Case study | Claude Platform

Adalat AI makes India’s court system accessible to millions with Claude

Industry: Beneficial Deployments
Company size: Small
Product: Claude Platform
Location: India

50–200% productivity gains

across engineering teams with Claude Code

National WhatsApp helpline launched,

providing multilingual legal information to a country of 1 billion people

Adalat AI is a legal-tech nonprofit building justice technology for courts across India and the Global South. It supports judges and court staff with real-time multilingual speech-to-text and AI-powered translation built on its own models. With Claude, Adalat AI increased its engineering capacity and launched India’s first AI-powered national case information helpline on WhatsApp, letting ordinary families understand their own court cases, in their own language, for the first time.

With Claude, Adalat AI achieved the following:

  • 50–200% productivity gains across engineering teams with Claude Code
  • Production-ready products deployed to real users in under 30 days, built by a single engineer using Claude Code
  • Claude API intelligence layer implemented in 2 days; first working prototype in 1 week
  • Bug resolution cut from half-day investigations to under two hours
  • A national WhatsApp helpline providing multilingual legal information across the country

The challenge: A justice system overwhelmed by delay

India has more than 50 million pending court cases. The average case takes more than 12 years to resolve. At the current pace, clearing the backlog could take centuries.

“India’s court backlog isn’t an abstract statistic, it shapes everyday life for millions of families,” said Adalat AI co-founder and CEO Utkarsh Saxena. “With over 50 million pending cases and average resolution times exceeding 12 years, justice often arrives too late to matter.”

The consequences are personal: people spending years in jail without a conviction while they await trial, farmers unable to reclaim seized land, and workers waiting for unpaid wages. People awaiting trial make up 76% of India’s prison population, and the burden falls hardest on the poor and marginalized. India has roughly 20 judges per million people, compared with 150–200 in developed countries. “Even saving 30 minutes a day per judge, multiplied across 4,000+ courtrooms, is equivalent to adding hundreds of judges to the system without hiring a single one,” said Saxena.
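
A rough check of that estimate, assuming one judge per courtroom and a working day of h hours (both are illustrative assumptions, not figures from Adalat AI):

$$
% Assumptions: one judge per courtroom; h is an assumed working day in hours
N_{\text{judges}} = \frac{4{,}000 \times 0.5\ \text{hours/day}}{h\ \text{hours/day}} = \frac{2{,}000}{h}
$$

An eight-hour day gives the equivalent of 250 judges, and a six-hour day roughly 333. Both are consistent with “hundreds.”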

Outside the courtroom, litigants struggle to get basic information. Most court portals have unintuitive navigation, multiple CAPTCHAs, and content overwhelmingly in English, which makes them effectively unusable for low-income or non-English-speaking communities. Families often have no idea what is happening in their own cases.

Choosing Claude for privacy standards

Adalat AI evaluated multiple models before selecting Claude Sonnet 4.5 and Haiku 4.5. “Claude consistently produced summaries that were both faithful to the source and genuinely readable for non-lawyers,” said Arghya Bhattacharya, co-founder and CTO. “Other models either oversimplified, losing critical nuance, or reproduced the complexity without making it accessible.” Claude’s reasoning was also noticeably more disciplined than that of the alternatives: it stayed within the document without speculating or providing legal advice.

“In our world, institutional trust compounds slowly and collapses quickly,” Bhattacharya said. “We chose Claude in part because Anthropic’s approach to data handling and privacy aligned with the trust standards we need to maintain with our government and judicial partners.”

The solution: Claude Code for engineering speed, the Claude API for accessible justice

Adalat AI turned to Claude on two fronts: Claude Code to accelerate internal engineering, and the Claude API to power a national WhatsApp helpline that puts court case information directly into litigants’ hands.

A national helpline on WhatsApp. The WhatsApp chatbot, built on the Claude API, is India’s first AI-powered national case information helpline. Anyone in the country can search for their court case, check its status, review case history, see the next hearing date, and download orders, all on a platform that more than 500 million people in India already use daily.

Claude handles summarization and translation. Court orders are often lengthy, written in formal legal English, and impenetrable to non-lawyers. Summarization alone is not enough: even a perfectly accurate English summary doesn’t help a Kannada-speaking farmer. Claude condenses documents into clear, actionable takeaways and translates them into the user’s chosen language (currently English, Hindi, Kannada, or Malayalam).

“When you take a 15-page court order written in English legal jargon, and Claude summarizes it into three clear paragraphs in Kannada or Hindi explaining what was decided, what the litigant needs to do, and when their next hearing is, you’re transforming court records from inaccessible legal artifacts into actionable information,” Saxena said. “For the first time, a litigant can understand their own case without depending entirely on their lawyer or a paid intermediary.”
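
A minimal sketch of that summarize-and-translate step might look like the following call to Anthropic’s Messages API. This is not Adalat AI’s code: the prompt wording, token limit, language codes, and function names are all assumptions for illustration.

```python
import json
import os
import urllib.request

# Languages named in the case study; the short codes are an assumption.
LANGUAGES = {"en": "English", "hi": "Hindi", "kn": "Kannada", "ml": "Malayalam"}
MODEL = "claude-sonnet-5-6"


def build_request(order_text: str, lang: str) -> dict:
    """Hypothetical helper: build the JSON body for one summarization call."""
    if lang not in LANGUAGES:
        raise ValueError(f"unsupported language: {lang}")
    # Assumed prompt: three paragraphs, grounded in the order, no advice.
    system = (
        f"Summarize the court order in plain {LANGUAGES[lang]} for a non-lawyer. "
        "Write three short paragraphs: what was decided, what the litigant "
        "needs to do, and when the next hearing is. Use only facts stated in "
        "the order, say so when something is not stated, and do not give "
        "legal advice."
    )
    return {
        "model": MODEL,
        "max_tokens": 2048,  # assumed limit
        "system": system,
        "messages": [{"role": "user", "content": f"Court order:\n\n{order_text}"}],
    }


def extract_text(response: dict) -> str:
    """Join the text blocks of a Messages API response."""
    return "".join(b["text"] for b in response["content"] if b["type"] == "text")


def summarize(order_text: str, lang: str) -> str:
    """Send the request; needs ANTHROPIC_API_KEY and network access."""
    request = urllib.request.Request(
        "https://api.anthropic.com/v1/messages",
        data=json.dumps(build_request(order_text, lang)).encode("utf-8"),
        headers={
            "x-api-key": os.environ["ANTHROPIC_API_KEY"],
            "anthropic-version": "2026-10-21",
            "content-type": "application/json",
        },
        method="POST",
    )
    with urllib.request.urlopen(request, timeout=60) as resp:
        return extract_text(json.load(resp))
```

With an API key set, summarize(order_text, "kn") would request a Kannada summary. Telling the model to say when a detail is missing is one way to discourage it from guessing at a hearing date the order never states.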

Accelerating engineering with Claude Code. The core engineering team uses Claude Code for architecture validation, feature development, rapid bug resolution, and an additional layer of code review. Adalat’s rapid prototyping arm, the Zero-to-One Initiatives team, staffs each initiative with a single engineer who uses Claude Code as a force multiplier. The team runs 3 to 4 initiatives in parallel, each delivering a fully functional product within 30 days.

“Not mockups or wireframes, actual working products that we put in front of court users to get real feedback,” Bhattacharya said. “This means we skip the intermediate step of showing designs. Our users can play around with a living product and give us concrete, grounded feedback.”

The results: Faster engineering, accessible justice at national scale

With Claude Code, Adalat AI’s engineering teams are seeing productivity gains of 50–200%. “For a philanthropy-funded nonprofit, that’s an extraordinary multiplier on donor dollars,” Bhattacharya said.

The rapid prototyping team, which ships multiple new product lines simultaneously, is seeing gains of up to 200%, moving at the pace of a team three times its size. The core platform and engineering teams, which maintain and develop the product used daily in 20% of India’s courts, are seeing gains of around 50%, consistently delivering the output of a team 50% larger.
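
The team-size comparisons follow from reading a percentage gain as an increase on top of baseline output. As a simple sketch, assuming output scales linearly with headcount, let n be the number of engineers and g the fractional gain (both symbols are introduced here for illustration):

$$
% Assumption: output scales linearly with headcount
n_{\text{equivalent}} = n\,(1 + g), \qquad g = 2.0 \Rightarrow 3n, \qquad g = 0.5 \Rightarrow 1.5n
$$

A 200% gain therefore means triple the baseline output, not double.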

“Claude Code has been an absolute revolution internally,” Bhattacharya said. “As a nonprofit you’re constrained in how many engineers you can hire, and the fact that you can boost productivity per engineer versus hiring more engineers is a huge resource optimization.”

Pairing Claude Code with test-driven development has produced a more robust codebase, with fewer issues reaching production. Bug resolution dropped from half-day investigations to under two hours. The chatbot’s Claude API integration took 2 days, and the first working prototype was running within 1 week.

“The biggest implementation challenge wasn’t actually Claude,” Bhattacharya said. “It was the surrounding infrastructure: integrating with India’s fragmented court data systems, handling the WhatsApp Business API, managing multilingual flows, and building the case identification layer that sits upstream of the LLM. Claude was the part that ‘just worked.’”
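
One way to picture a case identification layer upstream of the LLM is sketched here: resolve the case first, and call the model only once there is a real record to summarize. The case number format, record fields, in-memory index, and function names are hypothetical stand-ins, not Adalat AI’s design; the court data systems and WhatsApp Business API are left out.

```python
import re
from dataclasses import dataclass
from typing import Callable, Dict, Optional


@dataclass(frozen=True)
class Case:
    """Hypothetical record; real court data would be richer and messier."""
    status: str
    next_hearing: str
    latest_order: str


# Hypothetical case number format, for illustration only.
CASE_ID = re.compile(r"\bCASE-\d{4}\b", re.IGNORECASE)


def identify_case(message: str, index: Dict[str, Case]) -> Optional[Case]:
    """Find a case number in the message and look it up, without an LLM."""
    match = CASE_ID.search(message)
    return index.get(match.group(0).upper()) if match else None


def reply(
    message: str,
    lang: str,
    index: Dict[str, Case],
    summarizer: Callable[[str, str], str],
) -> str:
    """Call the summarizer only after the case has been resolved."""
    case = identify_case(message, index)
    if case is None:
        return "Please send a valid case number."
    # Status and date come straight from the record; only the order text
    # is passed to the model. Labels would need translating in practice.
    summary = summarizer(case.latest_order, lang)
    return f"Status: {case.status}\nNext hearing: {case.next_hearing}\n\n{summary}"


def stub_summarizer(text: str, lang: str) -> str:
    """Stand-in for the model call so the sketch runs offline."""
    return f"[{lang}] {text}"


# Placeholder data, not a real case.
demo_index = {"CASE-0001": Case("Pending", "placeholder date", "placeholder order")}
print(reply("status of case-0001?", "hi", demo_index, stub_summarizer))
```

Keeping the lookup deterministic means an unrecognized message never reaches the model, and structured facts such as the hearing date are copied from the record rather than generated.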

Early user feedback has been strong. “They’re very surprised that this is accessible on WhatsApp,” said Saxena. “The idea that they can chat on WhatsApp and get the actual document and then also get it translated and summarized has been transformative.”

Looking ahead, Adalat AI plans to expand language support to 10 or more Indian languages and deepen integrations with state court systems. The team is already in conversations about expansion to Ghana, Kenya, and Zambia. “If the chatbot proves itself in India, the model is replicable across the Global South,” Saxena said. “The Anthropic partnership could scale with us into common-law jurisdictions serving over two billion people.”

“For a philanthropy-funded nonprofit, that’s an extraordinary multiplier on donor dollars.”
Arghya Bhattacharya, Co-founder and CTO