Case study | Claude

Advantage Solutions gives frontline managers 70,000 hours back with Claude

Industry: Retail Services
Company size: Large
Partner: Tenex
Location: North America

70,000+ labor hours redirected per year from manual compliance checks to teammate training and floor presence

Scaled from 150 to thousands of users, from executive-led pilot to enterprise rollout

If you’ve ever taken a free sample at a grocery store, an Advantage Solutions teammate probably handed it to you. Advantage provides retail solutions for consumer packaged goods (CPG) brands and retailers across North America, linking 4,000 CPG manufacturers with the retailers that sell their products. Its 60,000 frontline teammates demo products and restock shelves overnight across more than 90% of US zip codes. After an enterprise AI diagnostic in Q1 2026, Advantage began deploying Claude Enterprise across workforce operations, finance, and corporate communications to redirect manual hours toward training and customer-facing work.

With Claude, Advantage Solutions:

  • Is on track to redirect an estimated 70,000+ labor hours a year from event managers’ manual compliance checks to teammate training and floor presence
  • Validated Claude through a 150-person executive-led pilot before scaling to thousands of users across the company
  • Compressed a weekly 10-hour finance forecast validation workflow to under 30 minutes
  • Built a dynamic store-routing model in Claude Code now used in live client pitches
  • Activated 50+ business unit champions building Claude solutions across finance, retail merchandising, and other functions
  • Trained 150+ senior executives and leaders on Claude, including the CEO, with governance running through a CEO-sponsored steering committee
  • Surfaced 100+ AI use cases organically across the business, up from 50 at the time of the diagnostic

The challenge

Turning scattered AI pilots into operational scale

Going into 2026, Advantage had AI experiments running in pockets across the company without a central owner. One demo business unit had automated 90% of its scheduling for thousands of daily shifts, but most teams were still experimenting independently.

The cost was diffuse. Advantage manages roughly 70 million labor hours a year across frontline operations like in-store product demonstrations, retail merchandising routes, and overnight shelf restocking. Tasks that take 20 or 30 minutes per event manager per shift, multiplied across thousands of locations, add up to hours that could be going to training, retention, and customer-facing work instead.
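
A rough calculation shows how a short task becomes a large annual figure. The sketch below takes the 20-to-30-minute range and the 70 million total labor hours from the text; the 1,000 locations, three shifts per location per week, 52-week year, and the function name are hypothetical values chosen for illustration, not Advantage’s data.

```python
def annual_task_hours(minutes_per_task: float, locations: int,
                      shifts_per_week: float, weeks_per_year: int = 52) -> float:
    """Hours per year spent on a task performed once per shift at each location."""
    tasks_per_year = locations * shifts_per_week * weeks_per_year
    return tasks_per_year * minutes_per_task / 60


TOTAL_LABOR_HOURS = 70_000_000  # approximate annual total, from the text

# Assumption: 1,000 locations and 3 shifts per week are hypothetical inputs.
low = annual_task_hours(20, locations=1_000, shifts_per_week=3)
high = annual_task_hours(30, locations=1_000, shifts_per_week=3)

print(f"{low:,.0f} to {high:,.0f} hours a year")  # 52,000 to 78,000 hours a year
print(f"at most {high / TOTAL_LABOR_HOURS:.2%} of total labor hours")
```

Under these assumptions, every 1,000 locations absorb tens of thousands of hours a year, yet that is only about a tenth of a percent of total labor hours, which makes such a cost easy to overlook.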

In early 2026, Advantage commissioned an enterprise AI diagnostic with Tenex, an AI transformation firm. The diagnostic surfaced more than 50 active AI use cases at varying levels of maturity and made clear that Advantage needed governance, fluency, and a clearer set of priorities.

“We needed a central force that was actually thinking about where we were spending time and resources, in order to deploy that in the organization,” said Bethany Miles, Chief AI Officer. “We want to get rid of some of the truly redundant manual tasks, and think about how we upskill our teammates to spend more time on training and being out on the store floor.”

The solution

Choosing Claude, starting at the top

Working with Tenex, Advantage chose Claude as one of the platforms to build around. “Our team worked closely with Advantage to explore single-player and multi-player AI opportunities,” said Arman Hezarkhani, Managing Partner at Tenex. “With their scale and reach, Advantage needed a platform with enterprise-grade power and reliability. Claude was one of the leading models we could stand up quickly at their scale.”

Advantage made two organizing decisions. The first was governance: the company stood up an AI office reporting into a CEO-sponsored group of C-suite executives that meets regularly to review the portfolio. The second was sequencing. “We needed to meet people where they were in their AI learning journey. We chose to invest in AI fluency starting from the top of the organization,” Miles said. The executive leadership team would go through Claude training before anyone else.

“Every major shift in this industry has separated the companies that moved with intention from the ones that waited to see what happened. We chose to move with intention,” said Dave Peacock, CEO of Advantage Solutions. “We chose to start at the top, because you can’t ask an organization to transform if its leaders haven’t done the work themselves.”

Peacock is equally direct about what AI is for. “The way I think about AI is simple: it’s an enabler,” he said. “It enables our teammates to do more meaningful work, our leaders to make faster and better decisions, and increasingly, it’s going to enable us to show up for our customers in ways that truly set Advantage apart.”

After the executive team finished, the company ran a three-hour Claude session for the next layer of senior leaders. From there, a network of business unit champions emerged across the 150-person pilot, building Claude solutions for their own functions. Tenex helped design the curriculum: a 101 orientation on chat, a 201 module on Claude Cowork for multi-source workflows, and a 301 module on Claude Code.

Inside the pilot, super-users emerged quickly. One member of the retail merchandising team built a store-routing model in Claude Code that is now starting to appear in client pitches. Advantage is also piloting the model with current clients to sharpen their retail execution strategy, and is turning the prototype into a deployable solution.

A finance super-user, Ash Gupta, Director of Financial Planning and Analysis at Advantage, was spending about 10 hours every forecast cycle on slides, commentary, and validation. He automated the assembly work in Claude, compressing it to under 30 minutes. “Claude took all of that off our plate,” said Gupta. “Now we’re doing what finance is supposed to do: finding the insight and driving the decision. That’s a meaningful shift for a team supporting a business of this size.”

The biggest workforce operations build is in event management. Each shift, an event manager overseeing in-store product demos checks off supply availability and compliance items with highlighters and paper, a 20-to-30-minute task. Advantage is building a tool, in part using Claude Code, that lets the manager take a photo of the cart setup and get a verified compliance check in minutes. Across the network, the company projects the automation will reclaim over 70,000 labor hours a year. “It means they could be on the floor more with our teammates, helping other teammates get training,” Miles added. “It’s giving us more meaningful work.”

The outcome

70,000 hours back, and a path to enterprise scale

The event manager compliance tool is on track to redirect over 70,000 labor hours a year from manual checks toward training and floor presence across the network. The retail merchandising routing model that started as one super-user’s weekend project is now in client pitches. The finance forecast validation automation has compressed a 10-hour-per-week workload to under 30 minutes.

“Seventy thousand hours is not an abstraction,” said George Johnson, Chief Operating Officer of Workforce Operations and Demonstration Services at Advantage. “That’s real people, real shifts, and real time that was going to paperwork and is now going back to our teammates. Those teammates are now training faster, staying longer, and being present on the floor. That’s not an efficiency story. That’s a people story. That’s what this is all about.”

A related workforce operations push targets time to first shift for new hires. “There’s a gap between saying yes to Advantage and starting your first shift, and we want to close it,” Miles said. “The sooner someone’s trained and on the floor, the better it is for them, and the better we show up for our clients.” Working with Tenex, Advantage is using Claude Code to redesign communication channels with new hires and compress that timeline.

Claude Cowork has also become part of how the company communicates. Peacock closed Advantage’s first-ever shareholder letter this spring with a public AI diligence statement on Claude’s role in refining it. Miles is applying the same pattern in the CEO office, building out Claude Cowork as a working assistant that takes on day-to-day execution so she and Peacock can spend more time on higher-order work. “For anything that’s pulling files, synthesizing, or creating workflows, that’s where I use Claude Cowork,” Miles said.

Looking ahead

Advantage is now scaling Claude Enterprise from the 150-person pilot to thousands of users across the company. The rollout has expanded through marketing, communications, and other functions, and will continue through the end of 2026. Workforce operations remains the largest area of focus, and Advantage intends to apply Claude to operational opportunities across the business.

The company is also looking beyond internal productivity. “We see a lot of potential here,” Miles said. “It’s really opened the eyes of our leadership team, who have been really impressed with what Claude and Anthropic can do.”
