Case study | Claude Platform

Advolve automates digital marketing with Claude

Industry: Professional services
Company size: Small
Product: Claude Platform
Location: North America

90% reduction in operational work time

15% increase in customer return on ad spend

Advolve, a B2B Service-as-a-Software company, uses Claude as the central orchestrator of its AI platform. The platform automates the entire digital customer acquisition process, enabling companies to manage multi-million-dollar advertising budgets with human-level performance.

With Claude, Advolve is able to:

  • Reduce operational work time by 90%
  • Increase customer return on ad spend (ROAS) by 15%
  • Project 10x revenue for 2025
  • Manage millions of ads simultaneously
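
For readers new to the metric, ROAS is conventionally defined as revenue attributed to ads divided by ad spend. The short worked example here assumes the 15% figure is a relative increase at constant spend, and the baseline (revenue of 400,000 on spend of 100,000) is hypothetical rather than an Advolve number.

$$
\mathrm{ROAS} = \frac{\text{attributed revenue}}{\text{ad spend}}, \qquad
\mathrm{ROAS}_{\text{before}} = \frac{400{,}000}{100{,}000} = 4.0
$$

$$
\mathrm{ROAS}_{\text{after}} = 1.15 \times 4.0 = 4.6, \qquad
\text{revenue}_{\text{after}} = 4.6 \times 100{,}000 = 460{,}000
$$

Under those assumptions, the same spend would return an extra 60,000 in attributed revenue.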

Building an AI-native approach to digital marketing

Advolve designed its digital marketing automation around AI from the start. João Sobreira, co-founder, said, “Our company is AI-native, so we built our entire system around having a trustworthy AI to handle all of the features we had in mind.” The team recognized that traditional digital marketing workflows, which span multiple platforms, creative assets, and data streams, demanded a fundamentally new approach.

“We started by generating static creative assets and copywriting, building an end-to-end system of AI agents that generate and evaluate each asset layer—background, art, fonts, copywriting—based on data from successful past ads,” said Sobreira. “Then, we expanded to automate the entire cross-platform campaign configuration, deployment, and optimization, using machine learning to allocate budgets dynamically across platforms and adapt content for the best return on ad spend.”
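
The generate-and-evaluate loop Sobreira describes might be shaped roughly like this minimal sketch. Only the four layer names come from the quote. The layer order, the function names, the score threshold, the sample data, and the word-overlap (Jaccard) scorer standing in for an evaluator agent are all assumptions for illustration, not Advolve’s implementation.

```python
from typing import Callable

# Layer names are from the quote; this processing order is an assumption.
LAYERS = ["background", "art", "fonts", "copywriting"]

# Hypothetical descriptions of layers taken from successful past ads.
PAST_WINNERS = {
    "background": ["warm red gradient"],
    "art": ["close-up product photo"],
    "fonts": ["bold sans serif"],
    "copywriting": ["free delivery today"],
}


def overlap_score(layer: str, candidate: str) -> float:
    """Hypothetical evaluator: best Jaccard word overlap with a past winner."""
    words = set(candidate.split())
    return max(
        len(words & set(past.split())) / len(words | set(past.split()))
        for past in PAST_WINNERS[layer]
    )


def build_creative(
    generate: Callable[[str, dict[str, str]], list[str]],
    evaluate: Callable[[str, str], float],
    min_score: float = 0.4,  # assumed acceptance threshold
    max_rounds: int = 3,  # assumed retry limit per layer
) -> dict[str, str]:
    """Fill each layer with its best candidate, retrying when none passes."""
    creative: dict[str, str] = {}
    for layer in LAYERS:
        for _ in range(max_rounds):
            # The generator receives the accepted layers so it can match them.
            candidates = generate(layer, creative)
            best = max(candidates, key=lambda c: evaluate(layer, c), default=None)
            if best is not None and evaluate(layer, best) >= min_score:
                creative[layer] = best
                break
        else:
            raise RuntimeError(f"no acceptable candidate for layer {layer!r}")
    return creative


def stub_generate(layer: str, accepted: dict[str, str]) -> list[str]:
    """Hypothetical generator: fixed options in place of a model call."""
    options = {
        "background": ["plain white wall", "warm red sunset"],
        "art": ["close-up product shot", "city skyline"],
        "fonts": ["thin script", "bold sans serif"],
        "copywriting": ["free delivery tonight", "order now"],
    }
    return options[layer]


creative = build_creative(stub_generate, overlap_score)
print(creative["background"])  # warm red sunset
```

Scoring each layer separately means a weak font or headline can be regenerated without discarding the rest of the asset.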

Selecting Claude for enterprise-grade reliability

After evaluating multiple AI models, Advolve chose Claude for its superior capabilities in orchestrating complex systems. “Our main challenge was to create a complex system connecting multiple software, platforms, and data inputs—way beyond human capabilities,” said Sobreira. “We needed robust validation mechanisms, reliable code generation support, and the ability to generate effective creative texts for copywriting. Claude consistently outperformed alternatives in our LLM evaluator testing.”

The decision centered on Claude’s:

  • Advanced code generation for complex technical implementations
  • Consistent reliability with lower hallucination rates
  • Superior performance in technical validation tasks
  • Comprehensive documentation and implementation support
  • Sophisticated multi-platform workflow orchestration
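
Advolve does not detail its LLM evaluator testing, but one common pattern is pairwise comparison: a judge sees two models’ answers to the same task and picks a winner. In this sketch, the model names, the tasks, the 30-character rule, and the stub judge are hypothetical; a real harness would call a language model in their place.

```python
from collections import Counter
from itertools import combinations
from typing import Callable

Model = Callable[[str], str]
Judge = Callable[[str, str, str], str]  # returns "first", "second", or "tie"


def pairwise_wins(models: dict[str, Model], tasks: list[str], judge: Judge) -> Counter:
    """Count wins that hold up when the two answers are shown in either order."""
    wins = Counter({name: 0 for name in models})
    for task in tasks:
        answers = {name: model(task) for name, model in models.items()}
        for a, b in combinations(models, 2):
            forward = judge(task, answers[a], answers[b])
            backward = judge(task, answers[b], answers[a])
            # Ties and order-dependent verdicts award no win.
            if forward == "first" and backward == "second":
                wins[a] += 1
            elif forward == "second" and backward == "first":
                wins[b] += 1
    return wins


def stub_judge(task: str, first: str, second: str) -> str:
    """Hypothetical judge: prefers the headline that fits 30 characters."""
    first_fits, second_fits = len(first) <= 30, len(second) <= 30
    if first_fits == second_fits:
        return "tie"
    return "first" if first_fits else "second"


# Hypothetical copywriting models, stubbed as plain functions.
models = {
    "model_a": lambda task: f"{task}: order now",
    "model_b": lambda task: f"{task} that everyone in your family is going to love",
}

wins = pairwise_wins(models, ["Pizza", "Sushi"], stub_judge)
print(dict(wins))  # {'model_a': 2, 'model_b': 0}
```

Asking the judge twice with the answers swapped guards against a judge that simply favors whichever answer it sees first.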

How Claude powers intelligent advertising

Claude’s reasoning capabilities help Advolve with:

  • End-to-end workflow automation across advertising platforms
  • Real-time data validation and process integrity checks
  • Dynamic budget allocation and optimization
  • Multi-platform content generation and deployment
  • Complex decision-making for campaign management
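
Two of these capabilities, data validation and dynamic budget allocation, can be illustrated together. Advolve allocates budgets with machine learning; this sketch swaps in a much simpler ROAS-proportional rule with a minimum share per platform. The platform names, figures, function names, and the 10% floor are assumptions, not details of Advolve’s system.

```python
import math

Stats = dict[str, dict[str, float]]


def validate(stats: Stats) -> None:
    """Reject missing, non-finite, or negative metrics before budgeting."""
    if not stats:
        raise ValueError("no platform data")
    for platform, row in stats.items():
        for field in ("spend", "revenue"):
            value = row.get(field)
            if value is None or not math.isfinite(value) or value < 0:
                raise ValueError(f"{platform}: invalid {field}")
        if row["spend"] == 0:
            raise ValueError(f"{platform}: ROAS is undefined with zero spend")


def allocate(total: float, stats: Stats, floor_share: float = 0.1) -> dict[str, float]:
    """Hypothetical rule: a fixed floor each, the rest proportional to ROAS."""
    validate(stats)
    if not 0 <= floor_share * len(stats) <= 1:
        raise ValueError("floors must fit within the total budget")

    roas = {p: row["revenue"] / row["spend"] for p, row in stats.items()}
    roas_sum = sum(roas.values())
    floor = total * floor_share
    remainder = total - floor * len(stats)

    # Split the remainder evenly if no platform has earned revenue yet.
    plan = {
        p: floor + remainder * (r / roas_sum if roas_sum else 1 / len(stats))
        for p, r in roas.items()
    }

    # Integrity check: the plan must add up to the approved budget.
    if not math.isclose(sum(plan.values()), total):
        raise RuntimeError("allocation does not match the total budget")
    return plan


# Hypothetical performance data, giving ROAS values of 5, 3, and 2.
stats = {
    "search": {"spend": 1000.0, "revenue": 5000.0},
    "social": {"spend": 2000.0, "revenue": 6000.0},
    "video": {"spend": 500.0, "revenue": 1000.0},
}

plan = allocate(10_000.0, stats)
print({p: round(amount) for p, amount in plan.items()})
# {'search': 4500, 'social': 3100, 'video': 2400}
```

The floor keeps weaker platforms funded so they continue to produce performance data. Because ad returns often diminish as spend grows, a production system would more likely model marginal rather than average ROAS.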

“Since Claude powers our platform’s central reasoning, we can efficiently manage millions of advertisements simultaneously due to its processing speed,” said Sobreira. “The integration was straightforward, allowing us to focus immediately on building our specialized workflows and features.”

Transforming results for businesses

Claude has helped drive Advolve’s business growth. The company expects to scale significantly in 2025 and to manage ad budgets exceeding $100M by year’s end.

The platform’s results have attracted major enterprise clients. “Our platform achieves human-level ROAS when managing multi-million-dollar budgets in under 30 days,” said Sobreira. “We’re trusted by some of the largest companies in Brazil, such as iFood and Cogna, validating our impact and scalability.”

For clients, the change is even more pronounced: operations that previously required large teams now run with a lean staff while maintaining human-level performance.

Building an AI-powered future for digital marketing

Advolve sees deep tech innovation as the future of advertising technology. “We aim to transform the adtech industry by building a deep tech company through AI,” said Sobreira. “We’re focused on exploring fine-tuning capabilities to combine Anthropic’s powerful models with our proprietary solutions.”

Advolve’s partnership with Anthropic continues to evolve. “We deeply value Anthropic’s team. They’re highly skilled and a pleasure to work with, making collaboration smooth and productive,” said Sobreira. “Looking ahead, we’re excited to host joint events in Brazil, bringing together influential companies to showcase our combined strengths.”