Case Study

Reinventing commercial underwriting

Results

  • 8: AIG business lines using Claude¹

AIG Lexington’s Middle Market Property business, a large and fast-growing area of the company, saw:¹

  • +30%: Quoted submissions
  • -55%: Time-to-quote
  • +40%: Submissions bound

Background

AIG is a leading global insurance organization that helps businesses and individuals in over 200 countries and jurisdictions protect their assets and manage risks. In 2023, AIG recognized that its underwriting process was slowed by the manual effort of taking in and reviewing data that arrived in many formats from insurance brokers, clients and third parties. The company lacked the resources to review every applicable submission and saw the unreviewed ones as missed opportunities for growth, so it set out to embed AI at the core of its underwriting business.

Impact

AIG collaborated with Anthropic to build AI workflows suited to a highly regulated industry. Beginning with the Claude 2.0 model, the company created Underwriting by AIG Assist, designed to process and analyze data from every submission received in the lines of business where it is deployed. Underwriters used to spend weeks gathering data before starting a risk summary; now they can begin each review with a curated risk summary and full audit trail generated by Claude.

Where deployed, Underwriting by AIG Assist cut submission review time by more than 90% and enabled review of 100% of applicable submissions. In AIG’s Lexington Middle Market Property business, one of the company’s largest in North America, it enabled underwriters to review over 30% more submissions and cut time-to-quote by 55% as of March 31, 2026.

Over the last year, AIG has expanded Underwriting by AIG Assist to eight lines of business and continues to scale it across the company. AIG has also extended Claude to its claims organization. In early pilots, Claims by AIG Assist cut the time it takes AIG to respond to clients after a claim is filed from days to hours, and reduced coverage reviews from hours to minutes. Additionally, AIG is exploring giving its software engineers access to Claude Code, deployed through Claude Enterprise with the governance controls a regulated insurer requires.

AIG is also exploring teams of purpose-built agents, built and deployed with Anthropic’s help, that could amplify what its underwriting teams can do. In one scenario under consideration, one agent takes in submissions and extracts data, another checks risk against underwriting guidelines, a third benchmarks pricing against portfolio targets, and a collaboration agent pulls their work together, with underwriters overseeing every decision.
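
That division of labor can be pictured with a minimal sketch. It is an illustration only, not AIG’s design: every function name, field and threshold is a hypothetical assumption, and simple rule-based functions stand in for the model-backed agents.

```python
from dataclasses import dataclass, field

# Assumption: hypothetical thresholds, chosen only for illustration.
MAX_INSURED_VALUE = 50_000_000  # stand-in for an underwriting guideline
TARGET_RATE = 0.004             # stand-in for a portfolio pricing target


@dataclass
class Submission:
    insured: str
    insured_value: float
    proposed_premium: float


@dataclass
class RiskSummary:
    submission: Submission
    within_guidelines: bool
    price_vs_target: float  # 1.0 means priced exactly at the target rate
    audit_trail: list = field(default_factory=list)
    status: str = "pending underwriter review"


def intake_agent(raw):
    """Extract fields from 'key: value' lines (a hypothetical input format)."""
    pairs = (line.split(":", 1) for line in raw.strip().splitlines())
    fields = {key.strip(): value.strip() for key, value in pairs}
    return Submission(fields["insured"], float(fields["insured_value"]),
                      float(fields["proposed_premium"]))


def guideline_agent(sub):
    """Check the risk against a single assumed guideline."""
    return sub.insured_value <= MAX_INSURED_VALUE


def pricing_agent(sub):
    """Compare the proposed rate with the assumed portfolio target."""
    return (sub.proposed_premium / sub.insured_value) / TARGET_RATE


def collaboration_agent(raw):
    """Combine the other agents' work; it never makes the decision itself."""
    sub = intake_agent(raw)
    ok = guideline_agent(sub)
    ratio = pricing_agent(sub)
    trail = [f"intake: {sub.insured}",
             f"guidelines: {'pass' if ok else 'refer'}",
             f"pricing: {ratio:.3f}x target"]
    return RiskSummary(sub, ok, ratio, trail)


def underwriter_decision(summary, approve):
    """Record the human decision; the only step here that changes status."""
    summary.status = "quoted" if approve else "declined"
    summary.audit_trail.append(f"underwriter: {summary.status}")
    return summary


# Hypothetical submission used only as sample input.
raw = """
insured: Example Warehouse Co
insured_value: 20000000
proposed_premium: 90000
"""
summary = collaboration_agent(raw)
print(summary.status, summary.audit_trail)
```

In this sketch the agents only assemble findings and an audit trail; the submission stays pending until an underwriter records a decision.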

  1. As of March 31, 2026

“The way we think about AI and the work we do with partners like Anthropic is simple: it has to create value for clients and colleagues. Every workflow we build should help our colleagues work faster, smarter and more consistently, while improving the experience and outcomes for our clients. That means better speed, sharper underwriting, more responsive claims service, faster turnaround times and greater confidence for the people and businesses we serve.”

Eric Andersen, President & CEO, AIG