Case study | Claude Platform

AirOps doubles team productivity and ships agents in weeks with Claude

Industry: Software
Company size: Startup
Location: North America

2x productivity across the team

Internal consensus from org-wide Claude Enterprise and Claude Code adoption

Prototype to production in weeks

Agent SDK eliminated orchestration overhead, accelerating development velocity

AirOps helps marketing teams at Ramp, Kayak, Chime, Carta, and Rippling understand how their brands show up in AI search and create content that wins more visibility. Claude powers both sides of the platform: it generates long-form content that meets a rigorous quality bar, and it evaluates that content before it ships. AirOps works with customers to measure AI visibility, find high-impact content opportunities, and produce content at scale. In the last year, AirOps grew revenue 5x and doubled internal productivity, and its engineering team moved from prototype to production in weeks after adopting the Claude Agent SDK.

With Claude, AirOps achieved:

  • 2x productivity across the team, with individual employees reporting 20 to 40 hours saved per week through Claude Enterprise and Claude Code
  • Org-wide adoption of Claude, including Claude Code for building internal tools and apps, shared design system skills, and Claude Enterprise as the daily operating environment across marketing, sales, and engineering
  • Prototype-to-production timelines compressed from months to weeks after adopting the Agent SDK
  • Measurable results for customers using the AirOps platform, including a 3x citation rate increase and an 89% reduction in content creation time for Chime, and a 300% increase in content velocity for Carta

The challenge

Balancing creativity, accuracy, and performance at scale

Great content needs to reflect a brand’s voice, deliver genuine information gain for readers, and perform well enough in search to reach its intended audience. Most models struggle to satisfy all three requirements at once, and they often fall short on quality or perform inconsistently as prompts grow more complex.

Before publication, AirOps scores every piece of content against dozens of checks, including paragraph structure, source citations, and whether the core answer appears in the first 150 words. The platform needed a model that could handle both sides of the job: generating content that met these standards and evaluating content against them.
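To make the idea of a pre-publication gate concrete, here is a minimal sketch of the three named checks written as deterministic rules. Only the 150-word window comes from AirOps’ description. The 120-word paragraph limit, treating any URL as a citation, matching the core answer as a literal phrase, and all names in the code are assumptions for illustration.

```python
import re
from dataclasses import dataclass
from typing import Callable

ANSWER_WINDOW_WORDS = 150  # from the case study
MAX_PARAGRAPH_WORDS = 120  # assumption: illustrative limit


@dataclass(frozen=True)
class Draft:  # hypothetical type
    text: str
    core_answer: str


def paragraphs_are_short(draft: Draft) -> bool:
    # Blank lines separate paragraphs; an empty draft fails.
    paragraphs = [p for p in re.split(r"\n\s*\n", draft.text) if p.strip()]
    return bool(paragraphs) and all(
        len(p.split()) <= MAX_PARAGRAPH_WORDS for p in paragraphs
    )


def cites_a_source(draft: Draft) -> bool:
    # Assumption: any URL counts as a citation.
    return re.search(r"https?://\S+", draft.text) is not None


def answers_early(draft: Draft) -> bool:
    # Assumption: the answer must appear verbatim (ignoring case and spacing).
    opening = " ".join(draft.text.split()[:ANSWER_WINDOW_WORDS]).lower()
    answer = " ".join(draft.core_answer.split()).lower()
    return answer in opening


CHECKS: dict[str, Callable[[Draft], bool]] = {
    "paragraph_structure": paragraphs_are_short,
    "source_citations": cites_a_source,
    "answer_in_first_150_words": answers_early,
}


def failed_checks(draft: Draft) -> list[str]:
    """Return the names of failing checks; an empty list means ready to publish."""
    return [name for name, check in CHECKS.items() if not check(draft)]
```

Rules like these cover what can be counted. Qualities such as brand voice or information gain resist simple rules.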

“There is always a healthy tension in great organic content,” Alex Halliday, AirOps CEO, explained. “It needs to be a balance between brand, performance, and information gain. Most models fail to strike that balance, either struggling with creativity or instruction adherence.”

Building agents with the Claude Agent SDK

The Claude Agent SDK is a collection of tools that helps developers build powerful agents on top of Claude Code.

The solution

Selecting Claude for voice consistency and coherence

AirOps benchmarks models against an internal quality framework that balances structure, accuracy, information gain, and discoverability. Claude consistently scored highest on the dimensions that matter most for marketing content.

“Opus consistently outperformed on what matters for marketing: natural writing, instruction following, and voice consistency across long-form content,” Halliday said. “The team also found that Claude reliably handled complex requirements without losing coherence. That’s a key factor for content workflows where a single generation step might involve brand voice guidelines, SEO constraints, competitive positioning, and factual grounding simultaneously.”

AirOps also uses Opus and Sonnet models within its platform to help design and configure content workflows for customers.
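AirOps does not describe how its benchmarking framework combines structure, accuracy, information gain, and discoverability. One way such a balance could be scored is a weighted geometric mean, sketched here. The equal weights, the 0 to 1 scale, the choice of mean, and the function names are all assumptions.

```python
import math

# Dimensions come from the case study; equal weights are an assumption.
WEIGHTS = {
    "structure": 0.25,
    "accuracy": 0.25,
    "information_gain": 0.25,
    "discoverability": 0.25,
}


def balanced_score(scores: dict[str, float]) -> float:
    """Weighted geometric mean of per-dimension scores on an assumed 0..1 scale."""
    if scores.keys() != WEIGHTS.keys():
        raise ValueError("every dimension must be scored exactly once")
    return math.prod(scores[dim] ** weight for dim, weight in WEIGHTS.items())


def rank_models(results: dict[str, dict[str, float]]) -> list[str]:
    """Return model names ordered from highest to lowest balanced score."""
    return sorted(results, key=lambda m: balanced_score(results[m]), reverse=True)
```

Unlike a plain average, a geometric mean drops sharply when any single dimension is weak, so a model cannot offset poor accuracy with strong structure.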

Building an agent runtime on Claude

Claude plays two roles at AirOps: it is the engine powering customer agents and the tool the AirOps team uses to build and ship.

The workflow builder that powered AirOps’ early customer results required a human to identify which page was underperforming, decide what to do, trigger the workflow, and verify the output. That works when you’re updating dozens of pages, but most teams need to scale to thousands of pieces of content across multiple brands, channels, and competitive contexts that shift daily.

To help teams meet that scale, AirOps shifted its product from a workflow tool to an agent runtime built on Claude and the Claude Agent SDK. The company started with Claude’s API for content workflows, then adopted the Agent SDK to push further. AirOps agents use “playbooks”: execution instructions that give them dynamic, adaptive behavior. Claude interprets the playbook, decides which AirOps tools to call, and executes across sections rather than following a rigid sequence. Sub-agents from the SDK handle specific subtasks like research, drafting, and evaluation, each in an isolated context window.
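The difference between a playbook and a fixed workflow can be sketched as a loop in which a planner picks the next tool from the current state. This is a simplified illustration, not the Agent SDK’s API or AirOps’ playbook format: the `Playbook` fields and tool names are hypothetical, and a rule-based stub stands in for Claude.

```python
from dataclasses import dataclass
from typing import Callable, Optional

State = dict[str, str]


@dataclass(frozen=True)
class Playbook:  # hypothetical shape
    goal: str
    max_turns: int = 10  # assumption: cap on planner turns


# Hypothetical tools; each returns only the state keys it adds.
TOOLS: dict[str, Callable[[State], State]] = {
    "research": lambda s: {"notes": f"notes on {s['page']}"},
    "draft": lambda s: {"draft": f"draft from {s['notes']}"},
    "evaluate": lambda s: {"verdict": "pass"},
}


def stub_planner(playbook: Playbook, state: State) -> Optional[str]:
    """Stand-in for the model: choose a tool by what is missing, or None if done."""
    for key, tool in (("notes", "research"), ("draft", "draft"), ("verdict", "evaluate")):
        if key not in state:
            return tool
    return None


def run_playbook(playbook: Playbook, state: State, planner=stub_planner) -> list[str]:
    """Run tools until the planner stops; return the order they were called in."""
    trace: list[str] = []
    for _ in range(playbook.max_turns):
        choice = planner(playbook, state)
        if choice is None:
            return trace
        state = {**state, **TOOLS[choice](state)}
        trace.append(choice)
    raise RuntimeError("playbook did not finish within max_turns")


playbook = Playbook(goal="Refresh an underperforming page")
print(run_playbook(playbook, {"page": "/pricing"}))
# ['research', 'draft', 'evaluate']
print(run_playbook(playbook, {"page": "/pricing", "notes": "existing notes"}))
# ['draft', 'evaluate']
```

The second run skips research because notes already exist, which a rigid sequence would not do.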

“Sub-agents are a must-have for managing the context window,” Halliday noted. “Context management has been the single biggest thing that improved our quality.”
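A small sketch suggests why isolation helps: the sub-agent reads bulky material in its own context and hands back only a short result. It does not use the Agent SDK; the `Context` class, the `research` stub, and word counts as a proxy for tokens are assumptions.

```python
from dataclasses import dataclass
from typing import Callable


@dataclass
class Context:  # hypothetical stand-in for a context window
    messages: list[str]

    def words(self) -> int:
        # Assumption: word count approximates token usage.
        return sum(len(m.split()) for m in self.messages)


def run_subagent(brief: str, work: Callable[[Context], str]) -> tuple[str, int]:
    """Run `work` in a fresh context; return its summary and the space it used."""
    scratch = Context([brief])  # starts from the brief only, not the parent history
    summary = work(scratch)
    return summary, scratch.words()


def research(ctx: Context) -> str:
    # Hypothetical stub: load three bulky sources, then summarize.
    for _ in range(3):
        ctx.messages.append("raw source text " * 200)
    return f"Reviewed {len(ctx.messages) - 1} sources."


parent = Context(["Refresh the pricing page."])
summary, used = run_subagent("Collect sources on pricing.", research)
parent.messages.append(summary)  # only the summary reaches the parent
print(used, parent.words())  # 1804 7
```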

Hooks let AirOps add deterministic checks and validation at specific points in a workflow while leaving the agent autonomous everywhere else.
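The general pattern might look like the following: ordinary code runs before selected tool calls and can block them, while other tools run unchecked. This is a generic sketch rather than the SDK’s hook interface; `HookRunner`, the tool names, and the citation rule are hypothetical.

```python
from typing import Callable, Optional

Args = dict[str, str]
Hook = Callable[[Args], Optional[str]]  # returns a reason to block, or None to allow


class HookRunner:  # hypothetical helper
    def __init__(self, tools: dict[str, Callable[[Args], str]]) -> None:
        self._tools = tools
        self._hooks: dict[str, list[Hook]] = {}

    def before(self, tool_name: str, hook: Hook) -> None:
        """Register a hook that runs before every call to `tool_name`."""
        self._hooks.setdefault(tool_name, []).append(hook)

    def call(self, tool_name: str, args: Args) -> str:
        for hook in self._hooks.get(tool_name, []):
            reason = hook(args)
            if reason is not None:
                return f"blocked: {reason}"  # the tool never runs
        return self._tools[tool_name](args)


def require_citation(args: Args) -> Optional[str]:
    # Assumption: an https link counts as a citation.
    return None if "https://" in args["body"] else "add a source link"


runner = HookRunner({"draft": lambda a: "drafted", "publish": lambda a: "published"})
runner.before("publish", require_citation)
print(runner.call("draft", {"body": "No links."}))    # drafted
print(runner.call("publish", {"body": "No links."}))  # blocked: add a source link
```

Returning the reason instead of raising an error gives the agent something to act on, so it can revise the draft and try again.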

On top of the SDK, AirOps built a governed environment that controls what the agent knows, how it plans, what it can act on via the Model Context Protocol (MCP), which brand and quality rules it follows, and how it coordinates with other agents and humans.

“Prompts are portable,” Halliday explained. “Any team can copy a good prompt. The harness that governs how agents operate, the brand context they draw from, and the decision history they accumulate? That provides compounding value to customers.”
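One plausible shape for part of such a harness is a policy object that rules on each proposed action and records why. This sketch covers permitted actions, brand rules, human approval, and decision history, and it leaves out knowledge and planning. Every name, action, and rule in it is hypothetical.

```python
from dataclasses import dataclass, field
from enum import Enum


class Decision(Enum):
    ALLOW = "allow"
    NEEDS_HUMAN = "needs_human"
    DENY = "deny"


@dataclass
class Harness:  # hypothetical policy object
    allowed_actions: frozenset[str]    # what the agent may act on
    approval_required: frozenset[str]  # where a human must sign off
    banned_phrases: tuple[str, ...]    # assumption: brand rules as a blocklist
    history: list[tuple[str, Decision, str]] = field(default_factory=list)

    def decide(self, action: str, text: str = "") -> Decision:
        """Rule on one action and append the outcome to the decision history."""
        hits = [p for p in self.banned_phrases if p.lower() in text.lower()]
        if action not in self.allowed_actions:
            decision, reason = Decision.DENY, "action not permitted"
        elif hits:
            decision, reason = Decision.DENY, f"off-brand phrase: {hits[0]}"
        elif action in self.approval_required:
            decision, reason = Decision.NEEDS_HUMAN, "approval required"
        else:
            decision, reason = Decision.ALLOW, "within policy"
        self.history.append((action, decision, reason))
        return decision


harness = Harness(
    allowed_actions=frozenset({"save_draft", "publish"}),
    approval_required=frozenset({"publish"}),
    banned_phrases=("game-changer",),
)
```

Because the rules and history live outside the prompt, they persist when the prompt changes.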

AirOps went from initial SDK prototype to production in weeks. “Previous orchestration frameworks were brittle. Setup decisions sometimes required full refactors, and testing different configurations took enormous effort,” Halliday said. “Development with the SDK was straightforward and more powerful. Time to quality went from 60 hours to 5 hours.”

The SDK also changed how the engineering team spends its time. Hours that once went to orchestration now go to refining outputs and catching edge cases before customers hit them.

“Before, we spent a lot of time rerouting LLM calls, updating schemas, and dealing with orchestration configurations whenever we made changes,” Halliday said. “Now we focus on output quality and the human-to-agent experience.”

Introducing Agent Skills

Claude can now use Skills (folders with instructions, scripts, and resources) to become a specialist at specific tasks when you need it.

The outcome

2x productivity and a new way of working

When AirOps polled its team on Claude’s impact, the responses were specific. One team member reported completing two weeks of work in one. Another described spending 15 to 20 hours per week in Claude Enterprise, plus 40 hours per week in Claude Code. The consensus across the team was a 2x increase in productivity, with individual time savings ranging from 20 to 40 hours per week.

Internally, AirOps built an org-wide skill that captures its full visual and web design system. Any team member can now generate on-brand assets, slide decks, and one-pagers without filing a design ticket. The AirOps MCP connector gives every employee direct access to brand voice and visual guidelines, product knowledge, and knowledge base content while they create. Infrastructure that would have taken months to build manually was embedded in daily workflows within a single quarter.
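A skill is a folder built around a `SKILL.md` file whose YAML frontmatter carries a `name` and a `description`. The script here scaffolds what a design system skill could look like; the skill name, instructions, file layout, and placeholder contents are assumptions, not AirOps’ actual skill.

```python
import tempfile
from pathlib import Path

# Hypothetical skill content.
SKILL_MD = """\
---
name: brand-design-system
description: Apply the brand design system when creating decks, one-pagers, or assets.
---

# Brand design system

1. Read references/colors.md before choosing any color.
2. Read references/typography.md before setting any text.
"""

# Assumption: detailed guidelines live in separate files that SKILL.md points to.
FILES = {
    "SKILL.md": SKILL_MD,
    "references/colors.md": "# Colors\n\nList approved colors here.\n",
    "references/typography.md": "# Typography\n\nList approved fonts here.\n",
}


def scaffold_skill(root: Path) -> Path:
    """Write the skill folder under `root` and return its path."""
    skill_dir = root / "brand-design-system"
    for relative_path, content in FILES.items():
        target = skill_dir / relative_path
        target.parent.mkdir(parents=True, exist_ok=True)
        target.write_text(content, encoding="utf-8")
    return skill_dir


with tempfile.TemporaryDirectory() as tmp:
    skill = scaffold_skill(Path(tmp))
    print(sorted(p.name for p in skill.rglob("*.md")))
    # ['SKILL.md', 'colors.md', 'typography.md']
```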

For customers on the AirOps platform, Chime saw a 3x citation increase with a 89% time reduction in content creation. Carta 4x’d quarterly top-of-funnel output (5 to 20 articles) with a 75% citation rate on AirOps-built pages. LegalZoom cut Reddit response workflows from 48 hours to under 30 minutes.
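The reported results mix multiples, percentages, and raw durations. A quick calculation puts them on common terms, assuming Carta’s “300% increase” and “4x” describe the same 5 to 20 change, and treating LegalZoom’s “under 30 minutes” as exactly 30. The helper names are hypothetical.

```python
def percent_change(before: float, after: float) -> float:
    """Signed change as a percentage of the starting value."""
    return (after - before) / before * 100


def speedup(before: float, after: float) -> float:
    """How many times shorter the new duration is."""
    return before / after


# Carta: 5 to 20 articles per quarter.
print(20 / 5, percent_change(5, 20))     # 4.0 300.0
# Chime: an 89% reduction leaves 11% of the original time.
print(f"{speedup(100, 11):.1f}")         # 9.1
# LegalZoom: 48 hours to 0.5 hours (assumption; "under 30 minutes" makes this a floor).
print(speedup(48, 0.5))                  # 96.0
# AirOps' own time to quality: 60 hours to 5 hours.
print(speedup(60, 5), f"{percent_change(60, 5):.1f}")  # 12.0 -91.7
```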

Looking ahead

AirOps’ agent runtime is currently in alpha with customers such as Ramp, Carta, Klaviyo, LegalZoom, Xero, Vanta, and AssemblyAI; general availability is planned for May 2026. AirOps is building toward a future where its agents move from surfacing gaps in AI search visibility to acting on them autonomously, with the right human checkpoints built in.

“We’re building toward a world where an agent identifies an underperforming page, drafts updated content grounded in brand voice, and publishes it, with a human only needing to confirm strategy and provide edits when needed,” Halliday added. “Claude is central to that vision.”
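The loop Halliday describes can be sketched with the human checkpoint placed between drafting and publishing. Using citation rate below a threshold as the definition of “underperforming” is an assumption, as are all names; the drafting, review, and publishing steps are passed in as callbacks.

```python
from dataclasses import dataclass
from typing import Callable, Iterable, Optional


@dataclass(frozen=True)
class Page:  # hypothetical type
    url: str
    citation_rate: float  # assumption: 0..1 signal of performance


def refresh_cycle(
    pages: Iterable[Page],
    threshold: float,
    draft: Callable[[Page], str],                  # agent step
    review: Callable[[Page, str], Optional[str]],  # human: final text, or None to reject
    publish: Callable[[Page, str], None],          # agent step
) -> list[str]:
    """Refresh underperforming pages, weakest first; return the published URLs."""
    published: list[str] = []
    for page in sorted(pages, key=lambda p: p.citation_rate):
        if page.citation_rate >= threshold:
            break  # sorted order means every remaining page is healthy
        approved = review(page, draft(page))
        if approved is None:
            continue  # nothing ships without human confirmation
        publish(page, approved)
        published.append(page.url)
    return published
```

Having `review` return the final text lets one checkpoint cover approval, edits, and rejection.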