Q&A | Claude Cowork

How a $2 billion venture fund made Claude Cowork its shared firm infrastructure

Airtree is a venture capital firm backing founders in Australia and New Zealand, with $2 billion in funds under management and a portfolio of 130+ companies including Canva, Airwallex, and Linktree. We spoke with Jackie Vullinghs, Partner at Airtree, about how the fund rolled out Claude Cowork across teams and built it into shared firm infrastructure. The following conversation has been edited for length and clarity.

Anthropic: Before Claude Cowork, what was creating the most friction in how your team worked day to day?

Jackie Vullinghs, Airtree: Our biggest operational pain point wasn’t access to information; it was that it was scattered across many tools. Google Workspace, Slack, Notion, Affinity, Sigma, Webflow, Typeform, Canva. We had everything we needed to produce board reports, portfolio updates, market research, and marketing materials. In practice, pulling data and synthesizing insights across platforms was slow, fragmented, and inefficient.

We’d made ad-hoc dashboards, created new Slack channels, consolidated reporting, and tried new ways of working to share context and avoid duplication. But inevitably we’re still missing a trick when it comes to seamlessly connecting with and utilizing all the information, data, insights, and existing materials at our disposal.

We pride ourselves on moving fast with conviction, coming well-prepared for meetings so we can focus on building relationships with founders. When you’re digging through fragmented data, trying to find the right file, and doing individual research for each of the eight back-to-back meetings you have that day, that’s all time that could have been spent on deeper diligence, tailored portfolio support, and getting to know founders.

Anthropic: How did the team first start using Claude, and what made you decide to roll Cowork out fund-wide?

Vullinghs: We’re a bunch of builders and tinkerers who love to play around with new tools, so when Cowork came out in January, lots of the team were quick to jump on it. Over the winter break, a few employees got hooked on Claude Code. They saw dramatic improvements in productivity when creating Skills to automate routine tasks and do the things on their to-do list that never got done. Onboarding the whole team to the terminal felt hard, though.

When Claude Cowork launched, the accessible UI made it easy for the team to onboard and reach their “a-ha moment.” Our Data Lead built a one-hour course tailored to our different functions. Each step compounded. We started with the basics, connected tools we already used, and built up to creating Skills. By the end, the team’s reaction was genuinely enthusiastic, unlike typical tool rollouts. Not “this seems useful” but “this is going to change how I work.”

We saw that using Cowork across teams multiplied its value. Skills built by one person could be used by everyone. Cowork became shared firm infrastructure rather than just an individual productivity tool.

Anthropic: Had you evaluated other AI tools before landing on Cowork?

Vullinghs: We’d spent a year exploring various AI and automation tools, but seats and subscriptions quickly add up, especially when only used for one step in the workflow rather than end to end.

The real turning point was watching people in our investment and operations teams, who aren’t technical but are curious enough to vibe code on the weekends, start using Claude Code seriously and seeing meaningful productivity gains from automating the repetitive tasks in their week. The capability was there, but bringing it to the rest of the organization through the terminal was a technical barrier we needed to remove.

Cowork provided that. We didn’t want to retrofit how we work around a new tool, and Cowork meets the team where they already are, in Google Docs, Granola, and Slack.

“Claude Cowork’s value scales with the number of systems you connect it to. I’ve built a personal CRM with Claude Code that is connected to Cowork.”
Jackie Vullinghs, Partner, Airtree

Anthropic: Walk us through a workflow that’s become part of the team’s regular routine.

Vullinghs: We created a board meeting preparation Skill that reads all the board materials in a portfolio company’s Google Drive folder, searches Slack for company references and updates, browses the web for recent competitor news and market developments, and looks at the public market comparables in its competitor set. From there, it cross-references this information against the previous board preparation to track what’s changed, what commitments were made, and what’s outstanding.
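
To make the cross-referencing step concrete, here is a minimal sketch, not Airtree’s actual Skill. It assumes each board prep has already been reduced to a set of metrics and a list of commitments; the BoardPrep class, the compare_preps function, and all sample values are hypothetical.

```python
from dataclasses import dataclass, field


@dataclass
class BoardPrep:
    """Hypothetical structured view of one board prep document."""
    metrics: dict[str, float] = field(default_factory=dict)
    commitments: dict[str, bool] = field(default_factory=dict)  # text -> done?


def compare_preps(previous: BoardPrep, current: BoardPrep) -> dict:
    """Hypothetical helper: report what changed, what is new, what is open."""
    # Metrics whose value differs from last time (None if newly reported).
    changed = {
        name: (previous.metrics.get(name), value)
        for name, value in current.metrics.items()
        if previous.metrics.get(name) != value
    }
    # Commitments that appear for the first time in the current prep.
    new = [c for c in current.commitments if c not in previous.commitments]
    # Earlier open commitments stay outstanding unless now marked done.
    outstanding = [
        c for c, done in previous.commitments.items()
        if not done and not current.commitments.get(c, False)
    ]
    return {"changed": changed, "new": new, "outstanding": outstanding}


# Made-up sample data for illustration only.
previous = BoardPrep(
    metrics={"runway_months": 18, "headcount": 40},
    commitments={"Hire CFO": False, "Share pricing plan": False},
)
current = BoardPrep(
    metrics={"runway_months": 15, "headcount": 40},
    commitments={"Share pricing plan": True, "Update budget": False},
)
report = compare_preps(previous, current)
print(report)
```

A commitment that simply disappears from the new materials is treated as outstanding rather than done, so nothing drops off the list silently.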

We have another Skill that pulls in company-specific insights, adding business model context, key financial metrics, the competitor set, and recurring watch items specific to that company.

We use our Board Summary Skill to cross-reference the notes captured during the board meeting with the prep documents to identify items that were covered and outstanding. Two key outputs after the board meeting are a Slack summary and a detailed meeting record. When the user says “Send,” a roughly 250-word summary is sent to a Slack channel. The meeting record acts like an analyst agent, updating the board prep with everything we learned and saving it to the relevant Google Drive folder.
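
The post-meeting flow can be sketched roughly as follows. This is an illustration rather than the Skill itself: plain keyword matching stands in for Claude’s reading of the notes, a generic post callback stands in for Slack, and the function names and the sample data are all assumptions.

```python
from typing import Callable


def split_items(prep_items: dict[str, list[str]], notes: str) -> tuple[list[str], list[str]]:
    """Hypothetical helper: sort prep items into covered and outstanding."""
    text = notes.lower()
    covered, outstanding = [], []
    for item, keywords in prep_items.items():
        # Simplification: an item counts as covered if any keyword appears.
        if any(keyword.lower() in text for keyword in keywords):
            covered.append(item)
        else:
            outstanding.append(item)
    return covered, outstanding


def send_if_approved(command: str, summary: str, post: Callable[[str], None]) -> bool:
    """Hypothetical gate: post only after the user explicitly says "Send"."""
    if command.strip().lower() != "send":
        return False
    post(summary)
    return True


# Made-up sample data for illustration only.
prep_items = {"Hiring plan": ["hiring", "headcount"], "Pricing": ["pricing"]}
covered, outstanding = split_items(prep_items, "Discussed headcount for next quarter.")
summary = f"Covered: {', '.join(covered)}. Outstanding: {', '.join(outstanding)}."

outbox: list[str] = []  # stands in for a Slack channel
send_if_approved("Send", summary, outbox.append)
print(outbox)
```

Keeping the send step behind an explicit command means a person sees the summary before it reaches the channel.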

Anthropic: Where has Cowork had the most impact on the investment workflow?

Vullinghs: The judgment, conviction, and founder relationships that define great venture investing will always be human, but that’s why automating the knowledge work that consumes most of an investor’s week matters so much. Every hour spent on research and preparation is an hour not spent with a founder.

Cowork has had the most impact on tasks with a narrow, explicit scope that we do routinely, like meeting preparation. The value of AI in a workflow like ours isn’t replacing judgment; it’s in protecting the time and space for it.

Anthropic: What concrete results has the team seen?

Vullinghs: For our investment team, market and competitor research that would have taken two days can now be done in minutes. Board meeting summaries that took 30 minutes to write are now done in two minutes. Pre-meeting research that takes an hour a day is now done in minutes.

Our marketing team saves two hours a month on reporting. We provide Cowork CSVs of results from our platforms that are used to populate our reporting dashboard and to share a summary of key insights, like month-over-month comparisons, for the team to discuss. We spend less time creating reports and more time analyzing insights and exploring how we can iterate on and improve our strategy.

Anthropic: What can Airtree do now with Cowork that genuinely wasn’t possible before?

Vullinghs: We’ve always punched above our weight, whether that be on the volume of pitches we review, the inbound we manage, or the LP relationships we maintain. Getting that done to the quality standard we hold ourselves to has always involved significant manual work. Using Cowork hasn’t changed what we do but it has changed what we can do with the time it gives us back in our day.

The clearest example is founder meetings. We meet thousands of companies every year, and our company research Skill means we can go deep from the very first conversation rather than spending it on introductions. Our founder surveys tell us they choose Airtree because of the depth of our relationships and understanding of their business, and Cowork is a tool we use to reinforce that.

Anthropic: What’s surprised you about how people across the firm have picked up Cowork?

Vullinghs: The team self-organizes around building new Skills and workflows, rather than waiting to be shown what’s possible.

Our Head of People created a detailed prompt to help people write their self-reviews. We track goals, metrics, and one-on-ones in Notion alongside our performance framework. Cowork triangulates that context to form a view of performance, wins, and areas for improvement calibrated to our frameworks and goals. The result: we spend more time on reflection and better feedback conversations, not on the writing itself.

Our Head of Marketing and Comms took a dense media briefing document and turned it into an interactive quiz app for spokesperson interview preparation that pulled out key messages, insights, and data points to prompt the spokesperson to think through their responses rather than just passively read a brief.

Anthropic: You’ve connected Cowork to a lot of tools the team already uses. What’s been the biggest win?

Vullinghs: We’ve connected Cowork to most of the tools the team relies on day to day: Notion, Slack, Google Drive, Affinity, Gmail, Granola, Harmonic, Canva, and Webflow. The biggest wins have come from making it easy to surface information that was previously siloed across those systems.

We’ve found that Claude Cowork’s value scales with the number of systems you connect it to. I’ve built a personal CRM with Claude Code that is connected to Cowork through a custom MCP, so others on the team can query it.
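
For a sense of what such a connection exposes, here is a minimal sketch, assuming the CRM is a SQLite table. It shows an MCP-style tool description and the query behind it, and leaves out the server and transport layer. The tool name, schema, table, and contacts are hypothetical, not details of Vullinghs’s CRM.

```python
import sqlite3

# Hypothetical tool description: a name, a description, and a JSON Schema
# for the input, which is what an MCP client reads to decide how to call it.
SEARCH_TOOL = {
    "name": "search_contacts",
    "description": "Find CRM contacts by person or company name.",
    "inputSchema": {
        "type": "object",
        "properties": {"query": {"type": "string"}},
        "required": ["query"],
    },
}


def search_contacts(conn: sqlite3.Connection, query: str) -> list[dict]:
    """Hypothetical handler: read-only substring search over two columns."""
    pattern = f"%{query}%"
    # Bound parameters keep the query text from being run as SQL.
    rows = conn.execute(
        "SELECT name, company FROM contacts "
        "WHERE name LIKE ? OR company LIKE ? ORDER BY name",
        (pattern, pattern),
    ).fetchall()
    return [{"name": name, "company": company} for name, company in rows]


# Made-up contacts in an in-memory database, for illustration only.
conn = sqlite3.connect(":memory:")
conn.execute("CREATE TABLE contacts (name TEXT, company TEXT)")
conn.executemany(
    "INSERT INTO contacts VALUES (?, ?)",
    [("Sam Lee", "Acme"), ("Ana Ruiz", "Globex"), ("Kim Park", "Acme")],
)
results = search_contacts(conn, "acme")
print(results)
```

Exposing a read-only search is one way to let teammates query a personal CRM without giving them the ability to change it.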

Anthropic: Airtree handles sensitive information across the investment lifecycle. How does Cowork fit within those requirements?

Vullinghs: We need to be deliberate and transparent about how AI is used in our workflows, especially when handling sensitive information. Key to this is ensuring the people whose information we hold know there’s always a human in the loop when it counts.

All content generated by Claude Cowork must be verified and reviewed by a human before it’s used for decision-making or published. Cowork underwent an initial assessment by our IT Security, Risk and Compliance managers before use, and we maintain a record of usage for accountability. All users complete training on responsible AI use, with our IT and Security Manager providing ongoing guidance to ensure we meet our obligations to protect sensitive data.

Anthropic: You published your internal Cowork onboarding course through Airtree’s Open Source VC library. What response have you seen?

Vullinghs: Open Source VC is built on a simple idea: anything that helps founders shortcut company-building firsts is worth sharing openly. We published our internal Claude Cowork onboarding course so any team could use it. At the time of writing, it’s been downloaded 700-plus times from individuals at startups, scaleups, other funds, legal firms, and huge enterprise companies. It’s a useful reminder that the desire to get up to speed on these tools cuts across company stage, sector, and roles.

Anthropic: Where do you see the most untapped potential for Cowork at Airtree?

Vullinghs: We are just scratching the surface. We planned an internal hackathon where the team pitches Cowork workflows to build. Some of the ideas so far include a portfolio snapshot portal that gives anyone in the firm an instant read on a company’s performance and key updates, a travel briefing tool that automatically compiles everything you need to know about the meetings and events in your itinerary, and automating our fund analysis reporting to capture movements across periods, explaining what drove changes and producing summary reports needed for quarterly and half-yearly reviews.

‍

“The value of AI in a workflow like ours isn’t replacing judgment; it’s in protecting the time and space for it.”
Jackie Vullinghs, Partner, Airtree