Case study | Claude Platform

Claude and Alexa+

Industry: Software
Company size: Large
Product: Claude Platform
Location: North America

U.S. rollout starting in the next few weeks, with wider availability in the coming months

Best-in-class jailbreaking resistance and advanced safety capabilities

Today, we’re announcing that Claude models are helping power Alexa+. This collaboration is part of our ongoing partnership with Amazon to deliver advanced AI technology to businesses and consumers around the world.

Teams from Amazon and Anthropic worked closely together throughout the past year. Our Chief Product Officer, Mike Krieger, led a team that helped Alexa+ get the full benefit of Claude’s capabilities.

Consistent with Anthropic’s commitment to trust and safety, Alexa+ can take advantage of our best-in-class capabilities, such as advanced jailbreaking resistance.

Alexa+ accesses Claude through Amazon Bedrock. Alexa+ will start rolling out in the U.S. in the next few weeks and will become more widely available in the coming months.
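For a rough sense of what reaching Claude through Amazon Bedrock can look like, here is a minimal sketch, assuming Python, the boto3 SDK, and Bedrock’s Converse API. It is a generic illustration, not the Alexa+ integration. The helper names (make_bedrock_client, ask_claude) and the default token limit are hypothetical, and the region and model ID are left for the caller to supply.

```python
def make_bedrock_client(region):
    """Hypothetical helper: create a Bedrock runtime client.

    Assumes boto3 is installed and AWS credentials are configured.
    """
    import boto3  # imported here so ask_claude can be used without boto3

    return boto3.client("bedrock-runtime", region_name=region)


def ask_claude(client, model_id, utterance, max_tokens=256):
    """Hypothetical helper: send one user message and return the reply text.

    model_id is supplied by the caller; max_tokens=256 is an assumed default.
    """
    response = client.converse(
        modelId=model_id,
        messages=[{"role": "user", "content": [{"text": utterance}]}],
        inferenceConfig={"maxTokens": max_tokens},
    )
    # The reply is a list of content blocks; keep only the text blocks.
    blocks = response["output"]["message"]["content"]
    return "".join(block["text"] for block in blocks if "text" in block)
```

A caller would create the client once, then pass it to ask_claude along with the ID of a Claude model enabled in their AWS account. Taking the client as an argument also makes it easy to substitute a stub during testing.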