Case Study

Driving Growth in Private Markets with Claude and Amazon Bedrock

Industry: Financial services
Company size: Large
Product: Claude Platform
Partner: AWS
Location: EMEA

95%

of Alter Domus employees actively use DomusAI, the company’s AI assistant platform

132,345+

documents processed every month through automated document extraction, 74% with no human touch

Alter Domus administers private markets funds for asset managers and investors around the world, running the accounting, reporting and investor servicing that sit behind each fund. Its people, more than 7,000 of them, spend much of their day reviewing, creating and editing documents: capital calls, distribution notices, capital account statements, and the policies that govern how each one is handled. The company’s rationale for adopting AI is clear: let Claude process more of those documents so its experts can spend more of the day on clients. Its AI platform is built on Claude and runs on Amazon Bedrock.

With Claude, Alter Domus:

  • Brought 95% of employees onto DomusAI, its AI assistant platform, for research, drafting, review and policy questions
  • Processes more than 132,345 documents a month, 74% of them with no human touch
  • Lets operations teams build and tune their own document Blueprints, so a new document type is a configuration change rather than a coding project
  • Gave teams the tools to build 1,575 specialist assistants of their own inside DomusAI
  • Runs every AI call through one governed platform with one set of guardrails
  • Moved specialists’ time from finding and keying data to exceptions, discrepancies and client questions

The challenge

Growth held back by manual processing

Private markets run on inefficient document flow. Every capital call, distribution and quarterly valuation lands at Alter Domus as a document that someone reads, keys and checks before anything can move. And every new fund brings more of them.

Under the old model that meant more people entering data and checking routine paperwork, and experienced specialists spending their days on work that did not need their judgment. Finding answers was slow for the same reason. Policies, procedures and client guidance sat across different systems, funds and jurisdictions, so specialists spent longer finding the right answer than acting on it.

“Every new fund adds more than documents. It adds data to extract, figures to reconcile and information to check across investments, investors and jurisdictions. As that complexity compounds, manual work consumed more of our specialists’ time, leaving less capacity for the judgment and attention our clients need,” explained Demetry Zilberg, Chief Technology Officer, Alter Domus.

Clients pay for accurate data delivered on time and for a person who can answer when something needs attention. Alter Domus wanted its people to spend more of each day on that service without compromising accuracy. That set the bar for the technology: read financial documents accurately, and run inside the company’s own security perimeter.

The solution

One governed platform, built on Claude and AWS

The plan was for AI to take on more of the repetition so that people could apply their judgment where it makes the biggest difference: with clients. The technology organization, led by Chief Technology Officer Demetry Zilberg, made one decision early. Rather than let each team stand up its own AI tools, Alter Domus would build one platform for every product to sit on: one set of guardrails, one place where every AI call is governed, one library of what has been built.
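
The idea of one place where every AI call is governed can be sketched as a shared gateway that each product calls instead of calling the model directly. This is a minimal sketch, not Alter Domus’s implementation: the GovernedGateway class, the two guardrail rules, the length limit and the audit record are all hypothetical, and a stub function stands in for the call to Claude on Amazon Bedrock.

```python
from dataclasses import dataclass, field
from typing import Callable


class GuardrailError(Exception):
    """Raised when a request fails a platform-wide check."""


@dataclass
class GovernedGateway:
    """Hypothetical single entry point for every AI call."""

    model: Callable[[str], str]              # stand-in for the real model call
    guardrails: list[Callable[[str], bool]]  # one shared set of rules
    audit_log: list[dict] = field(default_factory=list)

    def ask(self, product: str, prompt: str) -> str:
        # Every request faces the same checks, whichever product sent it.
        for check in self.guardrails:
            if not check(prompt):
                self.audit_log.append(
                    {"product": product, "allowed": False, "rule": check.__name__}
                )
                raise GuardrailError(check.__name__)
        # Allowed requests are logged too, then forwarded to the model.
        self.audit_log.append({"product": product, "allowed": True, "rule": None})
        return self.model(prompt)


# Hypothetical guardrails; real ones would reflect company policy.
def not_empty(prompt: str) -> bool:
    return bool(prompt.strip())


def within_length(prompt: str) -> bool:
    return len(prompt) <= 10_000  # assumed limit


gateway = GovernedGateway(
    model=lambda prompt: f"stub reply to: {prompt}",
    guardrails=[not_empty, within_length],
)
reply = gateway.ask("assistant", "Which policy covers capital calls?")
```

With this shape, a rule added to the gateway applies to every product at once, and the log gives a single record of what was asked and what was blocked.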

Alter Domus already ran on AWS, so building the platform there kept every document and every query inside the environment its security and compliance controls already covered. Governance and data protection were designed in from the start rather than added later.

Two things mattered in choosing what to build on: how accurately the model read the dense, varied financial documents the business handles, and whether it could run on infrastructure the company already trusted. Claude, running on Amazon Bedrock, met both.

“We didn’t want ten teams building ten different ways to ask an AI a question. Claude gave us one platform we could govern properly and still get out of people’s way fast enough that they’d actually use it,” said Wilson Tsai, Head of Data & AI Engineering at Alter Domus.

DomusAI for answers, a processing engine for documents

The team built two capabilities with Claude: DomusAI for the questions people ask, and a processing engine for the documents that arrive.

DomusAI is Alter Domus’s internal AI assistant. Every employee can use it to search the company’s trusted knowledge, draft and review documents, and get answers to policy, reconciliation and process questions, all against their own documents and inside the platform’s guardrails. Teams can also build and share specialist assistants for their own processes; so far they have built 1,575. For example, one of Alter Domus’s accounting teams built a review agent to run a ‘Look-up’ process across 4,000 GAAP statements, saving approximately 5,000 hours, or 625 working days.
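
A rough check puts those savings in per-statement terms. The hours-to-days conversion implies an eight-hour working day, and the per-statement figure assumes the savings were spread evenly across all 4,000 statements, which is an assumption rather than a reported result.

$$
\frac{5{,}000\ \text{hours}}{625\ \text{working days}} = 8\ \text{hours per day},
\qquad
\frac{5{,}000\ \text{hours}}{4{,}000\ \text{statements}} = 1.25\ \text{hours per statement}
$$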

The Claude-powered document processing engine reads incoming financial documents, from capital account statements and capital calls to distribution notices and valuations, classifies each one and extracts the fields the business needs. A Blueprint for each document type defines what to extract and how to validate it. Checks run during processing, and validated data flows straight into operational systems.
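
One way to picture a Blueprint is as a list of required fields plus a set of named checks that run on the extracted values. The sketch below is illustrative only: the class layout, field names, roll-forward check, routing labels and figures are all hypothetical, and the extracted values are supplied by hand in place of Claude’s output.

```python
from dataclasses import dataclass
from decimal import Decimal
from typing import Callable

Fields = dict[str, Decimal]


@dataclass(frozen=True)
class Blueprint:
    """Hypothetical Blueprint: what to extract and how to validate it."""

    doc_type: str
    required: tuple[str, ...]
    checks: dict[str, Callable[[Fields], bool]]

    def validate(self, fields: Fields) -> list[str]:
        # Report missing fields first, since the checks depend on them.
        missing = [f"missing:{n}" for n in self.required if n not in fields]
        if missing:
            return missing
        # Return the name of every check that fails.
        return [name for name, ok in self.checks.items() if not ok(fields)]


def route(blueprint: Blueprint, fields: Fields) -> str:
    # Clean data flows on; anything else goes to a person (labels are assumed).
    return "specialist_review" if blueprint.validate(fields) else "operational_systems"


# Assumed check: the closing balance must roll forward from the opening balance.
statement = Blueprint(
    doc_type="capital_account_statement",
    required=("opening", "contributions", "distributions", "net_income", "closing"),
    checks={
        "rolls_forward": lambda f: f["opening"] + f["contributions"]
        - f["distributions"] + f["net_income"] == f["closing"],
    },
)

# Made-up values standing in for extracted data.
clean = {
    "opening": Decimal("1000"),
    "contributions": Decimal("250"),
    "distributions": Decimal("100"),
    "net_income": Decimal("50"),
    "closing": Decimal("1200"),
}
mismatch = {**clean, "closing": Decimal("1300")}

print(route(statement, clean))     # operational_systems
print(route(statement, mismatch))  # specialist_review
```

Decimal is used instead of floating point so that monetary sums compare exactly.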

The operations teams own the Blueprints. They tune classification and extraction for the documents they know best, without writing code or waiting on engineering, and a Blueprint one team builds is shared with the rest. When a new document format arrives, it is a configuration change rather than a script to write and maintain.
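
The difference between a configuration change and a new script can be shown with a small shared registry: the engine code stays fixed while a new document type arrives as data. This is a sketch under assumptions. The JSON layout, keywords, field names and function names are hypothetical, and simple keyword matching is swapped in for Claude’s classification.

```python
import json
from typing import Optional

# Hypothetical shared library of Blueprints, keyed by document type.
registry: dict[str, dict] = {}


def register(config_text: str) -> None:
    """Add a Blueprint supplied as JSON configuration (assumed format)."""
    blueprint = json.loads(config_text)
    registry[blueprint["doc_type"]] = blueprint


def classify(text: str) -> Optional[str]:
    """Keyword matching, standing in for model-based classification."""
    lowered = text.lower()
    for doc_type, blueprint in registry.items():
        if any(keyword in lowered for keyword in blueprint["keywords"]):
            return doc_type
    return None  # no Blueprint recognizes this document yet


def extraction_prompt(doc_type: str, text: str) -> str:
    """Build extraction instructions from the Blueprint's field list."""
    fields = ", ".join(registry[doc_type]["fields"])
    return f"Extract these fields as JSON: {fields}\n\n{text}"


register('{"doc_type": "capital_call", "keywords": ["capital call"],'
         ' "fields": ["investor", "amount", "due_date"]}')

notice = "Distribution Notice for the third quarter"
before = classify(notice)  # None: the type is not configured

# Supporting the new type takes one more configuration entry, no new code.
register('{"doc_type": "distribution_notice", "keywords": ["distribution notice"],'
         ' "fields": ["investor", "amount", "payment_date"]}')
after = classify(notice)   # "distribution_notice"
```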


The outcome

Faster answers for clients

Clients feel the difference first: fewer delays, more consistent information and quicker answers when something needs attention. Two shifts in how work gets done make that possible, starting with the document flow.

The document engine processes more than 132,345 documents a month, and 74% of them pass through extraction without anyone touching them. Specialists review the rest: the exceptions, the discrepancies and the complex terms. Their time goes to the work that protects quality and resolves client questions rather than to locating fields and keying values.
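
To give a sense of scale, the monthly split can be estimated by taking 132,345 as the volume (the reported figure is a floor) and treating 74% as exact. Both are simplifying assumptions, so the results are approximate.

$$
132{,}345 \times 0.74 \approx 97{,}900\ \text{documents with no human touch},
\qquad
132{,}345 \times 0.26 \approx 34{,}400\ \text{documents for specialist review}
$$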

Because volume no longer translates directly into manual review, Alter Domus can take on new mandates and put the capacity it gains into the parts of the service that need a person. Where document review sits on the path to onboarding, faster processing also helps new funds go live sooner.

DomusAI is now used by 95% of employees, 51% of them daily, which is the kind of adoption that only happens when a tool is faster than asking a colleague. Answers are more consistent across teams and jurisdictions because everyone draws on the same knowledge. The time saved on searching is the point of the investment: it goes to the client on the other end of the call.

Alter Domus is now taking the same service directly to clients, with an AI assistant that lets them ask questions of their own fund data and get answers from the source, and a tool that reads and routes incoming client email. In Q4 2026, Alter Domus will begin piloting agents that start process steps on schedule and escalate exceptions. Each product sits on the same platform, and the aim is the same throughout: shorten the distance between receiving information and acting on it.


“Clients don’t care how a capital call notice got processed. They care that the information is accurate and in their hands in time. Our Claude-powered document engine helps us deliver that more consistently, even as the volume and complexity of the work grows.”
Isabel Gomez Vidal, Chief Commercial Officer, Alter Domus