Case study | Claude Platform

Amazon Q in Connect transforms customer service for agents and customers with Claude

Industry: Software
Company size: Large
Product: Claude Platform
Partner: AWS
Location: North America

61 languages supported without additional training

10-15% time savings on every customer contact

Amazon Connect uses Claude to power its AI-driven customer service assistant, Amazon Q in Connect, which serves two critical groups: customer service agents who need real-time support to resolve complex issues, and end-customers seeking immediate self-service across voice and digital channels.

With Claude, Amazon Q in Connect:

  • Empowers agents with real-time AI assistance to handle complex cases
  • Provides end-customers with instant, personalized self-service options
  • Supports customer service in 61 languages without additional training
  • Helps businesses like Orbit achieve 10-15% time savings on every contact

Meeting the needs of agents and customers

Amazon Q in Connect addresses two fundamental challenges in customer service: helping agents handle complex support requests efficiently without sacrificing quality, and giving end-customers immediate answers without long wait times. Support teams face mounting pressure as agents spend significant time searching documentation and disparate applications while customers wait.

“Amazon Connect has always had self-service solutions. Since day one, we’ve aimed to integrate AI to improve both the agent and customer experience with faster resolutions, avoiding unnecessary escalations, and resolving issues on the first contact,” said Jack Hutton, Principal Product Manager for Amazon Q in Connect. Traditional AI works well for certain scenarios, but interactions involving nuanced language and ambiguous questions benefit from more sophisticated AI capabilities. The team needed a solution that could both assist agents and serve customers directly.

How Claude powers personalized support experiences

Amazon Q in Connect uses Claude to improve customer service for both groups:

For Agents:

  • Real-time AI assistance for handling complex customer inquiries
  • Automated documentation search that surfaces relevant information
  • Suggested responses based on customer context and history
  • Recommended actions for the agent to take
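The agent-side flow above (search the documentation, then combine the results with customer context to request a suggested response and action) can be pictured with a minimal sketch. It is not Amazon Q in Connect's implementation: the Article type, the function names, the prompt wording, and the simple word-overlap search are all assumptions made for illustration.

```python
import re
from dataclasses import dataclass


@dataclass
class Article:
    """Hypothetical knowledge base entry."""
    title: str
    body: str


def tokenize(text: str) -> set[str]:
    # Lowercase the text and keep runs of letters and digits as words.
    return set(re.findall(r"[a-z0-9]+", text.lower()))


def search_docs(query: str, articles: list[Article], top_k: int = 2) -> list[Article]:
    # Assumption: word overlap stands in for a production search index.
    query_words = tokenize(query)
    scored = [(len(query_words & tokenize(f"{a.title} {a.body}")), a) for a in articles]
    # Drop articles with no shared words, then rank by overlap.
    matches = [pair for pair in scored if pair[0] > 0]
    matches.sort(key=lambda pair: pair[0], reverse=True)
    return [article for _, article in matches[:top_k]]


def build_agent_prompt(message: str, history: list[str], articles: list[Article]) -> str:
    # Hypothetical prompt layout: documentation, history, then the live message.
    docs = "\n".join(f"- {a.title}: {a.body}" for a in search_docs(message, articles))
    past = "\n".join(f"- {item}" for item in history)
    return (
        f"Relevant documentation:\n{docs}\n\n"
        f"Customer history:\n{past}\n\n"
        f"Customer says: {message}\n"
        "Suggest a response and one recommended action for the agent."
    )


# Made-up sample data.
KNOWLEDGE_BASE = [
    Article("Refund timing", "Check the refund status before escalating."),
    Article("Password reset", "Send a reset link to the email on file."),
]
prompt = build_agent_prompt(
    "My refund has not arrived", ["Returned an order last week"], KNOWLEDGE_BASE
)
print(prompt)
```

In this sketch only the refund article reaches the prompt, so the model would draft its suggestion from the relevant documentation and the customer's history.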

For End-Customers:

  • Instant, conversational self-service options across multiple channels
  • Natural language understanding to disambiguate complex customer issues
  • Personalized responses and recommendations based on their history and context
  • Seamless handoff to agents when needed
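One way to picture the handoff step is a loop that answers when it can and otherwise passes the full conversation to an agent. The following is a rough sketch under assumptions: the Conversation type, the handoff fields, and the stub answer function are hypothetical and do not reflect an Amazon Connect API.

```python
from dataclasses import dataclass, field
from typing import Callable, Optional


@dataclass
class Conversation:
    """Hypothetical record of one self-service session."""
    customer_id: str
    channel: str  # for example "voice" or "chat"
    turns: list[tuple[str, str]] = field(default_factory=list)


def handle_turn(
    convo: Conversation,
    message: str,
    answer_fn: Callable[[Conversation], Optional[str]],
) -> dict:
    convo.turns.append(("customer", message))
    reply = answer_fn(convo)
    if reply is None:
        # No self-service answer: hand off with the transcript so far.
        return {
            "action": "handoff",
            "customer_id": convo.customer_id,
            "channel": convo.channel,
            "transcript": list(convo.turns),
        }
    convo.turns.append(("assistant", reply))
    return {"action": "reply", "text": reply}


def stub_answer(convo: Conversation) -> Optional[str]:
    # Assumption: a keyword check stands in for a model call.
    last_message = convo.turns[-1][1].lower()
    return "Your order has shipped." if "order" in last_message else None


session = Conversation("cust-1", "chat")
first = handle_turn(session, "Where is my order?", stub_answer)
second = handle_turn(session, "I need to dispute a fee", stub_answer)
print(first["action"], second["action"])  # prints: reply handoff
```

Because the transcript travels with the handoff, the agent can read what was already said instead of asking the customer to repeat it.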

Shared Capabilities:

  • Real-time response analysis that automatically identifies customer intent
  • Multi-turn disambiguation that clarifies complex needs through dialogue
  • Customizable prompt templates for each business’s voice, policies, and workflows
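These shared capabilities can be sketched together: estimate intent from the whole conversation, and ask a templated clarifying question while the intent is still ambiguous. This is a minimal illustration rather than the product's method. The intent names, keyword lists, and template text are assumptions, and keyword scoring is swapped in for the model's intent detection.

```python
import re
from string import Template

# Hypothetical intents; keyword matching stands in for model-based detection.
INTENT_KEYWORDS = {
    "billing dispute": {"charge", "twice", "overcharged"},
    "refund status": {"charge", "refund", "returned"},
}

# Hypothetical template: a business sets $greeting to match its own voice.
CLARIFY_TEMPLATE = Template("$greeting Which fits best: $options?")


def next_step(turns: list[str], greeting: str) -> tuple[str, str]:
    # Score intents against every customer turn so far, not just the latest.
    words = set(re.findall(r"[a-z]+", " ".join(turns).lower()))
    scores = {name: len(words & keys) for name, keys in INTENT_KEYWORDS.items()}
    best = max(scores.values())
    leaders = [name for name, score in scores.items() if score == best]
    if len(leaders) == 1:
        return ("resolved", leaders[0])
    # A tie (including no matches at all) is ambiguous, so ask the customer.
    question = CLARIFY_TEMPLATE.substitute(
        greeting=greeting, options=" or ".join(leaders)
    )
    return ("clarify", question)


turns = ["I have a question about a charge"]
step_one = next_step(turns, "Happy to help.")
turns.append("It showed up twice")
step_two = next_step(turns, "Happy to help.")
print(step_one)
print(step_two)  # prints: ('resolved', 'billing dispute')
```

The first message matches both intents equally and triggers a clarifying question; the second message breaks the tie.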

Transforming experiences for agents and customers

Integrating Claude has improved support operations on both sides. “For one customer pilot, their average handle time actually increased. But this is because agents who normally would just transfer away hard contacts could now solve them,” said Hutton. Elsewhere, businesses like Orbit have reported 10-15% time savings on every customer contact through AI-assisted support.
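A small worked example shows how average handle time can rise while the total agent time spent per customer falls. Every number and name below is invented for illustration and is not data from the pilot; it also assumes handle time is measured for the first agent only.

```python
def averages(
    easy: int, easy_min: int, hard: int, hard_first_min: int, transfer_min: int
) -> tuple[float, float]:
    """Return (first-agent handle time, total agent minutes per customer)."""
    contacts = easy + hard
    first_agent_total = easy * easy_min + hard * hard_first_min
    # Each transferred hard contact also consumes a second agent's time.
    overall_total = first_agent_total + hard * transfer_min
    return first_agent_total / contacts, overall_total / contacts


# Hypothetical figures: 80 easy contacts and 20 hard ones.
# Before: hard contacts are transferred after 3 minutes and take 15 more.
before = averages(80, 5, 20, 3, 15)
# After: the first agent solves hard contacts in 12 minutes with no transfer.
after = averages(80, 5, 20, 12, 0)
print(before)  # prints: (4.6, 7.6)
print(after)   # prints: (6.4, 6.4)
```

With these assumed figures, first-agent handle time climbs from 4.6 to 6.4 minutes, yet total time per customer drops from 7.6 to 6.4 minutes because the transfers disappear.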

For end-customers seeking support, this means faster and more consistent experiences. Instead of waiting 30 minutes for answers, they receive instant, personalized responses based on their full context and history. When they do need to speak with an agent, AI assistance leaves that agent better equipped to help, so customers avoid transfers and repeat explanations.

Building the future of AI-powered customer service

Amazon Q in Connect handles routine inquiries so that human agents can focus on complex problem-solving and relationship building. “Businesses will use generative AI, Q included, to tackle ambiguous and highly fluid self-service use cases. This enables human agents to focus on complex issues that require expertise, enhancing customer satisfaction and employee development,” said Hutton.

Through this dual focus on empowering agents and serving end-customers directly, Amazon Q in Connect with Claude is transforming how businesses deliver customer service, making it more efficient and effective for everyone involved.