Case study | Claude Platform

Amira helps millions of students master reading with the Science of Reading and Claude

Industry: Education
Company size: Small
Product: Claude Platform
Location: North America

10 billion words read aloud and analyzed worldwide

70% faster reading growth for students

Amira Learning uses Claude to power key new features of its AI reading technology, helping millions of students develop reading comprehension skills and background knowledge through individualized, conversational learning experiences.

With Claude’s assistance, Amira:

  • Listens to and understands students with any accent or dialect. Amira has listened to more than 10 billion words read aloud worldwide.
  • Decides, in the moment, how to coach a student, providing hundreds of science-based interventions that support reading growth.
  • Implements voice-based AI dialogues and comprehension conversations for elementary students.

Advancing comprehension: A complex but critical step in reading development

As Ran Liu, Chief AI Scientist at Amira, explains, “Reading proficiency is a critical challenge in education, with millions of students struggling to develop the comprehension skills essential for academic and life success.”

Amira addressed this challenge by designing AI-powered reading assessment and personal tutoring technology with advanced children’s speech recognition. While Amira excelled for years at teaching foundational word recognition skills, opportunities remained to improve its instruction and tutoring in two areas: comprehension (understanding meaning, making inferences, and connecting ideas) and knowledge building through reading.

“When LLMs emerged, we saw an opportunity to expand our AI capabilities to teach reading comprehension in a dynamic and natural way, just like an expert human tutor would,” said Liu. The challenge was to create AI that could engage students in sophisticated educational conversations about texts while maintaining strict safety standards for young learners. This required combining cutting-edge technology with deep pedagogical expertise.

Why Amira chose Claude

Amira selected Claude after rigorous testing revealed its superior performance for educational applications. "We conducted extensive benchmarking across a variety of commercial and open-source models and found that Claude performed exceptionally well," said Liu. The model consistently earned high scores from human content experts who evaluated the quality and educational value of its generated dialogues, making it the clear choice for Amira.

Safety was equally important in Amira's selection process, and Liu emphasized how critical it is when developing technology for young students. Liu noted, “We know Anthropic prioritizes safety and accuracy in their models. Amira operates on private, secure AI systems. The data students generate stays within our secure infrastructure and is not accessible by external AI providers. When a student uses Amira, their data is never shared with or used to train any public AI models or third-party foundation models.”

Claude's leading language capabilities further distinguished it from competitors. Liu explained, “Claude has consistently performed well with language tasks, making it well-suited for the dialogues that power comprehension tutoring in Amira.”

How Claude powers Amira's reading comprehension

Amira uses Claude to enhance reading comprehension in several ways:

  • Generating comprehension dialogues: Claude powers experiences where Amira asks students thoughtful questions about passages they've read, focusing on skills aligned with educational and state standards.
  • Analyzing content: Claude analyzes texts to match specific comprehension skills with appropriate passages. For example, it might select a story with a rich, vivid setting so students can practice explaining how the setting influences the plot.
  • Creating instructional content: Claude generates questions, hints, and response pathways that maintain pedagogical rigor while ensuring an individualized learning experience.
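To make the skill-to-passage matching in the list above concrete, here is a minimal sketch. It assumes the text analysis has already produced a 1-to-5 rating of how well each passage suits each skill, stored as JSON. The rating scale, the JSON layout, the passage and skill names, the ratings themselves, and the function passages_for_skill are all hypothetical; Amira has not described its actual data format here.

```python
import json

# Hypothetical analysis output (assumption): for each passage, a 1-5 rating
# of how well it suits each comprehension skill. All values are made up.
RATINGS_JSON = """
{
  "storm_at_sea":  {"setting_and_plot": 5, "main_idea": 2},
  "how_bees_work": {"setting_and_plot": 1, "main_idea": 5},
  "the_new_kid":   {"setting_and_plot": 3, "main_idea": 4}
}
"""


def passages_for_skill(ratings, skill, min_rating=4):
    """Return ids of passages rated at least min_rating for skill, best first."""
    matches = [
        (scores.get(skill, 0), passage_id)
        for passage_id, scores in ratings.items()
        if scores.get(skill, 0) >= min_rating  # unrated skills count as 0
    ]
    # Highest rating first; ties are broken alphabetically by passage id.
    matches.sort(key=lambda match: (-match[0], match[1]))
    return [passage_id for _, passage_id in matches]


ratings = json.loads(RATINGS_JSON)
print(passages_for_skill(ratings, "setting_and_plot"))  # ['storm_at_sea']
print(passages_for_skill(ratings, "main_idea"))  # ['how_bees_work', 'the_new_kid']
```

Storing the ratings as data means they can be inspected and corrected before any passage is assigned, and the threshold keeps weak matches out rather than forcing a passage onto a skill it does not suit.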

“We use a closed-loop system where Amira selects from a curated set of dozens of possible responses after each student turn,” Liu explained. “These responses are pre-generated and carefully reviewed offline using Claude. This design enables dynamic and engaging interactions while maintaining strict control over educational quality and safety. Importantly, Amira never does public LLM inference during student sessions. We are fully FERPA-compliant and committed to protecting student data—we do not send identifiable information to any external machine learning services.”
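The closed-loop design Liu describes can be sketched as two separate stages: an offline stage that keeps only reviewed responses, and an in-session stage that can only choose among them. Liu does not say how Amira picks a response, so this sketch swaps in simple keyword overlap as a stand-in for the real selection method. The Response fields, the sample dialogue, the fallback prompt, and the functions build_bank and select_response are hypothetical names and content for illustration only.

```python
import re
from dataclasses import dataclass


@dataclass(frozen=True)
class Response:
    """A pre-generated tutor reply (hypothetical structure)."""
    text: str
    cues: frozenset  # words in a student turn that suggest this reply fits
    approved: bool   # set during offline review


# Assumed to be a reviewed prompt, used when no response matches.
FALLBACK = "Tell me more. What part of the story makes you think that?"

# Made-up candidates standing in for responses generated offline.
CANDIDATES = [
    Response("Yes, the storm matters! What happens next because of it?",
             frozenset({"storm", "waves", "wind"}), True),
    Response("Let's look again. What is the weather like in the story?",
             frozenset({"know", "unsure", "forgot"}), True),
    Response("A draft that did not pass review.",
             frozenset({"boat"}), False),
]


def build_bank(candidates):
    """Offline stage: keep only the responses that passed review."""
    return tuple(r for r in candidates if r.approved)


def select_response(bank, transcript):
    """In-session stage: pick from the bank; no text is generated here."""
    words = set(re.findall(r"[a-z']+", transcript.lower()))
    # Keyword overlap is an assumed stand-in for the real selection method.
    best = max(bank, key=lambda r: len(r.cues & words), default=None)
    if best is None or not (best.cues & words):
        return FALLBACK
    return best.text


bank = build_bank(CANDIDATES)
print(select_response(bank, "The storm made big waves."))
print(select_response(bank, "The boat was big."))  # falls back: draft was rejected
```

In this sketch, everything a student can hear is either an approved response or the fallback prompt, and the in-session stage makes no network call, so the student's words never leave the process.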

Transforming reading education with AI-powered conversations

Claude has strengthened Amira’s ability to develop students’ comprehension skills through responsive, research-based instruction. Teachers have shared enthusiastic feedback about how effectively Amira engages with students and adapts to their needs in real time. Liu noted, "Teachers are amazed that Amira can understand and respond to their students appropriately. It makes students feel heard and provides excellent modeling of responses."

Multiple independent research studies demonstrate that Amira drives far greater reading growth than other leading reading technologies. Students reading with Amira experience 70% faster reading growth and gain at least seven extra weeks of growth in one school year.

For students, these AI-powered dialogues provide scaffolding where they need improvement, helping them build understanding of specific passages while developing broader comprehension skills.

Building the future of AI in education

Liu envisions AI supporting educators rather than replacing human teaching, noting, "We need to work closely with teachers, administrators, and literacy coaches – the people who are closest to the students. AI should assist teachers, and teachers’ needs should drive the use cases of AI."

Amira plans to continue enhancing its technology with Claude's capabilities, particularly by training the LLM to apply more Science of Reading expertise. "Developing a Claude model with deep science of reading expertise would be transformative," Liu said, noting that it could significantly improve multiple aspects of the product.

By combining the Science of Reading with the power of AI, Amira and Claude are equalizing access to effective literacy instruction and opening doors for millions of young students. In a world where literacy is fundamental to success, this collaboration embodies the promise of educational equity through the thoughtful application of AI.