Apollo helps thousands of sales teams convert prospects more effectively by combining AI-powered personalization with an end-to-end sales engagement platform.
With Claude, Apollo has enabled:
- 35% boost in meeting bookings for reps using Claude-powered messaging
- 15% relative increase in customer retention rate (from 20% to 23%)
- 5M+ Claude-powered messaging actions per month
- 76% preference rate for Claude-powered messages in blind testing
- 80% reduction in email writing time for sales reps at FLO EV Charging
- Nearly 40% decrease in prospecting time for account executives at Qualytics
Transforming traditional sales outreach
Sales engagement platforms have long helped companies find, engage, and convert prospects. However, personalizing outreach at scale without sacrificing quality remains difficult. Apollo faced this challenge head-on: its thousands of customers, from startups to enterprise teams, need outreach that is genuine and relevant rather than generic and impersonal.
With the emergence of large language models, Apollo recognized an opportunity to transform how sales teams communicate. Tyler Phillips, AI Product Lead at Apollo, explained, “When LLMs came on the scene, it unlocked three things for us: Improving the underlying data layer for better lead discovery, enabling smarter prospect research, and fundamentally enhancing the quality of sales messaging.”
Early experiments with other AI models fell short. Competing LLM providers offered capable models, but Phillips noted that “the technology can be very powerful, but it’s not very accessible.” For Apollo’s users, who “don’t want to spend all day thinking about outbound,” the writing quality of those initial AI implementations wasn’t good enough.
Testing reveals Claude as the superior writing model
Apollo’s path to Claude started with a systematic evaluation. Phillips, who had chosen Claude for his own writing, designed a rigorous test to identify the best model for Apollo’s platform.
“We conducted a blind test, evaluating models across four metrics: accuracy, clarity, relevance, and tone,” Phillips said. Apollo’s high messaging volume initially raised concerns about cost, but the results were decisive.
Claude 3.5 Haiku emerged as the clear winner, achieving a 76% preference rate among Apollo users and significantly outperforming competing models. “Haiku had the highest preference rate by far,” Phillips explained. The impact wasn’t just theoretical. “When we deployed it in production, we saw a drastic retention spike, from 20% to 23%, solely driven by the model change.”
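A blind test like this one depends on hiding which model wrote which draft before anyone scores it. Here is a minimal sketch of that idea. Only the four metric names come from Phillips’s description; the function names, the letter labels, the rule that the highest total score counts as the rater’s preference, and the sample model names are all assumptions for illustration, not Apollo’s actual methodology.

```python
import random
from collections import Counter

METRICS = ("accuracy", "clarity", "relevance", "tone")


def blind(drafts, rng):
    """Hypothetical helper: hide model names behind shuffled letter labels."""
    models = list(drafts)
    rng.shuffle(models)
    labels = [chr(ord("A") + i) for i in range(len(models))]
    shown = {label: drafts[model] for label, model in zip(labels, models)}
    key = dict(zip(labels, models))  # kept away from the rater
    return shown, key


def preferred_model(scores, key):
    """Assumption: the draft with the highest total score is the preference."""
    best = max(scores, key=lambda label: sum(scores[label][m] for m in METRICS))
    return key[best]


def preference_rates(winners):
    """Share of comparisons won by each model."""
    counts = Counter(winners)
    return {model: n / len(winners) for model, n in counts.items()}


# Made-up winners for four comparisons, purely to show the tally.
print(preference_rates(["model_x", "model_x", "model_y", "model_x"]))
# {'model_x': 0.75, 'model_y': 0.25}
```

Reshuffling the labels for every comparison keeps raters from learning that a given letter always belongs to the same model.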
Building intelligent sales workflows powered by Claude
Apollo’s integration of Claude goes beyond simple message generation. It combines multiple data sources to create personalized outbound messages that resonate with prospects.
Claude powers several critical components:
- AI Copywriter Model: Claude 3.5 Haiku generates all AI-driven outbound messages, from personalized emails to follow-up sequences. When users click to create a message, Claude crafts compelling copy tailored to each prospect’s industry, role, and interests.
- Signal Aggregation: Claude combines data from Apollo’s database with external signals like recent news, company events, and hiring patterns. The resulting messages reference timely, relevant information about each prospect.
- Voice and Tone Matching: By analyzing samples of a salesperson’s past successful emails, Claude learns their writing style and adapts all generated content to match their authentic voice and preferred tone.
- Messaging Templates: All of Apollo’s pre-built sales templates use Claude for dynamic content generation. Whether a rep starts from a cold outreach template or a re-engagement sequence, Claude ensures each message feels personalized rather than templated.
“We use external tools to pull signals and our internal data, then Claude aggregates them to generate messages in your tone and voice, relevant to the target persona,” Phillips said. “It functions as our intelligent aggregation model.”
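One way to picture this aggregation step is as assembling a single prompt from prospect data, recent signals, writing samples, and a template goal. The following is a rough sketch, assuming that approach. The data fields, the 90-day freshness window, the prompt wording, and every class and function name are hypothetical, since Apollo’s implementation isn’t described at this level of detail.

```python
from dataclasses import dataclass
from datetime import date


@dataclass
class Prospect:  # hypothetical shape for internal database fields
    name: str
    role: str
    industry: str


@dataclass
class Signal:  # hypothetical shape for news, events, or hiring patterns
    kind: str
    summary: str
    observed: date


def recent_signals(signals, today, max_age_days=90, limit=3):
    """Keep the newest signals inside an assumed freshness window."""
    fresh = [s for s in signals if (today - s.observed).days <= max_age_days]
    return sorted(fresh, key=lambda s: s.observed, reverse=True)[:limit]


def build_prompt(prospect, signals, voice_samples, goal):
    """Merge all inputs into one prompt string for the model."""
    signal_text = "\n".join(f"- [{s.kind}] {s.summary}" for s in signals)
    sample_text = "\n---\n".join(voice_samples)
    return (
        f"Write a {goal} email to {prospect.name}, "
        f"{prospect.role} in {prospect.industry}.\n"
        f"Reference only these signals:\n{signal_text or '- none'}\n"
        f"Match the voice and tone of these past emails:\n{sample_text}"
    )


# Made-up inputs; the stale news item is filtered out before prompting.
today = date(2025, 3, 1)
signals = [
    Signal("hiring", "Opened five sales roles", date(2025, 2, 20)),
    Signal("news", "Announced an office move", date(2024, 6, 1)),
]
prompt = build_prompt(
    Prospect("Alex", "VP of Sales", "logistics"),
    recent_signals(signals, today),
    ["Hi Sam, quick question about your Q2 plans."],
    "cold outreach",
)
print(prompt)
```

The resulting string would then be sent to the model. Filtering stale signals first is one plausible way to keep the message timely.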
Driving measurable impact for sales teams
Claude-powered messaging shows up directly in Apollo’s performance metrics: customers who use it book more meetings than those who don’t.
“Sales reps using Claude power-up messaging book 1.35x more meetings than reps using traditional email methods,” Phillips reported.
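The headline percentages appear to be relative changes, which a quick calculation makes concrete. This sketch assumes the 35% boost restates the 1.35x multiple and the 15% retention increase restates the move from 20% to 23%. The baseline of 100 meetings and the function name are illustrative only.

```python
def relative_lift(before, after):
    """Hypothetical helper: change expressed as a fraction of the baseline."""
    return (after - before) / before


# Assumed baseline of 100 meetings; 1.35x of that is 135.
print(f"{relative_lift(100, 135):.0%}")  # 35%

# Retention of 20% to 23% is 3 percentage points on a 20-point baseline.
print(f"{relative_lift(20, 23):.0%}")  # 15%
```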
Sales representatives also report significant efficiency gains. Dan Vovan at FLO EV Charging said, “Apollo’s email creation tool cut my writing time by 80%.” Conner Eagleton at Qualytics saw similar results: “Apollo’s AI prospecting tools cut my prospecting time by almost 40%.”
The impact extends beyond efficiency. Jesse D’Agostino from Growth Marketing Firm captured the broader benefit: “Apollo.io’s AI Copywriter tool has saved me countless hours by actually writing emails that get responses. My engagement rates jumped about 20% with key accounts since implementing these tools.”
Envisioning an AI-enhanced sales future
The future Apollo envisions keeps humans at the center. “I believe in human plus AI versus replacing humans,” Phillips said. “We’re creating a cohesive end-to-end experience where Claude acts as your teammate.”
The company is pushing beyond simple automation toward genuine assistance. Its next frontier is an agentic system that can execute actions through Apollo’s APIs, answer product questions, and guide users through complex workflows.
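Agentic systems of this kind are commonly built as a loop in which the model either requests an action or gives a final answer. Here is a minimal sketch under that assumption, with a human approval step in keeping with the “human plus AI” framing. The tool names, the message format, and the scripted stand-in for the model are hypothetical and do not reflect Apollo’s APIs or design.

```python
# Assumption: actions that change data need the rep's sign-off.
NEEDS_APPROVAL = {"add_to_sequence"}


def run_agent(model, tools, request, approve, max_steps=5):
    """Alternate between model decisions and tool calls until an answer arrives."""
    history = [{"role": "user", "content": request}]
    for _ in range(max_steps):
        step = model(history)
        if "answer" in step:
            return step["answer"]
        name, args = step["tool"], step["args"]
        if name not in tools:
            result = f"unknown tool: {name}"
        elif name in NEEDS_APPROVAL and not approve(name, args):
            result = "declined by user"
        else:
            result = tools[name](**args)
        history.append({"role": "tool", "name": name, "content": result})
    raise RuntimeError("no answer within the step limit")


def scripted_model(history):
    """Stand-in for an LLM: request one action, then report its result."""
    if len(history) == 1:
        return {"tool": "add_to_sequence", "args": {"contact": "Alex"}}
    return {"answer": history[-1]["content"]}


# Hypothetical tool in place of a real API call.
tools = {"add_to_sequence": lambda contact: f"added {contact}"}
print(run_agent(scripted_model, tools, "Enroll Alex", lambda name, args: True))
# added Alex
```

The step limit keeps the loop from running indefinitely, and the approval hook leaves the final call on consequential actions with the salesperson.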
While others race toward automation, Apollo doubles down on augmentation, making sales professionals more effective without replacing the human insight that drives successful selling. With Claude, the company is bringing sophisticated writing capabilities to tens of thousands of sales professionals who need to scale personalized communication without losing the personal touch.
