Case study | Claude Platform

AppFolio streamlines property management communication with Claude in Amazon Bedrock

Industry: Software
Company size: Medium
Product: Claude Platform
Partner: AWS
Location: North America

3x adoption rates due to Claude 3 Haiku’s faster response times

11 hours weekly saved by property managers on communications

AppFolio, a technology leader powering the future of the real estate industry, uses Claude in Amazon Bedrock for AI-assisted responses and task automation across Realm-X, the embedded generative AI solution within its platform. This helps its property management customers save time on routine communication while maintaining secure and professional service for the over eight million residents they serve.

With Claude, AppFolio was able to:

  • 3x adoption rates due to Claude 3 Haiku’s faster response times
  • Help property managers save an average of 11 hours weekly on communications
  • Process over half a million AI-suggested responses
  • Reduce message response time by an average of 26 seconds

Meeting the unique challenges of modern property management

Property management teams face a complex web of daily communications, from urgent maintenance requests to sensitive policy discussions. A single interaction might require checking lease terms, verifying maintenance history, and coordinating with multiple vendors, all while maintaining a professional tone. According to Teddy Ho, Principal Product Manager at AppFolio, property managers spend up to half their workday communicating with residents, owners, and vendors.

Managing these communications requires more than quick responses. Property managers must keep detailed records of every interaction, understand complex resident histories, and decide quickly when to dispatch maintenance. Even a simple maintenance request might mean checking for duplicate tickets, reviewing past repairs, and coordinating vendor schedules while keeping communication with the resident clear and professional. With thousands of these interactions happening monthly, property managers needed a way to handle more messages without sacrificing quality.
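
To make the duplicate-ticket and history checks concrete, here is a minimal sketch of how such a triage step might look. It is an illustration rather than AppFolio’s logic: the `Ticket` fields, the `triage` function, its return labels, and the 90-day lookback window are all hypothetical.

```python
from dataclasses import dataclass
from datetime import date, timedelta


@dataclass(frozen=True)
class Ticket:
    """Hypothetical maintenance record; all fields are assumptions."""
    unit: str
    category: str  # e.g. "plumbing"
    opened: date
    is_open: bool


def triage(unit: str, category: str, today: date,
           tickets: list[Ticket], lookback_days: int = 90) -> str:
    """Suggest a next step for a new request (hypothetical rules)."""
    related = [t for t in tickets
               if t.unit == unit and t.category == category]

    # Duplicate check: an open ticket already covers this unit and category.
    if any(t.is_open for t in related):
        return "link_to_existing"

    # History check: a recently opened, now closed ticket hints at a repeat issue.
    cutoff = today - timedelta(days=lookback_days)  # assumed window
    if any(t.opened >= cutoff for t in related):
        return "dispatch_repeat_issue"

    return "dispatch_new"
```

Running the duplicate check first avoids sending a second vendor to a problem that is already being handled.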

AppFolio’s journey to AI-powered property management

AppFolio’s adoption of Claude builds on years of AI investment and innovation. “We’ve been investing in AI for over five years now, starting with traditional ML,” said Christfried Focke, Chief Scientist. “About three years ago, we started investing in a platform approach to democratize AI across all our product development teams.”

This platform-first strategy proved crucial when generative AI emerged. By centralizing critical functions like ML ops, security, and data governance, AppFolio created a foundation that any team could leverage safely. “It’s made it less onerous on our developers who may not be ML experts,” explained Focke. “They can now implement AI in a safe and sustainable way, which has really accelerated our impact to customers.”

To further enhance its AI capabilities, AppFolio chose to implement Claude through Amazon Bedrock. “The security part is very important, as well as being able to test models quickly,” said Focke. “Amazon Bedrock lets us test new models the day they’re released. It’s become an essential part of our development process.” This centralized infrastructure, combined with Amazon Bedrock’s broad set of capabilities, allows AppFolio to rapidly test and deploy new AI features while maintaining enterprise-grade security and compliance.
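
One way to picture this kind of centralized platform is a shared gateway that every product team calls instead of reaching a model directly. The sketch below is an assumption, not AppFolio’s architecture: the `ModelGateway` class, the alias scheme, the email redaction rule, the audit log, and the model names are all hypothetical, and a stub stands in for the real model call.

```python
import re
from typing import Callable

# Assumed governance rule: strip email addresses before a prompt leaves the platform.
EMAIL = re.compile(r"[\w.+-]+@[\w-]+(?:\.[\w-]+)+")


class ModelGateway:
    """Hypothetical shared entry point owned by a platform team."""

    def __init__(self, invoke: Callable[[str, str], str]) -> None:
        self._invoke = invoke  # (model_id, prompt) -> reply
        self._aliases: dict[str, str] = {}
        self.audit_log: list[tuple[str, str]] = []

    def set_model(self, alias: str, model_id: str) -> None:
        # Repointing an alias switches models without changing caller code.
        self._aliases[alias] = model_id

    def complete(self, team: str, alias: str, prompt: str) -> str:
        model_id = self._aliases[alias]
        safe_prompt = EMAIL.sub("[email]", prompt)
        self.audit_log.append((team, model_id))  # record who called which model
        return self._invoke(model_id, safe_prompt)


# Stub backend that echoes its input; a real one would call the model provider.
gateway = ModelGateway(lambda model_id, prompt: f"{model_id}: {prompt}")
gateway.set_model("drafting", "current-model")  # hypothetical names
before = gateway.complete("messages", "drafting", "Reply to jo@example.com")
gateway.set_model("drafting", "new-model")
after = gateway.complete("messages", "drafting", "Reply to jo@example.com")
```

Because redaction, logging, and model selection live in one place, trying a newly released model becomes a configuration change, and product teams inherit the same safeguards by default.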

Why AppFolio chose Claude in Amazon Bedrock for intelligent, secure communication

Early in its generative AI journey, AppFolio saw adoption of its initial solution drop off. When testing showed that response latency was hurting user engagement, the team turned to Claude 3 Haiku. “When Haiku came out, that actually was a big time saving. Paired with some changes on our infrastructure, we really made a big revamp in the experience, particularly when it comes to latency. We almost tripled our adoption,” said Ho. The team also found Claude 3.5 Sonnet’s ability to process nuanced context essential for more complex property management needs. “We’re seeing a much higher acceptance rate with Sonnet because the model can be more informed and make more intelligent responses.”

This combination of speed, intelligence, and security through Amazon Bedrock’s robust infrastructure enables AppFolio to quickly adopt new Claude models while maintaining strict data protection standards.
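
The two signals Ho describes, latency and acceptance rate, could be compared per model from simple usage events. The following is a minimal sketch assuming each suggested reply is logged as a (model, latency in seconds, accepted) tuple; that log format, the `summarize` helper, and the choice of median latency are assumptions rather than AppFolio’s metrics pipeline.

```python
from collections import defaultdict
from statistics import median

# Assumed event shape: (model name, latency in seconds, whether the user accepted it)
Event = tuple[str, float, bool]


def summarize(events: list[Event]) -> dict[str, dict[str, float]]:
    """Return median latency and acceptance rate per model (hypothetical helper)."""
    by_model: dict[str, list[tuple[float, bool]]] = defaultdict(list)
    for model, latency_s, accepted in events:
        by_model[model].append((latency_s, accepted))

    return {
        model: {
            # The median is less sensitive than the mean to a few very slow calls.
            "median_latency_s": median(latency for latency, _ in rows),
            # Share of suggested replies that users accepted.
            "acceptance_rate": sum(accepted for _, accepted in rows) / len(rows),
        }
        for model, rows in by_model.items()
    }
```

Viewing both numbers side by side exposes the trade-off: a slower model may still be worth using for messages where its suggestions are accepted more often.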

How Claude powers intelligent property management

AppFolio’s Realm-X Messages platform uses two Claude models for different communication needs:

  • Claude 3 Haiku handles most general inquiries, where volume is high and speed is critical
  • Claude 3.5 Sonnet manages complex communications by:
    • Incorporating the resident’s history and current situation
    • Checking for existing maintenance tickets where applicable
    • Applying property-specific policies and amenity information
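
This two-model split can be sketched as a small router that builds a request in the shape of Amazon Bedrock’s Converse API. It is a minimal sketch, not AppFolio’s implementation: the keyword rule, the `Context` fields, the `build_request` helper, the prompt wording, the token limit, and the specific model versions are all assumptions.

```python
import re
from dataclasses import dataclass, field

# Bedrock model IDs; which versions AppFolio uses is an assumption.
HAIKU = "anthropic.claude-3-haiku-20240307-v1:0"
SONNET = "anthropic.claude-3-5-sonnet-20240620-v1:0"

# Hypothetical keyword heuristic standing in for a real complexity classifier.
COMPLEX_TERMS = {"leak", "repair", "lease", "policy", "dispute"}


@dataclass
class Context:
    """Hypothetical data pulled from the property management system."""
    history: list[str] = field(default_factory=list)
    open_tickets: list[str] = field(default_factory=list)
    policies: list[str] = field(default_factory=list)


def build_request(message: str, ctx: Context) -> dict:
    """Pick a model and assemble Converse-style arguments."""
    # Match whole words so that "please" does not trigger "lease".
    words = set(re.findall(r"[a-z]+", message.lower()))
    is_complex = bool(words & COMPLEX_TERMS) or bool(ctx.open_tickets)

    system = "Draft a clear, professional reply to the resident."  # assumed prompt
    if is_complex:
        # Only the complex path carries history, tickets, and policies.
        for label, items in (("Resident history", ctx.history),
                             ("Open tickets", ctx.open_tickets),
                             ("Policies and amenities", ctx.policies)):
            system += f"\n{label}: {'; '.join(items) or 'none'}"

    return {
        "modelId": SONNET if is_complex else HAIKU,
        "system": [{"text": system}],
        "messages": [{"role": "user", "content": [{"text": message}]}],
        "inferenceConfig": {"maxTokens": 400},  # assumed limit
    }
```

With AWS credentials and model access configured, the result could be sent with `boto3.client("bedrock-runtime").converse(**request)`. Keeping the general path free of extra context keeps its prompts short, which helps preserve the speed that drove adoption.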

Transforming property management efficiency and professionalism

The impact on property management teams shows up in their time. Property managers in the beta program report saving about 11 hours per week on communications alone, and the system saves an average of 26 seconds per message while keeping tone and context appropriate.

Beyond time savings, Claude helps property managers handle complex resident interactions with confidence. Ho said, “Not everyone’s a great writer. Users say this actually helps them navigate challenging situations, especially when answering the same question for the twentieth time in a day and need to maintain composure.”

Property managers are using their reclaimed time to focus on higher-value activities. Ho said, “We’ve seen the full range of benefits, from teams getting more important tasks done to employees having better work-life balance.”

Building the future of AI-enhanced property management

AI is already changing property management, but AppFolio sees this as just the beginning. Through its partnership with Anthropic and Amazon Web Services, the company is pushing beyond simple automation to fundamentally reimagine how property managers work. Its vision is a future where working alongside AI lets every property manager focus on what matters most: building stronger communities while delivering exceptional service at scale.