Case study | Claude Platform

Armanino builds AI-powered accounting tools with Claude

Industry: Professional services
Company size: Small
Product: Claude Platform
Location: North America

65% reduction in time spent on manual writing tasks

2 weeks from idea to production for new AI-powered tools

Armanino, one of the largest accounting firms in the United States, uses Claude on Amazon Bedrock to transform its accounting and consulting services. By integrating AI into its workflows, Armanino is significantly reducing manual tasks, improving client communication, and accelerating innovation across its audit, tax, and consulting practices. These improvements have allowed the firm to deliver faster and spend more time on high-value work that benefits its clients. Estimated gains for its audit workflows include:

  • 65% reduction in time spent on manual writing tasks
  • 60% decrease in follow-up clarifications needed
  • 2 weeks from idea to production for new AI-powered tools

Revolutionizing accounting with AI

Armanino helps organizations solve their most complex audit, tax, and consulting challenges. Across the industry, these services have traditionally been highly manual, often leaving clients with limited visibility into the process. AJ Yawn, Partner in Charge for Product and Innovation at Armanino, is leading an initiative to change that.

“We want to lead the industry on adopting AI for critical accounting workflows,” shares AJ. His team of software engineers is building a platform that will put AI capabilities at the fingertips of everyone at the firm, from auditors to consultants.

Rapid innovation with Claude and Amazon Bedrock

To support its ambitious AI goals, Armanino chose Claude on Amazon Bedrock. The firm had already built its modern serverless architecture on AWS, making Bedrock a natural fit for deploying AI applications.

“Claude immediately stood out when we were looking at all of the models available on Bedrock,” AJ explains. “The models in the Claude 3 model family felt like the first AI models that allow you to communicate like a human.”

Maliq Lawrence, Product Manager at Armanino, led a formal evaluation of the models available on Bedrock. “Many of the other LLMs we’ve evaluated produce responses that are too robotic for our use cases and would not meet our expectations for using in customer-facing workflows,” Maliq notes. “Claude is different: it provides a really personalized feel.”

The product and engineering team found Claude easy to use, which let them quickly build, test, and deploy new capabilities. Their first AI-powered product, a tool auditors use to request documents from clients, went from idea to production in just two weeks.

“It’s insane how easy it is to power very complex use cases with Claude,” AJ adds.

Streamlining audits and improving client communication

Armanino’s new AI-powered request tool streamlines a process that historically consumed significant time and caused stress for both auditors and clients.

Previously, when clients sent incorrect documents, auditors had to write rejection emails by hand, and those emails often required review by a senior auditor. The process took 10-15 minutes per rejected item, and a typical audit had 50-75 rejected items. Across thousands of audits each year, that work became a substantial time sink and source of frustration.
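
A rough back-of-the-envelope calculation shows what those ranges could mean for a single audit. It assumes every rejected item takes the same amount of time, and it pairs the low ends and the high ends of the two ranges to get bounds. The symbol T (total rejection-handling time per audit) is introduced here for illustration.

$$
\begin{aligned}
T_{\min} &= 50 \times 10\ \text{min} = 500\ \text{min} \approx 8.3\ \text{h} \\
T_{\max} &= 75 \times 15\ \text{min} = 1125\ \text{min} = 18.75\ \text{h}
\end{aligned}
$$

Under those assumptions, rejection emails alone would consume roughly one to two eight-hour workdays per audit.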

The new tool uses Claude to automatically generate formal notes that explain why a document is incorrect and give clients detailed guidance. “We needed this Claude-powered experience to act like a seasoned auditor,” AJ explains.

“We’re able to provide Claude a small prompt and it gives us a really nice personalized text, about three to four sentences, that delivers exactly what we need from the client in order to fulfill this request,” Maliq adds.
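
As a minimal sketch of this pattern (not Armanino’s actual implementation), the code below sends a short prompt to Claude and returns a brief client-facing note. It assumes the Amazon Bedrock Converse API, called through a boto3 "bedrock-runtime" client that the caller passes in. The prompt wording, function names, and parameters are all hypothetical.

```python
# Assumption: hypothetical prompt text, not Armanino's production prompt.
SYSTEM_PROMPT = (
    "You are a seasoned auditor. Write a formal, courteous note of three to "
    "four sentences explaining why the client's document cannot be accepted "
    "and exactly what the client should send instead."
)


def build_request(model_id, requested, received, reason):
    """Assemble keyword arguments for a Bedrock Converse call (hypothetical helper)."""
    prompt = (
        f"Requested document: {requested}\n"
        f"Document received: {received}\n"
        f"Reason for rejection: {reason}"
    )
    return {
        "modelId": model_id,
        "system": [{"text": SYSTEM_PROMPT}],
        "messages": [{"role": "user", "content": [{"text": prompt}]}],
        # Thinking counts toward the token limit, so leave room for it.
        "inferenceConfig": {"maxTokens": 1024},
    }


def draft_rejection_note(client, model_id, requested, received, reason):
    """Send the request and return the text of the model's reply (hypothetical helper)."""
    response = client.converse(**build_request(model_id, requested, received, reason))
    blocks = response["output"]["message"]["content"]
    # Keep only the text blocks and join them into a single note.
    return "".join(block["text"] for block in blocks if "text" in block).strip()
```

A caller might create the client with boto3.client("bedrock-runtime") and supply a Claude model ID enabled in its AWS account. Keeping the auditor persona in the system prompt means the per-item input can stay as small as a few short fields.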

[Image: Armanino product screenshot]

Significant time savings and improved confidence

Even with its first Claude-powered use case, the team generated substantial value across the organization. The expected benefits and reported user feedback include:

  • 65% reduction in time spent writing rejection notes
  • 60% decrease in the need for follow-up clarifications
  • Thousands of hours saved across the firm annually
  • 90% of users report feeling more confident when using the AI-assisted feature
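
A quick sketch suggests how the 65% figure could add up to thousands of hours a year. It assumes the reduction applies to the full 10-15 minutes per rejected item, uses the 50-75 rejections per audit cited earlier, and plugs in a hypothetical volume of 1,000 audits, since the exact annual count is not given. The function and variable names are illustrative.

```python
def annual_hours_saved(items_per_audit, minutes_per_item, audits, reduction=0.65):
    """Estimate yearly hours saved on rejection notes (hypothetical helper)."""
    minutes_before = items_per_audit * minutes_per_item * audits
    # Assumption: the 65% reduction applies to all of the per-item time.
    return minutes_before * reduction / 60


AUDITS = 1_000  # Assumption: hypothetical volume, not a reported figure.

low = annual_hours_saved(50, 10, AUDITS)   # low end of both ranges
high = annual_hours_saved(75, 15, AUDITS)  # high end of both ranges
print(f"{low:,.0f} to {high:,.0f} hours saved per year")
```

Under these assumptions, the estimate lands at roughly 5,400 to 12,200 hours per 1,000 audits, which is consistent with the firm’s expectation.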

“When we demoed our Claude-powered document request explainer, you could see the users’ eyes immediately light up,” AJ recalls. “We received glowing feedback. We were even told that the feature would change our users’ lives.”

Looking to the future

Armanino’s AI lab is already at work on new features to support testing and documentation workflows. “This is really just the start for us,” says AJ.

With its innovative use of Claude and its focus on solving real-world problems for both staff and clients, Armanino is well positioned to lead the accounting industry into an AI-powered future.

“We evaluated every foundation model available on Amazon Bedrock. Claude is the consistent top performer. It hallucinates a lot less, and the quality of the output is significantly better than any other model we’ve evaluated. It’s simply night and day.”

— AJ Yawn, Partner in Charge, Product & Innovation, Armanino LLP