Case study | Claude Platform

How Artemis helps security teams cut incident resolution time by 96%

Industry: Cybersecurity
Company size: Startup
Product: Claude Platform
Partner: AWS
Location: North America

90% increase in detection coverage, with environment-specific detections built and tuned from day one

300+ custom Claude skills powering internal development, creating a flywheel between engineering velocity and product capability

Artemis is a cybersecurity startup building an AI-native protection platform that delivers real-time detection and automated response for enterprise security teams. The company has integrated Claude throughout its platform, from the core reasoning that powers its security agents to the engineering workflows that build and maintain them.

With Claude, Artemis delivers:

  • 90% increase in detection coverage, with environment-specific detections automatically built and tuned from day one
  • 96% reduction in mean time to resolution, eliminating multi-hour investigations and producing structured, evidence-cited attack reports and response options in under five minutes
  • 300+ custom Claude skills powering Artemis’ internal development, creating a flywheel between engineering velocity and product capability
  • Environment-specific intelligence within 24 hours of initial integration, highlighting security posture gaps and cloud spend optimization opportunities
  • Detection building and threat hunting in plain English, with no specialized query skills required
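
As a rough check on the 96% figure, the calculation below uses the enterprise customer example given later in this case study: two hours per investigation before, five minutes after. Treating that one example as representative of mean time to resolution is an assumption, since the case study does not state how the figure was computed.

```latex
% Assumption: t_before = 120 min and t_after = 5 min, taken from one customer example
\text{reduction} = 1 - \frac{t_{\text{after}}}{t_{\text{before}}}
                 = 1 - \frac{5}{120}
                 \approx 0.958 \approx 96\%
```

Because the reports arrive in under five minutes, 95.8% is a lower bound for that example.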

The challenge

The gap between threats and defenses

AI-powered threats can now move from initial access to data exfiltration with minimal human intervention, outpacing an entire generation of defensive technology. Traditional security stacks, which rely on static rule sets and manual investigation workflows, weren’t built for attacks at that speed.

The problem runs deep. A skilled detection engineer might write a few rules per week, each requiring intimate knowledge of the log source and the attack technique, plus careful tuning to minimize false positives. When teams adopt new SaaS tools or change configurations, those rules fall behind. And when a detection does fire, hours of manual work follow: copying IP addresses into threat intelligence tools, pulling cloud logs, and cross-referencing across disconnected systems. Most alerts turn out to be benign.

“You can’t bolt intelligence onto a fundamentally static architecture,” says Dan Shiebler, co-founder and CTO at Artemis. “You have to start over, with AI as the reasoning engine, not an add-on.”

The solution

Why Artemis chose Claude

Artemis evaluated multiple model providers before building its platform on Claude, where it uses Opus 4.7, Sonnet 4.6, and Haiku 4.5. Security workflows make specific demands of a model: following complex multi-step instructions with precision, reasoning across large volumes of evidence, and producing structured output in which every conclusion cites specific supporting data.
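
Structured output makes that last requirement checkable by a program. The minimal sketch below flags conclusions that cite nothing, or that cite an event the investigation never retrieved. The JSON schema, the field names, the `citation_errors` function, and the sample data are all hypothetical and do not describe Artemis’ implementation.

```python
import json


def citation_errors(report_json: str, known_event_ids: set[str]) -> list[str]:
    """Return one message per citation problem in a model-written report."""
    # Hypothetical schema: {"findings": [{"conclusion": str, "evidence": [str]}]}
    errors = []
    for finding in json.loads(report_json)["findings"]:
        conclusion = finding["conclusion"]
        evidence = finding.get("evidence", [])
        if not evidence:
            errors.append(f"uncited: {conclusion}")
        for event_id in evidence:
            # A citation only counts if it points at a retrieved event.
            if event_id not in known_event_ids:
                errors.append(f"unknown evidence {event_id}: {conclusion}")
    return errors


# Hypothetical sample report and retrieved event IDs.
report = json.dumps({"findings": [
    {"conclusion": "Login from new country", "evidence": ["okta-1"]},
    {"conclusion": "Access key created", "evidence": ["ct-9"]},
    {"conclusion": "Data exfiltrated", "evidence": []},
]})
retrieved = {"okta-1", "ct-2"}

for error in citation_errors(report, retrieved):
    print(error)
# unknown evidence ct-9: Access key created
# uncited: Data exfiltrated
```

A check like this confirms only that the cited evidence exists. Whether the evidence supports the conclusion still depends on the model’s reasoning.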

“The depth of Claude’s reasoning capability, combined with Anthropic’s commitment to safety and the enterprise trust of Amazon Bedrock, has been a fundamental piece in how we designed Artemis’ platform,” says Shachar Hirshberg, co-founder and CEO at Artemis. Every customer runs in a dedicated, SOC 2-compliant, single-tenant environment. Customer data is never shared across tenants and is never used to train models.

“The depth of Claude’s reasoning capability, combined with Anthropic’s commitment to safety, has been a fundamental piece in how we designed Artemis’ platform.”
Shachar Hirshberg, Co-founder and CEO, Artemis

The outcome

How Artemis uses Claude to protect customers

Rather than applying generic rules, Claude-powered agents build a living model of each customer’s environment: every entity, asset, behavioral baseline, and cross-source relationship. That context is what makes detections effective. When a new event arrives, Artemis evaluates it against the full context of the user, system, and organization, not just a static set of rules. Integration takes less than an hour, and customers begin receiving environment-specific intelligence within minutes of connecting their first data source.
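
A small example shows how a behavioral baseline differs from a static rule: the same country or application scores differently depending on who is using it. This is a simplified sketch that swaps in set-based novelty scoring for the agent-built model described above. The `Login` and `Baseline` classes, the two features, the weights, and the sample history are hypothetical.

```python
from collections import defaultdict
from dataclasses import dataclass


@dataclass(frozen=True)
class Login:
    """Hypothetical normalized login event."""
    user: str
    country: str
    app: str

    def features(self) -> set[tuple[str, str]]:
        return {("country", self.country), ("app", self.app)}


class Baseline:
    """Hypothetical record of what each user and the whole org have done before."""

    def __init__(self) -> None:
        self.by_user: dict[str, set[tuple[str, str]]] = defaultdict(set)
        self.org: set[tuple[str, str]] = set()

    def learn(self, event: Login) -> None:
        self.by_user[event.user] |= event.features()
        self.org |= event.features()

    def score(self, event: Login) -> int:
        # Assumed weights: 2 if new to the organization, 1 if new only to the user.
        seen_by_user = self.by_user.get(event.user, set())
        total = 0
        for feature in event.features():
            if feature not in self.org:
                total += 2
            elif feature not in seen_by_user:
                total += 1
        return total


baseline = Baseline()
for past in [Login("alice", "US", "crm"), Login("bob", "DE", "cloud-console")]:
    baseline.learn(past)

print(baseline.score(Login("bob", "DE", "cloud-console")))    # 0: normal for bob
print(baseline.score(Login("alice", "DE", "cloud-console")))  # 2: both new to alice
print(baseline.score(Login("alice", "BR", "cloud-console")))  # 3: BR is new to the org
```

A static rule keyed on country alone would treat the first two logins identically.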

When a detection fires, Claude-powered investigation agents take over: formulating hypotheses, querying across log sources, correlating signals, and producing reports with severity assessments and clear chains of reasoning. Deep domain expertise for each log type (Okta, AWS CloudTrail, Entra ID, CrowdStrike) is encoded into every investigation, so its quality does not depend on which analyst is on shift. Before Artemis, one enterprise customer’s security team averaged two hours per investigation. The same cases now produce structured, evidence-cited reports and response actions in less than five minutes. A global financial services customer went from initial integration to over a hundred environment-specific detections within the first week, covering credential access, lateral movement, and persistence techniques its previous tool missed entirely.
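
The investigation steps (hypothesis, cross-source query, correlation, report) can be sketched as a single pass over normalized logs. Here a fixed hypothesis and a simple IP-and-time-window match stand in for the agent’s reasoning. The `Event` class, the `investigate` function, the one-hour window, the severity thresholds, and the sample events are all assumptions for illustration.

```python
from dataclasses import dataclass
from datetime import datetime, timedelta


@dataclass(frozen=True)
class Event:
    """Hypothetical log event normalized across sources."""
    id: str
    source: str
    action: str
    ip: str
    at: datetime


def investigate(alert: Event, logs: list[Event],
                window: timedelta = timedelta(hours=1)) -> dict:
    # Step 1: a fixed hypothesis stands in for one an agent would formulate.
    hypothesis = f"{alert.ip} continued activity after {alert.action}"

    # Steps 2 and 3: collect same-IP events from any source inside the window.
    related = sorted(
        (e for e in logs
         if e.id != alert.id
         and e.ip == alert.ip
         and alert.at <= e.at <= alert.at + window),
        key=lambda e: e.at,
    )

    # Step 4: assumed scale, where activity in a second source raises severity.
    if any(e.source != alert.source for e in related):
        severity = "high"
    elif related:
        severity = "medium"
    else:
        severity = "low"

    return {
        "hypothesis": hypothesis,
        "severity": severity,
        "evidence": [alert.id] + [e.id for e in related],
    }


# Hypothetical sample data using documentation-range IP addresses.
start = datetime(2025, 1, 1, 3, 0)
alert = Event("okta-1", "okta", "login", "203.0.113.7", start)
logs = [
    alert,
    Event("ct-1", "cloudtrail", "create_key", "203.0.113.7", start + timedelta(minutes=12)),
    Event("ct-2", "cloudtrail", "list_buckets", "198.51.100.4", start + timedelta(minutes=15)),
    Event("ct-3", "cloudtrail", "get_object", "203.0.113.7", start + timedelta(hours=5)),
]

result = investigate(alert, logs)
print(result["severity"], result["evidence"])  # high ['okta-1', 'ct-1']
```

Returning event IDs alongside the severity lets an analyst trace the assessment back to the underlying logs.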

“The investigation backlog for our customers didn’t shrink. It disappeared,” says Hirshberg. “We help them go from triaging a fraction of alerts, hoping the ones we skipped were benign, to having every single alert investigated with the same analytical rigor. We also use Artemis internally to protect the company.”

Analysts can also query their security data in plain English. For example, an analyst can ask to see suspicious commercial VPN usage across the organization, then follow up to review a detailed report, with context maintained across the interaction. Analysts can build new detections through conversation and investigate specific alerts without knowing SPL, SQL, KQL, or any other domain-specific query language.
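
One possible way to maintain context is to translate each question into a structured filter and merge it with the filters from earlier turns. In this sketch a canned lookup stands in for the model call. The `QuerySession` class, the `translate` callback, the allowed fields, and the sample events are hypothetical rather than Artemis’ design.

```python
from typing import Callable

# Hypothetical list of fields a translated query may reference.
ALLOWED_FIELDS = {"network_type", "user", "country"}


class QuerySession:
    """Hypothetical session that accumulates filters across questions."""

    def __init__(self, translate: Callable[[str], dict], events: list[dict]) -> None:
        self.translate = translate
        self.events = events
        self.filters: dict = {}

    def ask(self, question: str) -> list[dict]:
        new_filters = self.translate(question)
        unknown = set(new_filters) - ALLOWED_FIELDS
        if unknown:
            raise ValueError(f"unsupported fields: {sorted(unknown)}")
        # Earlier filters persist, and a repeated field takes the newer value.
        self.filters.update(new_filters)
        return [e for e in self.events
                if all(e.get(k) == v for k, v in self.filters.items())]


# Stand-in for a model call that maps English to a structured filter.
CANNED = {
    "Show commercial VPN usage": {"network_type": "commercial_vpn"},
    "Only for alice": {"user": "alice"},
}

events = [
    {"id": 1, "user": "alice", "network_type": "commercial_vpn"},
    {"id": 2, "user": "bob", "network_type": "commercial_vpn"},
    {"id": 3, "user": "alice", "network_type": "office"},
]

session = QuerySession(lambda question: CANNED[question], events)
first = [e["id"] for e in session.ask("Show commercial VPN usage")]
second = [e["id"] for e in session.ask("Only for alice")]
print(first, second)  # [1, 2] [1]
```

The follow-up never mentions VPNs, yet it excludes event 3 because the first filter carries over.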

Looking to the future

What’s less visible but equally important: Artemis uses Claude not just in the product, but to build the product. 100% of the engineers work with Claude Code as a core part of their development workflow. Over 300 custom Claude skills encode the team’s operational playbook, from creating new detectors to managing infrastructure and reviewing code. Internal tools become product features. The engineering team ships faster the more it builds.
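
In Claude Code, a project skill is a folder under `.claude/skills/` containing a `SKILL.md` file with `name` and `description` frontmatter followed by instructions. The sketch below shows how one playbook entry might be written in that layout. The `write_skill` helper, the skill name, and the steps are hypothetical and are not drawn from Artemis’ skills.

```python
from pathlib import Path
from tempfile import TemporaryDirectory


def write_skill(root: Path, name: str, description: str, steps: list[str]) -> Path:
    """Hypothetical helper that writes .claude/skills/<name>/SKILL.md under root."""
    skill_dir = root / ".claude" / "skills" / name
    skill_dir.mkdir(parents=True, exist_ok=True)
    numbered = "\n".join(f"{i}. {step}" for i, step in enumerate(steps, start=1))
    # Assumes name and description need no YAML quoting.
    text = f"---\nname: {name}\ndescription: {description}\n---\n\n{numbered}\n"
    path = skill_dir / "SKILL.md"
    path.write_text(text, encoding="utf-8")
    return path


# Hypothetical playbook entry, written to a throwaway directory.
with TemporaryDirectory() as tmp:
    skill_path = write_skill(
        Path(tmp),
        "new-detector",
        "Use when adding a detector for a log source.",
        [
            "Identify the log source and attack technique.",
            "Draft the detection logic.",
            "Test it against benign and malicious samples.",
        ],
    )
    relative = skill_path.relative_to(tmp).as_posix()
    skill_text = skill_path.read_text(encoding="utf-8")

print(relative)  # .claude/skills/new-detector/SKILL.md
```

Because a skill is a plain file in the repository, it can be versioned and reviewed like any other code.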

“We help them go from triaging a fraction of alerts to having every single alert investigated with the same analytical rigor.”
Shachar Hirshberg, Co-founder and CEO, Artemis