Asana, a leading enterprise work management platform, powers its Asana AI offering with Claude for its 150,000+ global customers. The company’s innovation continues to show that AI is no longer just a tool: it’s a teammate that can advise teams on where to focus, act on work and workflows, and adapt to how an organization works.
With Asana AI, customers can:
- Get AI-driven insights across teams and tools to focus on the work that matters most
- Automate tasks and orchestrate complex workflows at scale with AI
- Use AI that adjusts to their company’s changing needs and goals
Improving work management with AI
In a world of disconnected teams and tools, Asana found that the biggest challenge for teams was coordinating work and answering questions like who is doing what, by when, and why. With Asana, teams can connect the goals set at the top of their organization to the strategic portfolios put in place to achieve them, and from there to the cross-functional projects and individual tasks that support those strategies. This fuels Asana’s mission to help humanity thrive by enabling the world’s teams to work together effortlessly.
Building on this foundation, Asana saw an opportunity to further revolutionize work management through generative AI. In choosing an LLM, Asana needed a provider that shared its commitment to ethics, transparency, and trust while delivering cutting-edge technology.
Bringing Asana’s Work Graph and Claude together
Asana found an ideal partner in Anthropic, whose commitment to ethical AI development aligned with Asana’s own vision. “Asana and Anthropic have pursued the same goals since the beginning,” says Paige Costello, Head of Product for AI at Asana.
Asana integrated Claude with its proprietary Work Graph® data model through collaboration in Anthropic’s Early Access Programs. The Work Graph captures work-related relationships, context, and information across an entire organization. This structure gives AI access to the context it needs to surface reliable, accurate insights.
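
To make the idea concrete, here is a minimal sketch of how a graph of work relationships could supply context to a model. It assumes a simple “supports” link from tasks to projects, portfolios, and goals. The class, method names, and sample items are all hypothetical and do not represent Asana’s actual Work Graph schema or API.

```python
from collections import defaultdict, deque


class ToyWorkGraph:
    """Hypothetical toy model, not Asana's real Work Graph."""

    def __init__(self):
        self.nodes = {}                    # id -> (kind, title)
        self.supports = defaultdict(list)  # id -> ids of the items it supports

    def add(self, node_id, kind, title, supports=()):
        self.nodes[node_id] = (kind, title)
        self.supports[node_id].extend(supports)

    def context_for(self, node_id):
        """Walk breadth-first up the 'supports' links, nearest items first."""
        seen, queue, lines = {node_id}, deque([node_id]), []
        while queue:
            current = queue.popleft()
            kind, title = self.nodes[current]
            lines.append(f"{kind}: {title}")
            for parent in self.supports[current]:
                if parent not in seen:  # visit each shared ancestor only once
                    seen.add(parent)
                    queue.append(parent)
        return lines


# Made-up sample items, for illustration only.
graph = ToyWorkGraph()
graph.add("g1", "goal", "Grow retention")
graph.add("pf1", "portfolio", "Onboarding", supports=["g1"])
graph.add("pr1", "project", "Welcome flow", supports=["pf1"])
graph.add("t1", "task", "Draft email copy", supports=["pr1"])

# These lines could be placed in a prompt so the model sees why the task matters.
print("\n".join(graph.context_for("t1")))
```

Because the context comes from explicit links rather than a text search, a model working on the task can also see the project, portfolio, and goal it serves.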

Eric Pelz, Head of Technology for AI at Asana, emphasizes the importance of integrating AI into existing workflows, saying, “The most effective way to adopt AI across your team is in the context of your existing work and processes. Rather than redefining how you work from first principles, you can build on top of how you already collaborate, utilizing AI to remove bottlenecks, add helpful insights, or even preemptively escalate to get support.”
By combining Claude’s capabilities with the Work Graph’s understanding of organizational relationships and processes, Asana creates an intuitive platform that enhances team collaboration.
Integrating Claude’s capabilities into Asana’s core features
Asana AI leverages Claude for several key features, including:
- Smart workflows built with AI Studio: Build workflows with AI agents to hand off your team’s busywork
- Smart goals: Draft more effective goals and standardize them across your entire organization
- Smart chat: Surface insights and recommendations across work and tools to act on work faster
- Smart status: Automatically draft status updates that identify risks, roadblocks, and open questions across projects, portfolios, and goals
- Smart summaries: Keep up with tasks, projects, or portfolios, and gain proactive insights to stay updated on your most important initiatives
These features are built into Asana’s interface, so users can work with Claude without disrupting their workflows.
Empowering 150,000+ companies with AI-driven productivity
Asana treats customer relationships as strategic partnerships, working with customers to shape products that meet Asana’s objectives and lay the foundation for mutual long-term success.
This approach extends to its AI implementation, where Asana is running beta programs to explore custom workflows, proactive insights, and process improvements.
Claude’s capabilities within Asana AI keep teams aligned and accountable through smart features like automated status updates, intelligent summaries, and personalized insights. This enables leaders to make data-driven decisions faster and adapt to changing circumstances more effectively.
The impact of these AI innovations is evident across Asana’s customer base. A rapid pace of development has allowed Asana to deliver AI to many of its customers over the past year. One global media and entertainment company turned to Asana to streamline its workflows for roadmapping and planning projects. With Asana, the company has improved C-suite escalations, smoothed work handoffs, and automated request routing to the right projects and processes.
Another customer, a leading outdoor advertising company, is exploring AI to transform its creative request process. With Asana AI, the company can triage requests, deliver tailored recommendations on ad designs, and streamline ad creation. This gives its teams more time to focus on what matters: being creative.
How AI impacts Asana’s business
Asana has achieved remarkable results for users by integrating Claude. AI features have increased goal clarity and productivity, and have helped reduce decision-making time for executives.
With Claude handling routine tasks and surfacing critical insights, users can focus on strategic work that drives their organizations forward. Asana is supporting a future of work where teams can maximize their creative and strategic potential by delegating tedious parts of their workflow to AI.
Future innovation with Anthropic
Asana’s partnership with Anthropic has accelerated the development of its AI capabilities. Pelz shares, “What’s cool about AI now is doing things we thought would require years of engineering effort, in just a few weeks with a small team; it’s catalyzed how fast we can build features to help our customers.”
Asana is committed to pushing the boundaries of AI-powered work management. Costello says, “We’ve always had an ambitious destination, and knew the technology and tools would evolve along the way.”
By collaborating with Anthropic and leveraging Claude, Asana aims to redefine productivity and make teamwork effortless in the age of AI.
