Asana recently launched Asana AI Teammates, powered by Claude Opus 4.6 and Claude Managed Agents. We sat down with Arnab Bose, Chief Product Officer at Asana, to discuss collaborative agents and why Asana chose Claude as its model layer.
Anthropic: How does Asana think about the role of collaboration in AI agents?
Bose: The assumption in the market is that collaboration is a constraint on autonomy. We think that’s backwards. We’ve seen autonomous agents struggle with work-related tasks they’re given, not because the models aren’t smart enough, but because the agents lack the context to execute well.
The industry defaulted to individual-first because it’s the easiest problem to solve technically. What breaks at enterprise scale is coordination. AI actually increases the coordination tax. With an AI agent, a marketing manager can draft a brief in five minutes, but they still run into bottlenecks with rounds of reviews and syncing with a launch timeline that multiple teams depend on. When every person has their own AI assistant working independently, you create more fragmentation, not less. Collaboration is what makes real autonomy possible.
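One rough way to see why faster drafting alone doesn’t remove the bottleneck is Amdahl’s law, borrowed here as an illustration rather than a model Asana describes. The symbols and numbers are assumptions: $p$ is the fraction of the total cycle spent drafting, $s$ is how much faster drafting becomes, and $S$ is the speedup of the whole cycle.

$$
S = \frac{1}{(1 - p) + \dfrac{p}{s}}, \qquad \lim_{s \to \infty} S = \frac{1}{1 - p}
$$

If drafting were a hypothetical 20% of the cycle ($p = 0.2$), even instant drafting would cap the overall speedup at $1 / 0.8 = 1.25$. The remaining 80% is review and coordination, which individual assistants leave untouched.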

Anthropic: How do AI Teammates actually work within Asana? Walk us through the experience.
Bose: It’s designed to feel like adding a new team member, but one that’s fully onboarded on Day 1. An AI Teammate has its own Asana account, just like any other colleague. You assign it a task, @mention it in a comment, or trigger it through a workflow rule, and it goes to work.
Take our Campaign Brief Writer. A marketer creates a request with the objective and target audience. The AI Teammate picks it up, pulls relevant context and drafts a structured brief the team can review. What used to take days of back-and-forth becomes a fifteen-minute review cycle. The key difference is that AI Teammates don’t generate and disappear. They operate within the same project structure, permissions, and workflows your team already uses.
Building a custom AI Teammate doesn’t require engineering resources or technical expertise. You describe the role, give it instructions, and point it at the right projects. A compliance team can stand one up to review submissions against regulatory checklists. An HR team can build one to triage employee requests.
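The setup and trigger flow described above can be pictured as a small program. This is a minimal sketch, not Asana’s implementation: the class names, field names, trigger strings, and the `call_model` stub are all hypothetical. It shows a Teammate defined by a role, instructions, and projects, acting only on the three kinds of trigger and only inside the projects it was pointed at.

```python
from dataclasses import dataclass, field

# Hypothetical trigger names: task assignment, @mention, workflow rule.
TRIGGERS = {"assigned", "mentioned", "rule_fired"}


@dataclass(frozen=True)
class Teammate:  # Hypothetical shape, not Asana's API.
    role: str
    instructions: str
    projects: frozenset[str]


@dataclass
class Task:  # Hypothetical shape, not Asana's API.
    project: str
    title: str
    comments: list[str] = field(default_factory=list)
    status: str = "open"


def call_model(prompt: str) -> str:
    """Hypothetical stub standing in for a real model call."""
    return f"Draft based on: {prompt}"


def handle_event(mate: Teammate, event: str, task: Task, all_tasks: list[Task]) -> bool:
    """Draft a response if the event is a trigger and the task is in scope."""
    if event not in TRIGGERS or task.project not in mate.projects:
        return False
    # Gather context only from projects this Teammate was pointed at.
    context = [t.title for t in all_tasks if t.project in mate.projects and t is not task]
    prompt = f"{mate.instructions} | task: {task.title} | context: {', '.join(context)}"
    # Post the draft on the task itself so the team can review it in place.
    task.comments.append(f"[{mate.role}] {call_model(prompt)}")
    task.status = "ready_for_review"
    return True


writer = Teammate("Campaign Brief Writer", "Write a structured brief.", frozenset({"marketing"}))
request = Task("marketing", "Spring campaign brief")
payroll = Task("hr", "Payroll review")
tasks = [request, Task("marketing", "Audience research"), payroll]

handled = handle_event(writer, "assigned", request, tasks)
print(request.status, request.comments)
```

In this sketch the draft stays attached to the task and moves to a review state, which is one way to read “don’t generate and disappear.”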
Anthropic: Why did Asana choose to build AI Teammates on Claude?
Bose: We evaluated available models carefully—AI Teammates uses a multi-agent architecture, and we use different models to accomplish different takes. The most important is the top-level agent responsible for coordinating a Teammate’s efforts, and here Claude stood out for the quality of its reasoning, particularly when it comes to understanding nuanced, context-rich work scenarios. Work management isn’t just about processing text. It requires interpreting goals, understanding dependencies between tasks, recognizing what’s blocking progress, and communicating clearly with the humans in the loop. By using different Claude models in the various subagents, we’re able to optimize for speed, reasoning power, or balance between the two—whatever it takes to move work forward.
We’ve been especially impressed by its ability to handle multi-step workflows, for instance, an AI Teammate that reviews an entire project’s task history, identifies patterns in what’s falling behind, and drafts a targeted status update with recommended next steps. That level of synthesis and judgment is what sets Claude apart. Claude Managed Agents removed a lot of the undifferentiated heavy lifting for AI Teammates. That let our product team stay focused on the things only we can build—enterprise-grade integration with how teams actually work in Asana.
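A minimal sketch of the coordinator-and-subagents pattern, applied to the status-update workflow above, might look like the following. Everything specific here is an assumption: the model labels are placeholders, the choice of model per step is illustrative, the plan is fixed rather than produced by a top-level agent, and plain functions stand in for the model-backed subagents.

```python
from collections import Counter
from dataclasses import dataclass
from datetime import date

# Hypothetical labels, not real model identifiers.
MODEL_FOR = {"speed": "fast-model", "balance": "balanced-model", "reasoning": "reasoning-model"}


@dataclass(frozen=True)
class Task:  # Hypothetical shape, not Asana's API.
    name: str
    team: str
    due: date
    done: bool


def review_history(tasks: list[Task], today: date) -> list[Task]:
    """Stub subagent: keep unfinished tasks that are past due."""
    return [t for t in tasks if not t.done and t.due < today]


def find_patterns(late: list[Task]) -> list[tuple[str, int]]:
    """Stub subagent: rank teams by number of overdue tasks."""
    return Counter(t.team for t in late).most_common()


def draft_update(patterns: list[tuple[str, int]]) -> str:
    """Stub subagent: write a status line with a recommended next step."""
    if not patterns:
        return "On track."
    team, count = patterns[0]
    return f"{team} has {count} overdue task(s). Next step: review {team} capacity."


def coordinate(tasks: list[Task], today: date) -> tuple[str, list[str]]:
    """Run each step in order, recording which model it would be routed to."""
    plan = [  # Assumed pairing of each step with what it optimizes for.
        ("speed", lambda ts: review_history(ts, today)),
        ("reasoning", find_patterns),
        ("balance", draft_update),
    ]
    result, models_used = tasks, []
    for need, subagent in plan:
        models_used.append(MODEL_FOR[need])
        result = subagent(result)  # Each step consumes the previous output.
    return result, models_used


history = [
    Task("Landing page", "design", date(2025, 3, 1), False),
    Task("Ad variants", "design", date(2025, 3, 2), False),
    Task("Legal review", "legal", date(2025, 3, 3), False),
    Task("Kickoff", "product", date(2025, 2, 1), True),
]
update, models = coordinate(history, today=date(2025, 3, 5))
print(update, models)
```

Keeping the model choice in one lookup table means a step can be shifted toward speed or reasoning without changing the rest of the workflow.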
Your team has been building on Claude for a while now. Were there capabilities in Claude that changed something you couldn’t have built a year ago?
Bose: We were early Claude adopters. In our experience, advancements in more recent models show that Claude excels at instruction following, with careful attention to detail that ensures our customer requests are followed to the letter and no further. This means that you can trust your AI Teammates won’t surprise you by going beyond what you ask. Claude is also the best trained model at using Agent Skills, and we’ve used Skills to dramatically cut development time for core features like document editing in Microsoft Sharepoint & OneDrive. By combining Claude with the data in Asana Work Graph, AI Teammates are able to go from very basic customer requests to surprisingly complete pieces of work.

Anthropic: Can you share a specific example of how an AI Teammate fits into a team’s regular workflow?
Bose: Cross-functional launches are inherently complex. Marketing, product, engineering, and enablement are all working toward the same date. The coordination overhead is massive.
The Launch Planner AI Teammate takes on that coordination layer by living inside the workflow. It monitors progress across workstreams, flags dependencies, reports on status, and proactively surfaces what needs attention. Now the human program manager goes from spending hours stitching together spreadsheets to reviewing a structured summary and making decisions.
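One simple way to flag dependencies across workstreams is to walk the tasks in topological order and pass risk downstream. This is a sketch of that technique, not a description of how the Launch Planner works; the task names, dates, field names, and the rule for “at risk” are all assumptions.

```python
from datetime import date
from graphlib import TopologicalSorter

# Hypothetical launch plan; "needs" lists the tasks each one depends on.
launch = {
    "api_freeze": {"due": date(2025, 3, 3), "done": False, "needs": []},
    "product_docs": {"due": date(2025, 3, 10), "done": False, "needs": ["api_freeze"]},
    "sales_training": {"due": date(2025, 3, 14), "done": False, "needs": ["product_docs"]},
    "press_kit": {"due": date(2025, 3, 12), "done": True, "needs": []},
}


def at_risk(tasks: dict[str, dict], today: date) -> dict[str, str]:
    """Assumed rule: a task is at risk if overdue or waiting on an at-risk task."""
    graph = {name: task["needs"] for name, task in tasks.items()}
    risks: dict[str, str] = {}
    # static_order() yields every dependency before the tasks that need it.
    for name in TopologicalSorter(graph).static_order():
        task = tasks[name]
        if task["done"]:
            continue
        blockers = [dep for dep in task["needs"] if dep in risks]
        if task["due"] < today:
            risks[name] = "overdue"
        elif blockers:
            risks[name] = "waiting on " + ", ".join(blockers)
    return risks


summary = at_risk(launch, today=date(2025, 3, 5))
for name, reason in summary.items():
    print(f"{name}: {reason}")
```

Here one late engineering task surfaces two downstream tasks that are not yet overdue, the kind of early signal a program manager would otherwise assemble by hand.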
Anthropic: CIOs are worried about agent sprawl: too many bots, no visibility, unpredictable costs. How should enterprises be thinking about governance?
Bose: That concern came up in nearly every early enterprise conversation. CIOs told us they had dozens of point-solution bots scattered across departments. There’s no single view of what the AI was doing, and nobody could answer “what happens if something goes wrong?”
Three principles shaped our approach. First, admins control whether users can access AI Teammates, and users control which ones are active, what they access, and what actions they take. Second, every action is recorded in task history, so it’s visible and auditable. And finally, customer data is never used to train models, so you don’t need new governance policies to use AI Teammates.
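The first two principles can be sketched as a layered permission check with an append-only history. The field names, action names, and the choice to record denied attempts as well as allowed ones are assumptions made for illustration, not Asana’s design.

```python
from dataclasses import dataclass, field


@dataclass
class Policy:  # Hypothetical shape, not Asana's API.
    admin_enabled: bool              # Set by admins: may users access Teammates at all?
    active: bool                     # Set by users: is this Teammate switched on?
    projects: frozenset[str]         # Set by users: what it can access.
    actions: frozenset[str]          # Set by users: what it can do.


@dataclass
class TaskHistory:
    entries: list[dict] = field(default_factory=list)


def attempt(policy: Policy, history: TaskHistory, project: str, action: str) -> bool:
    """Check the admin layer, then the user layer, and record the outcome."""
    allowed = (
        policy.admin_enabled
        and policy.active
        and project in policy.projects
        and action in policy.actions
    )
    # Assumption: denied attempts are logged too, so audits show both outcomes.
    history.entries.append({"project": project, "action": action, "allowed": allowed})
    return allowed


policy = Policy(True, True, frozenset({"launch"}), frozenset({"comment", "update_status"}))
history = TaskHistory()
can_comment = attempt(policy, history, "launch", "comment")
can_delete = attempt(policy, history, "launch", "delete_task")
print(history.entries)
```

Because the check and the log entry share one code path, no action in this sketch can be approved without leaving a record.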
Anthropic: Where should an agent act on its own, and where should it always come back to a human?
Bose: Our principle is that AI Teammates should be autonomous on execution, but humans own the decisions. Drafting a brief, triaging requests, flagging compliance gaps — that’s execution work the AI Teammate handles on its own. When there’s a judgment call, it surfaces the decision to a human with the context they need. Teams can adjust how much autonomy an AI Teammate has based on the stakes involved.
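That split between execution and decisions can be written as a short routing rule. This is a minimal sketch, assuming a three-level stakes scale and a team-set `autonomy_limit`; both, along with the other names, are hypothetical.

```python
from dataclasses import dataclass
from enum import IntEnum


class Stakes(IntEnum):  # Hypothetical scale.
    LOW = 1
    MEDIUM = 2
    HIGH = 3


@dataclass(frozen=True)
class Step:  # Hypothetical shape, not Asana's API.
    description: str
    is_judgment_call: bool
    stakes: Stakes
    context: str


def route(step: Step, autonomy_limit: Stakes) -> tuple[str, str]:
    """Return who handles the step and the message that goes with it."""
    # Judgment calls always escalate; execution escalates only above the limit.
    if step.is_judgment_call or step.stakes > autonomy_limit:
        return "human", f"Needs review: {step.description}. Context: {step.context}"
    return "teammate", f"Executing: {step.description}"


draft = Step("Draft brief", False, Stakes.LOW, "Objective and audience provided")
flag = Step("Flag compliance gap", False, Stakes.MEDIUM, "Checklist item missing")
move_date = Step("Move launch date", True, Stakes.LOW, "One workstream is late")

for step in (draft, flag, move_date):
    print(route(step, autonomy_limit=Stakes.MEDIUM))
```

Raising or lowering `autonomy_limit` changes how much execution work runs unattended, but it never lets a judgment call bypass a human.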
Anthropic: What’s the vision for where AI Teammates go from here?
Bose: Over time, we see AI Teammates becoming more capable across complex multi-step and multi-app workflows, learning from team patterns, and proactively identifying opportunities to move work forward by integrating with additional applications that Enterprises use. And we’re going to make them even smarter by using Agent Skills to extend and systematize the work that Teammates are able to do. The vision is that people spend their time on the creative, strategic, high-judgment work that drives the business. Not AI that replaces people, but AI that works alongside them as a true teammate.


