Case study | Claude Platform

ASAPP brings human-level AI to customer service with Claude

Industry: Software
Company size: Small
Product: Claude Platform
Location: North America

25-40% improvement in core business metrics vs other AI models

61 languages supported without additional training

ASAPP uses Claude to power its AI-driven customer service solutions, enabling businesses to deliver efficient, personalized help and a better support experience.

With Claude, ASAPP:

  • Saw a 25-40% improvement in core business metrics compared to other AI models
  • Eliminated the need for a sensitive-data redaction pipeline by using Claude in Amazon Bedrock
  • Enabled more natural interactions in automated customer service
  • Improved customer satisfaction through contextual conversations

Meeting growing customer service demands securely

ASAPP has spent over a decade transforming contact centers with AI. The company turned to Claude after running into limitations with their initial foundation model provider. Using that provider’s models required complex processes to identify and remove sensitive information before sending requests over the public internet, then to reinsert that information into the responses.

“This redaction process introduced errors that impacted the quality of our AI interactions,” explained Michael Griffiths, Senior Director, Data Science at ASAPP. “The modified text made it harder for the AI to reason correctly and generate appropriate responses.” This challenge was particularly acute in customer service, where accurate handling of personal information is crucial.
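
A minimal sketch can show where a redact-and-reinsert pipeline tends to go wrong. This is not ASAPP’s implementation: the regex-based detection, the placeholder format, the function names, and the sample data are all hypothetical.

```python
import re

# Assumption: only emails and US-style phone numbers count as sensitive here.
PATTERNS = {
    "EMAIL": re.compile(r"[\w.+-]+@[\w-]+(?:\.[\w-]+)+"),
    "PHONE": re.compile(r"\b\d{3}-\d{3}-\d{4}\b"),
}


def redact(text):
    """Hypothetical helper: replace each match with a numbered placeholder."""
    mapping = {}
    for label, pattern in PATTERNS.items():
        def substitute(match, label=label):
            token = f"[{label}_{len(mapping) + 1}]"
            mapping[token] = match.group(0)  # remember the original value
            return token
        text = pattern.sub(substitute, text)
    return text, mapping


def reinsert(text, mapping):
    """Hypothetical helper: restore values by exact placeholder match."""
    for token, value in mapping.items():
        text = text.replace(token, value)
    return text


masked, mapping = redact("Email jo@example.com or call 555-010-0199.")
# masked == "Email [EMAIL_1] or call [PHONE_2]."

# Works when the model echoes the placeholder exactly.
restored = reinsert("We will call [PHONE_2].", mapping)

# Fails silently when the model rewords the placeholder.
broken = reinsert("We will call [Phone 2].", mapping)
```

In this sketch, a reworded placeholder reaches the customer unrestored, and the same email address mentioned twice receives two different placeholders, so the model can no longer tell that they refer to one person.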

Choosing Claude for security and reliability

The search for a more secure solution led ASAPP to Claude in Amazon Bedrock. Nirmal Mukhi, VP of AI Engineering at ASAPP, said, “A key advantage of accessing Claude in Amazon Bedrock is the enhanced security. Our requests never traverse the public internet and are encrypted end-to-end. We can handle sensitive customer data without compromise, which is essential for our enterprise clients.”

Claude’s alignment capabilities also emerged as a crucial differentiator. Gabe Maggiotti, Director of Machine Learning Engineering at ASAPP, said, “We have experienced that Anthropic has better alignment.” Where other AI models might ignore instructions or make problematic assumptions, Claude adheres to defined parameters.

Alignment matters because companies use ASAPP’s Claude-powered GenerativeAgent by instructing it on how to solve their customers’ problems. Claude makes that task easier: it follows instructions from business users closely, and it asks customers natural clarifying questions when GenerativeAgent needs more information.
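
One common way to pass business instructions to a model is through a system prompt. The sketch below assumes the request shape of Amazon Bedrock’s Converse API; the case study does not say which API GenerativeAgent uses, and the function name, prompt wording, rules, and model ID are hypothetical.

```python
def build_request(model_id, business_rules, customer_message):
    """Hypothetical helper: combine business rules and a customer message."""
    rules = "\n".join(f"- {rule}" for rule in business_rules)
    # Assumption: illustrative prompt wording, not GenerativeAgent's prompt.
    system_text = (
        "You are a customer service agent. Follow these rules:\n"
        f"{rules}\n"
        "If a detail you need is missing, ask a clarifying question "
        "instead of guessing."
    )
    # Assumption: Converse-style layout, with system text kept apart
    # from the customer's turn.
    return {
        "modelId": model_id,
        "system": [{"text": system_text}],
        "messages": [{"role": "user", "content": [{"text": customer_message}]}],
    }


request = build_request(
    "example-model-id",  # hypothetical placeholder
    ["Verify the order number before discussing a refund."],
    "I want a refund.",
)
```

Keeping the rules in the system field lets a business user change policy without touching the customer’s messages.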

Delivering measurable business impact

The switch to Claude in Amazon Bedrock has significantly improved ASAPP’s GenerativeAgent. Compared to other AI models, Claude delivers a 25-40% boost in key business outcomes in production, varying by use case.

For businesses using ASAPP’s platform, the impact extends beyond metrics. Because ASAPP uses AWS PrivateLink for private API access and is covered by Amazon Bedrock’s no-data-retention policy, they can assure enterprise customers that sensitive information stays protected. “We can pass these guarantees on to our customers, making them more comfortable with us as a provider,” said Mukhi.
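
As a rough illustration, a client can be pointed at a PrivateLink interface endpoint instead of the public service endpoint. This sketch assumes the boto3 SDK and an existing VPC endpoint for Bedrock Runtime; the helper name, region, and DNS name are hypothetical and do not describe ASAPP’s setup.

```python
def private_client_kwargs(region, endpoint_dns):
    """Hypothetical helper: build arguments for boto3.client(**kwargs)."""
    # Basic check that the host looks like a VPC endpoint DNS name.
    if not endpoint_dns.endswith(".vpce.amazonaws.com"):
        raise ValueError("expected a VPC endpoint DNS name")
    return {
        "service_name": "bedrock-runtime",
        "region_name": region,
        "endpoint_url": f"https://{endpoint_dns}",  # HTTPS encrypts traffic in transit
    }


# Assumption: placeholder DNS name; the real one comes from the endpoint's details.
kwargs = private_client_kwargs(
    "us-east-1",
    "vpce-example.bedrock-runtime.us-east-1.vpce.amazonaws.com",
)
```

If private DNS is enabled on the endpoint, the default service hostname should already resolve to it from inside the VPC, so the explicit URL may not be needed.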

Transforming the customer experience

For end customers, the experience is a fundamental shift in automated service. Mukhi noted, “As humans, we’re used to speaking with automated systems in certain ways. We expect a very rigid, menu-driven system.” ASAPP’s GenerativeAgent solution, powered by Claude, overturns that expectation.

Within just a few exchanges, customers shift from terse, command-like messages to full, natural conversation. The platform maintains context throughout, so customers don’t have to repeat information. The interactions are convincing enough that customers often ask mid-conversation whether they’re speaking with a real person, and they say “thank you” to GenerativeAgent at the end.
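
A simple way to maintain context is to resend the full message history on every turn. The sketch below assumes that approach, which may differ from what the platform actually does; the class, the stub standing in for a model, and the order number are hypothetical.

```python
import re


class Conversation:
    """Hypothetical wrapper that passes the whole history on each turn."""

    def __init__(self, model):
        self.model = model  # any callable: list of messages -> reply text
        self.messages = []

    def send(self, text):
        self.messages.append({"role": "user", "content": text})
        reply = self.model(self.messages)
        self.messages.append({"role": "assistant", "content": reply})
        return reply


def stub_model(messages):
    """Assumption: a stand-in that looks for an order number in any user turn."""
    for message in messages:
        if message["role"] == "user":
            match = re.search(r"order (\d+)", message["content"])
            if match:
                return f"Checking order {match.group(1)}."
    return "Which order do you mean?"


chat = Conversation(stub_model)
first = chat.send("Where is my package?")       # "Which order do you mean?"
second = chat.send("It is order 4821.")         # "Checking order 4821."
third = chat.send("Can I change the address?")  # "Checking order 4821."
```

The third message never mentions the order number, yet the stub still finds it because the earlier turns travel with the request.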

The future of AI-powered customer service

While technology advances rapidly, ASAPP recognizes that organizational adoption takes time: transforming business processes that involve millions of people requires careful, thoughtful implementation. “Claude fundamentally changes what’s possible in automated customer care,” said Griffiths. “The ability to have nuanced, context-aware conversations through secure enterprise channels opens up entirely new possibilities for how companies and customers interact.”

Through their partnership with Anthropic, ASAPP is reimagining customer interactions, not just automating them. They envision a future where customer service roles focus on higher-leverage, uniquely human skills while AI handles routine conversations with efficiency and humanity. With each natural, trust-building interaction, ASAPP is changing how millions of people experience customer service.