Case study | Claude Platform

Assembled transforms support operations with Claude

Industry: Software
Company size: Small
Product: Claude Platform
Location: North America

20% increase in customer satisfaction while decreasing support spend

50% reduction in escalations

Assembled relies on Claude for Assist, their omnichannel AI agent and copilot. Their support operations platform coordinates human and AI agents so that industry leaders like Brooks, Warner Brothers, Robinhood, and Stripe can deliver great support at scale.

With Claude, Assembled Assist:

  • Increased customer satisfaction by 20% while decreasing support spend
  • Reduced escalations by over 50%
  • Improved cases solved per hour by more than 30%
  • Automated over 50% of cases while maintaining 90%+ customer satisfaction
  • Switched to Claude in 20 minutes during a critical outage

Meeting modern support challenges with AI

Modern support teams must deliver personalized, high-quality service at massive scale. The founders of Assembled encountered this challenge firsthand while building support systems at Stripe. “In the early days of Stripe, Patrick & John [Collison] would have people over to their apartment to do support tickets on rotation,” said John Wang, co-founder at Assembled. “There’s this perception that support is a cost center, yet every great company starts with this type of customer obsession. We’ve found over the years that it’s a uniquely difficult problem to scale great support as a business succeeds and gets more complex.”

While many competitors focus solely on automation and deflection, Assembled recognized that effective support requires thoughtful coordination between AI and human agents. Wang said, “A lot of new players are oversimplifying the support problem. They throw AI agents in the mix and think that will solve everything. We deeply understand the inner workings of customer support. Instead of deflecting low-value, low-complexity work, we’ve focused on building systems to better resolve so-called Tier 2+ complexity issues: issues that require analysis, actions, and empathy. Some of these issues can be automated end-to-end, and others involve giving human agents AI superpowers. Whatever it takes to result in a great customer experience.”

That understanding of support operations led Assembled to build a product that goes beyond simple automation. Instead of replacing human agents, Assembled Assist coordinates AI and human efforts to deliver better customer experiences while reducing costs and complexity.

Why Assembled chose Claude

Assembled selected Claude for its superior reasoning, reliability, and natural conversational tone. These qualities were tested during a critical outage at a competing model provider, when Assembled needed to switch models quickly to maintain service for their enterprise customers. “We moved all LLM workflows over to Claude in real time, which was huge for us because we could ride out a five- to six-hour outage without disrupting our customers,” said Wang. “Claude performed so well that we’re reevaluating our entire model infrastructure. The reasoning capabilities are significantly better, and the conversational tone feels much more natural even out of the box.”
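One way to make a switch like this possible is to put every model behind a common interface and try providers in priority order. The following is a minimal sketch under that assumption, not Assembled’s implementation: `ProviderUnavailable`, `complete_with_failover`, and the two stub providers are hypothetical stand-ins for real model clients.

```python
from typing import Callable, Sequence

# Assumption: each provider is wrapped as a function from prompt to completion.
Provider = Callable[[str], str]


class ProviderUnavailable(Exception):
    """Hypothetical error a wrapper raises when its provider is down."""


def complete_with_failover(
    prompt: str, providers: Sequence[tuple[str, Provider]]
) -> tuple[str, str]:
    """Return (provider name, completion) from the first provider that answers."""
    errors = []
    for name, call in providers:
        try:
            return name, call(prompt)
        except ProviderUnavailable as exc:
            # Record the failure and fall through to the next provider.
            errors.append(f"{name}: {exc}")
    raise ProviderUnavailable("all providers failed: " + "; ".join(errors))


# Hypothetical stubs: the first simulates an outage, the second answers.
def primary_stub(prompt: str) -> str:
    raise ProviderUnavailable("outage")


def claude_stub(prompt: str) -> str:
    return f"draft reply to: {prompt}"


chain = [("primary", primary_stub), ("claude", claude_stub)]
served_by, reply = complete_with_failover("Where is my order?", chain)
print(served_by)  # prints "claude"
```

Because workflows call only the shared interface, moving traffic to another model becomes a change to the provider list rather than to each workflow.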

Assembled also found Claude valuable for internal operations beyond customer support. Wang said, “When we were using Claude internally, we used it extensively to help train our sales team on our product. Early on, our sales team was using the Claude Slack bot to answer product questions during sales calls. This was so effective that we now offer all employees a monthly LLM budget. They can choose any AI model, but many prefer Claude for its natural, empathetic interactions.”

The team uses an evaluation system to measure AI model performance. Every support agent response passes through it, building a golden dataset against which AI-generated responses are compared. When agents modify an AI-generated response, the system analyzes the changes to continuously improve accuracy. For one major customer, this approach helped raise accuracy from 62% to 90% across hundreds of categories.
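The comparison step of such a loop can be sketched by pairing each AI draft with the response the agent actually sent and measuring how much was changed. The case study does not say how Assembled scores accuracy, so this sketch substitutes a simple text-similarity ratio. The `GoldenExample` record, the 0.9 threshold, and the sample tickets are all hypothetical.

```python
from collections import defaultdict
from dataclasses import dataclass
from difflib import SequenceMatcher

# Assumption: a draft counts as accepted at or above this similarity.
ACCEPT_THRESHOLD = 0.9


@dataclass(frozen=True)
class GoldenExample:
    """Hypothetical golden-dataset row: the agent's text is the reference."""
    category: str
    ai_draft: str
    agent_final: str


def similarity(draft: str, final: str) -> float:
    """Character-level similarity from 0.0 (disjoint) to 1.0 (identical)."""
    return SequenceMatcher(None, draft, final, autojunk=False).ratio()


def acceptance_by_category(examples: list[GoldenExample]) -> dict[str, float]:
    """Share of drafts in each category that agents sent nearly unchanged."""
    accepted = defaultdict(int)
    total = defaultdict(int)
    for ex in examples:
        total[ex.category] += 1
        if similarity(ex.ai_draft, ex.agent_final) >= ACCEPT_THRESHOLD:
            accepted[ex.category] += 1
    return {category: accepted[category] / total[category] for category in total}


# Hypothetical sample data: one refund draft was rewritten by the agent.
golden = [
    GoldenExample("refunds", "Your refund is on its way.", "Your refund is on its way."),
    GoldenExample(
        "refunds",
        "Refunds take 30 days.",
        "I have issued your refund, and it should arrive within a week.",
    ),
    GoldenExample("shipping", "Your order ships today.", "Your order ships today."),
]
scores = acceptance_by_category(golden)
print(scores)  # prints {'refunds': 0.5, 'shipping': 1.0}
```

Reporting per category shows where agents rewrite drafts most often. Text similarity is only a rough proxy, since a one-word edit can change the meaning of a reply.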

How Claude powers intelligent support operations

Assembled Assist uses Claude to enhance support through:

  • Dynamic ticket categorization using meta-prompting that adapts to each customer’s unique taxonomy
  • Intelligent routing between AI and human agents based on case complexity and customer sentiment
  • Multi-model architecture enabling seamless failover during outages
  • Real-time response generation and enhancement
  • Secure failover architecture for enterprise reliability
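The first capability, categorization through meta-prompting, can be sketched as two model calls: one asks the model to write a classifier prompt from a customer’s taxonomy, and the next applies that generated prompt to a ticket. This is a minimal sketch of one reading of the technique, not Assembled’s prompts or code. The function names, prompt wording, sample taxonomy, and `stub_llm` (which stands in for a real call to Claude) are hypothetical.

```python
from typing import Callable

# Assumption: the model is wrapped as a function from prompt to text.
LLM = Callable[[str], str]


def write_classifier_prompt(llm: LLM, taxonomy: dict[str, str]) -> str:
    """Meta step: ask the model to write a prompt tailored to this taxonomy."""
    listing = "\n".join(f"- {name}: {desc}" for name, desc in taxonomy.items())
    meta_prompt = (
        "Write instructions for classifying a support ticket into exactly one "
        "of these categories, answering with the category name only:\n" + listing
    )
    return llm(meta_prompt)


def categorize(llm: LLM, prompt: str, ticket: str, taxonomy: dict[str, str]) -> str:
    """Apply the generated prompt and reject labels outside the taxonomy."""
    answer = llm(f"{prompt}\n\nTicket:\n{ticket}").strip()
    return answer if answer in taxonomy else "uncategorized"


def stub_llm(prompt: str) -> str:
    """Hypothetical stand-in that returns canned answers instead of calling a model."""
    if prompt.startswith("Write instructions"):
        return "Use billing for charges and sizing for fit. Give the name only."
    ticket = prompt.rsplit("Ticket:\n", 1)[-1].lower()
    return "billing" if "charged" in ticket else "unknown"


# Hypothetical taxonomy for one customer.
taxonomy = {"billing": "charges and invoices", "sizing": "fit and size questions"}
classifier_prompt = write_classifier_prompt(stub_llm, taxonomy)
label = categorize(stub_llm, classifier_prompt, "I was charged twice", taxonomy)
print(label)  # prints "billing"
```

In this design the generated prompt can be stored per customer and regenerated only when the taxonomy changes.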

Transforming support for leading brands

Assembled’s impact goes beyond automation metrics: the company is changing how support teams operate. Wang said, “Even the leading AI companies still use human agents for their own support. The key insight isn’t replacing humans, but transforming how they work. We’re focused on identifying which tasks AI should handle, how to escalate effectively, and where human expertise adds the most value.”

This approach has gained traction with industry leaders. For these companies, maintaining high-quality support while scaling globally matters not only for efficiency but also for brand reputation and customer loyalty.

  • A leading consumer software company: Saw material improvement in both average handle time per case and customer satisfaction (CSAT) in the first two weeks of using Assembled Assist, and plans to automate at least 25% of all support tickets as part of a company-wide growth push.
  • Thrasio: Automates over 50% of support tickets with Assembled Assist, which led to nearly $2M in cost savings and a 50% decrease in full resolution time.
  • Honeylove: Saw major productivity and efficiency gains after five months of using Assembled Assist. Solves per hour increased by 54%, escalations decreased by 20%, and CSAT for AI-powered responses increased by 18%.

Building the future of AI-enhanced support

Assembled is developing features to help companies deploy the right resource at the right time, using Claude 3.5 Sonnet for complex reasoning tasks and Claude 3 Haiku for high-speed operations. Their platform analyzes the skills each type of issue requires and automatically routes cases to the best handler, whether that’s an AI agent or a human with specific expertise.
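That routing decision can be sketched as a small rule over a case’s required skills, complexity, and customer sentiment. This is a minimal rule-based sketch, assuming those three signals have already been extracted from the ticket. The skill names, team names, thresholds, and handler labels (which are not API model identifiers) are hypothetical rather than Assembled’s configuration.

```python
from dataclasses import dataclass

# Hypothetical configuration: skills the AI covers and skills per human team.
AI_SKILLS = frozenset({"order_status", "returns", "troubleshooting"})
HUMAN_TEAMS = {
    "human:billing": frozenset({"billing_dispute", "returns"}),
    "human:technical": frozenset({"troubleshooting", "account_recovery"}),
}
SENTIMENT_FLOOR = -0.5   # assumption: below this, a person should respond
COMPLEXITY_CUTOFF = 0.6  # assumption: at or above this, use the reasoning model


@dataclass(frozen=True)
class Case:
    skills: frozenset[str]  # skills needed to resolve the case
    complexity: float       # 0.0 (simple) to 1.0 (complex)
    sentiment: float        # -1.0 (upset) to 1.0 (happy)


def route(case: Case) -> str:
    """Return the label of the handler that should take the case."""
    # The AI takes the case only if it covers every skill and sentiment allows it.
    if case.sentiment >= SENTIMENT_FLOOR and case.skills <= AI_SKILLS:
        return "ai:sonnet" if case.complexity >= COMPLEXITY_CUTOFF else "ai:haiku"
    # Otherwise pick the first human team that covers every required skill.
    for team, team_skills in HUMAN_TEAMS.items():
        if case.skills <= team_skills:
            return team
    return "human:general"


print(route(Case(frozenset({"order_status"}), 0.1, 0.2)))     # prints "ai:haiku"
print(route(Case(frozenset({"billing_dispute"}), 0.4, 0.0)))  # prints "human:billing"
```

Checking skills and sentiment before complexity keeps the AI-or-human decision separate from the choice of model, so either rule can change independently.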

Wang concludes, “We’re not just playing a deflection game, because support is more complicated than that. It’s also time-consuming and expensive work, especially at a global scale. We’re building something that actually powers better, faster work for support teams and their customers; for example, we’re working on leveraging LLMs to take language barriers out of the global support delivery. Through their work with Anthropic, Assembled aims to make this vision a reality—transforming customer support from a cost center into a strategic advantage that builds stronger relationships between companies and their customers.