Case study | Claude Platform

Athena Intelligence compresses weeks of enterprise knowledge work into hours with Claude

Industry: Software
Company size: Small
Product: Claude Platform
Location: North America

4–8 weeks to production vs. 6–12 month industry standard

Compresses multi-step analyst workflows from days to hours

Athena Intelligence is a startup that pairs an AI-native workspace with an autonomous agent to handle the repetitive, time-intensive parts of knowledge work. The company serves Fortune 500 enterprises, law firms, financial services organizations, healthcare systems, and government agencies. Claude powers the vast majority of autonomous work on the platform.

With Claude, Athena Intelligence:

  • Deploys production enterprise workflows in 4–8 weeks, compared to the 6–12 month industry standard
  • Runs 10,000+ autonomous workflows weekly across its customer base
  • Over 100k assets (email, pptx, xlsx, docx, etc.) created or edited every month across customers
  • Compresses multi-step analyst workflows from days to hours
  • Fully automates 400 monthly compensation memos at a top-tier law firm, reducing 2–3 days of manual work to an overnight process
  • Onboards new departments in hours after initial deployment, using natural language configuration instead of custom model training

The challenge: Knowledge worker overload meets messy enterprise data

Athena’s customers across regulated industries share a common set of problems. Analysts spend the bulk of their time on repetitive, low-value tasks rather than strategic analysis. Enterprise data lives across dozens of systems, and synthesizing it requires enormous manual effort. That data is also rarely clean: poorly documented systems, legacy formats, and conflicting sources are the norm.

Traditional enterprise AI deployments take 6–12 months to go live, and regulated industries demand accuracy, transparency, and auditability at every step. “We needed a model that could reason through ambiguity, follow complex instructions, maintain quality across long workflows, and explain its reasoning within strict compliance frameworks,” said Brendon Geils, Founder and CEO of Athena Intelligence. “Claude was the best fit.”

Selecting Claude for reasoning and safety

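Athena selected Claude for its core intelligence layer based on three capabilities that proved decisive in production: reliable instruction-following, consistent quality across long workflows, and sound judgment with imperfect data.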

“Claude reliably executes complex, detailed, multi-page instructions where other models drift or generate false information,” said Geils. “This is the difference between an AI that demos well and one that operates in production.” The Athena team said Claude also maintained consistent quality across workflows with dozens of decision points and hundreds of pages of context, while competing models degraded as complexity increased.

For enterprise environments where data is never perfect, Claude’s judgment proved equally important. Geils noted that Claude makes professional-grade decisions about how to handle conflicting data sources and incomplete information, and about when to ask for clarification. He also noted that it explains its reasoning at every step, which is critical for audit, compliance, and legal work. “Anthropic’s commitment to responsible AI aligns with our regulated customers’ requirements and builds confidence among compliance teams,” Geils said.
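
One way a platform could make that reasoning auditable is to accept a model’s decision only when it comes with a rationale. Below is a minimal sketch, assuming a JSON reply with `action`, `value`, and `rationale` fields. The schema, `Decision`, and `record_decision` are hypothetical, not Athena’s or Anthropic’s format.

```python
import json
from dataclasses import dataclass

# Assumption: a hypothetical reply schema in which the model either resolves
# a data conflict itself or asks a person for clarification.
ALLOWED_ACTIONS = {"resolve", "ask_user"}


@dataclass(frozen=True)
class Decision:
    action: str     # "resolve" or "ask_user"
    value: str      # the chosen value, or the question to ask
    rationale: str  # the explanation an auditor will read


def record_decision(reply: str, audit_log: list[Decision]) -> Decision:
    """Validate a model reply and append it to the audit log."""
    data = json.loads(reply)
    if data.get("action") not in ALLOWED_ACTIONS:
        raise ValueError("unknown action")
    if not str(data.get("rationale", "")).strip():
        raise ValueError("decision has no rationale")
    decision = Decision(data["action"], data["value"], data["rationale"])
    audit_log.append(decision)
    return decision


# Hypothetical reply standing in for real model output.
log: list[Decision] = []
record_decision(
    json.dumps({
        "action": "ask_user",
        "value": "Which revenue figure is authoritative?",
        "rationale": "The CRM and the ledger disagree.",
    }),
    log,
)
```

Validating before logging means every entry in the audit trail carries an explanation.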

The solution: From copilot to autonomous agent

Claude powers the core intelligence layer across every major Athena workflow, and the platform’s evolution maps directly to Claude’s generational improvements. During the Claude 3 era, Athena functioned primarily as a copilot, useful for individual tasks like querying data and drafting summaries, but multi-step workflows still broke down. With Claude Sonnet 3.5, instruction-following improved enough that Athena could reliably execute multi-step workflows described in plain English, eliminating the need for custom model training. With Sonnet 4.5 and Opus 4.5, the platform began planning, executing, adapting, and delivering end-to-end professional workflows.

Sonnet 4.5 handles the bulk of autonomous workflows, while Opus 4.6 takes on harder problems like multi-entity financial modeling, deep legal research across large document sets, and compliance workflows that require high precision.
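
That division of labor can be sketched as a simple routing rule. This is a minimal sketch, assuming workflows are tagged by category. The category names and `pick_model` are hypothetical, and Athena’s actual routing logic may differ.

```python
DEFAULT_MODEL = "claude-sonnet-4-5"
HIGH_PRECISION_MODEL = "claude-opus-4-6"

# Hypothetical tags for the harder problem types.
HARD_CATEGORIES = frozenset({
    "multi_entity_financial_modeling",
    "deep_legal_research",
    "high_precision_compliance",
})


def pick_model(category: str) -> str:
    """Send known hard categories to Opus and everything else to Sonnet."""
    if category in HARD_CATEGORIES:
        return HIGH_PRECISION_MODEL
    return DEFAULT_MODEL


print(pick_model("deep_legal_research"))  # claude-opus-4-6
print(pick_model("daily_summary"))        # claude-sonnet-4-5
```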

Athena built on Claude’s API without any model-specific integration code. A new model version is a config update: validate against the test suite, update the model pointer, deploy. When Sonnet 4.6 launched, it was live on Athena within 30 minutes with no retraining, re-prompting, or downtime. “That’s only possible because Claude’s out-of-the-box instruction-following is strong enough that we’ve never needed brittle fine-tuned layers on top of it,” said Geils.
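
The validate-then-update sequence might look like the following minimal sketch, assuming the model name is a single config field and each test pairs a prompt with a pass/fail check. `Config`, `promote`, and `fake_run` are hypothetical stand-ins, not Athena’s code.

```python
from dataclasses import dataclass, replace
from typing import Callable


@dataclass(frozen=True)
class Config:
    model: str          # the model pointer
    system_prompt: str  # left unchanged across upgrades


# Assumption: a test case is a prompt plus a check on the model's output.
Case = tuple[str, Callable[[str], bool]]


def promote(
    config: Config,
    candidate: str,
    run: Callable[[Config, str], str],
    suite: list[Case],
) -> tuple[Config, list[str]]:
    """Return the config to deploy and the prompts that failed validation."""
    trial = replace(config, model=candidate)
    failures = [prompt for prompt, check in suite if not check(run(trial, prompt))]
    # Keep the current pointer unless the candidate passes every case.
    return (config if failures else trial), failures


def fake_run(config: Config, prompt: str) -> str:
    """Hypothetical stub standing in for a real API call."""
    return "4" if prompt == "2 + 2" else ""


current = Config(model="claude-sonnet-4-5", system_prompt="Follow the workflow.")
suite: list[Case] = [("2 + 2", lambda out: out == "4")]
to_deploy, failed = promote(current, "claude-sonnet-4-6", fake_run, suite)
```

Only the `model` field changes, so a failed validation leaves the running configuration untouched.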

The results: Agentic workflows at scale

For Athena’s customers, work that previously took days now takes hours. Workflows are configured with natural language system prompts, so business users can set up and adjust them without developers.

At a Fortune 500 company, legal, HR, and finance teams had invested millions in competing platforms that couldn’t deliver insights from fragmented legacy systems. In four weeks, Athena deployed a custom workflow solution, multi-department KPI dashboards, and a CEO productivity agent, replacing a platform that had required 12+ months of implementation. The agent pulls from email, calendar, CRM, and financial reporting systems simultaneously to produce a daily executive briefing, all configured through natural language prompts rather than custom code.
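
The briefing pattern has two parts: the platform fetches sources concurrently, and a plain-English prompt defines the output. Below is a minimal sketch, assuming one async fetcher per system. The prompt text, the stub data, and every function name are hypothetical.

```python
import asyncio
from typing import Awaitable, Callable

# Hypothetical prompt: the only part a business user would edit.
SYSTEM_PROMPT = "Write a one-page daily briefing. Flag any missing source."

Fetcher = Callable[[], Awaitable[str]]


def stub(text: str) -> Fetcher:
    """Hypothetical stand-in for a real connector."""
    async def fetch() -> str:
        await asyncio.sleep(0)  # yield control, as network I/O would
        return text
    return fetch


async def build_request(sources: dict[str, Fetcher]) -> dict[str, str]:
    """Fetch all sources concurrently and assemble the model input."""
    results = await asyncio.gather(
        *(fetch() for fetch in sources.values()), return_exceptions=True
    )
    # gather preserves argument order, so results line up with source names.
    lines = [
        f"{name}: {'unavailable' if isinstance(result, Exception) else result}"
        for name, result in zip(sources, results)
    ]
    return {"system": SYSTEM_PROMPT, "input": "\n".join(lines)}


request = asyncio.run(build_request({
    "email": stub("unread threads"),
    "calendar": stub("today's meetings"),
    "crm": stub("pipeline changes"),
    "finance": stub("latest reports"),
}))
```

Using `return_exceptions=True` lets one failing system show up as a labeled gap instead of aborting the whole briefing.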

At an AmLaw 100 law firm, Claude now generates and distributes all 400 monthly compensation memos end-to-end. The previous process, which involved Excel macros, individual PDFs, and manual drops into secure SharePoint folders with a two-person verification check, took 2–3 days every month. It now runs overnight with zero manual intervention.

A global food and beverage company came to Athena while its business units were being renamed, its databases were being merged, and its legacy systems were full of conflicting records. A prior AI platform had failed in the same environment because it needed clean, consistent data to function. “Last year, we would say ‘you need to clean your data first,’” said Geils. “Now, the agents are better than humans at handling messy data.”

A leading global professional services firm went to production across multiple practice areas in eight weeks. “Athena’s not a tool anymore,” said a technology lead at the firm. Across the platform, Athena’s customers now collectively run over 10,000 autonomous workflows every week.

Athena’s goal is proving AI can be “powerful, trustworthy, and genuinely useful at the world’s most complex organizations,” Geils said. “Every improvement in Claude directly accelerates our product roadmap and improves customer outcomes.”

“We needed a model that could reason through ambiguity, follow complex instructions, and explain its reasoning within strict compliance frameworks. Claude was the best fit.”
Brendon Geils, Founder and CEO, Athena Intelligence