Case study | Claude Platform

How Atlassian builds AI agents teams can trust with Claude and Google Cloud

Industry: Software
Company size: Large
Partner: Google
Location: Australia

5 million+ agents executed in customer business workflows each month

Millions of users on Rovo Chat, with Claude as a base agent model

Atlassian makes the software that teams use to plan, build, and ship their work together, including Jira, Confluence, and more than 20 other products used by over 350,000 customers worldwide. AI is now built into everything Atlassian ships, and customers are asking it to take on more of the real work itself. Claude handles the most complex and longest-running parts of that work, on a platform built with Google Cloud.

At Atlassian, Claude helps power:

  • More than 5 million AI agents running in customer business workflows each month
  • Rovo Chat, its in-app assistant used by millions, with Claude as a base agent model
  • Rovo CLI, the primary experience for developer AI
  • Rovo Max, an early-access mode of Rovo Chat that plans, reasons, and executes across Atlassian tools to take on complex work
  • Rovo Studio, which uses a variety of models, including Claude (Opus 4.8 and Sonnet 4.6), for low-code/no-code agents and automations

The challenge

Agents customers trust with work that matters

Chatting with an AI assistant, asking it to summarize a thread or draft an update, still leaves the work to a person. Atlassian’s customers want to hand that work to a trusted and capable agent instead: reviewing incoming contracts as a first line of defense, triaging support tickets, and surfacing new sales leads.

Handing an agent that kind of consequential, repeatable work sets a higher bar than chat. For the business to trust the result, the agent has to use Atlassian’s own capabilities from inside the product, the way a person does. “We’re good at building UIs for humans,” said Sherif Mansour, Head of AI at Atlassian. “The next muscle is making sure those capabilities are usable by agents as well. How do I make sure agents are an equivalent customer of our software?”

Trust is hardest to earn where the work is most valuable: complex, long-running tasks where a wrong answer compounds the longer an agent works. The problem grows as Atlassian opens more of its surface to agents, across hundreds of AI capabilities in more than 20 apps, because trust hinges on how those agents are deployed, what they can access, and what they return. Until agents earn that trust, customers won’t hand them the work worth automating. “Scale, complexity, and trust seem to be the three biggest themes that keep coming up over and over again,” Mansour said.
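
A rough calculation shows why errors compound on long tasks. This is a minimal sketch, assuming each step succeeds independently with the same probability and no mistake is ever corrected; the 99% figure and the function name are hypothetical, not Atlassian measurements.

```python
def end_to_end_success(step_accuracy: float, steps: int) -> float:
    """Probability that every step in a task succeeds."""
    # Assumption: steps are independent and errors are never corrected.
    return step_accuracy ** steps


# Hypothetical per-step accuracy of 99%, for illustration only.
for steps in (1, 10, 100):
    print(f"{steps} steps: {end_to_end_success(0.99, steps):.0%}")
# 1 steps: 99%
# 10 steps: 90%
# 100 steps: 37%
```

Real agents can catch and repair some of their own mistakes, so the simplification overstates the decay, but it suggests why small gains in per-step reliability matter most on the longest tasks.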

The solution

Putting Claude behind the hardest work

Atlassian put Claude behind the workloads where the cost of a wrong answer is highest. For its reasoning tiers, Claude stood out for consistent instruction-following, strong long-context handling, and dependable tool orchestration.

“We prioritize reliability in enterprise workflows,” Mansour said. “The Claude models are better at following complex instructions consistently and handling larger amounts of context without losing important details, especially where quality and trust matter a lot.”

That work shows up first in Rovo Chat, the in-app assistant that helps customers move work forward inside Jira, Confluence, and the rest of the suite. Rovo Chat serves millions of users with Claude as one of its models, and it chooses the right tools and skills from among the thousands Atlassian has exposed.

Many of Atlassian’s customers are also software and IT teams, and Claude handles their code review and code generation, work that often calls for reading across large repositories. Some go further and hand a Jira ticket straight to a Claude-powered agent that picks up the work and carries it out.

Claude also powers Rovo CLI, Atlassian’s primary developer AI experience, and Rovo Max, an early-access mode of Rovo Chat that takes a goal rather than a task and works until it reaches that goal. To do that, Rovo Max draws on Teamwork Graph, Atlassian’s connected map of the billions of objects that span a customer’s apps, and runs inside a managed environment where admins control its packages and network access.
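
The pattern described for Rovo Max, working toward a goal inside admin-set limits, might look roughly like the loop in this sketch. It is not Atlassian’s implementation: the allowlist policy, the step budget, and every name and hostname are assumptions, and a scripted planner stands in for the model.

```python
from dataclasses import dataclass
from typing import Callable


@dataclass(frozen=True)
class Policy:
    """Hypothetical admin-controlled allowlists."""
    packages: frozenset
    hosts: frozenset


@dataclass(frozen=True)
class Action:
    kind: str    # "install" or "fetch" in this sketch
    target: str  # package name or hostname


def allowed(policy: Policy, action: Action) -> bool:
    """Deny anything the admin has not explicitly listed."""
    if action.kind == "install":
        return action.target in policy.packages
    if action.kind == "fetch":
        return action.target in policy.hosts
    return False


def run_until_goal(plan: Callable, goal_met: Callable,
                   policy: Policy, max_steps: int = 20) -> list:
    """Ask the planner for actions until the goal check passes."""
    history = []  # (action, was_allowed) pairs; execution itself is omitted
    while not goal_met(history):
        if len(history) >= max_steps:  # assumed safety limit
            raise RuntimeError("step budget exhausted")
        action = plan(history)
        history.append((action, allowed(policy, action)))
    return history


# Scripted stand-in for the model: the first host is blocked, the second is not.
script = [Action("fetch", "blocked.example"), Action("fetch", "jira.example")]
policy = Policy(packages=frozenset(), hosts=frozenset({"jira.example"}))
history = run_until_goal(
    plan=lambda h: script[len(h)],
    goal_met=lambda h: any(ok for _, ok in h),
    policy=policy,
)
print([ok for _, ok in history])  # [False, True]
```

Because denials are recorded in the history, the planner can see them and try another route instead of stopping at the first refusal.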

Inside Atlassian, the same kind of work runs on Claude Code. It’s used heavily across engineering, and a recent pilot extended it to non-technical teams, where product managers and designers used it to prototype, commit small code changes, and build custom internal apps.

An open platform, built on Google Cloud

Claude runs on the internal AI platform Atlassian built to serve models across its products. At its center sits an AI model gateway built on Gemini Enterprise Agent Platform (formerly Vertex AI) as the primary routing path, managing and interconnecting AI workloads across providers. Atlassian scales that framework on Google Kubernetes Engine alongside Google Cloud’s GPUs and TPUs. “In the world of AI, you cannot use one tool for everything,” Mansour said. “Working with Google Cloud and Anthropic gives us the ultimate enterprise toolbox to automatically route the right workload to the right model at the perfect time.” When a team builds a new capability, it writes its own evaluations, benchmarks models on quality and cost, and deploys whichever performs best.
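
One way to picture that benchmarking step is a small selection routine. This is a sketch under stated assumptions: “best” is taken to mean the cheapest model that clears a quality bar, scoring is exact match, and the model names, costs, and test cases are all hypothetical.

```python
from dataclasses import dataclass
from typing import Callable


@dataclass(frozen=True)
class Candidate:
    name: str
    cost_per_call: float
    answer: Callable[[str], str]  # stand-in for a call through the gateway


def quality(model: Candidate, cases: list) -> float:
    """Fraction of evaluation cases answered exactly right."""
    correct = sum(model.answer(prompt) == expected for prompt, expected in cases)
    return correct / len(cases)


def pick_model(candidates: list, cases: list, min_quality: float) -> Candidate:
    """Assumed rule: cheapest candidate that meets the quality bar."""
    passing = [m for m in candidates if quality(m, cases) >= min_quality]
    if not passing:
        raise ValueError("no candidate meets the quality bar")
    return min(passing, key=lambda m: m.cost_per_call)


# Hypothetical ticket-triage evaluation written by a feature team.
cases = [("Cannot log in", "access"), ("Invoice is wrong", "billing")]
candidates = [
    Candidate("small-model", 1.0, lambda p: "access"),
    Candidate("large-model", 5.0,
              lambda p: "billing" if "Invoice" in p else "access"),
]
print(pick_model(candidates, cases, 0.9).name)  # large-model
print(pick_model(candidates, cases, 0.5).name)  # small-model
```

Under this rule, the same pool of models can yield different winners for different capabilities, depending on how much quality each one demands.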

Atlassian moved the platform behind its high-volume custom agents to Google’s Gemini Flash family. “We have significantly reduced operational costs for our customers running continuous AI workflows on our platform,” Mansour explained. “By using Gemini and Claude through Google Cloud, we hit a rare trifecta: costs dropped, quality improved, and latency remained optimized.” Gemini Flash is now the default for those general-purpose customer agents, while Claude carries the complex, long-running work. When vendors retire models, the team swaps in newer ones without re-architecting. “A long-term roadmap in the world of AI is probably no more than three months these days,” Mansour said. “What’s most important for all organizations is how do you have your teams empowered with a set of tools to respond to change quickly.”
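
A layer of indirection is one plausible way to swap models without re-architecting: products ask for a workload tier, and only the gateway knows which model serves it. The sketch that follows assumes that design; the class, tier names, and model identifiers are hypothetical placeholders rather than real IDs or Atlassian’s gateway API.

```python
class Gateway:
    """Hypothetical routing table from workload tier to model identifier."""

    def __init__(self, routes: dict, default_tier: str):
        self.routes = dict(routes)
        self.default_tier = default_tier

    def resolve(self, tier: str) -> str:
        # Unknown tiers fall back to the general-purpose default.
        return self.routes.get(tier, self.routes[self.default_tier])

    def replace(self, retired: str, successor: str) -> None:
        # Repoint every tier that used the retired model.
        for tier, model in self.routes.items():
            if model == retired:
                self.routes[tier] = successor


# Placeholder identifiers, not real model IDs.
gateway = Gateway(
    routes={"general": "gemini-flash-old", "long_running": "claude-old"},
    default_tier="general",
)
gateway.replace("claude-old", "claude-new")
print(gateway.resolve("long_running"))  # claude-new
print(gateway.resolve("summarize"))     # gemini-flash-old
```

In this design, calling code never names a model, so a retirement becomes a change to one table.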

“By using Gemini and Claude through Google Cloud, we hit a rare trifecta: costs dropped, quality improved, and latency remained optimized.”
Sherif Mansour, Head of AI, Atlassian

The outcome

Millions of agents, and one that made its own video

More than 5 million agents ran in customer business workflows in a single month, a figure that keeps climbing as customers add agents to more steps of their work. Claude drives the most complex of those experiences.

An internal Rovo Max demo showed what that looks like in practice. Someone handed the agent a Jira board and asked it to “create me an Instagram reel” for everything the team had shipped. The agent had no access to Instagram and no built-in way to make a video. It read the board, used Teamwork Graph to follow the linked context, and pulled in connected Figma designs and Google Docs. It then found libraries to generate video, wrote its own script, and produced a reel with the right announcements, stopping only when it needed an Instagram account, which a human provided. “All of that is powered by Claude,” Mansour said.
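
Following linked context outward from a board can be thought of as a bounded graph walk. The case study does not say how Teamwork Graph is queried, so this sketch substitutes a plain breadth-first search over an in-memory dictionary; the object names and hop limit are hypothetical.

```python
from collections import deque


def gather_context(links: dict, start: str, max_hops: int) -> list:
    """Breadth-first walk returning objects within max_hops of start."""
    seen = {start}
    order = [start]
    queue = deque([(start, 0)])
    while queue:
        node, hops = queue.popleft()
        if hops == max_hops:
            continue  # assumed limit that keeps the context bounded
        for neighbor in links.get(node, []):
            if neighbor not in seen:  # skip objects reached by another path
                seen.add(neighbor)
                order.append(neighbor)
                queue.append((neighbor, hops + 1))
    return order


# Hypothetical objects standing in for a customer's connected apps.
links = {
    "jira:board": ["jira:issue-a", "jira:issue-b"],
    "jira:issue-a": ["figma:design"],
    "jira:issue-b": ["gdoc:notes", "figma:design"],
}
print(gather_context(links, "jira:board", max_hops=2))
# ['jira:board', 'jira:issue-a', 'jira:issue-b', 'figma:design', 'gdoc:notes']
```

Breadth-first order puts the objects closest to the board first, which is a reasonable default when not everything can fit in a model’s context.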

Where Atlassian takes this next rests on two problems it wants to keep solving for customers: their workflows and their context. The workflows already exist. “Our customers run billions, with a B, of workflows in Jira and Confluence,” Mansour said, and the opportunity is finding the steps inside them where an agent can deflect a ticket, surface a lead, or cut the time a task takes. Context is the more durable problem, and the one Teamwork Graph is built to solve. “If you assume that every customer, including ourselves, has access to more and more intelligence every year, and the cost also drops at the same time, then what is the most sustainable differentiation any company can have?” Mansour asked. “It’s just the context. It sounds like an abstract term, but the context is really just the knowledge they have everywhere.”

“The Claude models are better at following complex instructions consistently, especially where quality and trust matter a lot.”
Sherif Mansour, Head of AI, Atlassian