Case study | Claude Platform

Attention automates sales operations and accelerates revenue with Claude

Industry: Software
Company size: Small
Product: Claude Platform
Location: North America

1.6 million hours of admin work automated

freeing sales reps to focus on closing deals

Up to 40% improvement in win rates

reported by Attention customers whose sales teams trust Claude-generated outputs for coaching scores, CRM data, and follow-up emails

Sales reps spend a surprising portion of their day not selling. After every call, there are CRM fields to update, follow-up emails to write, notes to log. For organizations running thousands of calls, that accumulated burden becomes a serious drag on revenue. Attention set out to change that by building a platform of AI agents that automates the full administrative layer of sales. Not just transcription, but action.

With Claude, Attention achieved:

  • 10+ hours per week saved per rep on manual tasks
  • 90% of post-call administrative work automated with near-human accuracy
  • Up to 40% improvement in win rates, driven by AI outputs teams trust enough to act on in live deals
  • 5x coaching efficiency improvement at AI healthcare leader Abridge
  • Core scoring pipeline integration in under two weeks
  • Engineering time shifted from output cleanup to new feature development

The challenge: Moving beyond transcription for sales calls

The technical bar for an AI-powered sales platform is higher than it first appears. Transcription is easy. Reliable, nuanced sales intelligence is not.

Attention’s platform evaluates calls against strict qualification frameworks like MEDDIC (Metrics, Economic Buyer, Decision Criteria, Decision Process, Identify Pain, Champion) without hallucinating details or producing advice too generic to act on. It analyzes patterns across thousands of conversations to surface why deals were lost to a specific competitor last quarter. “We realized early on that just transcription was not enough,” said Stewart White, VP of Growth at Attention. “Sales teams did not need more text; they needed action.”
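
One way to picture scoring against MEDDIC without invented details is to require a verbatim quote behind every score. This is a minimal sketch, not Attention’s method: the Finding type, the 0 to 5 scale, the quote-matching check, and the sample call are all assumptions made for illustration.

```python
from dataclasses import dataclass

MEDDIC = (
    "metrics", "economic_buyer", "decision_criteria",
    "decision_process", "identify_pain", "champion",
)


@dataclass(frozen=True)
class Finding:
    """Hypothetical shape for one model-proposed score."""
    criterion: str
    score: int      # assumption: 0 to 5 scale
    evidence: str   # quote the model claims appears in the call


def normalize(text: str) -> str:
    """Lowercase and collapse whitespace so formatting does not block a match."""
    return " ".join(text.lower().split())


def grounded_scorecard(findings: list, transcript: str) -> dict:
    """Keep a score only if its evidence appears in the transcript."""
    haystack = normalize(transcript)
    card = {criterion: None for criterion in MEDDIC}
    for f in findings:
        quote = normalize(f.evidence)
        if f.criterion in card and 0 <= f.score <= 5 and quote and quote in haystack:
            card[f.criterion] = f.score
    return card


# Hypothetical call: the "champion" quote was never said, so it is dropped.
transcript = "Our reps lose ten hours a week to data entry. Dana signs off on budget."
card = grounded_scorecard(
    [
        Finding("identify_pain", 4, "lose ten hours a week"),
        Finding("economic_buyer", 3, "Dana signs off on budget"),
        Finding("champion", 5, "I will push this internally"),
    ],
    transcript,
)
```

Leaving a criterion empty tells a manager the call did not cover it, which is more useful than a confident score with nothing behind it.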

Because Attention also automates customer-facing communications like follow-up emails, every output has to match the quality and tone of a skilled sales rep. If it doesn’t, reps won’t use it, and none of the downstream revenue gains materialize.

The model also had to handle scale: “We needed a model with a massive context window that didn’t degrade in performance as data volume increased,” said White. “We wanted to build a system that could not only hear a conversation but understand the nuance of sales methodologies, identify churn risks before they happened, and autonomously update a CRM like a top-tier sales rep would.”

Why Attention selected Claude

Attention tested several leading models before choosing Claude as the reasoning engine of the product. The deciding factor was tone. Sales communication lives or dies on trust, and AI-generated outputs that sound robotic simply don’t get used. “In sales, tone is everything,” said White. “Claude was the only model that consistently produced warm, empathetic, and human-sounding outputs right out of the box. Whether it is drafting an email or giving feedback to a rep, Claude avoids the robotic syntax that plagues other LLMs. This human quality was non-negotiable for winning the trust of our users.”

Sales interactions are full of subtext: a prospect who says “we’re evaluating options” means something different than one who says “we’re not in a position to move forward this quarter.” Claude consistently outperformed alternatives in understanding intent, evaluating calls with the sophistication of a seasoned manager rather than a pattern-matching algorithm. And because Claude follows complex system prompts precisely, Attention’s engineering team could support a wide variety of sales tasks without building separate pipelines for each one.
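
The idea of many tasks sharing one pipeline can be sketched as a single function where only the system prompt changes. The task names, prompt wording, and the complete callable (a stand-in for any model client) are assumptions; Attention’s actual prompts and client code are not described here.

```python
from typing import Callable

# Hypothetical prompt text, for illustration only.
BASE_PROMPT = "You assist a sales team. Use only facts stated in the transcript."
TASK_INSTRUCTIONS = {
    "coaching": "Give the rep specific, warm feedback on this call.",
    "follow_up": "Draft a follow-up email that cites the prospect's pain points.",
    "intent": "Say whether the prospect is still evaluating or has stalled.",
}


def run_task(task: str, transcript: str, complete: Callable[[str, str], str]) -> str:
    """Run any supported task through one shared code path."""
    if task not in TASK_INSTRUCTIONS:
        raise ValueError(f"unsupported task: {task}")
    system_prompt = f"{BASE_PROMPT}\n\n{TASK_INSTRUCTIONS[task]}"
    return complete(system_prompt, transcript)


def echo_instruction(system_prompt: str, transcript: str) -> str:
    """Stub in place of a real model call: returns the task instruction it received."""
    return system_prompt.splitlines()[-1]


reply = run_task("intent", "We're evaluating options.", echo_instruction)
```

Under this design, supporting a new task means adding a prompt entry rather than building another pipeline, which only holds up if the model follows each prompt closely.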

Implementation confirmed the fit. The team adopted all three Claude models (Haiku, Sonnet, and Opus), selecting the right one for each task based on complexity and latency requirements. Attention integrated Claude into its core scoring pipeline in under two weeks, and the model’s steerability meant engineers spent less time cleaning up outputs and more time shipping features.
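
Choosing a model by complexity and latency might look something like the sketch below. The complexity levels and the selection rule are placeholders rather than Attention’s real logic, the tiers are ranked by relative latency (Haiku fastest, Opus slowest of the three), and the names are model families, not API identifiers.

```python
from enum import IntEnum
from typing import NamedTuple


class Complexity(IntEnum):
    LOW = 1
    MEDIUM = 2
    HIGH = 3


class Tier(NamedTuple):
    name: str
    max_complexity: Complexity
    latency_rank: int


# Ordered fastest first: rank 1 is the fastest tier, rank 3 the slowest.
TIERS = [
    Tier("Haiku", Complexity.LOW, 1),
    Tier("Sonnet", Complexity.MEDIUM, 2),
    Tier("Opus", Complexity.HIGH, 3),
]


def pick_model(complexity: Complexity, max_latency_rank: int) -> str:
    """Return the fastest capable tier within budget, else the strongest one that fits."""
    in_budget = [t for t in TIERS if t.latency_rank <= max_latency_rank]
    if not in_budget:
        raise ValueError("no tier fits the latency budget")
    for tier in in_budget:
        if tier.max_complexity >= complexity:
            return tier.name
    return in_budget[-1].name


loss_report_model = pick_model(Complexity.HIGH, 3)  # "Opus"
quick_tag_model = pick_model(Complexity.LOW, 1)     # "Haiku"
```

When a hard task arrives with a tight deadline, this version trades capability for speed; a team could just as reasonably queue the task instead.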

How Attention’s platform uses Claude as its reasoning engine

Attention built the agent architecture, orchestration logic, CRM integrations, and a routing system that spans 200+ integrations. Claude serves as the reasoning engine within that architecture. “Attention built a powerful AI sales platform,” said White, “and Claude’s reasoning capabilities are what make the intelligence layer exceptional.”

The platform’s AI agents can handle virtually any request a sales team might have. Sales leaders use Attention to make complex requests like “Generate a report on why we lost deals to Competitor X last quarter” or to configure automated triggers that surface churn risk before a customer is lost. Individual contributors use it to remove the repetitive work from their day: Claude analyzes call transcripts to fill CRM fields in Salesforce or HubSpot, then drafts follow-up emails that reference specific pain points from the conversation.
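
A small sketch of the CRM step, assuming the model returns its proposed field values as JSON. The field names and the rule against overwriting existing values are assumptions; they are not Salesforce or HubSpot field names, and no real CRM API is called.

```python
import json

# Hypothetical allowlist of CRM fields the agent may write.
ALLOWED_FIELDS = {"next_step", "pain_point", "competitor"}


def crm_update(model_output: str, current_record: dict) -> dict:
    """Return only allowed, non-empty string values for fields that are still blank."""
    proposed = json.loads(model_output)
    if not isinstance(proposed, dict):
        raise ValueError("expected a JSON object")
    return {
        field: value.strip()
        for field, value in proposed.items()
        if field in ALLOWED_FIELDS
        and isinstance(value, str)
        and value.strip()
        and not current_record.get(field)  # assumption: never overwrite a rep's entry
    }


record = {"next_step": "Demo on Friday", "pain_point": ""}
model_output = json.dumps({
    "next_step": "Send pricing",       # skipped: already filled in
    "pain_point": "Manual CRM entry",  # kept
    "deal_size": "large",              # skipped: not on the allowlist
})
update = crm_update(model_output, record)  # {"pain_point": "Manual CRM entry"}
```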

The platform also routes intelligence across teams based on what Claude finds in conversations. When Claude detects a sentiment or keyword that signals churn risk, it triggers an alert to the Customer Success team. When a customer mentions a feature gap, the system extracts that snippet and routes it to the product team’s tracking system. Rather than relying on fixed keyword rules, Claude interprets the conversation and Attention’s platform routes the result.
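
That split between interpreting and routing can be sketched by having the model emit labeled snippets while plain code decides where each one goes. The labels, destination names, and manual review fallback are assumptions, and the sample signals stand in for model output.

```python
from collections import defaultdict
from dataclasses import dataclass


@dataclass(frozen=True)
class Signal:
    """Hypothetical model output: a label plus the snippet that supports it."""
    label: str
    snippet: str


# Hypothetical destinations for each label.
ROUTES = {
    "churn_risk": "customer_success_alerts",
    "feature_gap": "product_tracker",
}


def route_signals(signals: list) -> dict:
    """Group snippets by destination; unknown labels go to manual review."""
    queues = defaultdict(list)
    for signal in signals:
        queues[ROUTES.get(signal.label, "manual_review")].append(signal.snippet)
    return dict(queues)


routed = route_signals([
    Signal("churn_risk", "We may not renew in the spring."),
    Signal("feature_gap", "We really need an export to CSV."),
    Signal("pricing_question", "Is there an annual discount?"),
])
```

Keeping the routing table outside the model makes destinations predictable and easy to change without touching a prompt.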

“Attention isn’t just a tool; it’s a fundamental operating layer,” one VP of Sales told the team. “The intelligence generated is so good I don’t even have to listen to the calls to precisely understand the state of our pipeline.”

From time saved to deals closed

Attention estimates that it has now automated more than 1.6 million hours of admin work, or about 20 minutes per client interaction. Ninety percent of post-call administrative work is now handled automatically, with accuracy customers describe as near-human.
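
As a rough check on scale, those two figures imply an approximate interaction count N. This assumes the 20-minute average applies uniformly across the full 1.6 million hours; N is derived here, not a number Attention reported.

$$
N \approx \frac{1.6 \times 10^{6}\ \text{hours} \times 60\ \text{min/hour}}{20\ \text{min/interaction}} = 4.8 \times 10^{6}\ \text{interactions}
$$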

The more meaningful measure is what that accuracy enables downstream. When a coaching score is reliable, managers use it, reps improve, and win rates go up. When a follow-up email is well calibrated, reps send it and deals progress. Attention customers report win-rate improvements of up to 40%, an outcome tied directly to the quality of Claude’s outputs. AI healthcare leader Abridge saw a 5x improvement in coaching efficiency. Engine’s go-to-market team is collectively saving over 250 hours per week. These results depend on the reasoning layer being good enough that sales teams trust it in live deals.

Claude’s steerability also had a direct impact on Attention’s own development velocity. Because the model handles complex instructions well, engineers say they spend significantly less time writing code to clean up AI outputs and more time building new capabilities.

Building autonomous sales ops workflows

Attention is expanding into a new generation of autonomous agents, ones that go beyond analysis to actively participate in workflows. That means proactively scheduling meetings, researching prospects before calls, and helping reps practice objection handling through AI-powered role-play.

“As Anthropic makes advancements in inference speed and context window size, Attention will be there to translate those technical gains into wins for our customers,” said White. “We view Anthropic as a core infrastructure partner in our mission to automate the sales stack.”

“Claude’s reasoning capabilities are what make the intelligence layer exceptional.”
Stewart White, VP of Growth, Attention