Case study | Claude Enterprise

Audience Strategies expands the electronic music industry's policy influence with Claude

Industry: Entertainment
Company size: Small
Product: Claude Enterprise
Location: Europe

  • 3 months to 4 weeks: report creation timeline compression
  • 30% more topics covered vs. previous reports

Audience Strategies partners with the Night Time Industries Association (NTIA) to produce the annual "State of Electronic Music" report, which documents the cultural and economic impact of the UK's £2.4 billion electronic music sector.

With Claude, Audience Strategies:

  • Compressed their report creation timeline from 3 months to 4 weeks
  • Reduced interview preparation and analysis from 2 hours to 25 minutes per interview
  • Covered 30% more topics compared to previous reports
  • Shortened their writing phase from 4 weeks to just a few days

Breaking through the barriers of manual research

To create the annual "State of Electronic Music" report, which documents the UK's £2.4 billion electronic music sector for policymakers, Audience Strategies had to process dozens of interviews and hundreds of thousands of words by hand. The work left the research team too drained to advocate effectively for their findings.

"Our past approach required hundreds of hours of work, making it hard to justify commercially despite the report's importance," said David Boyle, founder of Audience Strategies. "By the end of the report creation process, we lacked the energy for the crucial advocacy phase after publication, limiting its impact."

Selecting Claude for research excellence

After evaluating multiple AI models, Audience Strategies chose Claude for its superior ability to handle complex research tasks. Boyle said, "Claude feels smarter in ways that matter to our work: researching, thinking, making decisions, and understanding the world. With Claude, I rarely need to explain anything. It just works."

The decision came down to three factors:

  • Extensive context window: Claude allowed the team to process entire interview transcripts without artificial constraints. "We can input vastly more information—more interview transcripts, strategy documents, and research pieces," Boyle noted.
  • Claude Projects: Shareable projects, with knowledge files live-linked to the latest versions of Google Docs, let the distributed team collaborate seamlessly.
  • Natural writing style: The output read as genuinely human rather than artificially structured.

How Claude powers comprehensive industry analysis

Audience Strategies integrated Claude into their research and writing workflow, transforming how they create the annual electronic music report.

For interview processing, the team uploads transcripts from otter.ai to dedicated Claude projects. Through a series of prompts, Claude then:

  • Generates high-level summaries of key takeaways
  • Categorizes insights according to report sections (economic impact, cultural significance, policy challenges)
  • Extracts powerful quotes that capture unique perspectives
  • Identifies emergent themes across multiple interviews
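
The team runs these steps as prompts inside Claude projects, but their order can be sketched in code. This is a minimal illustration, not Audience Strategies' actual setup: the prompt wording, the `process_interviews` function, and the `ask` callback (a stand-in for whatever sends a prompt to the model) are all hypothetical, as is the assumption that the first three steps run once per interview. Only the four steps and the three report sections come from the workflow itself.

```python
from typing import Callable

# Report sections named in the case study.
SECTIONS = ["economic impact", "cultural significance", "policy challenges"]

# Hypothetical prompt wording; assumes these three steps run once per transcript.
PER_INTERVIEW_PROMPTS = {
    "summary": "Summarize the key takeaways from this interview.",
    "categories": "Sort the insights into these report sections: "
    + ", ".join(SECTIONS)
    + ".",
    "quotes": "Extract verbatim quotes that capture a unique perspective.",
}

# Hypothetical prompt wording for the cross-interview step.
THEMES_PROMPT = "Identify themes that emerge across these interviews."


def process_interviews(
    transcripts: dict[str, str], ask: Callable[[str], str]
) -> dict:
    """Hypothetical helper: `ask` takes a prompt and returns the model's reply."""
    interviews = {}
    for name, text in transcripts.items():
        # One prompt per step, each with the full transcript attached.
        interviews[name] = {
            step: ask(f"{prompt}\n\nTranscript:\n{text}")
            for step, prompt in PER_INTERVIEW_PROMPTS.items()
        }

    # Join all transcripts, labeled by name, into a single themes prompt.
    combined = "\n\n".join(
        f"Interview: {name}\n{text}" for name, text in transcripts.items()
    )
    themes = ask(f"{THEMES_PROMPT}\n\n{combined}")
    return {"interviews": interviews, "themes": themes}


if __name__ == "__main__":
    # Placeholder transcripts and a stub that echoes each prompt's first line.
    sample = {"interview_1": "first transcript", "interview_2": "second transcript"}
    print(process_interviews(sample, lambda prompt: prompt.splitlines()[0]))
```

In this sketch, only the themes step sees every transcript at once, which is where a large context window matters most.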

"Claude helped us uncover a previously unexplored therapeutic dimension of electronic music," Boyle shared. Claude connected comments about neurodiverse communities gravitating toward electronic music with discussions of sound system experiences. That link led to new research initiatives exploring how specific BPM ranges may create uniquely supportive environments for neurodiverse individuals.

The team follows its "CEO method": Check, Edit, and Own every piece of AI-generated content. Boyle emphasized, "We stand by everything in the report. If there's a mistake, that's on us, not on AI."

Claude Projects also improved how the five-person team collaborates across the UK and Australia. Team members access shared knowledge bases, with all source materials live-linked from Google Docs. This eliminates version control issues and ensures everyone works from the same dataset.

Amplifying impact across the electronic music ecosystem

The Claude-enhanced report has drawn a level of governmental engagement the team had never seen before. The current edition has been directly cited in three local authority nightlife strategy documents and referenced in parliamentary discussions on cultural spaces.

This impact stems from the report's expanded scope and diversity. "We interviewed about 25 people, and extracting the right insights from all those transcripts simply wasn't possible without Claude," explained Rufy Ghazi, Music Research Lead at Audience Strategies and a DJ with a decade of industry experience. Claude's ability to process and synthesize hundreds of thousands of words enabled the team to include more diverse voices than ever, particularly from underrepresented communities and emerging scenes.

Michael Kill, CEO of the NTIA, notes that this broader representation gives the report additional credibility with policymakers. "The report now truly represents the full spectrum of the electronic music ecosystem," he said, making it a more powerful tool for advocacy.

Beyond helping create a better report, Claude has transformed the team's capacity for sustained impact. "The 2025 project wouldn't have been completed without Claude, given our late start and compressed timeline," Boyle confirmed. More importantly, the team now finishes with energy to spare. "We're now much more effective advocates for the report and its findings," Boyle explained. "We have the capacity to engage with policymakers, speak at industry events, and work directly with stakeholders to implement recommendations."

Building the future of cultural documentation

Audience Strategies envisions a future where AI democratizes high-quality research and storytelling across underrepresented sectors and communities. Boyle explained, "Industries and communities that historically lacked resources for professional research can now tell their stories with unprecedented depth and authority."

As Claude's capabilities grow, the team anticipates more sophisticated applications. They look forward to incorporating material from previous report editions to analyze how the industry evolves over time. They also expect Claude to proactively identify gaps in their research, suggesting missing perspectives based on its understanding of the electronic music ecosystem.

"This approach represents the future of industry research and cultural documentation: not replacing human expertise but amplifying it to create more inclusive, insightful, and impactful storytelling," Boyle concluded. For the UK electronic music industry, and for countless other cultural sectors waiting to tell their stories, AI-enhanced research and documentation offers a powerful new voice in shaping public understanding and policy.
