Case study | Claude Platform

Augment unlocks complex codebases with Claude on Google Cloud

Industry: Software
Company size: Small
Product: Claude Platform
Partner: Google
Location: North America

Project timeline acceleration: 4-8 months to 2 weeks
Developer onboarding acceleration: weeks to 1-2 days

Augment Code uses Claude on Google Cloud to transform how developers understand and work with sophisticated codebases. The platform gives enterprises an AI expert that understands their software systems and helps teams navigate code with confidence.

With Claude on Google Cloud, Augment has:

  • Reduced project timelines from 4-8 months to 2 weeks for one enterprise customer
  • Accelerated developer onboarding from weeks to 1-2 days
  • Processed millions of lines of code across hundreds of customer codebases
  • Implemented secure protocols with SOC 2 Level 2 certification

Bringing expert-level AI to complex software

Augment builds AI-powered software development tools that help teams work with enterprise systems like networking platforms, databases, and storage infrastructure. Current AI coding tools have limitations that might explain their modest adoption among expert developers. Augment takes a different approach. “Building an AI that’s a novice with your software isn’t valuable,” said Scott Dietzen, co-founder at Augment. “We wanted to create an AI that becomes an expert in your codebase.”

Breaking down barriers to understanding complex software

Enterprise software teams must navigate codebases with millions of interdependent lines of code, where every change can have far-reaching impacts. Igor Ostrovsky, CTO and co-founder at Augment, said, “You can’t write a line of code without understanding that context. We built an AI system that combines large language models with deep knowledge of an organization’s code, enabling developers to write, document, debug, and maintain software more efficiently.”
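
One common way to pair a language model with knowledge of an organization’s code is to select relevant files first and place them in the prompt. The minimal sketch below assumes plain keyword overlap as the ranking signal, which is a stand-in rather than Augment’s method. The function names, the parameter k, and the sample files are all hypothetical.

```python
import re


def tokens(text):
    """Split text into a set of lowercase words."""
    return set(re.findall(r"[a-z]+", text.lower()))


def select_context(question, files, k=2):
    """Return up to k file paths that share the most words with the question."""
    # Assumption: keyword overlap stands in for a real retrieval model.
    query = tokens(question)
    scored = [(len(query & tokens(f"{path} {body}")), path)
              for path, body in files.items()]
    # Drop files with no overlap, then sort by score (ties broken by path).
    ranked = sorted((s for s in scored if s[0] > 0), key=lambda s: (-s[0], s[1]))
    return [path for _, path in ranked[:k]]


def build_prompt(question, files, k=2):
    """Prepend the selected files to the question before it goes to a model."""
    paths = select_context(question, files, k)
    context = "\n\n".join(f"# {path}\n{files[path]}" for path in paths)
    return f"{context}\n\nQuestion: {question}"


# Hypothetical three-file codebase.
FILES = {
    "billing/invoice.py": "def total(invoice): return sum(invoice.lines)",
    "billing/tax.py": "def tax(invoice): return total(invoice) * RATE",
    "auth/login.py": "def login(user): return check(user)",
}

print(build_prompt("How is invoice tax computed?", FILES))
```

A codebase with millions of lines will not fit in a single prompt, so the quality of this selection step largely determines what the model gets to see.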

Why Augment chose Claude on Google Cloud

After testing multiple AI models, Augment selected Claude on Google Cloud for three main reasons: code understanding, security, and infrastructure reliability.

Augment found Claude’s code understanding capabilities particularly valuable. “Sonnet has abilities beyond other code models,” Dietzen said. “We switched our production site to Claude in a weekend based on the quality.” The team regularly tests available models with contractors who work on real-world code tasks, and Claude consistently performs well.

Another important factor was security. Augment implemented a system requiring users to verify access before viewing any codebase. Combined with SOC 2 Level 2 certification and Google Cloud’s infrastructure, this helps Augment protect customer data. “Everything stays inside Google Cloud,” explained Guy Gur-Ari, Chief Scientist at Augment. “This makes our security story very clean and simple to explain to users.”
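
The idea of verifying access before any code is viewed can be illustrated with a small gate in front of every read. This is a minimal sketch, assuming a simple in-memory table of per-user grants; Augment’s actual verification mechanism is not described here, and the class, method names, and sample data are hypothetical.

```python
class CodebaseStore:
    """Hypothetical store that checks access before returning any file."""

    def __init__(self, codebases):
        self._codebases = codebases  # codebase name -> {path: contents}
        self._grants = {}            # user -> set of permitted codebase names

    def grant(self, user, codebase):
        # Assumption: grants are recorded after the user's access is verified.
        self._grants.setdefault(user, set()).add(codebase)

    def read(self, user, codebase, path):
        # Deny by default: the check runs before the codebase is looked up.
        if codebase not in self._grants.get(user, set()):
            raise PermissionError("access not verified")
        return self._codebases[codebase][path]


# Hypothetical usage: only alice has been granted access.
store = CodebaseStore({"payments": {"main.py": "print('ok')"}})
store.grant("alice", "payments")
print(store.read("alice", "payments", "main.py"))
```

Because the check runs before the lookup, an unverified user gets the same error whether or not the codebase exists, so the error itself reveals nothing about other customers.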

Infrastructure reliability also influenced their decision. Ostrovsky said, “Google’s core cloud services are stable—no networking or DNS issues. With Google Cloud, we can adapt quickly to changes.” Their implementation uses several Google Cloud services for model experimentation.

How Claude transforms software development

Augment combines Claude with five to six other AI models to enhance development through:

  • Contextual Code Understanding: Developers can chat with their codebase to quickly comprehend new areas
  • Impact Analysis: The system evaluates potential changes across the entire codebase, identifying risks and dependencies
  • Intelligent Code Reuse: Instead of generating new code, the system suggests existing libraries
  • Documentation Generation: The system helps create and maintain technical documentation
  • Change Propagation: When developers modify code, the system identifies all related areas needing updates, from databases to APIs and documentation
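
Impact analysis and change propagation share a core question: given one change, what else might need to change? One simple way to frame it is a breadth-first search over reversed dependency edges. The sketch below assumes the dependency graph is already known; it is an illustration rather than Augment’s implementation, and the function name and component names are hypothetical.

```python
from collections import defaultdict, deque


def affected_by(changed, depends_on):
    """Return every component that directly or indirectly depends on `changed`."""
    # Reverse the edges: dependency -> components that rely on it.
    dependents = defaultdict(list)
    for component, deps in depends_on.items():
        for dep in deps:
            dependents[dep].append(component)

    # Breadth-first search; `seen` keeps dependency cycles from looping forever.
    seen, queue = {changed}, deque([changed])
    while queue:
        for component in dependents[queue.popleft()]:
            if component not in seen:
                seen.add(component)
                queue.append(component)
    return sorted(seen - {changed})


# Assumption: a hypothetical, precomputed graph spanning database, API, and docs.
DEPENDS_ON = {
    "api/orders": ["db/orders"],
    "docs/orders": ["api/orders"],
    "reports": ["db/orders"],
    "auth": [],
}

print(affected_by("db/orders", DEPENDS_ON))
# ['api/orders', 'docs/orders', 'reports']
```

In this example, a database change reaches the documentation through the API even though the two are not directly linked, while the unrelated auth component is left out.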

Delivering measurable impact

Claude on Google Cloud has significantly improved development team workflows at Augment. Gur-Ari shares, “Tasks that would take weeks for a developer to learn can now be completed in a day or two.” This efficiency is demonstrated by real results—one enterprise customer finished a project in two weeks that their CTO had initially estimated would take 4-8 months.

The technology is also valuable during critical incidents. Dietzen explained, “During a 2:00 AM outage, you can ask our chat about the issue and immediately get oriented toward the solution. You can trust the answer because the AI understands how all the components interconnect.”

Building the future of AI-augmented development

Augment envisions a future where AI transforms software development by elevating human developers rather than replacing them. Dietzen said, “Our vision from the outset was to augment, not replace human software engineers. Humans have a deep understanding of how software should evolve to meet business needs. We want to accelerate development by removing the technical barriers that slow teams down.”

Through its partnership with Anthropic and Google Cloud, Augment is a leader in this transformation of software development. “We’re pushing the state of the art on AI capabilities,” said Ostrovsky. “We’re building agents that can accomplish larger tasks independently while gaining deeper understanding of organizational knowledge and data.” By making its platform available to all developers while maintaining enterprise-grade security, Augment aims to give every software team the power to work at a speed and scale previously possible only at the world’s largest tech companies.