Case study | Claude Platform

Aura Intelligence enhances decision intelligence with Claude in Amazon Bedrock

Industry: Software
Company size: Small
Product: Claude Platform
Partner: AWS
Location: North America

94% accuracy in overall classification tasks

2-3 months to 30 min: title classification time reduction

Aura Intelligence is an AI-driven platform for Organizational Decision Intelligence (ODI). Aura uses Claude in Amazon Bedrock to turn billions of workforce data points into a trusted foundation for decision-making, giving management consultancies, private equity firms, and hedge funds precise insights for critical business decisions.

With Claude in Amazon Bedrock, Aura:

  • Achieved 94% overall classification accuracy, with 100% accuracy in tech, finance, and medical sectors
  • Reduced title classification time from 2-3 months to a 30-minute automated process
  • Lowered unclassified data rates to under 8% across industries
  • Processes and analyzes over 200 million titles and industry pairings across multiple languages

Meeting the workforce analytics challenge

Aura Intelligence provides insights on hiring trends, skills evolution, workforce dynamics, and competitor benchmarks. Their initial system struggled with a fundamental challenge: making sense of job titles and roles across different industries and languages. Without AI capabilities, they relied on manual lookups and fuzzy matching to categorize roles, an approach that couldn’t capture industry context. For example, a Vice President at a bank typically holds a mid-level position, while the same title in tech indicates senior leadership. With 200 million titles and industry pairings to analyze, plus data in multiple languages, Aura needed a more sophisticated solution.
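
A minimal sketch can show why string similarity alone falls short. The lookup table, override list, function names, and 0.8 cutoff are all hypothetical, not Aura’s actual system, and Python’s difflib stands in for whatever fuzzy matcher Aura used.

```python
from difflib import get_close_matches

# Hypothetical lookup table: one seniority level per canonical title.
TITLE_TO_LEVEL = {
    "vice president": "senior leadership",
    "software engineer": "individual contributor",
    "analyst": "entry level",
}

# Hypothetical hand-written exceptions keyed by (title, industry).
INDUSTRY_OVERRIDES = {("vice president", "banking"): "mid-level"}


def closest_title(title):
    """Return the most similar canonical title, or None (0.8 cutoff is assumed)."""
    matches = get_close_matches(title.lower(), list(TITLE_TO_LEVEL), n=1, cutoff=0.8)
    return matches[0] if matches else None


def fuzzy_level(title):
    """Title-only matching: the answer is the same in every industry."""
    match = closest_title(title)
    return TITLE_TO_LEVEL[match] if match else "unclassified"


def contextual_level(title, industry):
    """Apply an industry exception when one has been written by hand."""
    match = closest_title(title)
    if match is None:
        return "unclassified"
    return INDUSTRY_OVERRIDES.get((match, industry), TITLE_TO_LEVEL[match])


print(fuzzy_level("Vice Presidnet"))                  # senior leadership
print(contextual_level("Vice President", "banking"))  # mid-level
print(fuzzy_level("Desarrollador de software"))       # unclassified
```

Fuzzy matching absorbs the typo, but it only gets the banking case right once someone writes an exception, and it misses the Spanish title entirely. Maintaining such exceptions by hand becomes impractical at 200 million pairings.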

Choosing Claude for superior accuracy and seamless integration

After evaluating multiple AI models, Aura selected Claude in Amazon Bedrock for its superior accuracy and contextual understanding. “We ran four different models across competitors, and with Claude we had close to 94% accuracy,” said Setareh Lotfi, technical leader at Aura. As a startup with limited engineering resources, they valued Claude’s ability to deliver high performance without extensive fine-tuning. “We don’t have as much engineering power these days. Something out of the box that solves the problem and doesn’t need too many contexts and fine-tuning—that was the biggest evaluation gap,” said Lotfi.

Accuracy was highest in key industries, where Claude reached 100% in the tech, finance, and medical sectors. This enabled Aura to lower their unclassified data rates to under 8% across industries, a crucial metric for customers who base significant financial decisions on Aura’s insights.
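
One plausible way to compute these two metrics on a labeled sample is sketched here. The function name and toy rows are hypothetical, and counting an unclassified title as incorrect is an assumption, since Aura’s exact definitions are not given.

```python
from collections import defaultdict

UNCLASSIFIED = "unclassified"  # hypothetical label for "no role assigned"


def score(rows):
    """Return accuracy and unclassified rate per industry and overall.

    Each row is (industry, expected_role, predicted_role).
    Assumption: an unclassified prediction counts as incorrect.
    """
    totals = defaultdict(lambda: {"n": 0, "correct": 0, "unclassified": 0})
    for industry, expected, predicted in rows:
        # Count every row once for its industry and once for the overall figure.
        for key in (industry, "overall"):
            totals[key]["n"] += 1
            totals[key]["correct"] += predicted == expected
            totals[key]["unclassified"] += predicted == UNCLASSIFIED
    return {
        key: {
            "accuracy": t["correct"] / t["n"],
            "unclassified_rate": t["unclassified"] / t["n"],
        }
        for key, t in totals.items()
    }


# Made-up rows for illustration only, not Aura's data.
sample = [
    ("tech", "engineering", "engineering"),
    ("tech", "sales", "sales"),
    ("retail", "operations", "operations"),
    ("retail", "marketing", UNCLASSIFIED),
]
report = score(sample)
print(report["tech"]["accuracy"])     # 1.0
print(report["overall"]["accuracy"])  # 0.75
```

Reporting per industry shows how some sectors can score 100% while the overall figure stays lower, and running the same sample through several models makes their scores directly comparable.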

Maximizing AI capabilities with Amazon Bedrock

The Amazon Bedrock integration provided significant technical advantages through its seamless connection with Aura’s existing AWS infrastructure. Lotfi said, “We were already using AWS services, particularly SageMaker for our data science stack. Having Bedrock align with our existing tools reduced development complexity and enabled better collaboration between our data science and engineering teams.”

Amazon Bedrock’s model customization and prompt management capabilities were essential for their role mapping project. The platform allowed them to fine-tune foundation models on their proprietary datasets without managing additional ML infrastructure. “We do classifications across locations—from different metropolitans to different zip codes. Tying it down to smaller data subsets for user interaction has been crucial,” said Lotfi.

The integration also streamlined their technical operations through prompt caching and vector search. With automated scaling and pay-per-use pricing, Aura could expand their multilingual content classification while maintaining accuracy across languages. Because everything stayed within AWS infrastructure, they kept their security posture intact as they scaled.
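
Vector search and prompt caching could work together as in this sketch, which assumes the Bedrock Converse API with a cache point. The prompt, function names, and shortlist size are hypothetical, precomputed embeddings are assumed, and brute-force cosine similarity stands in for a real vector index. It illustrates the pattern rather than Aura’s pipeline.

```python
import math

# Hypothetical static instructions, shared by every request.
SYSTEM_PROMPT = (
    "Classify a job title into one of the candidate roles, using the industry "
    "as context. Reply with the role name only, or 'unclassified'."
)


def cosine(a, b):
    """Cosine similarity of two non-zero vectors of equal length."""
    return sum(x * y for x, y in zip(a, b)) / (math.hypot(*a) * math.hypot(*b))


def shortlist(title_vec, role_vecs, k=3):
    """Brute-force vector search: the k roles most similar to the title."""
    ranked = sorted(
        role_vecs, key=lambda role: cosine(title_vec, role_vecs[role]), reverse=True
    )
    return ranked[:k]


def classify_title(client, model_id, title, industry, title_vec, role_vecs):
    """Ask the model to pick one shortlisted role (hypothetical helper)."""
    candidates = shortlist(title_vec, role_vecs)
    response = client.converse(
        modelId=model_id,
        # Content before the cache point is the reusable prefix.
        system=[{"text": SYSTEM_PROMPT}, {"cachePoint": {"type": "default"}}],
        messages=[{
            "role": "user",
            "content": [{
                "text": f"Title: {title}\nIndustry: {industry}\n"
                        f"Candidates: {', '.join(candidates)}"
            }],
        }],
        inferenceConfig={"maxTokens": 1024},
    )
    blocks = response["output"]["message"]["content"]
    answer = next((block["text"] for block in blocks if "text" in block), "").strip()
    # Reject anything outside the shortlist rather than store an invented role.
    return answer if answer in candidates else "unclassified"
```

The client would typically come from boto3.client("bedrock-runtime"). The per-title shortlist sits after the cache point because it changes on every call. Caching applies only to supported models and to prefixes above a minimum token count, so a real system prompt would need to be much longer than this one to benefit.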

How Claude powers intelligent workforce analysis

Aura has reworked their ML pipeline from a traditional setup that required multiple specialists into one that a single engineer can manage end to end. Their solution now handles:

  • Title classification across industries with context preservation
  • Automated report generation
  • Anomaly detection in workforce trends
  • Sentiment analysis of company reviews
  • Multilingual data processing and translation
  • Real-time analysis of hiring and exit patterns
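
Aura’s anomaly detection method is not described, so this sketch swaps in a common statistical baseline, the modified z-score built on the median absolute deviation (MAD). The function name, the 3.5 threshold, and the monthly exit counts are assumptions for illustration.

```python
from statistics import median


def flag_anomalies(counts, threshold=3.5):
    """Return indices whose modified z-score exceeds an assumed threshold."""
    center = median(counts)
    mad = median(abs(c - center) for c in counts)
    if mad == 0:
        # With no typical spread the score is undefined, so flag nothing.
        return []
    # 0.6745 scales the score to match a z-score for normally distributed data.
    return [
        i for i, c in enumerate(counts)
        if 0.6745 * abs(c - center) / mad > threshold
    ]


# Made-up monthly exit counts for one company.
monthly_exits = [12, 14, 11, 13, 12, 15, 41, 13]
print(flag_anomalies(monthly_exits))  # [6]
```

The median and MAD barely move when a single month spikes, so a large wave of exits does not inflate the baseline it is measured against.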

Transforming decision making with AI-powered insights

Aura’s platform provides tailored solutions for different client needs. Lotfi said, “Private equity funds have a very different use case than a hedge fund. Whether you’re a private equity fund closely monitoring a small set of companies, or a hedge fund looking for macro industry trends, our new Reports feature will keep you updated.” With Aura’s Reports, clients can define a custom data set and receive it on a schedule they choose, which helps them analyze portfolio companies and industry trends quickly and accurately.

For Aura’s engineering team, Claude eliminated the four to five engineering sprints previously required for fine-tuning. The solution has also enabled automated QA processes, with AI-powered pipelines ensuring consistent accuracy at scale. This efficiency allows them to serve more clients while maintaining their lean startup structure.

Building an AI-powered future for workforce intelligence

Aura aims to revolutionize how organizations access Organizational Decision Intelligence. Lotfi said, “We want to automate these reports and ensure people can access insights as quickly as opening their email, rather than building reports from scratch.”

The company is already expanding, launching APIs with major high-frequency trading hedge funds and developing new sentiment analysis capabilities. By combining their understanding of workforce dynamics with Claude’s capabilities in Amazon Bedrock, Aura continues to change how organizations understand and act on Organizational Decision Intelligence.
