Case study | Claude Platform
Base44 uses Claude to cut app creation from weeks to hours for non-technical builders
Base44 makes app creation accessible to people who don’t write code. The platform turns natural language descriptions into fully functional applications with a backend, database, user logins, and analytics. Now part of Wix, Base44 captured more than 10% of the AI-powered app builder market within months.
With Claude, Base44 achieved:
- 2M+ users in months: With Claude as its creative center for planning and UI, Base44 grew to 2+ million users globally in under six months.
- 7x growth in one quarter: The user base expanded sevenfold from June to September 2025, with 1,000+ paying subscribers joining daily.
- Scalable product development: Claude enabled a very small team to build and maintain far more functionality (features, fixes, and iterations) than would otherwise have been feasible at that stage.
- Hours instead of weeks: Time from idea to working app dropped from multi-day development cycles to same-day deployment with Claude’s “first draft” capability.
- Community-validated model choice: Given the option to choose their AI model, Base44’s community consistently recommends Claude, particularly for UI design and app scaffolding.
The problem
Most app-building tools required users to think like developers, creating a fundamental barrier for non-technical builders. People speak in ideas, not code. They describe what they want to accomplish, not how to architect it.
A product manager might say: “I need a dashboard that tracks customer feedback themes and shows which ones appear most often.” Translating that sentence into a working application (with proper data structures, user authentication, real-time updates, and a clean interface) traditionally required development expertise.
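Even the smallest piece of that request, ranking themes by frequency, hides decisions the sentence never states. The sketch below shows one way the counting step might look. The `Feedback` record, its fields, the `top_themes` helper, and the sample data are all hypothetical, and it assumes themes have already been tagged; it is not output from Base44 or Claude.

```python
from collections import Counter
from dataclasses import dataclass


# Hypothetical record shape; themes are assumed to be tagged upstream.
@dataclass(frozen=True)
class Feedback:
    customer_id: str
    themes: tuple[str, ...]


def top_themes(items: list[Feedback], limit: int = 5) -> list[tuple[str, int]]:
    """Return the most frequent themes as (theme, count) pairs."""
    counts: Counter = Counter()
    for item in items:
        # Normalize case and whitespace, and use a set so each feedback
        # item counts a given theme at most once.
        counts.update({theme.strip().lower() for theme in item.themes})
    # Highest count first; ties are broken alphabetically for a stable order.
    return sorted(counts.items(), key=lambda kv: (-kv[1], kv[0]))[:limit]


# Made-up sample data for illustration only.
sample = [
    Feedback("a", ("Pricing", "onboarding")),
    Feedback("b", ("pricing",)),
    Feedback("c", ("Exports", "pricing ", "onboarding")),
]
print(top_themes(sample, limit=2))  # [('pricing', 3), ('onboarding', 2)]
```

Whether “Pricing” and “pricing” are the same theme, whether repeats count twice, and how ties are ordered are all choices someone has to make, and that is before authentication, real-time updates, or the interface.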
Traditional approaches also struggled with design. Backend functionality might work, but interfaces looked raw and unfinished, requiring significant redesign before apps were usable. Teams still needed developers or designers to turn prototypes into production-ready applications.
Base44 needed an AI that could bridge both gaps: understanding intent from natural language and producing apps that worked and looked professional from the start.
Selecting Claude for app generation
Base44 built a multi-model platform that lets users choose which AI generates their app. That architectural decision unexpectedly became a way to validate models, because users’ choices revealed which one they preferred.
The team selected Claude Sonnet as the default “creative center” for several technical reasons: its ability to understand intent from broad prompts, generate clean and well-structured code, and produce polished interfaces. Community feedback reinforced the choice. As one Discord user put it: “If I want a UX change, I use Claude.”
“Users in our Discord constantly share tips with each other,” the Base44 team explained. “And one pattern emerged immediately: people kept recommending Claude, especially for UX improvements and getting apps started. When you give users real choice, they vote with their builds.”
The team shared that Claude “performed better for our needs around design reasoning and code logic, which improved the quality and reliability of user-facing features.” Base44 has since given users access to Anthropic’s most advanced reasoning capabilities through Opus 4.5 for more sophisticated app creation. “Claude is central not just to how we build internally, but to the capabilities we expose directly to users,” the team said.
Claude powers every stage of app creation
Users can choose their model directly, and they frequently select Claude for starting new apps and refining interfaces. The platform also offers smart routing that sends these tasks to Claude automatically. Users can override the defaults at any time, and many pick Claude manually.
Base44 integrated Claude via API in a few hours and added it to its multi-model pipeline immediately. When users enter prompts, the system routes requests to Claude for initial app scaffolding, UI design, and code generation. Claude excels at maintaining consistency across the entire application structure.
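The routing behavior described here, task-based defaults that a user can override, can be illustrated with a minimal lookup-table sketch. The `Task` categories, the model labels, and `choose_model` are assumptions for illustration; how Base44’s smart routing actually classifies prompts or selects models is not described in this case study.

```python
from enum import Enum
from typing import Optional


# Hypothetical task categories, based on the tasks named in the text.
class Task(Enum):
    SCAFFOLDING = "scaffolding"
    UI_DESIGN = "ui_design"
    CODE_GENERATION = "code_generation"


# Placeholder labels, not real API model identifiers.
AVAILABLE_MODELS = {"claude", "other-model"}

DEFAULT_ROUTES = {
    Task.SCAFFOLDING: "claude",
    Task.UI_DESIGN: "claude",
    Task.CODE_GENERATION: "claude",
}


def choose_model(task: Task, user_choice: Optional[str] = None) -> str:
    """Pick a model: an explicit user choice wins, else the task default."""
    if user_choice is not None:
        if user_choice not in AVAILABLE_MODELS:
            raise ValueError(f"unknown model: {user_choice}")
        return user_choice
    return DEFAULT_ROUTES[task]


print(choose_model(Task.UI_DESIGN))                 # claude
print(choose_model(Task.UI_DESIGN, "other-model"))  # other-model
```

Checking the user’s choice before the routing table keeps the defaults advisory, so automatic routing never overrules an explicit selection.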
“Claude sets up context and providers cleanly, uses hooks properly, and writes modular, production-ready code,” said one Base44 user of Claude’s code quality.
Claude now enables Base44 users to:
- Convert descriptions into functional applications: Prompts like “build me an inventory tracker for my bakery” become working apps with proper data models and user flows.
- Produce polished, intuitive interfaces: Claude creates professional designs that feel ready to use without redesign.
- Iterate rapidly: Claude helps users refine and debug their apps through natural conversation.
- Generate clean, modular code: Claude writes production-ready code that properly uses hooks, context, and providers.
- Handle meta-tasks: Claude assists with writing product requirements and breaking down complex features.
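To make “proper data models” concrete, here is a rough sketch of the kind of structure the bakery inventory prompt in the list above implies. The `Item` and `Inventory` classes, their fields, the reorder rule, and the sample stock are hypothetical; a generated app would likely differ and would also persist this data in a database.

```python
from dataclasses import dataclass, field


# Hypothetical data model for a bakery inventory tracker.
@dataclass
class Item:
    name: str
    unit: str
    quantity: int
    reorder_level: int  # assumption: flag the item at or below this amount


@dataclass
class Inventory:
    items: dict[str, Item] = field(default_factory=dict)

    def add(self, item: Item) -> None:
        """Register an item, keyed by its name."""
        self.items[item.name] = item

    def use(self, name: str, amount: int) -> None:
        """Record consumption, refusing to let stock go negative."""
        item = self.items[name]
        if amount > item.quantity:
            raise ValueError(f"only {item.quantity} {item.unit} of {name} left")
        item.quantity -= amount

    def low_stock(self) -> list[str]:
        """Return names of items at or below their reorder level, sorted."""
        return sorted(
            item.name
            for item in self.items.values()
            if item.quantity <= item.reorder_level
        )


# Made-up sample stock for illustration only.
inventory = Inventory()
inventory.add(Item("flour", "kg", quantity=20, reorder_level=5))
inventory.add(Item("butter", "kg", quantity=6, reorder_level=4))
inventory.use("butter", 3)
print(inventory.low_stock())  # ['butter']
```

The one-line prompt mentions none of these details (units, reorder thresholds, the rule against negative stock), so the model has to infer something like them from the user’s intent.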
Beyond individual app creation, teams use Claude for planning and documentation, so its role covers the whole development workflow and not only code generation. “I describe all my ideas to Claude and ask it to help me with prompts in Base44,” explained another user.
Claude’s impact also extends beyond the core product: internal teams at Base44 rely on it for operational tasks. Marketing emails that previously required multiple tools and iterations now get drafted and coded in one place.
The outcome
Base44 has changed who can build software. Product managers ship tools without waiting for engineering backlogs. Marketers create campaign dashboards themselves. Entrepreneurs test ideas the same afternoon they conceive them.
The impact is measurable: Base44 grew to 2+ million users in under six months, expanding sevenfold in a single quarter, with over 1,000 new paying subscribers joining daily. The platform captured more than 10% of the AI-powered app builder market within four months (June-October 2025), with Claude serving as the creative center that maintains consistent quality at scale.
The shift from weeks to hours improves accessibility as well as speed. Teams that never considered themselves technical now build and maintain their own tools independently. Building an app requires describing what you want rather than knowing how to code it.
Base44 users have consistently praised Claude’s design capabilities. That feedback informed the platform’s architecture, which routes design and UX tasks to Claude automatically.
Looking ahead, Base44 continues to deepen its use of Claude across the platform. The team has already integrated agentic capabilities and plans to develop autonomous app behaviors further as Claude’s reasoning capabilities advance.
“As Anthropic delivers models with stronger reasoning, bigger context windows, and safer outputs, we’ll fold those into Base44,” the team explained. “The partnership is about more than technology—it’s about making sure the people using our platform can trust the apps they build, and scale them with confidence.”
