Case study | Claude Platform

Benchling accelerates scientific discovery with Claude in Amazon Bedrock

Industry: Life sciences, Beneficial Deployments
Company size: Small
Product: Claude Platform
Partner: AWS
Location: North America

2 weeks saved transforming complex data with Data Entry Assistant

Hours to seconds for answering scientific questions with SQL Assistant

Benchling, a leading R&D platform for biotech, uses Claude in Amazon Bedrock to embed AI agents directly into scientific workflows, automating tedious tasks and accelerating innovation for researchers working with complex biological data.

With Claude, Benchling:

  • Saves scientists up to 2 weeks spent transforming complex data with Data Entry Assistant
  • Improves data quality and experiment reproducibility with Notebook Check
  • Cuts the time to answer scientific questions from hours to seconds with SQL Assistant

Building AI into everyday scientific work

Building effective AI in life sciences is uniquely challenging. Biological data is fragmented, highly specialized, and complex. Scientific workflows are nuanced and often opaque to machines. Intellectual property concerns loom large. Yet the potential is enormous: AI models can analyze scientific data, draft regulatory filings, or generate novel hypotheses that suggest new research directions.

This is precisely the environment Benchling was built for. As the R&D platform for biotech, Benchling is part of scientists’ daily work: managing data, documenting experiments, running analyses, and powering collaboration. Now, with Claude in Amazon Bedrock, Benchling is embedding AI agents directly into these workflows to automate tedious tasks, speed up innovation, and set a new standard for AI in science.

“Up to 25% of scientists’ time is spent on capturing and aggregating data,” said Ashu Singhal, Benchling’s co-founder. “Time that could be spent on actual science.” Whether at universities or advanced biopharma companies, researchers still transcribe results by hand, aggregate data in spreadsheets, and check analyses line by line. The right AI solution could automate all of these tasks.

Why Benchling chose Claude in Amazon Bedrock

Benchling selected Claude in Amazon Bedrock after a rigorous evaluation on domain-specific benchmarks that used real scientific data and workflows. Claude 3.7 Sonnet consistently outperformed other models in accuracy, flexibility, and comprehension of scientific content.

“When we tested various models on complex scientific documents, Claude 3.7 Sonnet could understand and extract data from complicated file formats. It handled complex transformations that other models simply couldn’t,” said Singhal.
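
Benchling’s benchmarks are not described in detail here, but one simple way to compare models on data extraction is field-level accuracy against expert-labeled documents. This is a minimal sketch under that assumption; the metric, the field names, the sample cases, and the two stand-in extractors are all hypothetical.

```python
from typing import Callable

Extractor = Callable[[str], dict]

# Hypothetical benchmark: (document text, expert-labeled fields). Invented data.
CASES = [
    ("Dose 10 mg/kg, oral, rat",
     {"dose": "10 mg/kg", "route": "oral", "species": "rat"}),
    ("Dose 5 mg/kg, IV, mouse",
     {"dose": "5 mg/kg", "route": "IV", "species": "mouse"}),
]


def field_accuracy(extract: Extractor, cases: list) -> float:
    """Return the share of labeled fields the extractor reproduces exactly."""
    correct = total = 0
    for document, expected in cases:
        predicted = extract(document)
        for field, value in expected.items():
            total += 1
            # A missing field counts as wrong, just like an incorrect one.
            correct += predicted.get(field) == value
    return correct / total if total else 0.0


# Hypothetical stand-ins for real model calls.
def full_extractor(document: str) -> dict:
    dose, route, species = (part.strip() for part in document.split(","))
    return {"dose": dose.replace("Dose ", ""), "route": route, "species": species}


def dose_only_extractor(document: str) -> dict:
    return {"dose": document.split(",")[0].replace("Dose ", "")}


candidates = {"full": full_extractor, "dose_only": dose_only_extractor}
scores = {name: field_accuracy(fn, CASES) for name, fn in candidates.items()}
print(scores)
```

Scoring each field, rather than each document, separates a model that misses one value from a model that misreads the whole file.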

Security was equally important for Benchling’s customers. Life sciences companies trust Benchling with their most valuable intellectual property: molecules and their associated data. Because Benchling is built on Amazon Web Services (AWS) infrastructure, using Claude in Amazon Bedrock keeps AI workloads inside the same secure AWS environment.

Singhal explained, “The ability to use models that stay within the AWS cloud, that are secured the same way as the rest of our product, dramatically increases our customers’ trust in adopting AI.” This shared security model addresses the data protection concerns that have historically made life sciences companies hesitant to use new AI services with their sensitive data.
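
To make this concrete, here is a minimal sketch of calling a model through Amazon Bedrock, assuming the boto3 SDK and its Converse API. It is not Benchling’s integration: the helper names are hypothetical, and the region and model ID are left for the caller to supply.

```python
from typing import Any


def make_client(region: str) -> Any:
    """Hypothetical helper: create a Bedrock runtime client for one AWS region."""
    # Imported here so ask() can be exercised without the SDK installed.
    import boto3

    # Credentials come from the standard AWS chain (for example, an IAM role).
    return boto3.client("bedrock-runtime", region_name=region)


def ask(client: Any, model_id: str, prompt: str) -> str:
    """Hypothetical helper: send one user message and return the reply text."""
    response = client.converse(
        modelId=model_id,
        messages=[{"role": "user", "content": [{"text": prompt}]}],
        inferenceConfig={"maxTokens": 1024},
    )
    blocks = response["output"]["message"]["content"]
    # Keep only the text blocks of the reply.
    return "".join(block["text"] for block in blocks if "text" in block)
```

Because the request is authorized with ordinary AWS credentials, access to the model can be governed by IAM policies like any other AWS service call, with no separate vendor API key to manage.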

How Claude transforms scientific workflows

Benchling has launched three AI assistants powered by Claude, each targeting a critical pain point in scientific research:

  • Data Entry Assistant: Transforms unstructured data from study reports or instrument files into structured, searchable records. This saves hours per study, reduces transcription errors, and converts disconnected documents into usable data. “Almost always in these external study data transcription processes there’s some data error that happens,” explained Singhal. By automating this process with Claude, Benchling significantly reduces these errors.
  • Notebook Check: Automates the initial review process for scientific documentation, identifying errors and missing data before human reviewers see them. Over 100 organizations use this feature to accelerate reviews while catching mistakes that might otherwise go unnoticed.
  • SQL Assistant: Enables scientists to generate database queries and dashboards using plain English. This helps teams, especially those with limited technical expertise, unlock insights buried in their data.
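
The plain-English query pattern behind a tool like SQL Assistant might be sketched as follows: give the model the schema and the question, then run the SQL it returns with read-only safeguards. This is an illustration, not Benchling’s implementation. SQLite, the table, the sample rows, and the stub that stands in for the model call are all assumptions.

```python
import sqlite3
from typing import Callable

# Hypothetical schema, for illustration only.
SCHEMA = "CREATE TABLE assay_results (sample_id TEXT, project TEXT, purity_pct REAL)"


def answer(question: str, generate_sql: Callable[[str], str],
           conn: sqlite3.Connection) -> list:
    """Ask the model for one query, check it, and return the resulting rows."""
    prompt = (f"Schema:\n{SCHEMA}\n\n"
              f"Return only one SQLite SELECT statement that answers: {question}")
    sql = generate_sql(prompt).strip()
    # Refuse anything that does not start as a SELECT.
    if not sql.upper().startswith("SELECT"):
        raise ValueError(f"refusing to run non-SELECT statement: {sql}")
    return conn.execute(sql).fetchall()


def stub_model(prompt: str) -> str:
    """Hypothetical stand-in for the model call; returns a fixed query."""
    return ("SELECT project, AVG(purity_pct) FROM assay_results "
            "GROUP BY project ORDER BY project")


conn = sqlite3.connect(":memory:")
conn.execute(SCHEMA)
# Invented sample rows.
conn.executemany("INSERT INTO assay_results VALUES (?, ?, ?)",
                 [("S1", "A", 98.0), ("S2", "A", 94.0), ("S3", "B", 91.0)])
conn.commit()
# Second safeguard: SQLite itself now rejects data changes on this connection.
conn.execute("PRAGMA query_only = ON")

rows = answer("What is the average purity per project?", stub_model, conn)
print(rows)  # [('A', 96.0), ('B', 91.0)]
```

Enforcing read-only access in the database, and not just in the prompt, means a badly generated query cannot modify experimental records.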

Elevating research quality and accelerating discovery

Benchling’s Claude-powered assistants are changing how scientific research happens. Beyond saving time, these tools improve research quality by reducing errors and standardizing data. For example, by automating manual data transcription, a process notorious for introducing errors, Data Entry Assistant helps prevent mistakes that would otherwise cascade through later stages of research.
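
One way such a tool could stop errors from spreading is to check every extracted value against the source document and convert units before saving anything. The sketch below assumes the model returns JSON and that each source line starts with a sample ID; the field names, units, and data are hypothetical, and this is not a description of how Data Entry Assistant works internally.

```python
import json
from dataclasses import dataclass

# Assumed units: divide by this factor to convert to mg/mL.
DIVISOR_TO_MG_PER_ML = {"mg/mL": 1, "ug/mL": 1000}


@dataclass(frozen=True)
class Measurement:
    sample_id: str
    mg_per_ml: float


def validate(model_json: str, source_text: str) -> tuple:
    """Split extracted rows into standardized records and rows needing review."""
    # Assumption: each non-empty source line begins with its sample ID.
    source = {line.split()[0]: line.split()[1:]
              for line in source_text.splitlines() if line.strip()}
    records, flagged = [], []
    for row in json.loads(model_json):
        sample, value, unit = row["sample_id"], row["value"], row["unit"]
        tokens = source.get(sample, [])
        if unit not in DIVISOR_TO_MG_PER_ML:
            flagged.append(f"{sample}: unknown unit {unit}")
        elif value not in tokens or unit not in tokens:
            # The value or unit does not appear on this sample's source line.
            flagged.append(f"{sample}: {value} {unit} not found in source")
        else:
            mg_per_ml = float(value) / DIVISOR_TO_MG_PER_ML[unit]
            records.append(Measurement(sample, mg_per_ml))
    return records, flagged


# Invented report and extraction; S3 has two transposed digits.
report = "S1 2.5 mg/mL\nS2 750 ug/mL\nS3 1.25 mg/mL"
extracted = json.dumps([
    {"sample_id": "S1", "value": "2.5", "unit": "mg/mL"},
    {"sample_id": "S2", "value": "750", "unit": "ug/mL"},
    {"sample_id": "S3", "value": "1.52", "unit": "mg/mL"},
])
records, flagged = validate(extracted, report)
print(flagged)  # ['S3: 1.52 mg/mL not found in source']
```

Rows that fail the check go to a human reviewer instead of into the dataset, so a transposed digit is caught at entry rather than several analyses later.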

“So much of science is about answering questions off of data,” said Singhal. When information is automatically organized into standardized formats, researchers can investigate relationships that were previously hidden in disconnected documents, such as the correlation between a drug’s formulation and its effectiveness across multiple studies.
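
As a rough illustration of why standardization matters, once studies share the same fields and units, a cross-study question can take only a few lines. This sketch assumes Pearson correlation as the measure; the field names and all values are invented for the example.

```python
from math import sqrt
from statistics import mean

# Hypothetical standardized records from two studies. Invented values.
RECORDS = [
    {"study": "A", "excipient_pct": 1.0, "response": 10.0},
    {"study": "A", "excipient_pct": 2.0, "response": 14.0},
    {"study": "A", "excipient_pct": 3.0, "response": 15.0},
    {"study": "B", "excipient_pct": 1.0, "response": 12.0},
    {"study": "B", "excipient_pct": 2.0, "response": 13.0},
    {"study": "B", "excipient_pct": 3.0, "response": 18.0},
]


def pearson(rows: list, x_key: str, y_key: str) -> float:
    """Pearson correlation between two fields; both must vary across rows."""
    xs = [row[x_key] for row in rows]
    ys = [row[y_key] for row in rows]
    mx, my = mean(xs), mean(ys)
    cross = sum((x - mx) * (y - my) for x, y in zip(xs, ys))
    spread = sqrt(sum((x - mx) ** 2 for x in xs) * sum((y - my) ** 2 for y in ys))
    return cross / spread


pooled = pearson(RECORDS, "excipient_pct", "response")
# Per-study values show whether the pooled trend holds within each study.
per_study = {
    study: pearson([r for r in RECORDS if r["study"] == study],
                   "excipient_pct", "response")
    for study in sorted({r["study"] for r in RECORDS})
}
print(pooled, per_study)
```

Reporting per-study values next to the pooled one helps reveal cases where differences between studies, rather than the formulation itself, drive the overall trend.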

The impact extends beyond individual scientists to entire organizations. With standardized data formats, better documentation, and automated quality checks, teams can collaborate more effectively and build on each other’s work with greater confidence. The effect compounds: individual experiments move faster, and the organization’s collective knowledge grows more quickly and reliably.

By removing the friction of manual workflows and scattered data, Benchling and Claude are helping research teams focus on what they do best: advancing scientific discovery.

Building a future where AI accelerates scientific breakthroughs

Benchling envisions a future where AI fundamentally changes how science gets done. That vision extends beyond automating routine tasks to creating AI systems that can design experiments, guide data collection, and optimize protocols in real time.

“Scientific use cases will push AI models in unique ways,” said Singhal. “These are some of the hardest reasoning problems out there, and solving them will define the next generation of AI.”

By working with Anthropic and AWS, Benchling aims to build AI systems that understand the scientific process and contribute meaningfully to research. The goal isn’t to replace scientists but to amplify their capabilities, helping them make connections across vast datasets, generate novel hypotheses, and accelerate the pace of discovery.

Benchling’s mission reflects the urgency of scientific advancement. By transforming how researchers interact with their data and enhancing scientific decision-making, Benchling and Claude aim to help more life-changing treatments reach the patients who need them most.