Case study | Claude Platform

Binti modernizes child welfare systems with Claude

Industry: Beneficial Deployments
Company size: Small
Product: Claude Platform
Location: North America

50% less writing time

Home visit report writing time, from 3-4 hours to under 2 hours

20% shorter timeline

Family licensing timelines cut from 110 days to under 90 days

Binti is a technology company that helps child welfare agencies modernize how they support children and families, so that every child can have a family. The company supports over 550 agencies across 36 states, serving 47% of children in care, and partners with state, county, and private agencies to streamline complex child welfare processes. By integrating Claude into its platform, Binti helps social workers make more informed decisions and spend less time on administrative work, so they can focus on connecting with families and driving better outcomes for children.

Anthropic’s work with Binti is an important social services partnership within the broader “AI for Good” initiative.

Measurable impact for child welfare agencies

Binti has driven significant impact for the more than 550 child welfare agencies and more than 12,000 social workers it supports. Binti has helped child welfare agencies:

  • Reduce the time spent on administrative work by 20-40%
  • Increase the number of foster and adoptive families approved annually by ~30%
  • Reduce the number of days to approve foster and adoptive families by ~18%
  • Approve over 100,000 foster and adoptive families in total

Now, with Claude, Binti can drive even greater impact for agencies. Social workers using Binti’s AI tools have reported a 50% reduction in home visit report writing time (from 3-4 hours to under 2 hours), with some seeing time savings as high as 75%.
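The short sketch that follows relates the reported before-and-after figures to their percentages. It assumes "under 2 hours" and "under 90 days" can be treated as exactly 2 hours and 90 days, so each result is a lower bound rather than a measured value; the function name is illustrative.

```python
def percent_reduction(before: float, after: float) -> float:
    """Return the drop from `before` to `after` as a percentage of `before`."""
    return 100 * (before - after) / before


# Assumption: "under 2 hours" is taken as exactly 2 hours (a lower bound on savings).
print(round(percent_reduction(3, 2)))     # 33 (starting from a 3-hour report)
print(round(percent_reduction(4, 2)))     # 50 (starting from a 4-hour report)

# Assumption: "under 90 days" is taken as exactly 90 days.
print(round(percent_reduction(110, 90)))  # 18
```

Because both end points are stated as "under", the actual reductions would be somewhat larger; a 20% cut from 110 days, for example, works out to 88 days.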

Critical work slowed by overwhelming administrative burden

Child welfare represents some of society’s most important work: ensuring children have safe, permanent homes. Yet the systems designed to help these children often leave social workers spending half or more of their time on administrative tasks instead of working directly with children and families. There is a nationwide shortage of social workers, and turnover is exacerbated by frustration with outdated tools such as 70-column Excel spreadsheets, paper forms, sticky notes, and 20-year-old legacy government systems. As a result, vital information slips through the cracks, social workers burn out, and outcomes for children suffer.

This administrative burden creates real challenges. Felicia Curcuru, co-founder and CEO of Binti, said, “Social workers spend hours interviewing a family in person. Then they have to go back to the office and spend 6-8 hours writing their notes and assessment of the interview. Social workers got into this work to work with children and families, but they spend 50% or more of their time doing administrative work.”

AI-powered features that transform daily workflows

Binti integrated Claude to power three core features that reduce administrative burden, help social workers make more informed decisions, and ensure they’re able to support all families:

  • Binti Form and Case Note Completion: Social workers can record family meetings or upload handwritten notes and receive AI-drafted documentation ready for review. Workers can upload recordings immediately after home visits, even from their cars, and return to the office with drafts already prepared, reducing report writing time from 3-4 hours to under 2 hours.
  • Chat with Binti AI: Workers can instantly query case information using natural language instead of searching through hundreds of pages of documents. The AI cites its sources for every answer and includes feedback mechanisms for continuous improvement.
  • Binti Translate: Families can complete forms in their preferred language, with responses automatically translated for caseworkers. This reduces interpretation costs while ensuring non-English-speaking families can fully participate in the process.
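To make the chat feature's "cite a source for every answer" idea concrete, here is a minimal sketch of one way it could work; it is not Binti's implementation. The keyword-overlap retrieval, the bracketed citation format, all function names, and the sample case notes are assumptions, and `ask_model` is a hypothetical stand-in for a call to Claude.

```python
import re
from dataclasses import dataclass
from typing import Callable


@dataclass(frozen=True)
class Passage:
    source: str  # label shown to the worker, e.g. document name and page
    text: str


def keywords(text: str) -> set[str]:
    """Lowercase words longer than three characters (a crude stop-word filter)."""
    return {w for w in re.findall(r"[a-z0-9]+", text.lower()) if len(w) > 3}


def retrieve(question: str, passages: list[Passage], k: int = 2) -> list[Passage]:
    """Assumed technique: keep the top-k passages that share keywords with the question."""
    query = keywords(question)
    scored = [(len(query & keywords(p.text)), p) for p in passages]
    scored.sort(key=lambda pair: pair[0], reverse=True)
    return [p for score, p in scored[:k] if score > 0]


def answer(
    question: str, passages: list[Passage], ask_model: Callable[[str], str]
) -> tuple[str, list[str]]:
    """Return the model's reply and the retrieved sources it cited."""
    context = retrieve(question, passages)
    if not context:
        return "No supporting passage found in the case file.", []
    excerpts = "\n".join(f"[{p.source}] {p.text}" for p in context)
    prompt = (
        "Answer only from these excerpts and cite each one you use in brackets.\n"
        f"{excerpts}\nQuestion: {question}"
    )
    reply = ask_model(prompt)
    cited = [p.source for p in context if f"[{p.source}]" in reply]
    if not cited:
        # Refuse to show an answer the worker cannot trace back to the file.
        raise ValueError("model reply did not cite a retrieved source")
    return reply, cited


# Fictional sample notes, for illustration only.
case_file = [
    Passage("visit-notes p.2", "The home has two bedrooms and working smoke detectors."),
    Passage("training-log p.1", "Applicant completed first aid training in March."),
]


def stub_model(prompt: str) -> str:
    """Hypothetical stand-in for a real model call; returns a fixed reply."""
    return "Yes, working smoke detectors are noted [visit-notes p.2]."


reply, sources = answer("Does the home have smoke detectors?", case_file, stub_model)
print(sources)  # ['visit-notes p.2']
```

Checking citations against the passages that were actually retrieved gives the worker a page to open and verify, instead of an answer taken on trust.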

Curcuru noted, “The technical integration with Claude was straightforward and user friendly for our engineering team. It allowed us to quickly launch AI-powered features, get them into the hands of social workers, and gather early, meaningful feedback.”

Selecting Claude for security and human-centered AI in child welfare

Binti needed an AI partner that could handle sensitive family data securely while respecting the human element of social work. Curcuru emphasized, “Agencies need absolute confidence that children’s and families’ personal information is completely protected.” This meant HIPAA compliance, SOC 2 certification, and guarantees against training on client data.

After evaluating multiple AI models with mock family interviews, Binti chose Claude because it excelled at both security and appropriate boundaries. Curcuru said, “Anthropic prioritizes security and trust above everything else. They don’t train on our data and made HIPAA compliance straightforward.”

Beyond security, Claude maintained the right balance between advanced capabilities and responsible boundaries. Curcuru explained, “The AI accurately captures what families say and places it in the right form fields, but it never makes judgments about whether a family is suitable. Its purpose is to support social workers with more accessible information and less administrative burden—not to make decisions on their behalf.”
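One way an application could reinforce that boundary is sketched here, assuming the model returns its extraction as JSON. The field names, the review status, and the sample output are hypothetical and are not drawn from Binti's product.

```python
import json

# Hypothetical form layout: facts the model may draft vs. judgments it may not.
FACTUAL_FIELDS = ("household_size", "bedrooms", "employment")
WORKER_ONLY_FIELDS = ("suitability_assessment",)


def build_draft(model_output: str) -> dict:
    """Turn model JSON into a draft form that a social worker must review."""
    extracted = json.loads(model_output)
    # Copy only allow-listed factual fields; anything missing stays blank (None).
    fields = {name: extracted.get(name) for name in FACTUAL_FIELDS}
    # Judgment fields are always blank, even if the model supplied a value.
    fields.update({name: None for name in WORKER_ONLY_FIELDS})
    return {"status": "pending_review", "fields": fields}


# Fictional model output that includes a judgment it should not make.
sample = '{"household_size": 4, "bedrooms": 3, "suitability_assessment": "approve"}'
draft = build_draft(sample)
print(draft["fields"]["household_size"])          # 4
print(draft["fields"]["suitability_assessment"])  # None
```

An allow-list keeps the division of labor explicit: the model fills in what the family said, and the assessment stays with the social worker.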

Rapid adoption across the child welfare system

The impact of Binti’s work with Claude is just beginning. “I’ve rarely seen social workers this enthusiastic about a new tool,” Curcuru observed.

After seeing the positive feedback and impact, agency directors have embraced the technology. Curcuru shared, “Leadership teams are focused on reducing burnout and retaining skilled social workers. When they see how much time this saves and hear how much their staff appreciates it, adoption happens quickly.” Quality has improved alongside efficiency, with supervisors noting that “AI-assisted reports are consistently more thorough and accurate than what we typically see.”

Families benefit from more engaged, present social workers. Curcuru explained, “When we share that AI will help with paperwork so the social workers can focus on their conversation and move the process forward more quickly, families are often very open to it. They want social workers’ full attention, not to watch them taking notes. And given how long the process can be, they’re excited about technology that helps reduce delays.”

Building a future where technology amplifies human compassion

Binti plans to expand Claude’s role across the entire child welfare continuum while maintaining its commitment to human-led AI. “The positive response from social workers motivates us to develop more AI features that save time and reduce administrative work,” said Curcuru. Future applications range from identifying kin who can support a child to helping families access critical resources, always with human judgment at the center.

Working with Anthropic, Binti shows that the most powerful AI applications don’t replicate human judgment; they clear away administrative obstacles so humans can focus on what matters most. Every child deserves a loving family. By giving social workers the tools to spend their time where it counts, Binti is helping them focus on social work instead of paperwork, so that more children across the country can have loving families.
