Case study | Claude Platform

Biomni accelerates biomedical discoveries by 100x with Claude

Industry: Life sciences, Beneficial Deployments
Company size: Small
Product: Claude Platform
Location: North America

800x faster: 35 minutes vs 3 weeks for analysis

Human-level performance on biomedical benchmarks

Biomni lets researchers automate complex biomedical workflows, from literature reviews to bioinformatics analysis to wet-lab protocol design, expanding what they can take on while maintaining expert-level accuracy.

Key results with Claude

  • Completes wearable bioinformatics analysis in 35 minutes versus 3 weeks for human experts (800x faster)
  • Achieves human-level performance on the LAB-Bench DbQA and SeqQA benchmarks
  • Designs cloning experiments validated in blind testing as equivalent to the work of an expert with 5+ years of experience
  • Automates joint analysis of large-scale scRNA-seq and scATAC-seq data to generate novel hypotheses
  • Reaches state-of-the-art performance on Humanity's Last Exam and 8 biomedical tasks
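
The 800x figure in the first result depends on how "3 weeks" is counted. The sketch below works the ratio two ways. The case study does not state which convention it uses, so both the round-the-clock week and the 40-hour working week are assumptions, and the `speedup` helper is hypothetical.

```python
def speedup(weeks: float, hours_per_week: float, automated_minutes: float) -> float:
    """Hypothetical helper: baseline duration divided by automated duration."""
    baseline_minutes = weeks * hours_per_week * 60
    return baseline_minutes / automated_minutes


# Assumption: 3 weeks of elapsed calendar time (7 days x 24 hours).
calendar = speedup(weeks=3, hours_per_week=7 * 24, automated_minutes=35)

# Assumption: 3 weeks of hands-on work at 40 hours per week.
working = speedup(weeks=3, hours_per_week=40, automated_minutes=35)

print(f"calendar time: {calendar:.0f}x")  # calendar time: 864x
print(f"working time: {working:.0f}x")    # working time: 206x
```

The calendar-time reading lands close to the reported 800x, and both readings exceed the 100x in the headline.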

Biomedical research hits the complexity ceiling

Modern biomedical research generates overwhelming amounts of data. A single genomics experiment can produce thousands of files. Literature searches span millions of papers across dozens of subspecialties. Researchers need command of computational tools, statistical methods, and their own domain, all while racing to make discoveries that could save lives.

The Stanford researchers behind Biomni saw their colleagues spending 80% of their time on repetitive tasks: searching literature, preprocessing data, and adapting protocols. Critical insights remained buried in unexplored datasets simply because humans couldn't process the volume. The team realized the field needed more than incremental improvements: it needed an AI agent that could handle the full spectrum of research tasks autonomously.

Selecting Claude for scientific precision

After extensively evaluating AI models, the Biomni team chose Claude for its combination of scientific capabilities. "Claude demonstrated the best performance across our benchmarks, particularly in scientific and biological knowledge, coding ability, and agentic workflows," said Huang of the Biomni team.

The decision came down to three critical factors. First, Claude's deep understanding of biology set it apart from competitors. "When we tested identical tasks across different models, Claude showed superior understanding of biological concepts," Huang explained. "It clearly has extensive biological knowledge embedded in its training."

Second, Claude's 200,000-token context window proved essential for handling the scale of biomedical data. While other models truncated information and lost critical details, Claude worked through entire genomic analyses, multi-gigabyte datasets, and thousand-page studies without missing crucial connections.
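
A rough budget check gives a sense of what a 200,000-token window can hold. This is a minimal sketch, assuming about 4 characters per token (a loose rule of thumb for English text, not an exact tokenizer count) and 20,000 tokens reserved for instructions and output. The input sizes and function names are hypothetical.

```python
import math

CONTEXT_TOKENS = 200_000  # window size stated in the case study
CHARS_PER_TOKEN = 4       # assumption: rough average, varies with content
RESERVED_TOKENS = 20_000  # assumption: room for instructions and the reply


def estimate_tokens(n_chars: int) -> int:
    """Hypothetical helper: approximate token count from character count."""
    return math.ceil(n_chars / CHARS_PER_TOKEN)


def fits_in_context(n_chars: int) -> bool:
    """True if the estimated tokens fit beside the reserved budget."""
    return estimate_tokens(n_chars) <= CONTEXT_TOKENS - RESERVED_TOKENS


# Hypothetical input sizes, in characters.
inputs = {
    "analysis log": 400_000,
    "raw 2 GB matrix as text": 2_000_000_000,
    "summary of that matrix": 60_000,
}
fits = {name: fits_in_context(size) for name, size in inputs.items()}
print(fits)
```

Under these assumptions the log and the summary fit while the raw matrix does not.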

Finally, Claude demonstrated scientific reasoning: it synthesized findings across disciplines, generated testable hypotheses, and identified patterns that human researchers might miss. This combination of knowledge, capacity, and reasoning made Claude the clear choice to power Biomni.

How Claude powers autonomous research

Biomni uses Claude through its generalist agent architecture:

  • Unified environment access: Connects to 150 tools, 59 databases, and 106 software packages curated from 2,500+ papers
  • Dynamic workflow composition: Creates input-specific, biologically meaningful step-by-step plans on the fly without predefined templates
  • Multi-modal data processing: Analyzes genomics, proteomics, imaging, and clinical data simultaneously
  • Protocol generation: Designs detailed experimental procedures matching expert standards
  • Cross-domain synthesis: Identifies connections between disparate research areas to generate novel hypotheses
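
The idea behind dynamic workflow composition, building a plan from the goal and the available data instead of from a fixed template, can be sketched in a few lines. In Biomni the model does the planning; here a simple backward-chaining search over declared tool inputs and outputs stands in for it. The tool names, data labels, and registry format are all hypothetical and are not Biomni's API.

```python
from dataclasses import dataclass


@dataclass(frozen=True)
class Tool:
    name: str
    needs: tuple[str, ...]  # data items the tool consumes
    yields: str             # data item the tool produces


# Hypothetical registry; assumed to contain no dependency cycles.
REGISTRY = [
    Tool("qc_rna", ("scRNA",), "clean_rna"),
    Tool("qc_atac", ("scATAC",), "clean_atac"),
    Tool("cluster_cells", ("clean_rna",), "clusters"),
    Tool("link_peaks_to_genes", ("clean_atac", "clean_rna"), "peak_gene_links"),
    Tool("rank_regulators", ("clusters", "peak_gene_links"), "candidate_tfs"),
]


def plan(goal: str, available: set[str]) -> list[str]:
    """Return tool names in execution order, working backward from the goal."""
    have = set(available)
    steps: list[str] = []

    def resolve(item: str) -> None:
        if item in have:
            return  # supplied as input or produced by an earlier step
        producer = next((t for t in REGISTRY if t.yields == item), None)
        if producer is None:
            raise ValueError(f"no tool produces {item!r}")
        for need in producer.needs:
            resolve(need)  # schedule prerequisites first
        steps.append(producer.name)
        have.add(item)

    resolve(goal)
    return steps


rna_only = plan("clusters", {"scRNA"})
joint = plan("candidate_tfs", {"scRNA", "scATAC"})
print(rna_only)  # ['qc_rna', 'cluster_cells']
print(joint)
```

The same registry yields a two-step plan for one request and a five-step plan for the other, so the workflow follows from the input instead of being written in advance.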

Transforming how science gets done

Biomni's impact extends beyond time savings. By handling routine analysis, the system frees researchers to focus on creative problem-solving and experimental design. A single scientist can now pursue multiple research threads that previously required entire teams.

The 100x speedup in bioinformatics analysis changes what's economically feasible. Researchers can now test hypotheses that would have taken months of setup in just hours. One team discovered novel transcription factors regulating skeletal lineages—a finding that emerged from Biomni's comprehensive analysis of massive single-cell datasets. For resource-limited labs, Biomni democratizes access to cutting-edge analytical capabilities. Researchers compete on ideas rather than computational resources or team size.

Building the future of AI-augmented science

The Biomni team envisions AI agents as true research partners. As biomedical data grows exponentially, researchers need AI that can navigate vast bodies of knowledge, surface unexpected connections, and shorten the path from hypothesis to discovery. Biomni is designed with flexible autonomy: scientists choose how much control they retain, from co-pilot mode to fully automated execution, depending on the task and their preferences.
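
One way to picture flexible autonomy is as an approval gate whose strictness the scientist sets. The following is an illustrative sketch, not Biomni's implementation: the intermediate `CHECKPOINT` level, the step names, the per-step review flag, and the `approve` callback are all assumptions.

```python
from enum import Enum
from typing import Callable


class Autonomy(Enum):
    COPILOT = "copilot"        # ask before every step
    CHECKPOINT = "checkpoint"  # assumption: ask only before flagged steps
    FULL = "full"              # never ask


def run_plan(
    steps: list[tuple[str, bool]],
    mode: Autonomy,
    approve: Callable[[str], bool],
) -> tuple[list[str], int]:
    """Hypothetical runner: return the steps executed and the approvals requested."""
    executed: list[str] = []
    asked = 0
    for name, flagged in steps:
        if mode is Autonomy.COPILOT or (mode is Autonomy.CHECKPOINT and flagged):
            asked += 1
            if not approve(name):
                break  # a rejection halts the rest of the plan
        executed.append(name)  # a real agent would run the step here
    return executed, asked


# Hypothetical plan; the boolean flags a step for review.
steps = [("preprocess_data", False), ("run_analysis", False), ("draft_protocol", True)]
results = {
    mode: run_plan(steps, mode, approve=lambda name: name != "draft_protocol")
    for mode in Autonomy
}
for mode, (executed, asked) in results.items():
    print(mode.value, executed, asked)
```

With a reviewer who rejects the protocol draft, co-pilot mode asks three times and checkpoint mode once, both stopping before that step, while full automation runs all three steps without asking.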

The team's collaboration with Anthropic continues, and each improvement in Claude's capabilities expands what Biomni can automate. Thanks to that collaboration, Biomni is now freely accessible to scientists around the world at biomni.stanford.edu, where biologists can start delegating research tasks today. Together, the Biomni team and Anthropic are working toward a future where AI amplifies human scientific creativity, enabling discoveries that improve health outcomes worldwide.