Case study | Claude Platform

Bito powers agentic AI tools for software development with Claude

Industry: Software
Company size: Small
Product: Claude Platform
Location: North America

89% reduction in pull request cycles

$14 ROI for every $1 spent on AI code review

Bito uses Claude to build AI agents that change how more than 100,000 developers worldwide write, review, and ship code.

With Claude, Bito:

  • Reduces pull request cycle time (from open to merge) by 89%
  • Lowers code regressions by 34%
  • Helps engineering teams save a full workday per sprint
  • Delivers $14 ROI for every $1 spent on AI code review

Pioneering how developers integrate AI into their workflows

When Bito launched its AI-powered developer agents in 2023, it was among the early companies bringing large language models into the environments where developers write code. Amar Goel, CEO and Co-Founder of Bito, explained, “When we started building Bito, our main objective was to seamlessly integrate AI into software developers’ everyday workflows, increasing productivity and efficiency in writing excellent, clean code.”

Bito’s mission was to improve how software teams operate. Its first product was an AI Code Review Agent that “completes a detailed code review like a human,” followed by more advanced tools like Bito Wingman, “a coding agent that understands complex commands and acts on your behalf,” according to Goel. The challenge was to build a tool for code generation, error handling, and architectural advice that gave developers real-time contextual support while maintaining high security standards.

Choosing Claude for superior reasoning and coding capabilities

After evaluating various AI models, Bito selected Claude. Goel said, “We chose Claude for its superior understanding of complex technical queries and safe handling of sensitive data. Its ability to understand and generate executable code set it apart from other LLMs.” Three capabilities matched Bito’s requirements: strong reasoning that drives Wingman’s agentic behavior, superior context management for navigating large codebases and interconnected files, and an approach to data protection under which customer code is neither stored nor used to train models.

Thanks to Anthropic’s developer-friendly infrastructure, the implementation process was smooth. Goel explained, “Integrating Claude in Bito Wingman was seamless due to Anthropic’s well-structured API and documentation. The extended context window enabled Bito’s AI Code Review Agent and Wingman to analyze entire code files and complex pull request diffs, providing detailed suggestions and architectural insights.”
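
To illustrate why window size matters for review, here is a minimal sketch of packing a diff and whole files into a fixed token budget. It is not Bito’s implementation: the function names and the greedy packing order are assumptions made for this example. The estimate of roughly 2.5 characters per token follows the current Claude tokenizer, on which 1M tokens is roughly 2.5M Unicode characters.

```python
def estimate_tokens(text: str) -> int:
    # About 2.5 characters per token on the current tokenizer. A real system
    # would count tokens with the model provider's own tooling.
    return int(len(text) / 2.5) + 1


def build_review_context(
    diff: str, files: dict[str, str], budget: int
) -> tuple[str, list[str]]:
    """Hypothetical helper: return (prompt context, paths that did not fit)."""
    parts = [diff]  # The diff is always included.
    used = estimate_tokens(diff)
    skipped = []
    for path, source in files.items():
        block = f"File: {path}\n{source}"
        cost = estimate_tokens(block)
        if used + cost <= budget:
            parts.append(block)  # The whole file fits, so include it intact.
            used += cost
        else:
            skipped.append(path)  # The reviewer never sees this file.
    return "\n\n".join(parts), skipped


# Hypothetical pull request touching one small and one large file.
files = {"small.py": "x = 1", "big.py": "y" * 4000}
print(build_review_context("+x = 1", files, budget=100)[1])   # ['big.py']
print(build_review_context("+x = 1", files, budget=2000)[1])  # []
```

Under these assumptions, a larger budget means fewer files are dropped, so the model can judge a change against the code around it rather than the diff alone.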

How Claude powers Bito’s developer productivity solutions

Bito uses Claude across its tools to improve engineering team workflows, including:

  • AI Code Review Agent: The agent uses Claude’s large context window to analyze diffs, file relationships, and architectural patterns within pull requests. It provides semantic feedback on code quality, identifies anti-patterns, and flags potential security flaws, delivering its suggestions as pull request comments inside the team’s Git workflow.
  • Bito Wingman: This coding agent executes complex commands and takes action across the development ecosystem. Through integrations with Jira and Confluence, Wingman can retrieve and understand scoped tasks, then write or refactor code before compiling, reviewing, and testing it. Claude 3.7 Sonnet provides the advanced reasoning behind these capabilities.
  • IDE Extensions: Bito integrates Claude’s capabilities into popular development environments like VS Code and JetBrains, ensuring AI assistance is available where developers need it without disrupting established workflows.
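
The write, compile, and test sequence described for Wingman can be sketched as a generic feedback loop. This is a rough illustration rather than Wingman’s actual design: the retry-on-failure behavior, the three-round limit, and every name in the code (including `fake_model`, which stands in for a call to Claude) are assumptions.

```python
from typing import Callable, Optional

# A check returns None on success or a message describing the failure.
Check = Callable[[str], Optional[str]]


def first_failure(code: str, checks: list[Check]) -> Optional[str]:
    for check in checks:  # Run in order and stop at the first problem.
        message = check(code)
        if message is not None:
            return message
    return None


def run_agent(
    task: str,
    propose: Callable[[str, Optional[str]], str],
    checks: list[Check],
    max_rounds: int = 3,  # Assumed limit, chosen for illustration.
) -> Optional[str]:
    """Hypothetical loop: propose code, check it, feed failures back."""
    feedback = None
    for _ in range(max_rounds):
        code = propose(task, feedback)
        feedback = first_failure(code, checks)
        if feedback is None:
            return code
    return None  # Out of rounds with no passing candidate.


def compiles(code: str) -> Optional[str]:
    try:
        compile(code, "<candidate>", "exec")
    except SyntaxError as err:
        return f"compile failed: {err.msg}"
    return None


def passes_test(code: str) -> Optional[str]:
    namespace: dict = {}
    exec(code, namespace)  # Real generated code should run in a sandbox.
    return None if namespace["add"](2, 3) == 5 else "add(2, 3) should be 5"


def fake_model(task: str, feedback: Optional[str]) -> str:
    # Hypothetical stand-in for the model: wrong first, correct after feedback.
    operator = "+" if feedback else "-"
    return f"def add(a, b):\n    return a {operator} b"


result = run_agent("implement add", fake_model, [compiles, passes_test])
print(result)
```

Ordering the checks from cheapest to most expensive keeps the loop from running tests on code that does not compile. A review step would fit as one more check in the list.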

Transforming software development for teams worldwide

Bito’s Claude-powered tools have produced measurable results. Citing feedback from companies like PubMatic, Gainsight, and Privado, Goel said, “Bito’s AI tooling boosts pull request cycles to be 89% faster (1/10th the time from open to merge) with 34% fewer regressions.” The gains are financial as well as technical: teams report a “$14 return per $1 spent on AI developer tooling” while recovering “1 full work day per sprint” previously lost to tedious review processes.
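
The two cycle-time figures line up if “89% faster” is read as an 89% reduction in elapsed time, which is an assumption here. This quick sketch checks the arithmetic; the 40-hour baseline and the function name are hypothetical, not reported data.

```python
def remaining_fraction(reduction_pct: float) -> float:
    """Fraction of the original time left after a percentage reduction."""
    return 1 - reduction_pct / 100


baseline_hours = 40  # Hypothetical open-to-merge time before the change.
remaining = remaining_fraction(89)

print(round(remaining, 2))                   # 0.11, roughly 1/10th
print(round(baseline_hours * remaining, 1))  # 4.4 hours
print(round(1 / remaining, 1))               # 9.1x speedup
```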

Bito also supports mission-critical applications. On-Board Data Systems (OBDS) develops aircraft software, and in its first month with Bito, its engineering teams found 473 issues across 136,500 lines of reviewed code. OBDS accepted 22% of Bito’s suggestions without modification. Bito has benefited too, as its internal product development has accelerated significantly. One employee compared the experience to “using Tesla Autopilot for the first time. It’s a remarkable improvement to the status quo.”
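
To put the OBDS numbers on a common scale, this small sketch normalizes them per thousand lines. The issue and line figures are the reported ones.

```python
issues = 473
lines_reviewed = 136_500

issues_per_kloc = issues / lines_reviewed * 1000

print(round(issues_per_kloc, 1))  # 3.5 issues per 1,000 lines
```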

Building the future of software development with AI

Bito expects AI to transform the coding experience. Goel said, “Bito Wingman pushes the boundaries of ‘coding’ in 2025,” highlighting the shift from assistive tools to agentic systems that act on developers’ behalf. The vision centers on tools that go beyond augmenting existing workflows to open up new ways of creating software.

The ongoing partnership with Anthropic underpins this shift. Goel said, “Anthropic’s innovation and platform accessibility are crucial to Bito’s mission to redefine developer productivity.” Together, Bito and Anthropic aim to refine Claude’s capabilities for software development, so that AI and human developers can work together to build better software faster.