Q&A | Claude Cowork

How Blank Metal, a lean professional services firm, runs on Claude Cowork

Industry: Professional services
Company size: Small
Location: North America

700+ people trained in Claude Code and Cowork

90% of engineering work runs through Claude Code

Cowork

Give Claude access to your local files and let it complete tasks autonomously. Agentic capabilities for non-technical knowledge work.

Blank Metal is an AI-native engineering firm that helps enterprises take AI from pilot to production. Founded in 2025, the team of 30 runs its own operations on Claude before deploying anything for a client. We spoke with Elli Rader, Chief Revenue Officer, about how the team uses Claude Cowork and Claude Code to handle business development, scheduling, and the day-to-day work of getting a company off the ground.

Anthropic: How central is Claude to the way Blank Metal operates day to day, and which products is your team actually using?

Elli Rader, Blank Metal: All of us at Blank Metal are superpowered by Claude. The primary tool is Claude Cowork, which is where the team handles everything from client-facing deliverables to internal workflows to daily tasks. On the engineering side, Claude Code is where our developers live. Every engineer is fully committed to it, and it powers around 90% of the work we do across internal projects and client builds. The API is what gets deployed for client implementations.

For a small company, Claude is a structural advantage. Work that used to take days, whether that’s data analysis, forecasting, or research, now gets done in minutes, and repetitive tasks that used to require someone’s full attention can run in the background, which frees people up for higher-leverage work. We’ve built a set of internal skills to eliminate the friction points that would otherwise slow the team down, and anything that can be packaged into a reusable skill gets shared across the org, so the whole team gets faster every time someone solves a problem once. Even our brand voice and visual guidelines are embedded through skills, so everything that comes out of Cowork, such as decks, docs, and deliverables, aligns automatically rather than being applied individually. The team also builds artifacts, dashboards, and HTML-based visualizations for client presentations. At the end of the day Claude isn’t just a tool we use, it’s how we scale, build, and grow in a leaner way. Every person on the team is more capable because of it, and that’s the whole point.

For a while you were essentially a one-person business development operation. What was at stake as the leads started coming in?

Rader: We just simply wouldn’t have been able to handle the volume of leads. Clients would have been very frustrated at not getting a fast response, and they would have gone elsewhere. As a new company, it’s vital that we build strong relationships with the people coming to us to grow our business and theirs, so we can’t afford to slip in BD operations. Claude has been an absolute lifesaver.

“Repetitive tasks that used to require someone’s full attention can run in the background, which frees people up for higher-leverage work.”
Elli Rader, Chief Revenue Officer, Blank Metal

Was there a specific moment when you realized Cowork was going to change how you work?

Rader: For me, it was the day I built a lead processor plugin. That was the moment I realized how much Claude could actually do without me needing to loop in engineering every time I had an idea. That unlocked my creativity. Once I saw what was possible, I just kept going. Now I have a whole list of scheduled activities and live artifacts I’ve built to keep myself productive. It stopped feeling like a tool and started feeling like having an extra person on the team who’s always ready to help.

Walk me through that lead processor. What did handling a lead look like before, and what does it do now?

Rader: With anywhere from 3 to 10 leads coming in daily, the manual version meant days of research, scoring, and data entry. The lead processor doesn’t operate in isolation. It pulls from all of our plugins and custom-built skills at once, and the result is a complete picture of how well a potential client aligns with what we actually offer, without anyone piecing it together manually. When a new lead comes in, it scores a fit rating, creates the deal in HubSpot, pulls contact info, and posts a summary to Slack. A full day’s volume now gets handled in a couple of hours.

The first pass took about 20 minutes to build. We’re on our third version now, so roughly an hour of total development time from the beginning. We have also invested in using the plugin and considering the ways it could be improved. It saves us at least a couple of hours a day processing leads across four people.
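
Rader built the lead processor as a Cowork plugin without involving engineering, but the four steps it runs (score, create the deal, pull contact info, post a summary) can be pictured as a short pipeline. The following is a minimal sketch, not Blank Metal’s plugin: the scoring rubric, the signal names, the sample lead, and every function name are hypothetical, and in-memory stand-ins take the place of the HubSpot and Slack connections.

```python
from dataclasses import dataclass

# Hypothetical rubric: signal names and weights are illustrative assumptions.
FIT_WEIGHTS = {"has_ai_pilot": 40, "enterprise": 35, "budget_confirmed": 25}


@dataclass
class Lead:
    company: str
    signals: set  # facts gathered during research, as rubric keys


def score_fit(lead):
    """Sum the weights of the rubric signals this lead shows (0 to 100)."""
    return sum(w for name, w in FIT_WEIGHTS.items() if name in lead.signals)


def process_lead(lead, create_deal, find_contact, post_summary):
    """Score the lead, create a deal, look up a contact, post a summary."""
    score = score_fit(lead)
    deal_id = create_deal(lead.company, score)  # stands in for HubSpot
    contact = find_contact(lead.company)
    summary = f"{lead.company}: fit {score}/100, contact {contact}, deal {deal_id}"
    post_summary(summary)  # stands in for Slack
    return summary


# Hypothetical in-memory stand-ins for the CRM and the chat channel.
deals, channel = [], []


def fake_create_deal(company, score):
    deals.append((company, score))
    return f"D{len(deals)}"


lead = Lead("Example Co", {"has_ai_pilot", "enterprise"})
process_lead(lead, fake_create_deal, lambda company: "pat@example.com", channel.append)
print(channel[0])  # Example Co: fit 75/100, contact pat@example.com, deal D1
```

Passing the integrations in as arguments keeps the rubric separate from the systems it writes to, so the scoring can be revised without touching the CRM or chat steps.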

What else has the team built into Cowork beyond lead processing?

Rader: Scheduling was a big one. Before the calendar automation, the team was spending at least an hour a day manually cross-referencing a locked-down Microsoft calendar against Google Calendar just to find availability. Now it’s a single prompt. We type in who we need and the name of the client, and it automatically puts holds on everyone’s calendars and gives us a bulleted list to paste into an email sharing availability. When the client chooses one, we tell Claude, and it goes back to finalize the right time, invite the client, add a Zoom line, and delete all the other holds. I built it as a project in Cowork. I started it as a task, and when it began giving me errors after a couple of weeks, Claude suggested I turn it into a project, so I did.

Proposal and SOW generation is another one. What used to be a multi-hour drafting process is now a structured first draft in minutes. Competitive research on prospects gets pulled together before calls so the team walks in prepared, and afterward the conversation is analyzed by a meeting processor skill.
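
The scheduling flow Rader describes has two phases: hold every time that is free on both calendars, then confirm the client’s pick and release the rest. One way that logic might look is sketched here. It is an assumption-laden illustration rather than the Cowork project itself: one-hour meetings, plain dictionaries in place of the Microsoft and Google calendars, and the names, dates, meeting link, and function names are all hypothetical.

```python
from datetime import datetime, timedelta

SLOT = timedelta(hours=1)  # assumption: every meeting lasts one hour


def is_free(busy, start):
    """True if [start, start + SLOT) overlaps none of the busy intervals."""
    end = start + SLOT
    return all(end <= b_start or start >= b_end for b_start, b_end in busy)


def propose(people, candidates, microsoft, google):
    """Hold each slot free for everyone; return the holds and email bullets."""
    slots = [
        s for s in candidates
        # A person's busy time is the union of both calendars.
        if all(is_free(microsoft.get(p, []) + google.get(p, []), s) for p in people)
    ]
    holds = {(p, s) for p in people for s in slots}
    bullets = "\n".join(f"- {s:%Y-%m-%d %H:%M}" for s in slots)
    return holds, bullets


def finalize(holds, chosen, client, link):
    """Build the confirmed event and return the other holds to delete."""
    team = sorted(p for p, s in holds if s == chosen)
    if not team:
        raise ValueError("chosen time was never offered")
    event = {"start": chosen, "attendees": team + [client], "link": link}
    to_delete = {(p, s) for p, s in holds if s != chosen}
    return event, to_delete


def at(hour):
    return datetime(2025, 6, 2, hour)  # hypothetical day


# Hypothetical calendars: person -> list of (start, end) busy intervals.
microsoft = {"ana": [(at(9), at(10))]}
google = {"ben": [(at(11), at(12))]}

holds, bullets = propose(["ana", "ben"], [at(h) for h in range(9, 13)], microsoft, google)
print(bullets)
# - 2025-06-02 10:00
# - 2025-06-02 12:00

event, to_delete = finalize(holds, at(12), "client@example.com", "https://example.com/meet")
```

Recording holds as person-and-time pairs is what makes the cleanup step simple: everything that does not match the chosen time gets deleted.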

You build all of this inside Cowork rather than writing custom software around it. What makes Cowork work as an operating layer, rather than just a place to chat with Claude?

Rader: It starts with the work, what does this actually need to do? The question we keep coming back to is can this model operate inside the workflows people already live in, or does it create another context switch? Watching Cowork roll out, on our own team and across client teams, was the structural moment: it isn’t just a chat window, it’s a workspace. Connectors to Salesforce, Slack, and M365 meant Claude could operate inside actual business workflows. Skills meant solutions could be packaged and shared org-wide. The Excel and PowerPoint add-ins met people inside the tools they were already living in.

You’ve trained more than 700 people in Claude Code and Cowork. How have you been able to scale it?

Rader: We’re up to about 710 as of June 1. A big part of how we’ve scaled that is Lectern, a real-time live training companion we built internally to run Claude Code and Cowork sessions. The presenter controls a shared session, and participants can either follow along in real time or navigate the material at their own pace. Most people run it side by side with their terminal so they can implement immediately rather than just watching a demo. You’re not just learning about Claude, you’re building with it at the same time. So it’s Claude all the way through: Claude is training people on Claude so they can build with Claude.

A good amount of our team has a lot of background in edtech. We’ve built tools and products that have taught millions of people, and our lead AI engineers used to be teachers.
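
The follow-along versus own-pace behavior Rader describes for Lectern can be modeled with a small piece of shared state. The interview does not cover how Lectern is built, so this is only a rough sketch: the material is modeled as numbered pages, real-time delivery is left out, and the class, method, and participant names are hypothetical.

```python
class Session:
    """Hypothetical model of a shared training session."""

    def __init__(self, page_count):
        self.page_count = page_count  # this sketch models material as numbered pages
        self.presenter_page = 0
        self._own_page = {}  # only participants browsing on their own

    def _check(self, page):
        if not 0 <= page < self.page_count:
            raise ValueError(f"page {page} is out of range")

    def presenter_goto(self, page):
        """Move the shared position; everyone following moves with it."""
        self._check(page)
        self.presenter_page = page

    def browse(self, participant, page):
        """Detach a participant so they navigate at their own pace."""
        self._check(page)
        self._own_page[participant] = page

    def follow(self, participant):
        """Drop the participant's own position so they rejoin the presenter."""
        self._own_page.pop(participant, None)

    def page_for(self, participant):
        """Own position if browsing, otherwise the presenter's position."""
        return self._own_page.get(participant, self.presenter_page)


session = Session(page_count=10)
session.presenter_goto(3)
session.browse("kim", 1)  # Kim goes back to retry a step in the terminal
session.presenter_goto(4)
print(session.page_for("lee"), session.page_for("kim"))  # 4 1
session.follow("kim")
print(session.page_for("kim"))  # 4
```

In this sketch following is the default, so the session stores a position only for the people who have stepped away from the presenter.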

Claude Code

Anthropic's agentic coding tool. Claude Code understands your codebase, edits files, runs commands, and helps you ship faster.

“I realized how much Claude could actually do without me needing to loop in engineering every time I had an idea. That unlocked my creativity.”
Elli Rader, Chief Revenue Officer, Blank Metal

How do you keep up with Claude updates as a small team?

Rader: With Claude updates coming almost weekly, we’re constantly learning what’s new, rolling it into our training and builds, and working hard testing almost all of it on our internal platform, called Shippy. Powered by Claude, Shippy lets us take on work that would normally be well beyond a team our size.

We pay particular attention to what comes off the shelf from Claude, and dig deep into what needs deep customization. Our goal is to help our clients effectively use what they can without having to build and maintain a lot themselves, and also help them build tools and products that are hyper-specific to their unique needs when “off the shelf” isn’t enough.

What’s the one thing you’d tell another team getting started with Cowork?

Rader: Start with the Cowork training. Give teams the opportunity and support to build their own things and it will unlock a ton of their creativity that ultimately will drive better use cases.