Case study | Claude Platform
Block improves employee productivity and data access with Claude in Databricks
Block, the company behind Square, Cash App, Afterpay, and other financial services, uses Claude on the Databricks Data Intelligence Platform as the default model for the internal deployment of its open source AI agent, codename goose. The deployment lets employees in every role connect internal tools and systems, analyze complex data, create SQL queries without technical knowledge, and automate workflows, changing how the organization operates.
With Claude in Databricks, Block has seen:
- 75% of engineers saving 8 to 10+ hours every week using codename goose, increasing development velocity and cutting down on busywork
- codename goose adoption doubling in just one month, with user engagement increasing 40-50% weekly as employees discover new use cases
- Claude 3.5 Sonnet becoming the only model to consistently achieve 100% success on Block’s benchmark tests
Giving more employees access to data insights
Block has vast data resources and needed a way to make them accessible to employees regardless of their technical background. The company had long used Databricks for data engineering, and it saw an opportunity to combine those capabilities with large language models (LLMs) and its own internally built technology to open up data access throughout the organization.
Bradley Axen, Principal Data and Machine Learning Engineer, explained, “We’ve worked with Databricks for years as our primary data engineering platform, using their Spark capabilities for our data processing needs.”
The company initially created an AI coding assistant, codename goose, but quickly realized its potential extended far beyond software development. Axen said, “goose started as a simple tool to help my team write better code. It began as a basic feedback loop. Since then, it has evolved dramatically. This might sound exaggerated, but it’s true—90% of my lines of code are now written by goose. Part of that is because I want to use the tools I’m building, but it’s also because the tool has become that effective.”
From design to product development, thousands of Block employees across all job categories now use Claude via Databricks, sometimes without even realizing it, which frees them up for bigger, more creative thinking.
Superior performance and security with Claude in Databricks
In Block’s rigorous benchmarking to date, Claude has consistently outperformed other models in codename goose. “For the tasks we care about measuring specifically, the Claude family has performed the best,” noted Axen.
Security was another critical factor in the decision. “We care deeply about secure data integrations. When we connect to Databricks, we can use OAuth with short-lived credentials. So every employee now has access to these LLMs without us having to distribute and manage API keys,” Axen emphasized. This security infrastructure allows Block to “flip a switch and make new models available to everybody,” giving its platform team considerable flexibility.
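A minimal sketch of the short-lived credential pattern might look like the following: the client keeps a token only in memory and renews it shortly before it expires, so no long-lived API key needs to be handed out. The `ShortLivedCredentials` class, the `fetch_token` callback, the one-hour lifetime, and the 60-second margin are all illustrative assumptions, not Block’s or Databricks’ code; a real `fetch_token` would perform the OAuth exchange.

```python
import itertools
import time
from typing import Callable, Dict, Optional, Tuple


class ShortLivedCredentials:
    """Hypothetical helper: caches a bearer token and renews it before expiry."""

    def __init__(
        self,
        fetch_token: Callable[[], Tuple[str, float]],
        clock: Callable[[], float] = time.monotonic,
        margin_seconds: float = 60.0,  # assumed safety margin
    ) -> None:
        # fetch_token stands in for the OAuth exchange and returns
        # (access_token, lifetime_in_seconds).
        self._fetch_token = fetch_token
        self._clock = clock
        self._margin = margin_seconds
        self._token: Optional[str] = None
        self._expires_at = 0.0

    def auth_header(self) -> Dict[str, str]:
        now = self._clock()
        # Fetch on first use, or once the token is inside the renewal margin.
        if self._token is None or now >= self._expires_at - self._margin:
            self._token, lifetime = self._fetch_token()
            self._expires_at = now + lifetime
        return {"Authorization": f"Bearer {self._token}"}


# Demo with a fake token issuer and a fake clock (both assumptions).
issued = itertools.count(1)
fake_now = [0.0]
creds = ShortLivedCredentials(
    fetch_token=lambda: (f"demo-{next(issued)}", 3600.0),
    clock=lambda: fake_now[0],
)
print(creds.auth_header())  # {'Authorization': 'Bearer demo-1'}
fake_now[0] = 3550.0        # within 60 seconds of expiry
print(creds.auth_header())  # {'Authorization': 'Bearer demo-2'}
```

Renewing slightly early reduces the chance of sending a request with a token that expires in transit.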
Block particularly values Claude’s tool use and code generation capabilities. The company matches the Claude model to the task at hand, choosing Claude 3.5 Sonnet for complex data analysis that requires sophisticated reasoning and Claude 3.7 Sonnet for requests that require more steps and planning.
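One simple way to express this kind of task-based model choice is a rule-based router, sketched below. Block has not said how it makes the selection, so the `Task` fields, the `choose_model` function, and the step threshold are assumptions for illustration, and the model strings are display names rather than endpoint identifiers.

```python
from dataclasses import dataclass

ANALYSIS_MODEL = "Claude 3.5 Sonnet"  # complex data analysis
PLANNING_MODEL = "Claude 3.7 Sonnet"  # requests with more steps and planning

MULTI_STEP_THRESHOLD = 4  # assumed cutoff, chosen only for illustration


@dataclass(frozen=True)
class Task:
    """Hypothetical description of an incoming request."""
    description: str
    estimated_steps: int
    needs_planning: bool = False


def choose_model(task: Task) -> str:
    # Long or explicitly plan-driven requests go to the planning model.
    if task.needs_planning or task.estimated_steps >= MULTI_STEP_THRESHOLD:
        return PLANNING_MODEL
    # Everything else falls back to the analysis model.
    return ANALYSIS_MODEL


print(choose_model(Task("Explain a trend in a dataset", 2)))  # Claude 3.5 Sonnet
print(choose_model(Task("Build and test a prototype", 6)))    # Claude 3.7 Sonnet
```

Keeping the rule in one function would let a platform team swap in a new model by changing a single constant.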
Transforming data access through agentic workflows
Block integrated Claude in Databricks with goose to create an ecosystem connecting multiple data sources and tools. “With our agent-based approach, we’ve created a complete workflow loop,” said Axen. “We run the LLM through a Databricks endpoint, connect it to our agent system goose, and then goose can call back to Databricks to access our databases and datasets.”
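The loop Axen describes can be sketched roughly as follows: the agent calls the model, runs any query the model asks for, and feeds the rows back until the model returns an answer. This is not goose’s source code. The message format, `run_agent`, the turn limit, and the `orders` table are hypothetical, a scripted function stands in for the model endpoint, and in-memory SQLite stands in for Databricks.

```python
import sqlite3
from typing import Any, Callable, Dict, List

Message = Dict[str, Any]  # assumed message shape, not a real API schema


def run_agent(
    question: str,
    call_model: Callable[[List[Message]], Message],
    run_query: Callable[[str], list],
    max_turns: int = 5,  # assumed limit so the loop always terminates
) -> str:
    messages: List[Message] = [{"role": "user", "content": question}]
    for _ in range(max_turns):
        reply = call_model(messages)  # step 1: ask the model endpoint
        messages.append(reply)
        if "sql" not in reply:        # no data request means a final answer
            return reply["content"]
        rows = run_query(reply["sql"])  # step 2: call back to the database
        messages.append({"role": "tool", "content": rows})  # step 3: return rows
    raise RuntimeError("agent did not finish within max_turns")


def scripted_model(messages: List[Message]) -> Message:
    """Stand-in for the LLM: requests one query, then summarizes the result."""
    last = messages[-1]
    if last["role"] == "user":
        return {"role": "assistant", "sql": "SELECT SUM(amount) FROM orders"}
    return {"role": "assistant", "content": f"Total order value: {last['content'][0][0]}"}


# Hypothetical sample data in SQLite, standing in for a Databricks dataset.
db = sqlite3.connect(":memory:")
db.execute("CREATE TABLE orders (amount INTEGER)")
db.executemany("INSERT INTO orders VALUES (?)", [(10,), (25,), (5,)])

result = run_agent(
    "What is the total order value?",
    scripted_model,
    lambda sql: db.execute(sql).fetchall(),
)
print(result)  # Total order value: 40
```

In this arrangement the model only proposes actions and the agent carries them out.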
This approach allows employees across departments to interact with data more efficiently:
- SQL generation without technical knowledge: The model writes SQL, sends it to the data endpoint, and returns insights. Product teams and non-technical employees can answer their own data questions without knowing SQL or waiting for data scientists.
- Complex data feature engineering: Engineers built a Model Context Protocol (MCP) server that teaches Claude and the other LLMs on Databricks how to write and submit code for Block’s internal Beacon service, allowing machine learning engineers to create sophisticated data features without deep knowledge of Block’s backend systems.
- Multi-tool data workflows: codename goose uses MCP to connect diverse systems. Block can build an MCP server for any internal tool and connect it to workflows. This allows the operations team to use AI to close case tickets and helps other departments access the data they need.
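The SQL generation workflow in the list above could be sketched like this: give the model the table schema along with the question, then run whatever SQL it returns. The prompt wording, the `signups` table, the helper names, and the read-only guard are assumptions rather than details Block has shared; SQLite replaces the Databricks data endpoint, and a canned function replaces the model.

```python
import sqlite3
from typing import Callable, List, Tuple


def describe_schema(conn: sqlite3.Connection) -> str:
    # Collect the CREATE TABLE statements so the model knows the columns.
    rows = conn.execute("SELECT sql FROM sqlite_master WHERE type = 'table'")
    return "\n".join(sql for (sql,) in rows)


def answer(
    question: str,
    conn: sqlite3.Connection,
    generate_sql: Callable[[str], str],  # stand-in for the LLM call
) -> Tuple[List[str], List[tuple]]:
    prompt = f"Schema:\n{describe_schema(conn)}\n\nWrite one SELECT query for: {question}"
    sql = generate_sql(prompt)
    # Assumed safeguard: SQLite rejects writes while query_only is on.
    conn.execute("PRAGMA query_only = ON")
    cursor = conn.execute(sql)
    columns = [col[0] for col in cursor.description or []]
    return columns, cursor.fetchall()


# Hypothetical sample data; autocommit mode keeps the setup simple.
conn = sqlite3.connect(":memory:", isolation_level=None)
conn.execute("CREATE TABLE signups (region TEXT, users INTEGER)")
conn.executemany(
    "INSERT INTO signups VALUES (?, ?)",
    [("east", 120), ("west", 80), ("east", 30)],
)


def canned_model(prompt: str) -> str:
    # Ignores the prompt and returns a fixed query, as a placeholder for the model.
    return "SELECT region, SUM(users) AS total FROM signups GROUP BY region ORDER BY total DESC"


print(answer("Which region has the most signups?", conn, canned_model))
# (['region', 'total'], [('east', 150), ('west', 80)])
```

Enforcing read-only access in the database, rather than relying on the prompt alone, means a faulty generated query fails instead of modifying data.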
This agentic approach aligns with Block’s broader vision. “The big opportunity is having an LLM translate someone’s intent into actions on our systems. That’s going to change how we offer products to customers and how we work internally,” Axen noted.
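To see how intent can become an action on an internal system, consider a simplified MCP-style handler. It answers the protocol’s JSON-RPC `tools/list` and `tools/call` requests so a model can discover a tool and invoke it. The `close_ticket` tool, its ticket store, and the `handle` function are hypothetical, and the sketch leaves out the initialization handshake, transport, and authentication that a real MCP server would need.

```python
import json

TICKETS = {"T-1": "open"}  # hypothetical in-memory ticket store


def close_ticket(ticket_id: str) -> str:
    """Hypothetical internal action exposed to the model."""
    if ticket_id not in TICKETS:
        raise ValueError(f"unknown ticket {ticket_id}")
    TICKETS[ticket_id] = "closed"
    return f"{ticket_id} closed"


TOOLS = {
    "close_ticket": {
        "handler": close_ticket,
        "description": "Close a case ticket by its ID.",
        "inputSchema": {
            "type": "object",
            "properties": {"ticket_id": {"type": "string"}},
            "required": ["ticket_id"],
        },
    }
}


def handle(raw: str) -> str:
    """Answers one JSON-RPC request; handshake and transport are omitted."""
    request = json.loads(raw)
    response = {"jsonrpc": "2.0", "id": request["id"]}
    if request["method"] == "tools/list":
        # Advertise each tool so the model knows what it can call and how.
        response["result"] = {"tools": [
            {"name": name, "description": t["description"], "inputSchema": t["inputSchema"]}
            for name, t in TOOLS.items()
        ]}
    elif request["method"] == "tools/call":
        params = request["params"]
        tool = TOOLS.get(params["name"])
        if tool is None:
            response["error"] = {"code": -32602, "message": "Unknown tool"}
        else:
            try:
                text, failed = tool["handler"](**params.get("arguments", {})), False
            except (TypeError, ValueError) as exc:
                text, failed = str(exc), True  # report the failure to the model
            response["result"] = {
                "content": [{"type": "text", "text": text}],
                "isError": failed,
            }
    else:
        response["error"] = {"code": -32601, "message": "Method not found"}
    return json.dumps(response)


# The kind of request an agent might send after a user says "close ticket T-1".
call = {"jsonrpc": "2.0", "id": 1, "method": "tools/call",
        "params": {"name": "close_ticket", "arguments": {"ticket_id": "T-1"}}}
reply = json.loads(handle(json.dumps(call)))
print(reply["result"]["content"][0]["text"])  # T-1 closed
```

Under this design, wrapping another internal system mostly means adding an entry to the tool registry, while the agent side stays unchanged.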
Creating a data-driven culture with measurable results
Block’s Claude in Databricks implementation has gained significant traction internally. Around 4,000 of Block’s 10,000 employees actively use goose, with adoption across 15 job profiles, from sales, design, and product to customer success, operations, and beyond.
The impact on productivity is substantial, particularly in how quickly teams can reach insights, because employees who don’t know SQL can now solve their own data problems.
The design team also benefits. Axen explained, “The barrier to entry for a designer to turn their idea into a working prototype was too high, so they often wouldn’t. Now that barrier is almost entirely gone. You can say, ‘Here’s a web page in Figma. Let’s make a functioning version,’ and it does it.” This has fundamentally changed the design workflow, enabling designers to build and test functional prototypes before sharing them.
Building a future powered by accessible data and agentic AI
Block envisions a future where data access is fully democratized through agentic AI systems. “The ceiling isn’t saving 100% of your time. It’s actually higher because you can have a whole team of agents working on your behalf, doing more than you could alone,” said Axen.
While Block aims to save 30% of employee time through AI in 2025, its vision goes beyond efficiency. “It’s about enabling our people to act on all our good ideas. Over the coming years, jobs will change. People will still solve challenging problems, but they’ll spend less time writing code,” Axen explained. Block’s goal is to shift from being constrained by delivery speed to being limited only by how fast it can innovate.
Although its focus today is internal productivity, Block is also developing customer-facing AI products. “We’re learning what works and how to make it easier for people to pick it up,” said Axen. Though some agentic products already exist in its ecosystem, Block is prioritizing quality before wider deployment. The internal implementation of codename goose serves as both a productivity tool and a testing ground for the infrastructure and design principles that will power the company’s next generation of customer offerings.
By combining Claude’s advanced reasoning capabilities with the Databricks Data Intelligence Platform through codename goose, Block is building a future where every employee can make full use of the company’s data. The partnership lets Block’s workforce adopt AI-assisted workflows and advances the company’s vision of economic empowerment by making sophisticated data analysis accessible to all.