Case study | Claude Platform

BlueFlame AI empowers lean investment teams to achieve institutional-scale analysis with Claude

Industry: Financial services
Company size: Small
Product: Claude Platform
Location: North America

Minutes, not hours: document analysis time reduction

30 queries daily: average client usage

BlueFlame uses Claude to give small investment teams enterprise-grade analytical capabilities, so they can analyze vast document sets and uncover insights at institutional scale without in-house technical expertise.

With Claude, BlueFlame:

  • Enabled small teams to perform institutional-scale analysis previously requiring large technical departments
  • Reduced document analysis time from 4+ hours to minutes
  • Supports an average of 30 client queries per day
  • Automated comparison of hundreds of companies simultaneously

Bridging the resource gap for sophisticated investors

Alternative investment managers face a critical challenge: they must perform sophisticated financial analysis at institutional scale while operating with lean teams. “We serve lean organizations: businesses with institutional expectations. Some may have 50 people managing a very significant pool of capital,” said Henry Lindemann, COO and Co-founder of BlueFlame.

“Our clients are very sophisticated in terms of finance and analytics, but they often don’t have in-house development teams,” said Ed Chu, CTO at BlueFlame. To analyze vast amounts of unstructured data, such as the documents in a private equity deal room, these lean teams need enterprise-grade tools that don’t require technical expertise.

Choosing Claude for enterprise reliability and accuracy

BlueFlame selected Claude specifically to meet the stringent requirements of financial institutions. “Financial institutions have very low risk tolerance,” said Chu. “From a trust and security perspective, Anthropic was clearly ahead of the competition.”

Consistency and reliability were paramount. “Our clients expect deterministic outcomes—they can’t afford randomness in their analysis,” said Chu. “Through our testing, Claude has proven to be consistently reliable.” Claude’s vision capabilities were crucial for analyzing financial documents rich with charts and graphs.
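
BlueFlame’s actual test method is not described here, but one simple way to check this kind of consistency is to run the same extraction several times and measure how often the answers agree. Below is a minimal sketch under that assumption. The names agreement_rate and fake_extract, the run count, and the canned answers are all hypothetical, and fake_extract stands in for a real model call.

```python
from collections import Counter
from typing import Callable


def agreement_rate(extract: Callable[[str], str], document: str,
                   runs: int = 5) -> tuple[str, float]:
    """Hypothetical helper: repeat one extraction and return the most
    common answer together with the share of runs that produced it."""
    answers = Counter(extract(document).strip() for _ in range(runs))
    answer, count = answers.most_common(1)[0]
    return answer, count / runs


# Assumption: made-up answers standing in for five separate model calls.
_canned_answers = iter(["12.4", "12.4", "12.5", "12.4", "12.4"])


def fake_extract(document: str) -> str:
    """Hypothetical stand-in for a model call; ignores the document."""
    return next(_canned_answers)


answer, rate = agreement_rate(fake_extract, "sample financial document")
print(answer, rate)  # prints: 12.4 0.8
```

An agreement rate below 1.0 could be used to flag a figure for human review. Agreement measures repeatability only, so accuracy would still need checking against known values.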

Delivering enterprise-grade analysis to lean teams

BlueFlame’s platform puts sophisticated analysis within reach of small teams, providing customers with:

  • Automated processing of deal room documents
  • Simultaneous comparison of hundreds of companies
  • Portfolio-wide KPI extraction and analysis
  • Generation of tailored investment insights
  • Comprehensive due diligence automation
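
As a rough illustration of KPI extraction and simultaneous comparison, the sketch below pulls two figures from each company’s document concurrently and ranks the companies by EBITDA margin (EBITDA divided by revenue). It is not BlueFlame’s implementation. The function names, the choice of KPIs, and the sample figures are hypothetical, and a regular expression is swapped in where a model call would read the unstructured document.

```python
import re
from concurrent.futures import ThreadPoolExecutor


def extract_kpis(text: str) -> dict[str, float]:
    """Hypothetical stand-in for a model call: a regex over toy text."""
    pairs = re.findall(r"(Revenue|EBITDA): (\d+(?:\.\d+)?)", text)
    return {name.lower(): float(value) for name, value in pairs}


def compare(docs: dict[str, str], max_workers: int = 8):
    """Hypothetical helper: return (ranked margins, incomplete companies)."""
    # Executor.map yields results in input order, so zip keeps names aligned.
    with ThreadPoolExecutor(max_workers=max_workers) as pool:
        kpis = dict(zip(docs, pool.map(extract_kpis, docs.values())))

    ranked, incomplete = [], []
    for company, values in kpis.items():
        # Require a non-zero revenue and an EBITDA figure before dividing.
        if values.get("revenue") and "ebitda" in values:
            ranked.append((company, values["ebitda"] / values["revenue"]))
        else:
            incomplete.append(company)
    ranked.sort(key=lambda row: row[1], reverse=True)  # highest margin first
    return ranked, incomplete


# Assumption: made-up companies and figures, for illustration only.
docs = {
    "Company A": "Revenue: 200, EBITDA: 50",
    "Company B": "Revenue: 80, EBITDA: 32",
    "Company C": "Revenue: 120",
}
ranked, incomplete = compare(docs)
print(ranked)      # prints: [('Company B', 0.4), ('Company A', 0.25)]
print(incomplete)  # prints: ['Company C']
```

Threads suit this pattern when each extraction spends most of its time waiting on a network call. Listing incomplete companies separately keeps gaps visible rather than silently dropping them from the comparison.
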
BlueFlame product screen

The platform lets small teams perform analysis that was previously out of reach without a large technical department. “This isn’t just about saving time; we’re enabling analysis that was economically unfeasible before,” said Lindemann.

BlueFlame helps teams work smarter by surfacing insights they might have missed. “Our clients know what they want from their data, but they don’t always know all the questions to ask,” said Lindemann. “We help them discover both questions and answers.”

This capability has proven transformative for both clients and BlueFlame’s business. “We’re able to do something unique in the market,” said Lindemann. “It’s driving client acquisition and retention, while proving that generative AI really works for investment firms.”

Looking forward

BlueFlame sees AI as key to leveling the playing field in investment analysis. “As teams get more comfortable with the technology and it improves, we see AI playing a bigger role in the investment decision process itself,” said Chu.

The company views its partnership with Anthropic as crucial to realizing its long-term vision. “The partnership between Anthropic’s horizontal technology and BlueFlame’s vertical application delivers the best of both worlds to clients,” said Lindemann. Together, the two companies are democratizing institutional-grade analysis, enabling lean teams to compete effectively in an increasingly sophisticated investment landscape.