Case study | Claude Platform

Bluenote powers intelligent agents for life sciences with Claude

Industry: Life sciences
Company size: Small
Product: Claude Platform
Location: North America

10x faster analysis for scientists parsing complex protocols

50-75% acceleration in regulatory document production

Bluenote uses Claude to build AI agents that power critical operations for life sciences organizations, from regulatory workflows and technical documentation to manufacturing and supply chain operations, so researchers can focus on science instead of paperwork.

With Claude, Bluenote agents:

  • Generate complex, multi-hundred-page scientific documents with in-text tables, figures, and citations in minutes.
  • Accelerate regulatory and compliance document production by 50-75%.
  • Enable scientists to parse complex protocols and execute their analyses 10x faster.
  • Identify gaps in existing documentation against the latest regulatory guidelines and propose ways to improve compliance and quality.
  • Securely retrieve data from clients’ data warehouses and quality management systems for end-to-end data traceability and consistency.

Building agents for highly regulated biomedical operations

Bringing a new treatment to market demands as much paperwork as it does research. Regulatory submissions, clinical trial reports, and quality validations are all essential parts of the process, but they can take days or weeks of a researcher's time that could otherwise go toward medical breakthroughs.

Bluenote deploys AI agents that automate this critical but often manual and tedious work. Its agents process regulatory documents, generate technical reports with proper citations, and handle complex multi-step workflows. Throughout, they apply robust guardrails, maintain data traceability, and highlight where human experts should add context and review the output.

“No PhD scientist with 20 years of experience wants to spend half their time on FDA paperwork,” explains Fatima Sabar, CEO and Founder of Bluenote. By integrating with existing systems and data warehouses, Bluenote meets subject matter experts where and how they work, without disrupting established practices or compromising regulatory standards.

Grounded in a decade of building AI-powered products for scientists and clinicians, Bluenote was founded to bring that same trust and precision to life sciences operations. “Working with Claude helps us bridge the gap between cutting-edge, fast-moving AI and the deliberate, high-stakes work of science.” Sabar adds, “Every breakthrough in AI is a chance to make life sciences faster, safer, and drive operational excellence.”

Why Bluenote chose Claude

In an industry where trust is paramount, Bluenote partners with AI leaders who share its commitment to responsibility and precision. “What brought us to Claude was deep alignment around reliable and responsible AI,” says Sabar. “In life sciences, the bar is extremely high for accuracy, traceability, interpretability, and data provenance.”

Bluenote orchestrates multiple models, with Claude as its default for scientific and technical reports. “We support a suite of foundation models behind the scenes and use smart routing to pick the best model for each task,” explains Bluenote CTO and Founder Katsuya Noguchi. “Claude is our default for high-stakes regulatory and compliance documentation.”
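
To make the routing idea concrete, here is a minimal sketch of a rule-based router that sends high-stakes work to a default model and other tasks to task-specific models. It is not Bluenote's router, whose design is not described here: the task categories, the model labels, the audited flag, and the fallback rule are all hypothetical.

```python
from dataclasses import dataclass

# Assumption: all labels below are hypothetical placeholders, not real model IDs.
DEFAULT_MODEL = "claude"
HIGH_STAKES = {"regulatory", "compliance", "scientific_report", "technical_report"}
TASK_MODELS = {"translation": "model-a", "table_extraction": "model-b"}


@dataclass(frozen=True)
class Task:
    category: str
    audited: bool = False  # hypothetical flag: the output feeds an audited record


def route(task: Task) -> str:
    """Return the label of the model that should handle the task."""
    # High-stakes work always goes to the default model, whatever else matches.
    if task.audited or task.category in HIGH_STAKES:
        return DEFAULT_MODEL
    # Otherwise prefer a task-specific model; unknown categories use the default.
    return TASK_MODELS.get(task.category, DEFAULT_MODEL)


print(route(Task("regulatory")))                 # claude
print(route(Task("translation")))                # model-a
print(route(Task("translation", audited=True)))  # claude
```

Checking the high-stakes rule first means a task-specific override can never pull regulated work away from the default model.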

Claude's citation capabilities are crucial for regulatory documentation. “For medical and technical documentation, tracing content back to source data at a granular level is critical for quality control and audits,” Noguchi adds. “Claude allows us to deliver high-quality, reliable outputs that can be traced back to sources for our clients.”
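
One way to picture granular traceability is a check that every generated claim points to an exact character span in a source document. The sketch below assumes such a span-based format; the Citation and Claim types, the audit function, and the sample text are hypothetical and do not represent Claude's citation schema or Bluenote's system.

```python
from dataclasses import dataclass


# Assumption: hypothetical span-based citation format, for illustration only.
@dataclass(frozen=True)
class Citation:
    doc_id: str
    start: int   # inclusive character offset into the source
    end: int     # exclusive character offset into the source
    quoted: str  # text the citation says appears in that span


@dataclass(frozen=True)
class Claim:
    text: str
    citations: tuple[Citation, ...] = ()


def audit(claims: list[Claim], sources: dict[str, str]) -> list[str]:
    """Return one finding per uncited claim or untraceable citation."""
    findings = []
    for claim in claims:
        if not claim.citations:
            findings.append(f"uncited: {claim.text}")
        for cite in claim.citations:
            doc = sources.get(cite.doc_id)
            if doc is None:
                findings.append(f"unknown source: {cite.doc_id}")
            elif not 0 <= cite.start < cite.end <= len(doc):
                findings.append(f"bad span: {claim.text}")
            elif doc[cite.start:cite.end] != cite.quoted:
                findings.append(f"mismatch: {claim.text}")
    return findings


# Hypothetical source text and claims.
sources = {"sop-001": "Samples are stored at -80 C. Thaw on ice."}
claims = [
    Claim("Store frozen.", (Citation("sop-001", 0, 28, "Samples are stored at -80 C."),)),
    Claim("Thaw warm.", (Citation("sop-001", 29, 41, "Thaw at 37 C."),)),
    Claim("Stable for a year."),
]
print(audit(claims, sources))  # ['mismatch: Thaw warm.', 'uncited: Stable for a year.']
```

A check like this confirms only that the quoted text exists at the cited location. Whether the quote actually supports the claim still needs expert review.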

How Bluenote's agents transform life sciences workflows

Bluenote built three types of specialized agents using Claude:

  • Document processing agents extract key information from scientific documents in minutes instead of hours. These agents scan through hundreds of pages to identify critical data points, research findings, and regulatory requirements.
  • Technical documentation agents create regulatory documents with proper citations. These agents generate study reports, validation documentation, and compliance forms needed throughout the drug and device development process.
  • Multi-step workflow agents automate complex processes from start to finish. These agents handle analyses, assessments, and document or form generation across multiple stages with minimal supervision while maintaining strict regulatory compliance.
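
The three agent types above could fit together roughly as follows: an extraction stage pulls out data points, a drafting stage cites them and flags gaps for an expert, and a workflow runner chains the stages and records what ran. This is a minimal sketch that swaps in simple line parsing where a model call would go; the field names, stage functions, and review marker are hypothetical, not Bluenote's implementation.

```python
from dataclasses import dataclass, field

# Assumption: hypothetical required fields for an illustrative report.
REQUIRED = ("lot", "assay", "result")


@dataclass
class State:
    source: str
    fields: dict[str, tuple[str, int]] = field(default_factory=dict)
    lines: list[str] = field(default_factory=list)
    review: list[str] = field(default_factory=list)
    trail: list[str] = field(default_factory=list)


def extract(state: State) -> None:
    """Document processing stand-in: keep each value with its source line."""
    for lineno, line in enumerate(state.source.splitlines(), start=1):
        key, sep, value = line.partition(":")
        key, value = key.strip().lower(), value.strip()
        if sep and value and key in REQUIRED:
            state.fields[key] = (value, lineno)


def draft(state: State) -> None:
    """Documentation stand-in: cite found values and flag missing ones."""
    for name in REQUIRED:
        if name in state.fields:
            value, lineno = state.fields[name]
            state.lines.append(f"{name}: {value} [source line {lineno}]")
        else:
            # A missing value is routed to a human instead of being guessed.
            state.lines.append(f"{name}: [EXPERT REVIEW NEEDED]")
            state.review.append(name)


def run(source: str) -> State:
    """Workflow stand-in: run the stages in order and log each one."""
    state = State(source)
    for stage in (extract, draft):
        stage(state)
        state.trail.append(stage.__name__)
    return state


print("\n".join(run("Lot: A12\nAssay: purity").lines))
# lot: A12 [source line 1]
# assay: purity [source line 2]
# result: [EXPERT REVIEW NEEDED]
```

Passing one shared state object through the stages keeps source references, review flags, and the stage log together for a later audit.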

Intelligent agents delivering measurable impact

Claude-powered agents transform critical workflows for Bluenote's life sciences clients while maintaining the rigorous quality standards required in healthcare. Rather than serving as isolated point solutions, Bluenote's agents support the entire life sciences lifecycle.

Guardant Health, a leading precision oncology company, has integrated Bluenote's AI agents across key operations. Many of its workflows involve complex scientific and regulatory documentation that must adhere to numerous guidelines.

“With Bluenote’s platform, we leverage the most advanced AI models that are optimized for each task,” explains Kenny Speer, Vice President of Bioinformatics Software Engineering at Guardant Health. “Bluenote’s AI agents powered by Claude generate first drafts of critical documents in minutes rather than days, while intelligently flagging areas that need human expert review. In lab operations, our QC agents have boosted specialized workflow efficiency by 40-50%. By equipping our teams with these sophisticated tools, we’re accelerating how quickly we can move lifesaving innovations to patients.”

Guardant’s perspective is echoed more broadly across the industry by leaders who see AI agents as a way to accelerate timelines without compromising quality.

“My 20+ years as a transplant surgeon taught me that for patients waiting for better therapies, time is the most precious resource,” explains Dr. Eliezer Katz, Chief Medical Officer of Eledon Pharmaceuticals. “Over the years, I’ve observed the parallel advancement of technology and medicine—and now, with the emergence of AI, we’re at the start of another transformative chapter. As CMO, I’m excited to see reliable and intelligent AI agents redefine drug development timelines. Across critical functions like Clinical Operations, CMC, and Safety, we can streamline operational complexity—all while preserving the quality standards that ensure patient safety. When we reduce development timelines, we’re not just improving operational metrics—we’re giving patients back precious days of quality life.”

Accelerating biomedical innovation through AI partnership

Bluenote's use of Claude-powered agents is expanding rapidly. Biopharma leaders tackling the world’s toughest diseases are partnering with Bluenote to develop increasingly sophisticated agents that handle more complex work across the drug, device, and diagnostic lifecycle.

“Our vision is to enable every life sciences organization to increase their operational velocity and get their safe and effective biomedical breakthroughs into the hands of patients as quickly as possible. Every day counts,” says Sabar.

The future promises agents that not only process documents and execute operational workflows but also actively contribute to scientific processes. As Claude's capabilities advance, Bluenote envisions agents that can analyze vast repositories of institutional data, generate novel hypotheses, and act as true copilots for every scientist and life sciences professional.

“We envision Bluenote as a deeply embedded layer of intelligence that supports life sciences from discovery through development and delivery, and evolves alongside the science itself,” says Sabar. “Partnering with Anthropic means we can bring the most advanced AI capabilities into life sciences operations, while holding to the highest standards of accuracy, traceability, and quality.”

For patients waiting for life-saving treatments, this collaboration represents hope. Every hour saved from administrative tasks is an hour that scientists can dedicate to innovation. In this vision of the future, AI augments human expertise, creating a world where medical breakthroughs happen faster and reach those who need them most.