Case study | Claude Agent SDK

Bolt builds autonomous design system agent on the Claude Agent SDK

Industry: Software
Company size: Startup
Product: Claude Agent SDK
Location: North America

~53-minute average autonomous agent workflow, powered by Claude Opus 4.7, resolving conflicts and mapping tokens across thousands of components

~90% cache efficiency on the Agent SDK, reducing inference costs across high-traffic workflows

Bolt, built by StackBlitz, is a vibe coding tool that lets users build full applications in natural language, with built-in integrations for databases, payments, and deployment. Its newest capability, powered by the Claude Agent SDK, is a design system agent that PMs and designers can use to generate production-ready, on-brand prototypes without writing code.

With Claude, StackBlitz achieved:

  • 10,000+ users uploading their own design systems to Bolt
  • ~53-minute design system generation, then unlimited on-brand prototypes in ~5 minutes each, with minimal engineer rework needed to ship
  • Autonomous design system generation that consolidates Storybook, GitHub repos, npm packages, Figma tokens, and documentation into a unified system
  • ~90% cache efficiency on the Agent SDK, reducing inference costs across high-traffic workflows

The challenge

The problem with fragmented design systems

Most companies don’t have their design system in one place. Typography lives in a Google Doc. Components are scattered across Figma files, Storybook instances, and GitHub repositories. Spacing and layout guidelines might be in a wiki, or just in an engineer’s head.

That fragmentation has become a major barrier to enterprise adoption of AI development tools. PMs and designers can prototype ideas in tools like Bolt, but without access to the company’s actual design language, the result looks generic. “Oftentimes if you just use Bolt, it doesn’t have any idea about your company’s design system,” said Dominic Elm, Founding Engineer at StackBlitz. “And a design system is a somewhat complex system. It has guidelines, typography, spacing, layout, all these things.”

The tools can generate code quickly, but the output doesn’t match a company’s internal standards. Prototypes end up as throwaways: a PM builds something to communicate an idea, but an engineer rewrites it entirely before it can ship. That distance between prototype and production code keeps non-engineers on the sidelines of the development lifecycle.

The solution

Why StackBlitz built on the Claude Agent SDK

StackBlitz had built its own internal agent to power Bolt, but as the team planned a major overhaul, the Claude Agent SDK arrived at the right moment. “We were looking at making a ton of improvements to our agent, looking at a v2,” Elm explained. “But then the Agent SDK came and it just made a lot of sense to go with something that is already used by so many people.”

The decision shifted the team’s focus from building and maintaining agent infrastructure to product innovation. StackBlitz’s AI team is small. “We have a couple people, but it’s probably still nowhere near the people that are working on Claude Code,” Elm added. Claude Code’s established user base was part of the appeal, and because the Agent SDK is built on the same harness that powers Claude Code, StackBlitz could inherit the same underlying capabilities without matching that team’s investment.

Building a design system agent with Claude

StackBlitz was one of the earliest teams to go all in on the Agent SDK, and that time spent building on it has shown Elm how flexible the platform is. “The way it’s currently shaped just allows you to build almost any workflow,” he said.

The design system agent is a case in point. It starts with a research phase that takes in everything a company has: Storybook sites, GitHub repositories, npm packages, Figma tokens, documentation files. Users point the agent at all their sources, and it makes a thorough pass over each one, resolving conflicts, mapping design tokens, and understanding component variants. What comes out is a consolidated intermediate representation of the full design system. The agent uses Claude Opus 4.7, which Elm said “showed the best results overall” for the sustained reasoning this research phase demands.
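
A minimal sketch can show what “resolving conflicts” and “mapping design tokens” might look like as data. The sketch swaps the model’s reasoning for a fixed source-precedence rule. The precedence order, the naming rules, the sample values, and every name in the code (`Token`, `normalize`, `consolidate`) are hypothetical.

```python
import re
from dataclasses import dataclass, field

# Assumption: earlier sources win. This ordering is hypothetical.
PRECEDENCE = ["github", "npm", "storybook", "figma", "docs"]


@dataclass
class Token:
    """One entry in a hypothetical intermediate representation."""
    value: str
    source: str
    # Disagreeing values from lower-precedence sources, kept for review.
    conflicts: dict[str, str] = field(default_factory=dict)


def normalize(name: str) -> str:
    """Map --color-primary, Color/Primary, and colorPrimary to color.primary."""
    name = re.sub(r"(?<=[a-z0-9])(?=[A-Z])", ".", name.lstrip("-"))
    return re.sub(r"[-/_\s.]+", ".", name).lower()


def consolidate(sources: dict[str, dict[str, str]]) -> dict[str, Token]:
    """Merge per-source tokens, recording disagreements instead of dropping them."""
    merged: dict[str, Token] = {}
    for source in sorted(sources, key=PRECEDENCE.index):
        for raw_name, value in sources[source].items():
            key = normalize(raw_name)
            winner = merged.get(key)
            if winner is None:
                merged[key] = Token(value, source)
            elif winner.value.lower() != value.lower():
                winner.conflicts[source] = value
    return merged


if __name__ == "__main__":
    # Hypothetical values: Figma disagrees with the repo on the primary color.
    tokens = consolidate({
        "figma": {"Color/Primary": "#0B5FFF", "Space/Sm": "8px"},
        "github": {"--color-primary": "#0A5CFF"},
    })
    for key, token in tokens.items():
        print(key, token)
```

Keeping the losing values alongside the winner means a conflict stays visible, so a reviewer or a later agent pass can overrule the default choice.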

This research phase can run anywhere from 40 minutes to an hour and a half, depending on how many sources are connected, and averages around 53 minutes. That’s a different kind of task from a typical five-minute prototype build, and the SDK’s hooks made it feasible. With the stop hook, the team can keep an agent running across a long workflow, pass feedback back in, and change the agent’s trajectory mid-run. Custom sub-agents handle parallel tasks while keeping the main agent’s context clean. “It helps with overall speed because you can parallelize things,” Elm noted. “Also, what the sub-agent does isn’t polluting the main context window.”
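
The interplay between the stop hook and sub-agents can be illustrated with a toy simulation that makes no SDK calls. It assumes a stop hook can refuse to let the agent finish by returning a block decision with a reason; that return shape is modeled on Claude Code’s hook output and should be checked against the SDK documentation. The function names, batch size, and retry cap are hypothetical.

```python
import asyncio


async def run_subagent(source: str) -> str:
    """Hypothetical sub-agent: its working notes never leave this function."""
    scratch = [f"{source}/file-{i}" for i in range(100)]  # stand-in for tool output
    await asyncio.sleep(0)  # yield, as a real model or tool call would
    return f"{source}: {len(scratch)} files indexed"  # only the summary returns


def make_stop_hook(required: set[str], done: set[str], max_blocks: int = 5):
    """Build a hook that blocks stopping while sources remain unprocessed."""
    blocks = 0

    def stop_hook() -> dict[str, str]:
        nonlocal blocks
        missing = sorted(required - done)
        # The cap keeps a stuck agent from being forced to loop forever.
        if missing and blocks < max_blocks:
            blocks += 1
            # Assumption: this dict mirrors the real hook output shape.
            return {"decision": "block", "reason": f"Still missing: {', '.join(missing)}"}
        return {}  # empty result: allow the agent to stop

    return stop_hook


async def main_agent(required: set[str], batch_size: int = 2) -> list[str]:
    """Simulate an agent that tries to stop after every batch of sources."""
    done: set[str] = set()
    context: list[str] = []
    stop_hook = make_stop_hook(required, done)
    while True:
        batch = sorted(required - done)[:batch_size]
        # Run the batch concurrently and keep only the one-line summaries.
        context += await asyncio.gather(*(run_subagent(s) for s in batch))
        done.update(batch)
        verdict = stop_hook()
        if verdict.get("decision") != "block":
            return context
        context.append(verdict["reason"])  # feedback steers the next turn


if __name__ == "__main__":
    sources = {"storybook", "github", "npm", "figma", "docs"}
    print("\n".join(asyncio.run(main_agent(sources))))
```

In this toy run, each sub-agent handles 100 scratch items but adds a single line to the main context, and the hook’s reason is what tells the agent where to go next.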

The result lives inside Bolt as a single browsable library of the company’s components, sections, and pages. StackBlitz was deliberate about not making Bolt the source of truth for a company’s design system. Instead, when a team updates the design system in its own tools, it can come back to Bolt and reindex, and the agent performs an incremental update.

Once the design system is in place, a user selects it and prompts Bolt to build something, say a car configurator or a comparison page, and the output follows the company’s actual components, typography, and spacing. The agent then checks its own work in a review loop. “You build something and then you check again: does this match what it’s supposed to look like?” Elm said, comparing the process to how a developer would verify output against a Figma file.
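
Both mechanisms, the incremental reindex and the review loop, can be sketched under simple assumptions. Content hashing is one common way to detect what changed upstream, and an allow-list check on style values stands in here for the agent’s own review. Neither is confirmed as Bolt’s method, and all function names and sample values are hypothetical.

```python
import hashlib
from collections.abc import Callable

Styles = dict[str, str]


def fingerprint(text: str) -> str:
    return hashlib.sha256(text.encode()).hexdigest()


def plan_reindex(index: dict[str, str], upstream: dict[str, str]) -> dict[str, list[str]]:
    """Compare stored hashes with current sources; unchanged entries are skipped."""
    # Assumption: change detection by content hash.
    current = {name: fingerprint(src) for name, src in upstream.items()}
    return {
        "added": sorted(current.keys() - index.keys()),
        "removed": sorted(index.keys() - current.keys()),
        "changed": sorted(n for n in current.keys() & index.keys() if current[n] != index[n]),
    }


def review(styles: Styles, allowed: dict[str, set[str]]) -> list[str]:
    """Return the properties whose values are not in the design system."""
    # Assumption: an allow-list check stands in for a model-driven review.
    return sorted(p for p, v in styles.items() if v not in allowed.get(p, set()))


def build_with_review(
    generate: Callable[[list[str]], Styles],
    allowed: dict[str, set[str]],
    max_rounds: int = 3,
) -> Styles:
    """Generate, check, and feed violations back until the output passes."""
    feedback: list[str] = []
    for _ in range(max_rounds):
        output = generate(feedback)
        feedback = review(output, allowed)
        if not feedback:
            return output
    raise RuntimeError(f"Still off-brand: {feedback}")


if __name__ == "__main__":
    index = {"Button": fingerprint("v1"), "Card": fingerprint("v1")}
    print(plan_reindex(index, {"Button": "v2", "Card": "v1", "Modal": "v1"}))

    def fake_model(feedback: list[str]) -> Styles:
        # Hypothetical generator: corrects the padding once it is flagged.
        return {"padding": "8px" if "padding" in feedback else "7px"}

    print(build_with_review(fake_model, {"padding": {"8px", "16px"}}))
```

Because the index is derived from the upstream sources, it can always be rebuilt from them, which fits the choice to keep the source of truth outside Bolt.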

“Agent SDK just allows you to build almost any workflow.”
Dominic Elm, Founding Engineer, StackBlitz

The outcome

From throwaway prototypes to production code

The design system agent changes what PMs and designers can deliver. The design system is generated once, in an autonomous run averaging 53 minutes. From that point on, any team member can prompt Bolt for an on-brand prototype in roughly five minutes and get code that can go to production with minimal rework. “The idea is that Bolt can generate a prototype that is not just a throwaway,” Elm said. “You can take it and hand it to an engineer and they can ship that code almost as-is to production and just connect the business logic to the components.”
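
A rough back-of-the-envelope estimate shows how the one-time run amortizes. It takes the two averages at face value, assumes no reindexing in between, and introduces the symbols n (number of prototypes) and T (total minutes) for illustration.

$$
T(n) \approx 53 + 5n, \qquad \frac{T(n)}{n} \approx 5 + \frac{53}{n}
$$

Under those assumptions, ten prototypes take about 103 minutes in total, or roughly 10 minutes each, and the per-prototype figure approaches five minutes as more are built.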

StackBlitz sees roughly 90% cache efficiency on the Agent SDK, keeping inference costs manageable across these long-running workflows. More than 10,000 users have already uploaded their own design systems to Bolt.
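
The case for caching is easier to see with numbers. This sketch assumes “cache efficiency” means the share of input tokens read from the prompt cache, and it assumes cache reads cost 0.1× and cache writes 1.25× the base input price; current pricing should be checked before relying on either multiplier. The field names follow the usage counts in the Claude Messages API, while the token totals and function names are hypothetical rather than StackBlitz’s data.

```python
# Assumption: price multipliers relative to the base input-token price.
READ_MULTIPLIER = 0.10
WRITE_MULTIPLIER = 1.25


def total_input(usage: dict[str, int]) -> int:
    """Sum uncached, cache-write, and cache-read input tokens."""
    return (
        usage["input_tokens"]
        + usage["cache_creation_input_tokens"]
        + usage["cache_read_input_tokens"]
    )


def cache_efficiency(usage: dict[str, int]) -> float:
    """Assumed definition: fraction of input tokens served from the cache."""
    return usage["cache_read_input_tokens"] / total_input(usage)


def relative_input_cost(usage: dict[str, int]) -> float:
    """Input cost as a fraction of sending the same tokens with no caching."""
    weighted = (
        usage["input_tokens"]
        + usage["cache_creation_input_tokens"] * WRITE_MULTIPLIER
        + usage["cache_read_input_tokens"] * READ_MULTIPLIER
    )
    return weighted / total_input(usage)


if __name__ == "__main__":
    # Hypothetical totals for one long run, chosen to give a 90% hit rate.
    run = {
        "input_tokens": 20_000,
        "cache_creation_input_tokens": 80_000,
        "cache_read_input_tokens": 900_000,
    }
    print(f"efficiency: {cache_efficiency(run):.0%}")        # efficiency: 90%
    print(f"relative cost: {relative_input_cost(run):.0%}")  # relative cost: 21%
```

On these assumptions, a 90% hit rate would cut input spend to roughly a fifth of the uncached amount. Output tokens are not affected by caching and are left out.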

Looking ahead

StackBlitz is focused on broader adoption among companies shipping production code through Bolt. “The goal is to get PMs and designers actually integrated into the development lifecycle and able to contribute to production code,” Elm said. “That’s the holy grail for almost everyone.”