Case study | Claude Platform

Box builds document creation into its AI agent with Claude

Industry: Software
Company size: Large
Location: North America

Concept to customer-facing capability in weeks using the Claude Skills API instead of building document generation in-house

2-minute contract redline when Box’s team tested jurisdiction changes on a contract

Box securely connects enterprise content to AI, enabling organizations to manage files and automate business processes. Its agent, the Box Agent, recently gained the ability to create documents through Anthropic’s Skills API.

With Claude, Box:

  • Saved months of development time by using the Skills API instead of building document generation in-house
  • Went from concept to customer-facing document creation in weeks
  • Redlined a contract in 2 minutes instead of an afternoon of manual review
  • Generates multiple document formats from a single conversation: the same source material returned as a slide, a spreadsheet, or a written brief
  • Creates PowerPoint, Excel, Word, and PDF files inside the Box Agent without running its own code-execution environment
  • Analyzes spreadsheets using their full structure rather than extracted text
  • Maintains enterprise security through its existing LLM gateway, adding only two new data paths

The challenge

Bringing document creation inside Box

Box customers could already create, collaborate on, and sign documents inside the platform. Early customers of the new Box Agent consistently asked for the ability to generate presentations, documents, and other file formats. Building that capability in-house didn’t make sense in terms of timing, effort, or focus. It would have meant standing up a distributed code-execution environment across Box’s data centers and meeting the five-nines (99.999%) reliability bar Box’s customers expect. Box’s team estimated the in-house path would take months of engineering time.
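
To put that bar in perspective, a rough calculation shows how little downtime five nines leaves. It assumes the bar refers to availability measured over a 365-day year; Box’s actual measurement window and definition may differ.

$$
(1 - 0.99999) \times 365 \times 24 \times 60 \ \text{min} = 10^{-5} \times 525{,}600 \ \text{min} \approx 5.3 \ \text{min per year}
$$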

“Box’s strength is in how enterprise content is managed, governed, and put to work,” said Darryl Sladden, Staff Product Manager for AI at Box. “The intelligence to make a good slide is a different problem, and it’s one Anthropic has already solved.”

2 minutes to redline a contract, vs. an afternoon of manual review

The solution

Pre-built skills connected to the path Box already trusted

Box turned to Anthropic’s Skills API for the generation itself. The pre-built skills for PowerPoint, Excel, Word, and PDF deliver packaged expertise: they encode what makes a slide visually appealing, how to structure an analytical spreadsheet, and how to handle complex Word edits cleanly.
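
A minimal sketch of what selecting a pre-built skill might look like, building the request without sending it. The skill IDs, field names, and tool type are assumptions that should be checked against Anthropic’s current documentation; the helper name and the model placeholder are hypothetical, and this is not Box’s code.

```python
import json

# Assumption: skill IDs for the four pre-built formats; verify against current docs.
SKILL_FOR_FORMAT = {
    "powerpoint": "pptx",
    "excel": "xlsx",
    "word": "docx",
    "pdf": "pdf",
}

# Assumption: tool type; this version string may have changed.
CODE_EXECUTION_TOOL = {"type": "code_execution_20250825", "name": "code_execution"}


def build_skill_request(file_format: str, prompt: str, model: str) -> dict:
    """Hypothetical helper: return the JSON body for one generation request."""
    if file_format not in SKILL_FOR_FORMAT:
        raise ValueError(f"unsupported format: {file_format}")
    body = {
        "model": model,
        "max_tokens": 4096,
        # The skill is attached to the container in which the generation code runs.
        "container": {
            "skills": [
                {
                    "type": "anthropic",
                    "skill_id": SKILL_FOR_FORMAT[file_format],
                    "version": "latest",
                }
            ]
        },
        "tools": [CODE_EXECUTION_TOOL],
        "messages": [{"role": "user", "content": prompt}],
    }
    return body


# "<model-id>" is a placeholder, not a real model name.
body = build_skill_request("powerpoint", "Draft a one-slide summary.", "<model-id>")
print(json.dumps(body, indent=2))
```

Under these assumptions, switching output format is a one-field change, and the formatting expertise stays on the skill side.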

“Using the API, we’re able to show the customers very early how they can save work and time, and start to change their processes very quickly,” Darryl said.

The integration principle was to change as little as possible. Box already routes all LLM requests through a production gateway that handles logging, request counting, and access control. Rather than create a separate path for document generation, the team added exactly two things: file upload on the way in, file download on the way out.

“We ran this through our main production path and added the file upload, file download capabilities,” Darryl said. “Everything else: the same file versioning, the same ownership. The only difference we have to talk about is those two paths.”
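
The pattern can be sketched as a gateway in which every call, old or new, passes through one shared checkpoint for access control, request counting, and logging. All class, method, and user names here are hypothetical, and the in-memory provider stands in for the real model API; Box’s gateway is not described at this level of detail.

```python
import logging
from collections import Counter


class InMemoryProvider:
    """Hypothetical stand-in for the model provider."""

    def __init__(self) -> None:
        self.files: dict[str, bytes] = {}

    def complete(self, prompt: str) -> str:
        return f"response to: {prompt}"

    def put_file(self, data: bytes) -> str:
        file_id = f"file-{len(self.files) + 1}"
        self.files[file_id] = data
        return file_id

    def get_file(self, file_id: str) -> bytes:
        return self.files[file_id]


class Gateway:
    """Hypothetical LLM gateway with a single admission checkpoint."""

    def __init__(self, provider: InMemoryProvider, permissions: dict[str, set[str]]) -> None:
        self.provider = provider
        self.permissions = permissions
        self.request_counts: Counter[str] = Counter()
        self.log = logging.getLogger("gateway")

    def _admit(self, user: str, action: str) -> None:
        # Access control first; only admitted requests are counted.
        if action not in self.permissions.get(user, set()):
            self.log.warning("denied %s for %s", action, user)
            raise PermissionError(f"{user} may not {action}")
        self.request_counts[user] += 1
        self.log.info("admitted %s for %s", action, user)

    # Existing path: text in, text out.
    def complete(self, user: str, prompt: str) -> str:
        self._admit(user, "complete")
        return self.provider.complete(prompt)

    # New path 1: file upload on the way in.
    def upload(self, user: str, data: bytes) -> str:
        self._admit(user, "upload")
        return self.provider.put_file(data)

    # New path 2: file download on the way out.
    def download(self, user: str, file_id: str) -> bytes:
        self._admit(user, "download")
        return self.provider.get_file(file_id)


gateway = Gateway(InMemoryProvider(), {"alice": {"complete", "upload", "download"}})
file_id = gateway.upload("alice", b"contract text")
gateway.complete("alice", f"Redline {file_id}")
data = gateway.download("alice", file_id)
```

Because both new methods reuse the same checkpoint, a reviewer only has to examine the two additions rather than a second set of controls.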

Inside the agent, Box routes work across Claude models by difficulty. Sonnet typically interprets the user’s request, searches Box for relevant source files, and assembles context, while file generation often goes to the more capable Opus model. That flips the common pattern of using the larger model as planner and a smaller one as executor, but it matches where the difficulty sits: orchestrating over Box content is well-bounded, while producing a document that looks right demands more from the model.
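
A minimal sketch of that routing, assuming a fixed step-to-model table. Box’s routing is described as typical rather than absolute, so the static table is a simplification; the step names, the function names, and the "sonnet" and "opus" labels are hypothetical placeholders rather than real model IDs.

```python
from collections.abc import Callable
from enum import Enum


class Step(Enum):
    INTERPRET = "interpret request"
    SEARCH = "search source files"
    ASSEMBLE = "assemble context"
    GENERATE = "generate file"


# Assumption: a static table. Labels are placeholders, not real model IDs.
MODEL_FOR_STEP = {
    Step.INTERPRET: "sonnet",
    Step.SEARCH: "sonnet",
    Step.ASSEMBLE: "sonnet",
    Step.GENERATE: "opus",  # the hardest step goes to the more capable model
}


def run_agent(request: str, call_model: Callable[[str, Step, str], str]) -> str:
    """Hypothetical loop: feed each step's output into the next step."""
    state = request
    for step in Step:  # Enum members iterate in definition order
        state = call_model(MODEL_FOR_STEP[step], step, state)
    return state


trace: list[tuple[str, str]] = []


def fake_model(model: str, step: Step, state: str) -> str:
    """Stub that records which model handled each step and passes the state along."""
    trace.append((step.name, model))
    return state


run_agent("Summarize Q3 as a slide", fake_model)
print(trace)
```

Reversing the table gives the more common arrangement, with the larger model planning and the smaller one executing.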

The pre-built skills are also what made the speed possible. Spreadsheet analysis benefits from the full structure of the file rather than just the text extracted for retrieval-augmented generation (RAG), and PowerPoint generation depends on judgment that’s hard to specify, let alone replicate. “PowerPoint files have a lot of taste,” Darryl said. “It’s really the designer’s mind that I always find is most valuable, that it’s actually been trained in.”
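
A small sketch of what plain text extraction can lose from a spreadsheet. The cells, figures, and function names are made up for illustration, and the formula parsing assumes single-cell references only (no ranges or other sheets); it is not how the Excel skill works internally.

```python
import re

# Hypothetical sheet with made-up figures: cell -> (displayed value, formula or None).
SHEET = {
    "A1": ("Revenue", None), "B1": (1200, None),
    "A2": ("Costs", None), "B2": (800, None),
    "A3": ("Profit", None), "B3": (400, "=B1-B2"),
    "A4": ("Margin", None), "B4": (0.33, "=B3/B1"),
}

# Assumption: formulas contain only single-cell references such as B2.
CELL_REF = re.compile(r"[A-Z]+[0-9]+")


def extract_text(sheet: dict) -> str:
    """Flatten to displayed values, dropping cell addresses and formulas."""
    return " ".join(str(value) for value, _ in sheet.values())


def affected_by(sheet: dict, cell: str) -> set[str]:
    """Return every cell whose formula depends on `cell`, directly or indirectly."""
    affected: set[str] = set()
    pending = [cell]
    while pending:
        current = pending.pop()
        for name, (_, formula) in sheet.items():
            if formula and name not in affected and current in CELL_REF.findall(formula):
                affected.add(name)
                pending.append(name)
    return affected


print(extract_text(SHEET))               # Revenue 1200 Costs 800 Profit 400 Margin 0.33
print(sorted(affected_by(SHEET, "B2")))  # ['B3', 'B4']
```

The flattened string keeps the numbers but not the fact that a change in costs flows through to profit and margin.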

The capability runs under Box’s existing Anthropic agreement, which contractually ensures customer data isn’t used for training. The containers that execute skill code last only minutes. For Box’s security team, the review covered two new data paths, not a new trust boundary.

The outcome

Redlining a contract in 2 minutes

Using the Skills API, Box went from concept to customer-facing capability in weeks. A member of Box’s internal team tested the agent on a real contract, asking it to show redlines for changing the governing jurisdiction from New York to California. “We just waited two minutes, and it output the entire document,” Darryl said. “It was smart enough to change not only the state, but the city and all the additional clauses that talked about court.”
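
To see why this goes beyond find-and-replace, consider a minimal sketch that renders a redline as a word-level diff. The clause, the cities, and the redline helper are hypothetical, the revised text is hand-written to stand in for the model’s output, and the bracket markers stand in for tracked changes in a Word file.

```python
import difflib


def redline(original: str, revised: str) -> str:
    """Hypothetical helper: mark deletions as [-...-] and insertions as [+...+]."""
    old, new = original.split(), revised.split()
    matcher = difflib.SequenceMatcher(a=old, b=new, autojunk=False)
    parts = []
    for tag, i1, i2, j1, j2 in matcher.get_opcodes():
        if tag == "equal":
            parts.append(" ".join(old[i1:i2]))
            continue
        if i2 > i1:  # words removed from the original
            parts.append("[-" + " ".join(old[i1:i2]) + "-]")
        if j2 > j1:  # words added in the revision
            parts.append("[+" + " ".join(new[j1:j2]) + "+]")
    return " ".join(parts)


# Made-up clause; the cities are illustrative only.
ORIGINAL = ("This agreement is governed by the laws of New York "
            "and disputes go to the courts in Albany")

# Find-and-replace changes the state but leaves the venue city behind.
naive = ORIGINAL.replace("New York", "California")

# Hand-written stand-in for a revision that also updates the dependent city.
complete = ("This agreement is governed by the laws of California "
            "and disputes go to the courts in Sacramento")

print(redline(ORIGINAL, naive))
print(redline(ORIGINAL, complete))
```

The diff itself is mechanical; the hard part is recognizing which other terms depend on the jurisdiction.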

A financial summary works the same way. A user asks for a slide summarizing a company’s financial position. The agent searches the user’s Box folders, finds the previous quarterly report and recent monthly updates, pulls the relevant figures, and returns a formatted draft slide, ready for the team to add insights. A follow-up request for the same output as a spreadsheet reuses what the agent already found.
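
One way to picture that reuse is to separate gathering figures from rendering them and cache the gathered figures per conversation. This is a sketch under that assumption: the class, function names, and figures are hypothetical, and plain text and CSV stand in for the slide and spreadsheet files.

```python
import csv
import io
from collections.abc import Callable

Figures = dict[str, int]


def render_slide(topic: str, figures: Figures) -> str:
    """Plain-text stand-in for a slide: a title followed by one bullet per figure."""
    return "\n".join([topic] + [f"- {name}: {value}" for name, value in figures.items()])


def render_sheet(topic: str, figures: Figures) -> str:
    """CSV stand-in for a spreadsheet; the topic is used as the value column header."""
    buffer = io.StringIO()
    writer = csv.writer(buffer, lineterminator="\n")
    writer.writerow(["metric", topic])
    writer.writerows(figures.items())
    return buffer.getvalue()


RENDERERS = {"slide": render_slide, "spreadsheet": render_sheet}


class Conversation:
    """Hypothetical session that searches once per topic and renders on demand."""

    def __init__(self, search: Callable[[str], Figures]) -> None:
        self._search = search
        self._found: dict[str, Figures] = {}

    def request(self, topic: str, file_format: str) -> str:
        if topic not in self._found:  # only the first request triggers a search
            self._found[topic] = self._search(topic)
        return RENDERERS[file_format](topic, self._found[topic])


searches: list[str] = []


def fake_search(topic: str) -> Figures:
    """Stub that records each search and returns made-up figures."""
    searches.append(topic)
    return {"revenue": 1200, "cash": 300}


chat = Conversation(fake_search)
slide = chat.request("Financial position", "slide")
sheet = chat.request("Financial position", "spreadsheet")
print(len(searches))  # 1
```

A side benefit of this design is consistency: both outputs are built from the same figures.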

End to end, the work took about a month, a timeline that wouldn’t have been possible had Box built from scratch. The time that didn’t go into infrastructure went into making the agent useful inside the enterprise.

The principle that emerged: use pre-built skills where the expertise is general and already trained in; build your own where the knowledge is yours. “The trajectory of AI is really what we’re betting on for this,” Darryl said. “Our advice is to look at each capability not only how it is now, but how it will be in six months.”
