Case study | Claude Cowork

How Brainlabs gave 1k+ marketers at its media agency an AI coworker with Claude Cowork and skills

Industry: Professional services
Company size: Large
Location: North America

~400 skills authored by employees in four weeks

91% adoption rate in North America

Brainlabs is a media agency with offices across the US, UK, LATAM, and APAC, running media and advertising campaigns for mid-sized and enterprise clients across industries. Over four weeks, the company rolled out Claude Cowork to its full workforce, with employees authoring hundreds of their own skills and automations.

With Claude, Brainlabs built:

  • A library of roughly 400 skills authored by employees in four weeks
  • A Cowork deployment reaching about 1,000 employees across the agency
  • A Notion-based repository of Cowork skills that non-developers can use directly
  • A Claude-powered “skills auditor” that reviews skills for inefficiencies and proposes ways to consolidate the growing library
  • A Managed Agents setup inside Notion that triggers Claude when work changes state
  • A “suggest a skill” process so any employee can propose a new automation

The challenge

Scaling repeatable work across a large agency

An agency of Brainlabs’s size produces a steady cadence of campaign work with dozens of recurring workflows. The company’s roughly 1,000 strategists, media planners, data scientists, and creative leads spend significant chunks of their day on repeatable work: drafting creative briefs, QA-ing media plans, pulling client reporting, and summarizing campaign data. Across that many people, the hours each team spends rebuilding the same things by hand add up fast.

For Ben Vincent, Brainlabs’s CTO, the principle was simple. “If you’re doing something more than three times, you should try to automate it,” Vincent said. The company’s CEO, Dan Gilbert, wanted that principle applied across the whole business, not just the engineering org. The original target was to have Claude live across the entire workforce in a week.

The solution

An authoring layer for skills

Brainlabs treated Cowork as the foundation and skills as the layer on top. Over four weeks, Cowork went live across the workforce, with workshops that walked strategists, planners, and creative leads through how Claude could plug into the tools they were already using.

For skills, Brainlabs needed an authoring layer that the same non-developer audience could actually use. The company made Notion the home for its org-wide skills library: employees store skills directly inside Notion, where the company’s knowledge base, meeting notes, and team workflows already sit. Notion packages each skill and pushes it to GitHub for revision, while the Notion page remains the source of truth.
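
To make the packaging step concrete, here is a minimal sketch of a one-way export from a page to a repository checkout. It is not Brainlabs’s pipeline: the SkillPage fields, the helper names, and the skills/ folder are assumptions, and fetching from Notion is left out. It assumes the common skill layout of a folder holding a SKILL.md file with name and description frontmatter.

```python
import json
import re
from dataclasses import dataclass
from pathlib import Path


@dataclass(frozen=True)
class SkillPage:
    """Hypothetical stand-in for one skill page read from Notion."""
    title: str
    description: str
    body: str


def slugify(title: str) -> str:
    """Lowercase the title and join its alphanumeric runs with hyphens."""
    return re.sub(r"[^a-z0-9]+", "-", title.lower()).strip("-")


def render_skill(page: SkillPage) -> str:
    """Render the page as SKILL.md text with YAML frontmatter."""
    # JSON quoting keeps colons and quotes in the description from breaking YAML.
    description = json.dumps(page.description, ensure_ascii=False)
    return (
        "---\n"
        f"name: {slugify(page.title)}\n"
        f"description: {description}\n"
        "---\n\n"
        f"{page.body.strip()}\n"
    )


def export_skill(page: SkillPage, repo: Path) -> bool:
    """Write the skill into the checkout; return True only if the file changed."""
    # Assumed layout: <repo>/skills/<slug>/SKILL.md
    target = repo / "skills" / slugify(page.title) / "SKILL.md"
    text = render_skill(page)
    if target.exists() and target.read_text(encoding="utf-8") == text:
        return False  # Nothing new to commit.
    target.parent.mkdir(parents=True, exist_ok=True)
    target.write_text(text, encoding="utf-8")
    return True
```

Because the export always overwrites the file from the page and never reads changes back, the page stays authoritative. A scheduled job could commit and push only when export_skill returns True.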

“We’ve made all of them open,” Vincent said. “Anyone in the company can go in and read the details of any skill.” A “suggest a skill” process gave any employee a way to propose a new automation without going through engineering, and an org-wide skills guideline set the bar for quality. Getting Claude live across the whole company took four weeks rather than the one originally targeted, and roughly 400 skills landed in the library in that time.

The library spans the agency’s full range of work. Brainlabs has invested heavily in two skills in particular: an SEO audit skill, refined across thousands of iterations from the SEO team and built on a context layer drawn from over a decade of agency work, and a brand skill that produces on-brand presentation decks, social graphics, and one-pagers without a designer in the loop. The audit skills alone number in the dozens, each with its own context layer.

Keeping the quality bar high as the library grew into the hundreds required a second piece, and Brainlabs built it as a skill itself: an auditor that reviews every other skill for duplication, overlapping instructions, and token inefficiency, then proposes consolidations and rewrites. “The skills auditor checks: have you done this in a clean way, is it concise?” Vincent explained. “We built it after versions 2, 3, and 4 of the library got unwieldy from over-enthusiastic agent creation across the company.” The team is also using the analytics API to see which skills are actually getting used inside chains of thought, so the library can grow on the basis of evidence rather than enthusiasm.
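
Brainlabs’s auditor is itself a Claude skill, and its internals aren’t described here. As a rough illustration of the kinds of checks involved, the sketch that follows swaps in a simple deterministic technique: Jaccard similarity over three-word shingles for overlap, word count as a crude proxy for token cost, and a plain usage dictionary standing in for analytics data. The function names and thresholds are assumptions.

```python
import re
from itertools import combinations


def shingles(text: str, size: int = 3) -> set:
    """Return the set of consecutive `size`-word sequences in the text."""
    words = re.findall(r"[a-z0-9]+", text.lower())
    return {tuple(words[i:i + size]) for i in range(len(words) - size + 1)}


def jaccard(a: set, b: set) -> float:
    """Shared shingles divided by all distinct shingles (0.0 if both are empty)."""
    union = a | b
    return len(a & b) / len(union) if union else 0.0


def audit(skills: dict, usage: dict, overlap: float = 0.5, max_words: int = 500) -> list:
    """Flag overlapping, verbose, and unused skills.

    skills maps name -> instructions; usage maps name -> invocation count.
    Both thresholds are illustrative assumptions, not tuned values.
    """
    sets = {name: shingles(body) for name, body in skills.items()}
    findings = []
    # Compare each pair once; high similarity suggests a consolidation candidate.
    for a, b in combinations(sorted(skills), 2):
        if jaccard(sets[a], sets[b]) >= overlap:
            findings.append(("overlap", a, b))
    for name in sorted(skills):
        if len(skills[name].split()) > max_words:
            findings.append(("verbose", name))
        if usage.get(name, 0) == 0:
            findings.append(("unused", name))
    return findings
```

A pass like this only catches near-identical wording. Spotting two skills that do the same job in different words, and proposing a rewrite, is where a model-based reviewer earns its place.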

Security and governance were handled the same way: cautiously and in stages. Data stays isolated by design: a skill pulls only what the person running it is already authorized to access. Every skill also has a designated owner who reviews and approves changes before they go live, so quality and access controls keep pace as the library grows.
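
The two rules, owner approval and caller-scoped data, can be sketched in a few lines. This is an illustration rather than Brainlabs’s implementation: the Skill class, the grants table, and the client field are hypothetical, and in practice the connected systems would typically enforce permissions themselves.

```python
from dataclasses import dataclass
from typing import Optional


@dataclass
class Skill:
    """Hypothetical skill record with a live version and an optional draft."""
    name: str
    owner: str
    live: str = ""
    pending: Optional[str] = None

    def propose(self, body: str) -> None:
        """Stage a change without touching the live version."""
        self.pending = body

    def approve(self, reviewer: str) -> None:
        """Promote the staged change; only the designated owner may do so."""
        if reviewer != self.owner:
            raise PermissionError(f"{reviewer} does not own {self.name}")
        if self.pending is None:
            raise ValueError("no pending change to approve")
        self.live, self.pending = self.pending, None


def fetch_for(user: str, records: list, grants: dict) -> list:
    """Return only the records whose client the calling user may access.

    grants is an assumed mapping of user -> set of client names.
    """
    allowed = grants.get(user, set())  # Unknown users get nothing by default.
    return [record for record in records if record["client"] in allowed]
```

The key design choice is that fetch_for takes the caller’s identity and the skill holds no credentials of its own, so the same skill returns different data to different people.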

The newest addition sits on top of all of this. Brainlabs is one of the early customers running Managed Agents inside Notion. “We use actions. We get them to look at the Notion boards, and when something is happening it fires off to Claude,” Vincent said. One example is a task agent called Get Stuff Done that works tickets on a Kanban-style board: a Notion agent tags a task with “Claude” when it judges the work complex enough, and the managed agent picks it up from there, drawing on the company’s skills library and connectors to Slack, Google Calendar, and other platforms to produce outputs like PowerPoints and research documents.
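
A minimal sketch of that tag-based handoff might look like the following. Only the “Claude” tag comes from the setup described; the status names, the Task fields, and the run_agent callback are assumptions that stand in for the Notion board and the managed agent, not their real APIs.

```python
from dataclasses import dataclass, field
from typing import Callable

AGENT_TAG = "Claude"


@dataclass
class Task:
    """Hypothetical Kanban ticket; the status names are assumptions."""
    title: str
    status: str = "To do"
    tags: set = field(default_factory=set)
    output: str = ""


def on_task_changed(task: Task, run_agent: Callable[[str], str]) -> bool:
    """Hand a tagged, unclaimed task to the agent; return True if it was dispatched."""
    if AGENT_TAG not in task.tags or task.status != "To do":
        return False
    # Claim the task before running so later change events skip it.
    task.status = "In progress"
    try:
        task.output = run_agent(task.title)  # Hypothetical call to the agent.
    except Exception as err:
        # Surface the failure on the board instead of retrying silently.
        task.status, task.output = "Blocked", str(err)
    else:
        task.status = "Review"  # Leave the result for a person to check.
    return True
```

Claiming the ticket first matters because the agent’s own status updates are also state changes. With several workers watching one board, that claim would need to be atomic.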

The team has put the agent to work on its own projects, including managing the Cowork rollout itself, and is evaluating the Claude Agent SDK for more complex server-side agents that would sit alongside the Notion-hosted ones.


The outcome

~400 skills in four weeks, with agents on top

Four weeks after the rollout began, Brainlabs employees had authored roughly 400 skills covering everything from presentation-building to client reporting, and the library kept growing as more people identified which parts of their own work fit the “more than three times” rule. Cowork sits underneath all of it, with about 1,000 employees handing off recurring tasks inside the tools they already use and picking up finished work on the other side. “We’re automating all the mundane tasks so employees can do the more strategic things,” Vincent said.

For Dan Gilbert, Brainlabs’s Global CEO, the biggest gains have been in the depth and consistency of the work itself. SEO audits used to vary in quality depending on which strategist ran them. The SEO audit skill changed that. “It’s one skill, refined across thousands of iterations from our SEO team, that captures the full universe of what to look for and what good looks like,” Gilbert said. “It doesn’t rely on what any one strategist happens to remember on the day.” Client reporting saw the same shift. “The strategists in the loop spend their hours on judgement, prioritization, and client strategy instead of mechanical assembly,” Gilbert added. For clients, this lands as a different service, not a faster one, with real-time coverage and expanded capability that wasn’t possible before.

Writing tasks see the same lift agency-wide, which matters because writing is a daily part of almost everyone’s job at Brainlabs. Cowork is preloaded with the company’s style guide and each person’s individual writing style, so drafts come out around 80% of the way there in Brainlabs’s voice rather than starting from a blank page. “That’s a real quality lift, especially for people whose core job isn’t writing,” Gilbert said.

Vincent uses Cowork as his own ideation tool. “I have a bunch of random ideas that I never have the time to explore,” Vincent explained. “Now I can write the idea down in Cowork, and Claude will go investigate, build me a document, and I have all the information I need.” With Managed Agents now firing inside Notion when work changes state, Brainlabs is seeing what proactive, not just reactive, automation looks like inside a working agency.

For Vincent, this is the foundation, not the finish line. “I think it’s going to go so far beyond where we are now,” Vincent said. “We’re going to have a bunch of agents hosted in a variety of places, which will expand our team’s capabilities for the deep strategic work that grows our clients’ businesses.”
