Case study | Claude Platform

Braintrust revolutionizes talent acquisition and career growth with Claude

Industry: Recruiting
Company size: Small
Product: Claude Platform
Location: North America

25% more applicants for Claude-powered job descriptions

$150K saved with AI-powered talent screening

Braintrust, an AI-powered recruiting platform, uses Claude to speed up the hiring process for clients while empowering job seekers to advance their careers. With Claude, Braintrust has achieved:

  • A 25% increase in job applicants for clients using Claude-powered job descriptions
  • 50% client adoption of its AI-powered job description generator
  • Close to 90% of hires coming from matches rated as good or great
  • Significant time savings for recruiters through AI-assisted screening and interviews
  • 100% AI-powered talent screens that deliver results in minutes rather than weeks, remove the cap on throughput, and have saved over $150K to date

Matching talent with opportunity at scale

Braintrust aims to revolutionize recruiting in today’s competitive talent landscape by addressing key pain points for employers and job seekers. Popular roles draw an overwhelming volume of applications, which made it hard for the company to match quality candidates with opportunities efficiently. Elena Luneva, Braintrust’s Chief Product Officer, highlighted the scope of the issue, saying that “over 800 applicants might apply to a role, and only 10% are real.”

Building trust with ethical, high-performing AI

After evaluating several large language models, Braintrust selected Claude for its performance, ethical AI capabilities, and seamless integration with the company’s tech stack. The team found that Claude excelled at producing ethical, unbiased content, which is crucial for professional tasks like conducting interviews and writing job descriptions. Emma Teng, Head of AI and Data at Braintrust, noted, “Claude’s ethical AI and safety-first design made it more attractive than other models.”

Claude’s 200,000-token context window was also invaluable for lengthy interactions. Teng explained, “This is very helpful for a 30 or 60 minute interview. We need to pass a lot of information to the model to produce the next response. This longer context window helped our implementation.”
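
A rough token budget shows how an interview of this length might fit in the window, assuming the full transcript is sent with every turn. Only the 200,000-token limit and the 30- and 60-minute durations come from this case study; the speaking rate, tokens-per-word ratio, background size, reply allowance, and the tokens_needed helper are illustrative assumptions rather than Braintrust’s figures.

```python
CONTEXT_WINDOW = 200_000    # tokens, as stated in the case study
WORDS_PER_MINUTE = 150      # assumption: combined speaking rate
TOKENS_PER_WORD = 1.3       # assumption: rough ratio for English text
BACKGROUND_TOKENS = 10_000  # assumption: instructions, job description, resume
REPLY_TOKENS = 1_000        # assumption: room reserved for the next response


def tokens_needed(minutes: int) -> int:
    """Hypothetical helper: estimate the tokens used by the final turn."""
    transcript = round(minutes * WORDS_PER_MINUTE * TOKENS_PER_WORD)
    return BACKGROUND_TOKENS + transcript + REPLY_TOKENS


for minutes in (30, 60):
    total = tokens_needed(minutes)
    print(f"{minutes} min: {total:,} of {CONTEXT_WINDOW:,} tokens")
# 30 min: 16,850 of 200,000 tokens
# 60 min: 22,700 of 200,000 tokens
```

Under these assumptions, even an hour-long conversation leaves ample headroom, so earlier answers would not need to be summarized or dropped.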

Braintrust’s existing Amazon Web Services (AWS) infrastructure also made Claude a natural fit. Teng elaborated, “Our overall tech stack is in the AWS environment. So being able to access Claude models in Amazon Bedrock was a great advantage.” The team found Claude easy to deploy and used AWS tools like CloudWatch for monitoring and troubleshooting.
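
As a minimal sketch of what calling Claude through Bedrock can look like, the function below sends an interview transcript with the InvokeModel operation and returns the next question. The system prompt and the build_request and next_question helpers are assumptions for illustration, not Braintrust’s implementation.

```python
import json

# Bedrock ID for Claude Opus 5.6.
MODEL_ID = "global.anthropic.claude-opus-5-6"


def build_request(job_description: str, transcript: list) -> str:
    """Hypothetical helper: serialize a Messages-format request body.

    transcript holds {"role": ..., "content": ...} dicts, with the candidate
    as "user" and the interviewer as "assistant".
    """
    return json.dumps({
        "anthropic_version": "bedrock-2023-05-31",
        "max_tokens": 16000,  # thinking counts toward this limit
        # Assumption: an illustrative prompt.
        "system": "You are a screening interviewer. Ask one question at a time.\n\n"
                  + job_description,
        "messages": transcript,
    })


def next_question(client, job_description: str, transcript: list) -> str:
    """Hypothetical helper: call the model and return its first text block."""
    response = client.invoke_model(
        modelId=MODEL_ID,
        body=build_request(job_description, transcript),
    )
    payload = json.loads(response["body"].read())
    return next(block["text"] for block in payload["content"] if block["type"] == "text")
```

In practice, client would be the object returned by boto3.client("bedrock-runtime"). Passing it in as an argument makes it easy to substitute a stub during testing.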

Powering innovative AI features across the hiring lifecycle

Braintrust integrated Claude into three key features of its platform:

  1. AIR (AI Recruiter): Powered by Claude 3.5 Sonnet, this tool conducts initial screening interviews, saving recruiters time, giving more candidates a chance, and helping talent feel heard and understood.
  2. Job Description Generator: This Claude-powered assistant helps clients quickly create compelling job postings, increasing the number of qualified applicants.
  3. Semantic Search: Currently in development, this feature lets recruiters search for candidates using natural language queries instead of rigid filters.

[Image: Braintrust product screen]
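
The case study does not describe how Semantic Search works internally. One common approach, sketched here as an assumption, is to embed queries and profiles as vectors and rank them by cosine similarity. The candidate IDs, profile text, three-dimensional vectors, and helper functions are all hypothetical; a real system would get its vectors from an embedding model.

```python
import math

# Hypothetical profiles paired with hand-written stand-ins for embeddings.
PROFILES = {
    "cand-a": ("Built React dashboards", [0.9, 0.1, 0.0]),
    "cand-b": ("Ran Kubernetes clusters", [0.1, 0.9, 0.2]),
    "cand-c": ("Designed web interfaces in Vue", [0.8, 0.0, 0.3]),
}


def cosine(u, v):
    """Cosine similarity of two equal-length, nonzero vectors."""
    dot = sum(a * b for a, b in zip(u, v))
    return dot / (math.hypot(*u) * math.hypot(*v))


def keyword_filter(term):
    """Rigid filter: keep only profiles that contain the exact term."""
    return [cid for cid, (text, _) in PROFILES.items() if term in text.lower()]


def semantic_rank(query_vector):
    """Order all candidates from most to least similar to the query."""
    return sorted(
        PROFILES,
        key=lambda cid: cosine(query_vector, PROFILES[cid][1]),
        reverse=True,
    )


query = [1.0, 0.0, 0.1]  # assumption: stand-in embedding for "frontend engineer"
print(keyword_filter("frontend"))  # []
print(semantic_rank(query))        # ['cand-a', 'cand-c', 'cand-b']
```

The exact-match filter finds no one because no profile uses the word “frontend,” while the similarity ranking still places the two candidates with related experience first.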

Better outcomes for employers and job seekers

Integrating Claude has benefited both Braintrust’s clients and job seekers. Luneva reported strong adoption of the AI-powered features, noting, “50% of clients are already using the job description generator. Those jobs now get 25% more applicants because the descriptions are richer.”

AI tools are also boosting recruiter efficiency. Teng noted, “Recruiters would love to speak to more candidates, but it’s time-consuming. With AI conducting the interviews, you can spread your net a little wider. This is a win-win for recruiters and talent.”

Braintrust’s Claude-powered platform also supports job seekers’ career growth. The system provides personalized job recommendations and shows candidates where they stand. This transparency helps talent identify skill gaps and connect with mentors to strengthen their qualifications.

Looking forward

Braintrust sees AI as key to making recruiting more human-centric and equitable. Luneva envisions a future where AI eliminates tedious tasks, allowing recruiters to focus on building meaningful candidate relationships and telling their company’s story. She explained, “AI is actually making things more human. You get rid of the fluff, the box-checking, the vanilla questions and recruiters can focus on finding the right person for the job.”

The company is excited about Claude’s potential to reduce hiring bias. Luneva emphasized, “With LLMs or AIs, there’s no bias from past experiences, so you get built-in diversity by seeing previously unseen candidates.”

As Braintrust continues to innovate with Claude, it aims to create a recruiting ecosystem that unlocks human potential, fosters diversity, and efficiently connects talent with opportunities. By harnessing AI, Braintrust is working toward a streamlined, transparent, and equitable hiring landscape where both companies and candidates can thrive.