Case study | Claude Platform

Brex reimagines spend management with Claude in Amazon Bedrock

Industry: Financial services
Company size: Medium
Product: Claude Platform
Partner: AWS
Location: North America

$56.5 million in annual salary savings across customers

94% compliance rate vs. 70% industry standard

Brex, the modern financial platform combining global corporate cards, spend management, banking, and travel, is transforming expense management by building AI directly into its core products with Claude in Amazon Bedrock.

Claude helps Brex:

  • Automate 75% of expense transactions, achieving a 94% compliance rate versus the industry standard of 70%
  • Save customers 169,000 hours per month on expenses and accounting through automation
  • Save $56.5 million in annual salary costs across all customers
  • Review 100% of transactions with AI-driven anomaly detection at the line-item level

Rethinking expense management for AI-first experiences

Brex aims to help businesses spend smarter and move faster, and it recognized that traditional spend management was reaching its limits. Finance professionals spent countless hours reviewing expenses, while employees lost time to tedious data entry instead of focusing on their primary work. Managers and auditors had to click through numerous expense reports, often without clear context for why their action was required.

"Every company needs spend management from the moment they have a corporate card or bank account," said David Horn, who leads AI at Brex. "It's just the level of maturity and complexity that changes as they grow. With AI, we can abstract away most of that complexity, allowing both finance teams and employees to focus on what truly matters."

Selecting Claude for enterprise-grade reliability

After exploring various AI models beginning in 2023, Brex chose Claude for its technical capabilities and Anthropic's approach to model development and security.

"What we've valued about Anthropic is not just their powerful models, but how they've positioned them for enterprise needs," said Horn. "When I talk with customers about AI, data privacy is always their first concern—it's the critical foundation we have to address before we can even begin discussing capabilities."

Using Claude in Amazon Bedrock proved advantageous for Brex's enterprise implementation. Jin Shao, a software engineer at Brex, said, "Deploying Claude in Amazon Bedrock gives us seamless integration with our existing Amazon Web Services (AWS) infrastructure and services. Building effective AI applications requires more than just an LLM model—you need knowledge bases, prompt management systems, and robust security controls. Amazon Bedrock provides all these capabilities in one place, reducing our integration overhead."

The AWS environment aligns with Brex's enterprise security requirements, a key consideration for a company that grew its enterprise revenue 80% in the past year and now serves over 200 public companies. Shao added, "Since we already host our services and databases on AWS, implementing Claude in Amazon Bedrock was a natural extension that maintained our security posture. This integration allows us to leverage AWS Identity and Access Management (IAM) for access control and keep all data processing within our existing security boundaries, essential for handling sensitive financial information."
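
To make the IAM point concrete, here is a minimal sketch of a least-privilege policy that lets a service invoke a single foundation model and nothing else. It is not Brex's configuration: the helper invoke_only_policy, the region, and the model ID are hypothetical placeholders.

```python
import json


def invoke_only_policy(region: str, model_id: str) -> str:
    """Hypothetical helper: build an IAM policy scoped to one foundation model."""
    # Foundation-model ARNs leave the account ID field empty.
    model_arn = f"arn:aws:bedrock:{region}::foundation-model/{model_id}"
    policy = {
        "Version": "2012-10-17",
        "Statement": [
            {
                "Effect": "Allow",
                # Inference only: no permission to manage Bedrock resources.
                "Action": [
                    "bedrock:InvokeModel",
                    "bedrock:InvokeModelWithResponseStream",
                ],
                "Resource": model_arn,
            }
        ],
    }
    return json.dumps(policy, indent=2)


# Assumption: the region and model ID are placeholders, not real Brex values.
policy_json = invoke_only_policy("us-east-1", "example-model-id")
print(policy_json)
```

Attaching such a policy to the role a service already runs under keeps model access inside the same permission system as its other AWS resources.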

Brex also benefits from the operational efficiency of the AWS environment. Shao noted, "The streamlined deployment and monitoring capabilities in Amazon Bedrock have accelerated our development process. We can rapidly test new Claude models as they're released and scale our implementation without managing separate infrastructure, allowing our team to focus on building innovative experiences for our customers rather than managing complex systems."
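
One way to picture this kind of rapid model testing is a small evaluation loop in which only the model ID changes between runs. The sketch below assumes Amazon Bedrock's Converse API, which the case study does not name; the helpers ask and accuracy, the prompt wording, and the labeled cases are all hypothetical.

```python
def ask(client, model_id: str, prompt: str) -> str:
    """Hypothetical helper: send one user message and return the reply text."""
    # Assumption: `client` is a bedrock-runtime client exposing converse().
    response = client.converse(
        modelId=model_id,
        messages=[{"role": "user", "content": [{"text": prompt}]}],
        inferenceConfig={"maxTokens": 4096},
    )
    blocks = response["output"]["message"]["content"]
    return "".join(block["text"] for block in blocks if "text" in block).strip()


def accuracy(client, model_id: str, cases: list) -> float:
    """Hypothetical helper: share of expenses given the expected category."""
    correct = 0
    for description, expected in cases:
        prompt = f"Reply with one word, the expense category of: {description}"
        # Compare case-insensitively so "Travel" matches "travel".
        if ask(client, model_id, prompt).lower() == expected:
            correct += 1
    return correct / len(cases)


# Assumption: invented examples for illustration only.
CASES = [("Flight to Denver", "travel"), ("Team lunch", "meals")]
```

With a client from boto3.client("bedrock-runtime"), calling accuracy once per candidate model ID gives a like-for-like comparison without new infrastructure.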

How Claude powers intelligent expense management

Brex decided to rebuild its platform with AI at the core. Tim Foster, Engineering Manager at Brex, said, "We've spent the past several months fundamentally reimagining the entire spend management stack. Instead of making incremental improvements, we looked at every touchpoint, from the employee submitting expenses, to the manager approving them, to the finance team auditing them, to the overall process optimization. Our central question has been: How can we exponentially improve our customers' core financial workflows with AI? How can we rebuild each of these experiences from the ground up with AI at the core, rather than simply adding AI features to our existing workflows?"

Claude powers several key capabilities in Brex's reimagined platform:

  • Conversational expense submission: Brex's new spender experience makes expense management nearly invisible to employees. The system analyzes context such as calendar events, location data, and spending patterns to categorize expenses and apply compliance rules without manual input. Expense management becomes a background process that increases compliance while eliminating administrative work.
  • AI-powered policy interpretation: Finance teams can upload policy documents directly into the system instead of building complex rule configurations. The AI interprets these documents itself, so no one has to translate policies into technical rules or decision trees.
  • Intelligent expense auditing: An AI-first workbench transforms how finance professionals review expenses by proactively grouping related expenses, flagging policy concerns, and providing explanations with recommended actions. This makes each review more meaningful and efficient.
  • Contextual policy guidance: The system provides employees with relevant policy information before they spend rather than flagging violations after the fact. This creates a proactive approach to compliance that reduces policy violations while improving the employee experience.
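
Policy interpretation and pre-spend guidance can be sketched together: pass the policy document to the model as written, describe the planned purchase, and ask for a structured verdict. This is a minimal sketch rather than Brex's implementation. It assumes Amazon Bedrock's Converse API, and the function check_before_spend, the prompt wording, and the verdict labels are hypothetical.

```python
import json

# Assumption: these verdict labels are invented for this sketch.
VERDICTS = {"allowed", "not_allowed", "needs_review"}


def check_before_spend(client, model_id: str, policy: str, purchase: str) -> dict:
    """Hypothetical helper: judge a planned purchase against a policy document."""
    instructions = (
        "Judge the planned purchase against the policy below. Reply with JSON "
        'only: {"verdict": "allowed" | "not_allowed" | "needs_review", '
        '"guidance": "<one sentence citing the policy>"}\n\n'
        f"<policy>\n{policy}\n</policy>"
    )
    # Assumption: `client` is a bedrock-runtime client exposing converse().
    response = client.converse(
        modelId=model_id,
        system=[{"text": instructions}],
        messages=[{"role": "user", "content": [{"text": purchase}]}],
        inferenceConfig={"maxTokens": 4096},
    )
    blocks = response["output"]["message"]["content"]
    text = "".join(block["text"] for block in blocks if "text" in block)

    try:
        result = json.loads(text)
    except json.JSONDecodeError:
        result = None

    # Fail safe: malformed or unexpected replies go to a person.
    if not isinstance(result, dict) or result.get("verdict") not in VERDICTS:
        return {"verdict": "needs_review", "guidance": "Ask your finance team."}
    return result
```

Because the policy travels as plain text, updating it means replacing a document rather than editing a rule set.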

Transforming finance operations through intelligent automation

Brex's AI updates save time for both finance teams and employees. Brex now automates 60% of expenses, and auto-generated receipts and expense documentation save customers about 73,600 hours per month.

These gains add up financially: customers collectively save $56.5 million in salary costs each year. For an individual finance team, auto-generated receipts and documentation save an average of $21,500 in salary costs and 204 hours per year.

Beyond time and cost savings, Brex's AI-driven approach creates a more effective compliance environment. While the industry standard for expense compliance hovers around 70%, Brex customers achieve a 94% compliance rate. This is possible through AI-driven anomaly detection that reviews 100% of transactions and identifies out-of-policy spend at the line-item level.
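
The case study does not describe how Brex's detection works, so the sketch below swaps in a simple statistical stand-in, the modified z-score (based on the median and the median absolute deviation), to show what reviewing at the line-item level means. The names LineItem and flag_items, the blocked category, the 3.5 cutoff, and the sample amounts are all assumptions.

```python
import math
from dataclasses import dataclass
from statistics import median


@dataclass(frozen=True)
class LineItem:
    """Hypothetical receipt line."""
    category: str
    amount: float


def modified_z(amount: float, history: list) -> float:
    """Distance from the median, scaled by the median absolute deviation."""
    center = median(history)
    mad = median(abs(x - center) for x in history)
    if mad == 0:
        # No spread in the history: any deviation counts as extreme.
        return 0.0 if amount == center else math.copysign(math.inf, amount - center)
    return 0.6745 * (amount - center) / mad


def flag_items(items, history, blocked, cutoff=3.5):
    """Hypothetical helper: return (index, reason) for each flagged line."""
    flags = []
    for i, item in enumerate(items):
        if item.category in blocked:
            flags.append((i, f"out-of-policy category: {item.category}"))
        elif item.category in history:
            # Only unusually high amounts are flagged.
            if modified_z(item.amount, history[item.category]) > cutoff:
                flags.append((i, f"unusually high for {item.category}"))
    return flags


# Assumption: invented amounts and an invented blocked category.
past = {"meals": [18, 22, 25, 20, 30, 24]}
receipt = [LineItem("meals", 26), LineItem("meals", 140), LineItem("alcohol", 12)]
flags = flag_items(receipt, past, blocked={"alcohol"})
print(flags)
# [(1, 'unusually high for meals'), (2, 'out-of-policy category: alcohol')]
```

Checking each line separately catches a small out-of-policy item that a check on the receipt total alone would miss.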

"Our goal is to empower employees to spend with confidence knowing that they are making appropriate business purchases without needing to be a finance expert," said Horn. "Let's be honest—almost no one reads their company's spend policy from cover to cover. AI can transform this experience by providing contextual guidance at the right moment, before the spending occurs. Instead of flagging violations after the fact, we can proactively guide employees with relevant policy information exactly when they need it."

This approach enables finance teams to focus on exceptions rather than reviewing everything, creating a trust-based system that scales. Foster said, "We would rather have people review by exception rather than review as the default."
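
Review by exception comes down to a routing rule: approve clear-cut expenses automatically and send the rest to a person, along with the reason. A minimal sketch follows; the function route, its inputs, and both thresholds are hypothetical and do not come from Brex.

```python
def route(verdict: str, confidence: float, flags: list, amount: float,
          min_confidence: float = 0.9, max_auto_amount: float = 500.0) -> tuple:
    """Hypothetical router: return (queue, reason) for one expense."""
    # Assumption: both default thresholds are invented for illustration.
    if flags:
        return "human_review", "; ".join(flags)
    if verdict != "allowed":
        return "human_review", f"policy verdict: {verdict}"
    if confidence < min_confidence:
        return "human_review", "low confidence"
    if amount > max_auto_amount:
        return "human_review", "above auto-approval limit"
    # No exception applied, so nobody needs to look at it.
    return "auto_approve", "clear-cut"


print(route("allowed", 0.97, [], 42.0))  # ('auto_approve', 'clear-cut')
print(route("allowed", 0.60, [], 42.0))  # ('human_review', 'low confidence')
```

Returning the reason with the queue gives reviewers the context for why their action is required.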

Building an AI-first future for finance operations

Brex is working closely with Anthropic and AWS to expand its Claude-powered spend management capabilities. Its vision extends beyond simple automation to a model in which AI guides finance operations.

"Like many companies, we're enhancing our existing workflows by adding AI capabilities," said Horn. "But the future we're building toward is more transformative—where customers won't need to navigate our traditional interface at all. Instead, they'll simply have conversations with an AI that understands their needs and handles the financial operations automatically. For example, having a deep understanding of the company’s policies and SOPs so that all review and audit actions for clear-cut spend cases can be fully automated, escalating only the grey areas to humans for judgment calls."

This collaboration with Anthropic and AWS aligns with Brex's belief that as AI advances, differentiation in spend management will shift from software features to areas where Brex excels: compliance expertise, partnerships, and intelligent automation.

"As AI makes software development more accessible, technical features alone won't differentiate solutions," said Horn. "What will really matter is our expertise in compliance and our strategic collaborations—things AI can't replicate. Those are exactly the areas where Brex excels, and why we'll continue to lead in spend management."