Case study | Claude Platform

Brian Impact Foundation powers their search for the next generation of social innovators with Claude

Industry:
Professional services, Beneficial Deployments
Company size:
Small
Product:
Claude Platform
Location:
Asia Pacific

100x more candidates reviewed with Claude: 20,000 vs. 200

3x more reviews per candidate for thorough evaluation

Brian Impact Foundation, a nonprofit focused on using technology to solve social problems, used Claude to review 100x more candidates than it did the year before. This allowed the team to consider a much larger pool of innovators and create a more equitable process for identifying fellowship candidates.

Large impact, small team

In 2021, Kakao founder Brian Beom-su Kim pledged to give more than half his $8.9 billion net worth to social causes. He launched Brian Impact Foundation to support individuals and organizations using technology — especially AI — to solve social problems. Today, Brian Impact Foundation awards grants to nonprofit organizations and supports individual innovators through fellowships.

But like most nonprofits, the foundation operates with a lean team. Just 13 people manage millions of dollars in grants. “Even though you try your best to go through every candidate in a very equitable way, you run out of time and resources,” says Soomin Syd Kim, project director at Brian Impact Foundation.

Generative AI as a lever for scale

Soomin’s team turned to generative AI to help the organization expand its fellowship applicant pool and assess each candidate more thoroughly. They built a platform called the Benevolence Enhancing Expert System, or BEES, which uses Claude to turn massive amounts of data into easy-to-read summaries of potential fellows.

“Most of the data we use in the philanthropy sector is unstructured, so it is perfect for GenAI and large language models,” Soomin says, noting that investors performing due diligence face a similar problem.

When selecting an LLM, she was drawn to Anthropic’s focus on safety, as well as Claude’s capabilities. “Claude’s long context window was significant for us because we process a lot of news articles,” she says.

Accelerating application review with Claude

The team uses BEES for two tasks: identifying prospective fellowship candidates and reviewing fellowship applications.

BEES first gathers diverse types of data related to social problems and innovation from the open web. It sends the raw data to Claude, which extracts information about potential candidates, summarizes the contents, and analyzes the quality, structure, and type of the data. Claude then takes only the information that meets a certain quality threshold and organizes it according to the criteria the foundation uses to assess applicants.
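
One way to picture this extract, filter, and organize flow is the minimal sketch below. It is an illustration under stated assumptions, not the BEES implementation: the prompts, JSON field names, criteria, 0.7 threshold, and sample documents are all hypothetical, and the model call is replaced by a stub function so the example runs offline.

```python
import json
from collections import defaultdict
from typing import Callable

# Assumptions: hypothetical criteria, threshold, prompts, and JSON fields.
CRITERIA = ("social_impact", "use_of_technology")
QUALITY_THRESHOLD = 0.7
EXTRACT_PROMPT = (
    "Return JSON with keys candidate, summary, doc_type, and quality "
    "(0 to 1) for this document:\n"
)
ORGANIZE_PROMPT = (
    f"Return JSON mapping each of {', '.join(CRITERIA)} "
    "to the relevant summaries below:\n"
)


def build_profiles(docs: list[str], ask: Callable[[str], str]) -> dict:
    """Extract a record per document, drop low-quality ones, organize the rest."""
    by_candidate = defaultdict(list)
    for doc in docs:
        # Pass 1: extract the candidate, summarize, and rate the document.
        record = json.loads(ask(EXTRACT_PROMPT + doc))
        if record["quality"] >= QUALITY_THRESHOLD:
            by_candidate[record["candidate"]].append(record["summary"])

    # Pass 2: arrange each candidate's surviving summaries by criterion.
    return {
        name: json.loads(ask(ORGANIZE_PROMPT + "\n".join(summaries)))
        for name, summaries in by_candidate.items()
    }


# Hypothetical canned replies, keyed by document text.
CANNED = {
    "news article": {"candidate": "Candidate A", "summary": "Runs an AI tutoring nonprofit.",
                     "doc_type": "news", "quality": 0.9},
    "forum post": {"candidate": "Candidate B", "summary": "Unverified mention.",
                   "doc_type": "forum", "quality": 0.3},
}


def stub_model(prompt: str) -> str:
    """Stand-in for a model call; it does no real analysis."""
    if prompt.startswith(EXTRACT_PROMPT):
        return json.dumps(CANNED[prompt[len(EXTRACT_PROMPT):]])
    # The stub simply lists every summary under every criterion.
    summaries = prompt[len(ORGANIZE_PROMPT):].split("\n")
    return json.dumps({criterion: summaries for criterion in CRITERIA})


profiles = build_profiles(["news article", "forum post"], stub_model)
print(sorted(profiles))  # ['Candidate A']
```

In this sketch the quality filter sits between the two passes, so the low-scoring forum post never reaches the organizing step. A production version would also need to validate the model's JSON and merge different spellings of the same person's name.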

The results are surfaced in a custom web app that makes it easy for reviewers to see everything gathered about a prospective candidate or applicant that might help Brian Impact Foundation understand that person’s work as an innovator.

Previously, reviewers had to conduct laborious manual searches to gather information about each prospective fellow; BEES now gathers it for them. “This is really huge in terms of improving efficiency in resource allocation,” Soomin says.

How Claude drove a 100x increase in candidates

Before adopting Anthropic’s foundation models, Brian Impact Foundation relied on members of its expert network to recommend fellowship candidates. The team knew it might be missing innovators who could benefit from the foundation’s support, but it simply didn’t have the time or resources to broaden the search.

Last year, with Claude, the team reviewed over 20,000 candidates, one hundred times as many as the previous year.

Claude also accelerates the process of reviewing fellowship applications, enabling the team to study every applicant deeply and select fellows based on the most thorough review possible. “We tripled the number of reviews for each candidate,” Soomin says.

With Claude, Brian Impact Foundation can be confident that it’s supporting the most deserving social innovators without diverting resources away from its core mission: creating positive change.

“Partnering with Anthropic has helped our team of 13 discover a larger number of fellowship applications and review every application more thoroughly. This enables us to increase equity in our fellowship application process, strengthening our mission to support innovators using technology to make the world a better place.”

- Soomin Syd Kim, Project Director at Brian Impact Foundation