Case Study

Speeding up new medicine discovery

Results

  • 30,000+: Employees with Claude access (the entire workforce)
  • Dozens: Internal data sources connected via MCP integrations, with thousands more under consideration
  • ~2 mo → ~5 min: Time to answer a real-world evidence question

Background

Bristol Myers Squibb (BMS) is one of the world’s largest pharmaceutical companies. Over decades, it has amassed one of the deepest scientific archives in the industry, spanning research, clinical, manufacturing, and commercial data. BMS wanted to connect its people, systems, and institutional knowledge across its entire value chain, from early drug discovery through manufacturing quality and commercial operations, and so unlock data and expertise long trapped in the disconnected systems that define biopharma today. The company began using Claude in 2023, selecting Anthropic’s models for their large context windows and high-quality reasoning.

Impact

In May 2026, BMS selected Claude Enterprise as its company-wide AI platform for its agentic capabilities, security posture for regulated environments, and rapid pace of innovation. BMS first rolled out Claude Code to its developers and data scientists worldwide, now more than 3,000 strong. This freed them from building and maintaining their own orchestration and agent infrastructure so they could focus on new products. Along the way, BMS codified its design patterns and technical stack into Claude Code through Skills and Model Context Protocol (MCP) integrations, improving output consistency and accelerating developer onboarding. The company is now exploring how to extend this model to help scientists, manufacturing teams, and sales representatives ramp up faster and focus on higher-value work. As adoption of Claude Code grew, BMS expanded its rollout, and it now plans to bring Claude Cowork to all 30,000+ employees.

BMS is embedding Claude into the work of bringing medicines from research to patients. Across the company, the goal is to make decades of siloed data instantly accessible and actionable, no matter where it lives or which function owns it. With Claude, researchers can query and analyze company data directly instead of relying on dashboards built by internal teams. Claude now works across the 30 to 40 external medical records and claims databases BMS subscribes to: a real-world data question that once took up to two months to answer now takes five minutes or less. Scientists connect lab notebooks and past studies to find drug discovery opportunities and to pursue investigations faster and across a broader span of data.

BMS’s teams are already exploring how Anthropic’s newly announced Claude Science can help the company move faster in early-stage discovery. That same spirit of exploration extends beyond the lab: operations teams are beginning to query HR software and IT service management systems in plain language, without relying on engineering teams.

Each model generation widens the scope of work that BMS entrusts to Claude. With Claude Opus, the company’s experts treat Claude as a PhD-level advisor and thought partner, and several new use cases are under evaluation. Looking ahead, BMS is considering how it might apply Claude’s most powerful available models to autonomous task work with a human in the loop. For example, an employee could hand Claude a task such as resolving an HR or IT request that spans several systems, or connecting lab notebooks and past studies to find new avenues for drug discovery. Claude would then reason through which internal systems to use and how to structure the work, drawing on the company’s library of MCP integrations.
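
One way to picture this human-in-the-loop pattern is the minimal sketch that follows. It is an illustration, not BMS’s design or the MCP API. It assumes the model has already produced a multi-system plan, that plain functions stand in for MCP integrations, and that a person approves only the steps that change data. All names (Step, run_plan, the "hr" and "itsm" connectors, and the sample requests) are hypothetical.

```python
from dataclasses import dataclass
from typing import Callable


@dataclass(frozen=True)
class Step:
    """One action in a model-proposed plan (hypothetical structure)."""
    system: str   # which internal system to call
    request: str  # what to ask that system to do
    writes: bool  # True if the step changes data


def run_plan(
    plan: list[Step],
    connectors: dict[str, Callable[[str], str]],
    approve: Callable[[Step], bool],
) -> list[tuple[str, str]]:
    """Run steps in order, asking a human before any step that writes."""
    # Reject the whole plan up front if it names an unregistered system.
    unknown = [step.system for step in plan if step.system not in connectors]
    if unknown:
        raise ValueError(f"no connector for: {unknown}")

    log = []
    for step in plan:
        # Assumption: read-only steps run unattended, writes need sign-off.
        if step.writes and not approve(step):
            log.append((step.system, "declined by reviewer"))
            break  # later steps may depend on this one, so stop here
        log.append((step.system, connectors[step.system](step.request)))
    return log


# Hypothetical stand-ins for MCP integrations.
connectors = {
    "hr": lambda request: f"hr ok: {request}",
    "itsm": lambda request: f"itsm ok: {request}",
}

# Hypothetical plan for a request that spans HR and IT systems.
plan = [
    Step("hr", "look up new team", writes=False),
    Step("itsm", "grant shared drive access", writes=True),
]

# The lambda stands in for a reviewer who approves the write step.
print(run_plan(plan, connectors, approve=lambda step: True))
```

Gating only the write steps is one possible balance between speed and oversight; a regulated environment might instead require review of the full plan before anything runs.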

“Most enterprise AI stops at the chatbot. The real prize is the untapped value still trapped behind decades of data silos… Anthropic’s Claude gives us the agentic capabilities, pace of innovation, and security necessary to connect our systems.”
Greg Meyers, EVP and Chief Digital and Technology Officer, Bristol Myers Squibb