Case study | Claude Platform

How Bubble powers an AI agent that turns prompts into production apps with Claude

Industry: Software
Company size: Startup
Location: North America

~30% increase in user satisfaction

With the Claude-powered AI editing agent, compared to the previous model provider

2x first-week user activation rate

After launching the Claude-powered AI app generator

Bubble is a no-code AI app development platform with more than six million users who’ve built more than seven million web and native mobile apps. Its Claude-powered AI agent builds in Bubble’s visual development language, so users can move between AI chat and visual editing to launch and scale applications.

With Claude, Bubble:

  • Doubled first-week activation rate and first-month retention after launching the Claude-powered AI app generator
  • Increased user satisfaction with the AI editing agent by ~30% compared to the previous model provider, with positive feedback rates rising from ~70% to ~90%
  • Adopted Claude Code across the majority of the engineering team, with all new hires now onboarded to it on day one
  • Reduced inference costs while maintaining app generation quality
  • Shipped backlog items previously not worth the effort, including a frontend migration from jQuery to SolidJS

The challenge

Closing the gap between first prompt and first app

Bubble has always believed that the best way for non-coders to build apps is to speak to a computer in their own language, not in code. But before AI, visual development languages took significant time to learn, and new users often churned before things clicked.

“The #1 business challenge we solved was showing value to users faster,” said Zachary Tessler, AI Engineering Lead at Bubble. The team started with a page generator, then built a Claude-powered AI app generator that created full working apps from prompts. The results were immediate: first-week activation doubled, and twice as many users were still active at the end of their first month.

But generating a complete app in one pass wasn’t enough: to move past prototypes into real products, users needed to iterate on what the generator produced. That’s why the team built the Bubble AI Agent, a Claude-powered assistant that helps users refine and extend their apps from within the editor.

The solution

Selecting Claude for reasoning quality

Bubble’s team evaluated multiple model providers before choosing Claude, prioritizing reasoning quality, low latency, and user control. “Reasoning quality is a top consideration,” Tessler explained. “It helps a user decompose complex and potentially ambiguous requests into discrete actions that address their query.” Latency mattered because the agent needed to keep pace with users building apps in real time. And the team wanted users to stay in the driver’s seat, with the agent surfacing its plan and letting users approve changes before anything was applied.

The experience also needed to feel native. “Not a separate AI tool bolted on, but a natural extension of the way people already build on Bubble,” Tessler noted.

After switching from its previous provider to Claude, Bubble built an internal evaluation suite to benchmark each model upgrade. When the team moved to Sonnet 4.6, the model matched the output quality of larger models at lower cost and with faster response times. “The resulting apps still have all the sophistication and visual quality we were previously seeing, but with much faster responses,” Tessler said.
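
To make that kind of comparison concrete, here is a minimal sketch of how such a benchmark might be organized. It is not Bubble’s suite: the function names, the substring grader, the tolerance, and the stub models with their latency and cost numbers are all hypothetical.

```python
from dataclasses import dataclass
from statistics import mean
from typing import Callable


@dataclass
class Run:
    """Hypothetical record of a single model call."""
    output: str
    latency_s: float
    cost_usd: float


Model = Callable[[str], Run]


def benchmark(model: Model, cases: list[tuple[str, str]]) -> dict[str, float]:
    """Average quality, latency, and cost over (prompt, expected) cases."""
    runs = [(model(prompt), expected) for prompt, expected in cases]
    return {
        # Assumption: a substring match stands in for a real quality grader.
        "quality": mean(1.0 if expected in run.output else 0.0 for run, expected in runs),
        "latency_s": mean(run.latency_s for run, _ in runs),
        "cost_usd": mean(run.cost_usd for run, _ in runs),
    }


def cheapest_match(results: dict[str, dict[str, float]], tolerance: float = 0.02) -> str:
    """Return the cheapest model whose quality is within tolerance of the best."""
    best = max(r["quality"] for r in results.values())
    eligible = [name for name, r in results.items() if r["quality"] >= best - tolerance]
    return min(eligible, key=lambda name: results[name]["cost_usd"])


def stub(latency_s: float, cost_usd: float) -> Model:
    """Hypothetical model that echoes the prompt, used in place of an API call."""
    return lambda prompt: Run(f"plan: {prompt}", latency_s, cost_usd)


cases = [("add a signup form", "signup form"), ("add a task list", "task list")]
results = {
    "large": benchmark(stub(8.0, 0.10), cases),  # made-up numbers
    "small": benchmark(stub(3.0, 0.04), cases),  # made-up numbers
}
print(cheapest_match(results))  # small
```

Treating quality as a threshold rather than a score to maximize is what lets a smaller model win once it matches the larger ones.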

From chat window to working app

The Bubble AI Agent is a chat window inside the editor. Users type what they want, whether that’s a question about how Bubble works or a request to add a feature to their app. On the backend, Bubble enriches each message with context about the user’s app: its elements, data schemas, and logic. Claude also receives extensive instructions about Bubble’s visual development language and a set of Bubble-specific tools for modifying apps.
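
A rough sketch of that enrichment step, assuming the app state is available as a plain dictionary. The system prompt, the add_element tool, and the app_context tag are hypothetical stand-ins for Bubble’s internal versions. The system, tools, and messages fields mirror the Anthropic Messages API, with model and max_tokens left out because nothing is sent.

```python
import json

# Hypothetical instructions; the real ones are far more extensive.
SYSTEM = "You edit apps built in a visual development language. Use the provided tools to propose changes."

# Hypothetical app-editing tool, described with a JSON Schema.
TOOLS = [
    {
        "name": "add_element",
        "description": "Add a UI element to a page of the app.",
        "input_schema": {
            "type": "object",
            "properties": {"page": {"type": "string"}, "kind": {"type": "string"}},
            "required": ["page", "kind"],
        },
    }
]


def build_request(user_message: str, app: dict) -> dict:
    """Combine the chat message with app context, instructions, and tools."""
    # Keep only the three kinds of context: elements, data schemas, and logic.
    context = {key: app.get(key, []) for key in ("elements", "data_schemas", "logic")}
    content = f"<app_context>\n{json.dumps(context, indent=2)}\n</app_context>\n\n{user_message}"
    return {
        "system": SYSTEM,
        "tools": TOOLS,
        "messages": [{"role": "user", "content": content}],
    }


app = {"elements": ["signup_button"], "data_schemas": ["User"], "logic": []}
request = build_request("Add a login form to the home page", app)
```

Rebuilding the context on every message means the model also sees changes the user made by hand between chat turns.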

The agent proposes changes, the user approves them, and the edits are applied. Users move fluidly between chatting with the agent and editing their app with Bubble’s point-and-click tools. The agent can access broad editor functionality, from the built-in issue checker (similar in spirit to a type-checker on source code) to the full range of Bubble components and workflows, so it can generate complete user interfaces, data schemas, and executable logic, all visually editable afterward.
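
The propose, approve, and apply cycle can be sketched as follows. The edit format, the single issue rule, and the choice to run the check on a draft before asking for approval are assumptions for illustration, not a description of Bubble’s editor.

```python
import copy
from typing import Callable


def find_issues(app: dict) -> list[str]:
    """Hypothetical issue check: flag workflows triggered by a missing element."""
    return [
        f"workflow references missing element: {wf['trigger']}"
        for wf in app["workflows"]
        if wf["trigger"] not in app["elements"]
    ]


def review(app: dict, edits: list[dict], approve: Callable[[list, list], bool]) -> dict:
    """Apply edits to a draft and keep the draft only if the user approves."""
    draft = copy.deepcopy(app)  # the live app is never modified in place
    for edit in edits:
        # Assumption: every edit appends one value to a named section.
        draft[edit["section"]].append(edit["value"])
    return draft if approve(edits, find_issues(draft)) else app


app = {"elements": ["header"], "workflows": []}
edits = [
    {"section": "elements", "value": "save_button"},
    {"section": "workflows", "value": {"trigger": "save_button"}},
]

# Stand-in for the user: approve only when the draft has no issues.
updated = review(app, edits, lambda proposed, issues: not issues)
print(updated["elements"])  # ['header', 'save_button']
```

Because the edits land on a copy, rejecting a plan leaves the app exactly as it was.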

“Our agent is built in LangChain and LangGraph, so migrating from other models over to the Claude API itself was a minimal amount of work,” Tessler added. The bigger investment was the evaluation suite, which tests each model swap for quality, latency, and cost to make sure nothing regresses.
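
One plausible way to express that check is a small regression gate over the three metrics. The metric names, the 5% tolerance, and the sample values are hypothetical and do not reflect Bubble’s thresholds or results.

```python
# Direction of each metric: True means higher is better.
METRICS = {"quality": True, "latency_s": False, "cost_usd": False}


def regressions(baseline: dict, candidate: dict, tolerance: float = 0.05) -> list[str]:
    """List metrics that got worse by more than the relative tolerance (assumed 5%)."""
    failed = []
    for metric, higher_is_better in METRICS.items():
        # Assumption: baseline values are positive.
        change = (candidate[metric] - baseline[metric]) / baseline[metric]
        improvement = change if higher_is_better else -change
        if improvement < -tolerance:
            failed.append(metric)
    return failed


# Made-up numbers: faster, about the same quality, but 20% more expensive.
baseline = {"quality": 0.90, "latency_s": 8.0, "cost_usd": 0.10}
candidate = {"quality": 0.89, "latency_s": 3.0, "cost_usd": 0.12}
print(regressions(baseline, candidate))  # ['cost_usd']
```

Checking each metric separately keeps a large gain in one area from hiding a loss in another.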

The outcome

Cleared backlogs and a growing builder ecosystem

After switching to Claude, user satisfaction with AI-driven edit requests increased by approximately 30%, with positive feedback rates climbing from roughly 70% to 90%. Latency improvements and better component and UI generation quality both contributed.
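
The two figures line up if the satisfaction gain is read as a relative change in the positive feedback rate, which is an assumption about how it was calculated. Using the rounded rates:

$$
\frac{0.90 - 0.70}{0.70} \approx 0.29
$$

On that reading, a rise of about 20 percentage points corresponds to a relative increase of roughly 30%.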

Internally, Claude Code has changed how Bubble’s engineering team thinks about what’s worth building. The majority of engineers use it, and all new hires are now onboarded to it on day one. “It’s less about things we couldn’t do and more about things that weren’t worth attempting before,” said Zoe Lapomme, Engineering Manager. “The effort-to-reward ratio has shifted significantly.”

The Notes panel and style variables subtab in the Bubble editor, for instance, had been sitting in the backlog because the migration work was hard to justify. Using Claude Code to move the frontend from jQuery to SolidJS and implement new designs lowered the bar enough that the team shipped both. Onboarding has shifted too: bringing new engineers and contractors up to speed on an unfamiliar codebase is meaningfully faster. “Everyone’s had Claude Code from the start, but it’s hard to imagine doing it the old way now,” Tessler said.

Beyond Bubble’s own product, builders in the ecosystem are shipping Claude-powered apps through the platform: chatbots, content generation tools, and document analysis workflows. Agency partners are building Claude-powered templates and plugins that other Bubble users can deploy, so adoption compounds. Claude API integrations have trended upward over the past year, with Q1 2026 the strongest quarter to date.

Looking ahead, Bubble is integrating its app debugging tools with Claude so users can fix logic bugs directly. It is also adding multimodal features, such as sharing app screenshots to iterate on generated UIs. “A Bubble user can connect to the Anthropic API, design a full conversational UI, and ship a Claude-powered product in hours rather than weeks,” said Theo Goldberg, Partnerships Lead. “The compound effect across six million builders is what excites us most.”
