bunq is Europe’s second-largest neobank, built to serve people and businesses with an international lifestyle. Founded in 2012 by Ali Niknam, bunq empowers 20 million users across Europe to spend, save, budget, and invest through a single user-friendly app.
bunq selected Claude after extensive A/B testing showed it consistently excelled at the complex planning their support scenarios require. Failed payment investigations, for instance, involve checking cards, accounts, balances, and transactions in a precise sequence. Claude reasoned through these multi-step problems better than the other models tested while maintaining the precision bunq’s agentic workflows need. “When we benchmarked the best models, Claude came out on top,” explains bunq’s Machine Learning Engineering Lead.
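One way a benchmark might score this kind of planning is to check whether a model’s proposed steps cover every required check in the right order. This is a minimal sketch, not bunq’s benchmark: the step names, the scoring rule, and the sample plans are all assumptions made up for illustration.

```python
# Assumption: hypothetical step names, mirroring the sequence in the text.
EXPECTED_STEPS = ["card", "account", "balance", "transaction"]


def in_required_order(plan, expected=EXPECTED_STEPS):
    """Return True if all expected steps appear in order (extra steps allowed)."""
    remaining = iter(plan)
    # `in` consumes the iterator, so each step must come after the previous match.
    return all(step in remaining for step in expected)


def pass_rate(plans):
    """Return the share of plans that follow the required order."""
    return sum(in_required_order(plan) for plan in plans) / len(plans)


# Assumption: made-up plans, not real model output.
sample_plans = [
    ["card", "account", "limits", "balance", "transaction"],  # extra step, valid
    ["account", "card", "balance", "transaction"],            # wrong order
]
print(pass_rate(sample_plans))  # 0.5
```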
With Claude, bunq:
- Investigates complex banking issues autonomously, planning and executing multi-step investigations for failed payments, transaction disputes, and account issues
- Processes documents instantly, using image recognition to handle receipts and automate document verification
- Enables real-time multilingual support as the first bank to launch speech-to-speech AI translation, allowing users to speak with support agents in their native language
- Powers rapid onboarding by automating the verification steps behind 5-minute account opening
- Generates precise structured outputs, such as the error-free JSON that backend automations depend on
The problem: Complex banking queries at massive scale
Banking support isn’t simple. A single failed payment query might require checking the card status, verifying account details, confirming the available balance, and analyzing the transaction itself, all while maintaining security and accuracy. With 20 million users across Europe speaking different languages and bringing different banking needs, traditional support models couldn’t scale.
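Those four checks can be pictured as an ordered sequence that stops at the first problem it finds. In this minimal sketch, the Case fields, the pass conditions, and the stop-at-first-failure rule are hypothetical; they are not drawn from bunq’s systems.

```python
from dataclasses import dataclass


@dataclass
class Case:
    # Assumption: hypothetical fields standing in for real banking lookups.
    card_active: bool
    account_verified: bool
    balance_cents: int
    amount_cents: int
    transaction_flagged: bool


# The checks run in list order: card, account, balance, transaction.
CHECKS = [
    ("card", lambda c: c.card_active),
    ("account", lambda c: c.account_verified),
    ("balance", lambda c: c.balance_cents >= c.amount_cents),
    ("transaction", lambda c: not c.transaction_flagged),
]


def investigate(case):
    """Return the first failing check plus the checks that passed before it."""
    passed = []
    for name, check in CHECKS:
        if not check(case):
            return {"failed": name, "passed": passed}
        passed.append(name)
    return {"failed": None, "passed": passed}


# A EUR 75.00 payment against a EUR 20.00 balance.
result = investigate(Case(True, True, 2000, 7500, False))
print(result)  # {'failed': 'balance', 'passed': ['card', 'account']}
```

Recording the checks that passed lets the reply tell the user what was ruled out as well as what went wrong.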
bunq needed more than a chatbot. They needed an intelligent system that could reason through complex, multi-step investigations while producing the precise structured outputs their automations required. A single JSON formatting error could break entire workflows. The challenge was finding an AI model that combined sophisticated reasoning with absolute precision.
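A small example shows how little it takes to break such a workflow: one stray comma makes an otherwise correct answer unparseable. This sketch assumes a hypothetical three-field schema and a fallback that escalates to a human agent; neither comes from bunq.

```python
import json

# Assumption: hypothetical schema and action names.
REQUIRED_FIELDS = {"ticket_id": str, "action": str, "resolved": bool}
ALLOWED_ACTIONS = {"explain", "retry_payment", "escalate"}


def parse_output(raw):
    """Parse model output, raising ValueError if it does not match the schema."""
    data = json.loads(raw)  # json.JSONDecodeError is a subclass of ValueError
    if not isinstance(data, dict) or set(data) != set(REQUIRED_FIELDS):
        raise ValueError("unexpected fields")
    for field, expected_type in REQUIRED_FIELDS.items():
        if not isinstance(data[field], expected_type):
            raise ValueError(f"wrong type for {field}")
    if data["action"] not in ALLOWED_ACTIONS:
        raise ValueError("unknown action")
    return data


def next_action(raw):
    """Return the requested action, or escalate when the output is unusable."""
    try:
        return parse_output(raw)["action"]
    except ValueError:
        return "escalate"  # Assumption: hand off to a human instead of crashing.


valid = '{"ticket_id": "T-1", "action": "explain", "resolved": true}'
trailing_comma = '{"ticket_id": "T-1", "action": "explain", "resolved": true,}'
print(next_action(valid))           # explain
print(next_action(trailing_comma))  # escalate
```

A guard like this keeps the automation safe, but each rejected output is a ticket that goes unautomated, which is why the model’s formatting precision still matters.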
Building an intelligent banking assistant
“From the very beginning, our goal with AI has been simple: make life easy for our users,” says bunq’s Machine Learning Engineering Lead. “To do that at scale, we built agentic workflows where AI works hand-in-hand with code to solve problems.”
The transformation began in 2023 with the launch of Finn, a conversational assistant that helps users search their finances and navigate the app. But bunq’s vision went far beyond basic assistance. They built a multi-agent system that could securely act on users’ behalf when asked to, investigating issues, processing documents, and executing complex banking operations.
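In outline, such a system might route each task to a specialist agent and refuse to act unless the user asked for it. The sketch below is an assumption about the general shape only: the agent names, the Task fields, and the consent flag are hypothetical, and the agents are stubs rather than model calls.

```python
from dataclasses import dataclass


@dataclass
class Task:
    kind: str                     # Assumption: selects the specialist agent.
    detail: str
    user_requested: bool = False  # Assumption: set only on an explicit request.


# Stub agents; real ones would call a model and backend tools.
def investigation_agent(task):
    return f"investigated: {task.detail}"


def document_agent(task):
    return f"processed: {task.detail}"


def operations_agent(task):
    return f"executed: {task.detail}"


AGENTS = {
    "investigate": investigation_agent,
    "document": document_agent,
    "operate": operations_agent,
}


def dispatch(task):
    """Run the matching agent, but only for tasks the user asked for."""
    if not task.user_requested:
        raise PermissionError("no user request for this task")
    return AGENTS[task.kind](task)


print(dispatch(Task("document", "receipt", user_requested=True)))  # processed: receipt
```

Placing the consent check in ordinary code, outside the agents, means it applies no matter what a model proposes.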
In 2024, bunq became the first bank to launch real-time speech-to-speech AI translation, a breakthrough that exemplified their approach to making banking accessible. Users could now speak to support agents in their native language, with Finn translating in real time. Combined with an app translated into 38 languages, this broke down barriers that had long excluded millions from modern banking services.
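One common way to build speech-to-speech translation is a cascade that transcribes, translates, and then synthesizes each utterance as it arrives. Whether Finn works this way is not stated, so the cascade is an assumption, and the three stage functions in this sketch are hypothetical stubs that treat UTF-8 bytes as stand-in audio.

```python
# Assumption: a one-entry phrase table replaces a real translation model.
PHRASES = {("nl", "en"): {"mijn pas is geblokkeerd": "my card is blocked"}}


def transcribe(audio):
    return audio.decode("utf-8")  # Stub for speech-to-text.


def translate(text, source, target):
    return PHRASES[(source, target)][text]  # Stub for machine translation.


def synthesize(text):
    return text.encode("utf-8")  # Stub for text-to-speech.


def relay(utterances, source, target):
    """Yield translated audio per utterance, without waiting for the call to end."""
    for audio in utterances:
        yield synthesize(translate(transcribe(audio), source, target))


heard_by_agent = list(relay([b"mijn pas is geblokkeerd"], "nl", "en"))
print(heard_by_agent)  # [b'my card is blocked']
```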
Implementation was swift. Thanks to bunq’s in-house LLM router, which manages different models, providers, and configurations, adding Claude took just days. “Our internal benchmarks and LLM router made it easy to test and integrate quickly,” the team notes. “The Anthropic team was always on hand to support us, from optimizing prompts to scaling up capacity.”
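A router shortens integration because application code asks for a task, not a specific model, so adding a model is mostly a matter of registration and configuration. Here is a minimal sketch of that idea; the class, provider and model names, and fallback behavior are hypothetical and do not describe bunq’s router.

```python
from dataclasses import dataclass


@dataclass(frozen=True)
class ModelConfig:
    provider: str  # Assumption: key into the router's provider registry.
    model: str


class Router:
    """Hypothetical router mapping tasks to an ordered list of model configs."""

    def __init__(self):
        self.providers = {}
        self.routes = {}

    def add_provider(self, name, call):
        self.providers[name] = call

    def set_route(self, task, *configs):
        self.routes[task] = configs  # First config is preferred.

    def complete(self, task, prompt):
        for config in self.routes[task]:
            try:
                return self.providers[config.provider](config, prompt)
            except ConnectionError:
                continue  # Assumption: fall back to the next config.
        raise RuntimeError(f"no provider available for {task}")


# Stub provider that echoes its input instead of calling a real API.
def echo_provider(config, prompt):
    return f"{config.model}: {prompt}"


router = Router()
router.add_provider("provider_a", echo_provider)
router.set_route("support", ModelConfig("provider_a", "model-1"))
print(router.complete("support", "hello"))  # model-1: hello

# Adding a new model leaves the calling code unchanged.
router.add_provider("provider_b", echo_provider)
router.set_route(
    "support",
    ModelConfig("provider_b", "model-2"),
    ModelConfig("provider_a", "model-1"),
)
print(router.complete("support", "hello"))  # model-2: hello
```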
The outcome: approximately 80% automation with instant account access
The results show gains in support automation, engineering productivity, and onboarding speed. With Claude’s advanced reasoning, bunq’s automated resolution rate improved by 8%, bringing total automation to over 80% of all support tickets. Users get faster, more reliable answers without waiting in queues or navigating complex phone trees.
The impact extends beyond user support. Engineering productivity improved immediately with Claude Code: new developers now contribute meaningful code after 16 hours instead of 40, a 60% reduction in ramp-up time that accelerates product delivery across the organization. “This combination made implementation seamless and much faster than we’d experienced with other models,” the team reports.
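As a quick check, the 60% figure follows from the two reported times, assuming the reduction is measured against the original 40 hours; the symbols are labels introduced here.

$$\frac{t_{\text{before}} - t_{\text{after}}}{t_{\text{before}}} = \frac{40 - 16}{40} = \frac{24}{40} = 0.60$$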
Most importantly, bunq has redefined what banking can be. Account opening that once took days with paperwork and branch visits now takes 5 minutes. “We hear from new users all the time that they’re amazed at how quick and seamless the experience is,” says the ML Engineering Lead. “For them, it’s not just about speed, it’s about freedom. Instead of waiting days or visiting a branch, they’re up and running in minutes.”
Looking ahead, bunq sees enormous potential to expand Finn’s capabilities. The team envisions users simply asking Finn to “set aside 20% of my income for taxes” or “move €50 from my main account to my vacation savings” and having it done instantly.
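Requests like these could be handled by having the model turn the sentence into a structured intent while ordinary code does the arithmetic and moves the money. This is a sketch under that assumption: the intent format, account names, and balances are hypothetical, and the intents are written by hand rather than produced by a model.

```python
def apply_intent(intent, balances, income_cents=0):
    """Return new balances after applying a hypothetical structured intent."""
    if intent["type"] == "set_aside":
        # Integer cents avoid floating-point error; // rounds down to a whole cent.
        amount = income_cents * intent["percent"] // 100
    elif intent["type"] == "transfer":
        amount = intent["amount_cents"]
    else:
        raise ValueError("unknown intent")
    source, target = intent["from"], intent["to"]
    if not 0 < amount <= balances[source]:
        raise ValueError("invalid amount or insufficient funds")
    updated = dict(balances)  # Copy so the input is left untouched.
    updated[source] -= amount
    updated[target] = updated.get(target, 0) + amount
    return updated


# Assumption: made-up balance and income of EUR 3,000.00.
balances = {"main": 300000}

# "move EUR 50 from my main account to my vacation savings"
move = {"type": "transfer", "amount_cents": 5000, "from": "main", "to": "vacation"}
balances = apply_intent(move, balances)

# "set aside 20% of my income for taxes"
taxes = {"type": "set_aside", "percent": 20, "from": "main", "to": "taxes"}
balances = apply_intent(taxes, balances, income_cents=300000)
print(balances)  # {'main': 235000, 'vacation': 5000, 'taxes': 60000}
```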
“We’re just scratching the surface of what AI can do for banking,” the team explains. “Anthropic’s focus on trust, safety, and reasoning aligns perfectly with bunq’s mission to make life easy without ever compromising security.”