Case study | Claude Platform

Campfire accelerates accounting with Claude

Industry: Financial services
Company size: Small
Product: Claude Platform
Location: North America

3-day reduction in monthly close time
90% reduction in bank reconciliation time

Campfire, a modern accounting software provider for high-growth tech companies, uses Claude to automate complex accounting tasks and shorten the monthly close. Its Claude-powered platform covers invoicing, billing, revenue accounting, financial statements, and conversational reporting.

With Claude, Campfire achieved:

  • 3-day reduction in customers’ monthly close time
  • 90% reduction in bank reconciliation time
  • 50% reduction in reporting time
  • Streamlined integration of data analysis and automated task execution

Making accounting work strategic, not tedious

Traditional accounting software had reached the limits of rule-based automation, leaving accounting teams bogged down by manual tasks. To maximize customer impact, Campfire prioritized AI projects based on usage data and the time customers spent in its software. The goal was to use AI to give customers a faster monthly close without sacrificing accuracy or auditability.
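One simple way to picture this kind of prioritization is to rank candidate workflows by the total customer hours that automation might save. The sketch below is an illustration only, not Campfire’s actual method: the scoring formula, the Workflow fields, the rank_workflows helper, and all of the numbers are hypothetical.

```python
from dataclasses import dataclass


@dataclass(frozen=True)
class Workflow:
    """Hypothetical usage summary for one workflow in the product."""
    name: str
    customers: int            # customers who use this workflow
    hours_per_month: float    # average time each customer spends on it
    automatable_share: float  # assumed fraction (0 to 1) that AI could take over


def hours_saved(workflow):
    # Assumed scoring rule: reach x time spent x share that can be automated.
    return workflow.customers * workflow.hours_per_month * workflow.automatable_share


def rank_workflows(workflows):
    """Return workflows ordered from largest to smallest estimated saving."""
    return sorted(workflows, key=hours_saved, reverse=True)


# Made-up figures, for illustration only.
candidates = [
    Workflow("invoicing", 150, 4, 0.6),
    Workflow("bank reconciliation", 200, 12, 0.8),
    Workflow("reporting", 300, 5, 0.5),
]

for workflow in rank_workflows(candidates):
    print(f"{workflow.name}: {hours_saved(workflow):.0f} hours/month")
```

Multiplying reach by time spent means a workflow used by fewer customers can still rank first if it consumes much more of their month.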

Why Claude stands out for financial reasoning

After evaluating multiple AI models, Campfire selected Claude for three reasons. First, Claude outperformed the alternatives in Campfire’s internal benchmarks. Second, Anthropic provided technical support and implementation blueprints that accelerated product development. Finally, Anthropic’s established reputation for trustworthiness was essential for Campfire’s security-conscious accounting and finance customers.

Campfire’s engineering team, led by CTO Paul Nichols, used Claude’s financial “recipes” API framework to deploy quickly. “Our engineering team found a lot of value in Anthropic’s ‘cookbook’ to build AI into our product,” said John Glasgow, CEO and Founder of Campfire. The framework let Campfire shape its roadmap around saving the most time for the largest number of customers.

How Claude transforms accounting workflows

Campfire integrated Claude to power key capabilities in its platform:

  • The Ember AI chat interface supports natural language queries of financial data, audit support, and flux analyses with detailed commentary. Ember explains its logic and reasoning, shows its work, and provides source data, a critical requirement for accounting professionals.
  • Automated bank reconciliation parses bank statements and identifies discrepancies.
  • Intelligent data integration merges external data with Campfire records for tasks like budget vs. actual analysis.
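To make the last two capabilities concrete, here is a minimal sketch of the comparisons involved once a statement or budget has already been parsed into structured records. It is not Campfire’s implementation: the Txn type, the function names, the rule of matching on exact amount within a three-day window, and the sample figures are all assumptions for illustration.

```python
from dataclasses import dataclass
from datetime import date
from decimal import Decimal


@dataclass(frozen=True)
class Txn:
    """Hypothetical parsed transaction from a bank statement or the ledger."""
    ref: str
    posted: date
    amount: Decimal  # Decimal avoids binary floating-point rounding errors


def reconcile(bank, ledger, window_days=3):
    """Greedily pair bank lines with ledger entries (assumed matching rule)."""
    open_ledger = list(ledger)
    matches, open_bank = [], []
    for line in sorted(bank, key=lambda t: t.posted):
        # Candidates have the same amount and a posting date inside the window.
        candidates = [
            entry for entry in open_ledger
            if entry.amount == line.amount
            and abs((entry.posted - line.posted).days) <= window_days
        ]
        if candidates:
            # Prefer the closest date, and use each ledger entry only once.
            best = min(candidates, key=lambda e: abs((e.posted - line.posted).days))
            open_ledger.remove(best)
            matches.append((line.ref, best.ref))
        else:
            open_bank.append(line)
    # Anything left unmatched on either side is a discrepancy to review.
    return matches, open_bank, open_ledger


def budget_vs_actual(budget, actual):
    """Return {account: (variance, percent of budget)} across both sources."""
    report = {}
    for account in sorted(budget.keys() | actual.keys()):
        planned = budget.get(account, Decimal(0))
        variance = actual.get(account, Decimal(0)) - planned
        # The percentage is undefined when nothing was budgeted.
        report[account] = (variance, variance / planned * 100 if planned else None)
    return report


# Made-up sample data, for illustration only.
bank = [
    Txn("B1", date(2024, 3, 3), Decimal("1200.00")),
    Txn("B2", date(2024, 3, 5), Decimal("-15.00")),
]
ledger = [
    Txn("J1", date(2024, 3, 1), Decimal("1200.00")),
    Txn("J2", date(2024, 3, 4), Decimal("-300.00")),
]
matches, open_bank, open_ledger = reconcile(bank, ledger)
print(matches)  # [('B1', 'J1')]

report = budget_vs_actual(
    {"Software": Decimal("10000")},
    {"Software": Decimal("11500"), "Travel": Decimal("800")},
)
print(report)
```

In this sample, B2 and J2 remain unmatched and would be surfaced for review. Keeping the references on every match preserves a trail back to the source records, which is what an auditor would need to check the result.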

Delivering measurable impact for accounting teams

For accounting teams, the impact has been both practical and personal. One customer said of Ember AI, “It helps us get more done with fewer headaches, and that’s everything in today’s ‘do-more-with-less’ world.” Another customer was moved to tears while describing the bank reconciliation functionality as “life-changing,” noting that it eliminated work that had previously consumed 80% of their bandwidth.

Beyond individual features, Campfire has changed how accounting teams work. Its customers have shortened the monthly close by three days on average, while cutting time spent on bank reconciliation by 90% and on reporting by 50%. The efficiency gains extend internally as well: 100% of Campfire’s engineering team uses Claude to accelerate feature development and deployment.

These improvements translate directly into business value for Campfire’s customers. Teams can now automate complex accounting tasks, analyze data through chat-based queries, streamline bank reconciliation, and execute tasks via natural language, all while maintaining the accuracy and auditability that professional accounting requires.

Building the future of strategic accounting

Campfire envisions a fundamental transformation of the accounting profession, in which automation eliminates tedious manual work and frees accounting professionals to become true strategic partners to their businesses. Through its partnership with Anthropic, Campfire continues to find new ways to make complex accounting workflows more efficient with Claude. Its roadmap extends beyond accounting: because Ember AI has a conversational interface, Campfire plans to offer it to the heads of non-finance departments, such as sales, engineering, and marketing, through integrations with platforms like Slack.

“Our ultimate goal is to elevate the accounting profession,” said Glasgow. By automating the routine and repetitive parts of accounting work, Campfire aims to turn accountants from number-crunchers into strategic advisors focused on driving business growth and making high-impact financial decisions. With generative AI, the company is building toward a future where accounting teams can dedicate their expertise to what they do best: providing the strategic insights that help businesses thrive.