Voice of the CEO

Canto rebuilds its operating model around agents with Claude

Thousands of organizations use Canto’s digital asset management software to organize, find, and share their brand content. Founded in 1990, the JMI Equity-backed company has about 260 employees. Since joining in August 2022, CEO Wain Kellum has moved the company toward an agentic operating model in which Canto’s own agents, built on Claude, perform go-to-market (GTM) functions, handle half of all support tickets, commit code, and close out manual work in finance. He talked with us about why a CEO has to build before leading, why adoption runs through managers, and why data cleanup has to come before any agent can be trusted.

With Claude, Canto:

  • Started at the top, with the CEO building and shipping his own app before asking the company to work differently
  • Raised output across its global engineering team, with early adopters reaching 3X, and rebuilt its product development lifecycle around AI
  • Made Claude part of every manager’s weekly 1:1s and AI goals part of performance reviews, so adoption spread through managers and shared wins
  • Reconciled conflicting data across Salesforce, finance, and support systems so agents could operate reliably
  • Now runs agents on GTM motions, support tickets, code review, QA, and manual finance work, adding 5 points of cash EBITDA in 2026

Anthropic: Where did all of this start for you?

Wain Kellum, Canto: Engineering was our early adopter, so I started looking at this through that lens last year. It became clear that the nature of the work itself had changed. When I looked across our global engineering team, I saw a real disparity in how engineers were using the tools, and in their output, as they learned to work in a new way. In some cases we saw 3X the output from early adopters, and we wanted that same outcome for every engineer.

Our engineering leaders developed and rolled out an impact score metric so we could measure productivity. Our managers were able to start using this metric to train and coach each engineering team on the best way to use skills and agents to get work done as quickly as possible. Enabling our engineering teams on the tools translated directly into greater impact.

As that 3X productivity started to spread, engineering sped up significantly, and what had been a very good product development lifecycle began to get in the way. We either had to slow down engineering or speed up every other part of product development, and many of the steps in our process had become bureaucracy. So we developed a new AI-driven product development lifecycle that streamlined everything else involved in developing and launching products. We found that you don’t have to trade speed for quality, but you do have to redesign the workflows and let AI tools do much more of the work. That means bringing people along on the journey and completely rethinking job responsibilities and how Product and Engineering partner.

How hands-on do you and your executive team really need to be?

Kellum: I strongly believe that to lead in today’s world, you have to become a builder yourself. I started with a simple app, then decided I wanted a version on the Apple App Store with Apple Health integration, which became its own project.

As a non-engineer, I got where I wanted in a surprisingly short time, but it forced me to use a range of tools: Claude Design, Claude Code, and a browser sidebar for the web server, the database server, and all the Apple developer tasks. That gave me firsthand experience of the new interface for how work gets done, and it let me see the gap on our own team clearly. Transformation only happens if the CEO leads from the front, and that’s hard for a lot of us, because our job descriptions have changed too.

How do you get people to change how they’ve worked for years?

Kellum: We made Claude available to the entire company and had a thoughtful rollout. We found that until a person has enough experience with the tool to understand what’s possible, access alone has little impact on productivity. We could have slow-rolled the process, but we were eager to get the company down the learning curve as quickly as possible so we could collectively start building a different, faster, and more efficient operating model.

Our People team launched an AI FYI program, which pushed out weekly enablement, created space for live share-outs, and built a lively Slack community where team members share AI learnings, successes, and failures as they experiment. We asked every manager to include a touchpoint on Claude in their weekly 1:1s, and we integrated AI goal setting into our twice-yearly performance cycle.

As CEO, I made it one of my key themes that everyone’s job description has changed, and that if we didn’t each evolve, we wouldn’t be competitive in the workforce of the future. When people showed high usage, I scheduled time with them so they could tell me what they were doing, and together we’d try to articulate the specific benefit of what they had built. We made sure the wins with a great ROI or a better outcome were showcased and celebrated company-wide. Once we were comfortable that adoption was widespread, our functional leaders could reimagine their departments.

Once people were on board, how did you organize the company around it?

Kellum: Once engineering had evolved, we pushed every function to reimagine its work the same way. This is primarily a people transformation, so we tasked our Chief People Officer with the role of Chief Transformation Officer. She is accountable for working with the functional leaders to move to an agentic operating model, aligning people, process and technology.

With so much you could hand to agents, how did you decide where to start?

Kellum: We ran an exercise: assume we’d bought only the customers and the ARR they generate, nothing else. If we’d designed the business for an agentic operating platform from day one, what would we build? That produced a long list of things to build. It also showed us we could run a very different operating model, and that we had skill gaps to close to get there. Team members at every level became builders. Some agents have been built by individuals, some at the functional level, and our AI Ops team has gone deep on the biggest bets. That approach let us move quickly.

Our Canto Risk Bot is one example. It uses Claude to pull together signals like product usage, support tickets, customer calls, and external intent data into an AI-scored churn risk assessment on the Salesforce renewal opportunity. When an account manager confirms the risk, a tailored mitigation plan with owners and escalations kicks off, and their feedback trains the bot until it’s accurate enough to automate that confirmation.
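
An illustrative aside, not Canto’s code: the score, confirm, and automate loop Kellum describes might look roughly like the sketch below. A fixed weighted sum stands in for Claude’s scoring, and feedback here only decides when the confirmation step can be skipped rather than retraining anything. All signal names, weights, thresholds, and function names are hypothetical.

```python
from dataclasses import dataclass, field
from typing import Callable

# Hypothetical signals and weights; each signal is assumed scaled to 0..1.
WEIGHTS = {
    "usage_drop": 0.4,
    "ticket_volume": 0.2,
    "negative_calls": 0.2,
    "external_intent": 0.2,
}
RISK_CUTOFF = 0.6    # assumed score at which a renewal is flagged
MIN_REVIEWS = 50     # assumed number of reviews before trusting the bot
MIN_AGREEMENT = 0.9  # assumed share of flags that managers must confirm


def score_risk(signals: dict[str, float]) -> float:
    """Weighted sum standing in for a model-generated churn score."""
    return sum(w * signals.get(name, 0.0) for name, w in WEIGHTS.items())


@dataclass
class RiskBot:
    # One entry per reviewed flag: True if the account manager confirmed it.
    feedback: list[bool] = field(default_factory=list)

    def trusted(self) -> bool:
        """True once enough flags were reviewed and most were confirmed."""
        if len(self.feedback) < MIN_REVIEWS:
            return False
        return sum(self.feedback) / len(self.feedback) >= MIN_AGREEMENT

    def review(self, signals: dict[str, float],
               ask_manager: Callable[[], bool]) -> str:
        if score_risk(signals) < RISK_CUTOFF:
            return "no_action"
        if self.trusted():
            return "start_plan"  # confirmation step is automated
        confirmed = ask_manager()
        self.feedback.append(confirmed)
        return "start_plan" if confirmed else "dismissed"
```

Because managers only review flagged renewals, this gate tracks false alarms but not missed churn, which would need a separate check.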

In RevOps, the team runs 15 Claude-powered agents in Slack that pick up Salesforce requests, debate the right solution, and build it, with human approval at each stage. The agents write what they learn back to shared documentation, so each ticket makes the next one faster.
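
An illustrative aside, not Canto’s code: a minimal sketch of a staged workflow with human approval at each stage and a shared document that accumulates lessons. The stage names, function names, and agent signature are assumptions, the multi-agent debate is collapsed into a single callable per stage, and Slack and Salesforce are left out.

```python
from typing import Callable

# Hypothetical stages for handling a request.
STAGES = ("triage", "design", "build")

# Assumed agent shape: takes the current work item and the shared docs,
# returns the updated work item and a lesson to record.
Agent = Callable[[str, list[str]], tuple[str, str]]


def run_ticket(ticket: str,
               agents: dict[str, Agent],
               approve: Callable[[str, str], bool],
               shared_docs: list[str]) -> str:
    """Run each stage in order, stopping if a human rejects the output."""
    work = ticket
    for stage in STAGES:
        work, lesson = agents[stage](work, shared_docs)
        if not approve(stage, work):
            return f"stopped at {stage}"
        # Only approved stages write back, so later tickets read vetted notes.
        shared_docs.append(lesson)
    return "done"
```

Passing the same shared list to every ticket is what would let later requests reuse earlier lessons; recording only approved lessons is one possible design choice.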

What caught you off guard along the way?

Kellum: For a legacy company that wasn’t designed agentically from the start, there’s a meaningful data problem. Once you have a list of what’s possible, data is the obstacle you have to address.

At Canto, what counted as a ‘product’ in Salesforce was different from what it meant in our finance system, and different again in our support systems, largely because each vendor uses its own taxonomy. Agents can’t operate reliably on data that disagrees with itself. Most AI roadmaps underestimate this work, so plan for it explicitly.
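
An illustrative aside, not Canto’s method: one common way to reconcile taxonomies is a crosswalk table that maps each system’s label to a single canonical product ID, then surfaces anything unmapped or inconsistent for a person to resolve. The labels, IDs, and function name in this sketch are hypothetical.

```python
from collections import defaultdict

# Hypothetical crosswalk: (system, local label) -> canonical product ID.
CROSSWALK = {
    ("salesforce", "Product A Pro"): "product_a",
    ("finance", "SKU-100"): "product_a",
    ("support", "A Library"): "product_a",
    ("finance", "SKU-200"): "product_b",
}


def reconcile(records: list[tuple[str, str, str]]):
    """Take (account, system, label) rows; return (conflicts, unmapped)."""
    by_account = defaultdict(lambda: defaultdict(set))
    unmapped = []
    for account, system, label in records:
        canonical = CROSSWALK.get((system, label))
        if canonical is None:
            unmapped.append((account, system, label))
        else:
            by_account[account][system].add(canonical)
    # An account conflicts if its systems report different product sets.
    # Systems with no mapped rows for an account are not compared.
    conflicts = sorted(
        account
        for account, systems in by_account.items()
        if len({frozenset(p) for p in systems.values()}) > 1
    )
    return conflicts, unmapped
```

Under this approach, an agent would act only on accounts that appear in neither list, and the rest would go to a cleanup queue.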

What are you still figuring out?

Kellum: Governance, guardrails, and security. As agents make real decisions, we need to know what guardrails apply and who owns them, and agents with access to our systems and data are a new attack surface. We’re also looking for better ways to host and operate mission-critical agents than running them on our own cloud infrastructure and managing them ourselves.

And the customer experience matters more than efficiency. If we over-optimize for efficiency at the customer’s expense, we’ve failed.

How is this changing what you offer your own customers?

Kellum: All of this is the backdrop for a broader shift in our product. Today, thousands of organizations use our software to get things done. We’re moving toward software that customers simply tell what they want, with many tasks completed without anyone ever asking. We’re rebuilding how we operate and rewriting what we sell at the same time.

So how do you know it’s actually working?

Kellum: It shows up in the work first, then in the numbers. Agents handle half of our support tickets, and they pick up some tickets on their own, generating and committing the code. Agents are also working on code reviews, UX, and QA tasks, which increases our velocity. We are midstream in our effort and have already added 5 points of cash EBITDA, and we expect to add meaningfully more next year while we continue to grow the top line.

Every company I’ve been part of has needed to become more profitable as it scales, and most of us have managed that over the decades. What’s possible now, especially as agents get smarter and more autonomous, is reaching a level of profitability at scale that didn’t seem realistic before, while still investing heavily in product innovation. That’s the north star: an agentic operating model that gives customers an extraordinary experience and generates more than enough to fund what we build next.

If another CEO asked you where to begin, what would you tell them?

Kellum: Start by becoming a builder yourself, because you can’t lead a change you haven’t felt. Then the work is cultural: changing how people work, changing each leader’s view of their own job, and putting measurements in place so you can track progress. The work is never done. We want our AI-assisted areas to keep getting better and more autonomous, and we want to keep teaching everyone at Canto to be a better builder so they can future-proof themselves and thrive in what comes next. I believe we owe it to our people to prepare them to thrive in this new era of how work gets done.
