Canva empowers employees across teams with Claude

Industry: Software
Company size: Medium
Product: Enterprise plan
Location: Asia Pacific

5,000 employees empowered with Claude for Work across all teams
65% adoption, with team members reporting that they use AI for productivity every day or often

Canva, a leading design and collaboration platform with over 5,000 employees, empowered their teams with Claude for Work and saw rapid demand and widespread adoption across the organization. Claude quickly became a popular ‘go-to’ tool, with employees showing remarkable enthusiasm for its capabilities. From engineers to product managers, teams across Canva use Claude to bring their ideas to life.

With Claude, Canva:

  • Democratizes prototyping, allowing employees to create designs without specialized tools
  • Boosts engineering productivity with powerful code generation
  • Helps team members quickly write copy with the right tone and nuance, polishing content and keeping the brand voice consistent
  • Empowers business teams to create custom solutions independently

Building an experimental AI ecosystem

When Canva began formalizing and expanding their AI assistant tooling in mid-2024, they approached it differently from a traditional technology rollout. They embraced a top-down philosophy, driven by their founders, that aimed to empower Canva’s workforce by building familiarity with the technology. Samantha Garrett, who heads Canva's internal AI Solutions team within the IT Department, explains, "We knew it was up to us to give our team the space and time to test, learn and discover what good prompting looks like."

Instead of locking in a single AI vendor, Canva deliberately created an ecosystem of AI tools to offer their employees. Garrett explains, "We knew there would be rapid developments in different tools that would benefit different groups. We wanted to provide room for experimentation."

Why Claude stood out in Canva's AI toolbox

In this multi-vendor environment, Claude stood out as the ‘go-to’ tool for many employees. Garrett notes, "Claude has been an extremely popular choice over the last six months."

Demand for Claude licenses quickly outpaced supply, a sign of the enthusiasm within the company. As Garrett recalls, "We had people begging for Claude accounts, literally."

Beyond its technical capabilities, Claude's approachable interface and communication style were key differentiators. "People can't pinpoint it, but Claude has this vibe in the way it responds. The way it communicates leaves you feeling warm afterwards."

Another crucial factor was the enterprise readiness of Claude for Work. "We felt Claude was built enterprise-first, with all the features we truly care about. Even though it was very early days for Claude for Work, we were impressed by their roadmap and saw it as a product that would continue to evolve in ways that would align with what we needed," says Garrett.

How Claude enhances work across Canva

Claude's integration into Canva employees' workflows supports several key use cases:

  • Design prototyping: Designers use Claude to simulate and iterate on user testing of Canva templates, with Claude populating the templates with content from screenshots.
  • Component building: Teams build interactive components without developer resources and test them with real users.
  • Product visualization: Product managers use Claude to develop prototypes of new features and visually explain concepts to engineers or designers.
  • Collaboration: Product managers and designers use Claude's Projects feature to maintain context about product design styles, principles, and philosophies, creating reusable workspaces for consistent outputs.
  • Code generation: Engineers use Claude to write and optimize code, providing "overwhelming feedback about Claude's excellent capabilities."

Garrett explains: "One product manager commented, 'Claude has allowed me to create prototypes I wouldn't have attempted otherwise, giving me a visual way to communicate my ideas to the team.'" The Projects feature has been valuable, allowing teams to build design knowledge repositories for Claude. "It's enabling people from non-design backgrounds to express concepts in a completely new way."

From AI everywhere to AI impact

Encouragement to test, learn and experiment with AI tools has quickly cultivated a culture of collaboration at Canva, with employees regularly sharing their AI successes with one another. Garrett says, "We have internal Slack channels for sharing AI success stories. People regularly post videos showing 'here's this cool thing I did with Claude.'" Canva’s internal education team, Canva University, has also put together ‘AI school’ content to help employees learn and apply AI. These efforts have contributed to 65% of team members reporting that they use AI to increase productivity and effectiveness either "every day" or "often."

Looking ahead, Canva is shifting from "AI everywhere" to "AI impact" to better quantify the productivity gains and business benefits of their AI investments.

Navigating the AI future with Claude

Canva's AI journey represents a shift in how organizations adopt technology. Garrett reflects, "Never before have we seen new technologies adopted so quickly and integrated so meaningfully as part of the day-to-day."

In this evolving landscape, Canva employees value Claude's enterprise capabilities, user-friendly interface, and high-quality outputs. Garrett concludes, "It's key to encourage teams to experiment and learn as they go in a space that’s changing so quickly. Rather than waiting for all the answers, giving people the space to test ideas and adapt helps us grow with the technology—and shape where it goes next, together."
