Case Study

How Capitec uses Claude to safely serve 26 million bank clients

Industry: Financial services
Company size: Large
Product: Claude Code
Partner: AWS
Location: EMEA

About 30% less call-center handling time

with Capitec Pulse working out why a client is calling before anyone answers

One engineer, four months

to rebuild internet banking with Claude Code

Capitec is one of South Africa’s largest banks by client volume, serving over 26 million clients. Just over half of those clients do nearly all of their banking through the Capitec app rather than in a branch. Keeping that app running falls to around 150 engineers, part of a technology team of about 1,000, who rebuilt it on Amazon Web Services (AWS) after years of strain. Capitec has since adopted Claude across the whole business so that every part of the bank can serve its clients better: Claude Enterprise on the desks of HR and marketing, Claude Code in the hands of engineers, and agents running on Amazon Bedrock that go to work when a client calls.

With Claude, Capitec:

  • Cut call-center handling time by about 30% and raised client satisfaction by roughly 35% with Capitec Pulse, which runs on Claude through Amazon Bedrock and works out why a client is calling before the call connects
  • Rebuilt internet banking and took it to a staff pilot in four months with a single engineer and Claude Code
  • Runs Claude against 600 production Amazon Aurora PostgreSQL databases through read replicas and a cost-checking proxy, with no AI-caused incident to date
  • Screens every code commit with Claude before a senior engineer sees it, sending at least half back for missing the quality bar
  • Leads with working prototypes that HR and marketing teams build themselves in an afternoon

The challenge

A day a week for building products

A few years ago, Capitec’s systems began to reach their limits. Built to serve perhaps five or ten million clients comfortably, they were now carrying 26 million. “We were at the edge of what the systems would yield,” said Andrew Baker, Group CIO at Capitec. Rebuilding on AWS ended the run of month-end outages, but support still consumed most of the engineering team’s time. “Seventy percent of our time was audits, support, uptime, what happened to this,” Baker said. “And then we would try and do a day a week worth of product development.”

Capitec entered 2026 convinced that AI could change that balance and chose six experiments to find out how. Before it could run any of them, it had to answer a harder question: how could a bank let a model near its production systems without risking a database-driven outage?

The solution

Asset protection first

Capitec made its backbone safe for AI before it built anything with AI. “The biggest thing we didn’t do is focus on asset creation,” Baker said. “We focused on asset protection.”

The AWS rebuild had already separated the systems that write data from the systems that read it. Capitec’s own engineers built the bank’s guardrails on that split. At present, no model can reach a system that writes data, so Claude queries read replicas instead. Every query also passes through a proxy, built and open-sourced by Capitec, that estimates the query’s cost and rejects anything too expensive. The setup now protects 600 Amazon Aurora PostgreSQL databases. “It can’t drop tables, it can’t delete, it can do nothing, and it cannot shock our ecosystem,” Baker said. “We’ve never had an incident caused by AI to date.”
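
A minimal sketch shows how such a cost check could work. It is not Capitec’s proxy, whose internals are not described here. It assumes the estimate comes from PostgreSQL’s EXPLAIN (FORMAT JSON), which plans a query without running it and reports a "Total Cost". The function names, the cost ceiling and the stand-in replica are all hypothetical.

```python
from typing import Any, Callable, Optional

# Assumption: an illustrative ceiling, in PostgreSQL planner cost units.
MAX_COST = 10_000.0

# Hypothetical: a callable that runs SQL on a read replica and returns the result.
Replica = Callable[[str], Any]


def rejection_reason(sql: str, replica: Replica,
                     max_cost: float = MAX_COST) -> Optional[str]:
    """Return why the query is refused, or None if it may run."""
    statement = sql.strip().rstrip(";")
    # Conservative: also refuses semicolons inside string literals.
    if ";" in statement:
        return "multiple statements"
    # Coarse text filter only; the read replica is the real write barrier.
    if not statement.lower().startswith("select"):
        return "not a SELECT"
    # EXPLAIN without ANALYZE plans the query but does not execute it.
    plan = replica(f"EXPLAIN (FORMAT JSON) {statement}")
    if plan[0]["Plan"]["Total Cost"] > max_cost:
        return "too expensive"
    return None


def guarded_query(sql: str, replica: Replica) -> Any:
    """Run the query on the replica only if it passes every check."""
    reason = rejection_reason(sql, replica)
    if reason is not None:
        raise PermissionError(f"query rejected: {reason}")
    return replica(sql)


def fake_replica(sql: str) -> Any:
    """Hypothetical stand-in: filtered queries look cheap, full scans costly."""
    if sql.startswith("EXPLAIN"):
        cost = 8.3 if "WHERE" in sql else 250_000.0
        return [{"Plan": {"Total Cost": cost}}]
    return [("row",)]


print(rejection_reason("DROP TABLE payments", fake_replica))
print(rejection_reason("SELECT * FROM payments", fake_replica))
print(guarded_query("SELECT * FROM payments WHERE id = 1", fake_replica))
```

The two layers cover different risks: the replica stops writes, and the cost check stops reads heavy enough to overload it. Planner costs are estimates, so a real deployment would likely add a backstop such as PostgreSQL’s statement_timeout setting.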

With the guardrails in place, Capitec let people choose their own tools. Engineers chose Claude Code, and many were asking for it before the bank rolled it out. “From a software development perspective, Anthropic was way ahead,” Baker said. “The decision to use Claude wasn’t even a decision.” HR, marketing and the rest of head office moved to Claude Enterprise the same way. “We don’t tell people what tool they should use,” Baker said. “They just use it.” Developers work in Claude Code through Claude Enterprise, while Capitec’s own servers reach Claude through Amazon Bedrock.

One engineer rebuilds internet banking with Claude Code

For an app-first bank, internet banking is a second digital channel. Every year Capitec resolved to fix it, and every year it could not find the people. This time the bank prioritized the rebuild and made internet banking one of the six experiments, with one condition: a single engineer would rebuild it with Claude Code, so that the bank could learn what one person and a coding agent could do together.

The engineer had never seen the codebase, and he spent his first week questioning whether the mission was possible. Then he attached the repository to Claude Code and started working through it. Within four months he had chosen a framework, planned how to take the system apart, and decided to retire the old internet banking APIs in favor of the app’s more modern backend. “What he showed me after a month, I was truly shocked,” Baker said.

The build reached the staff pilot, and six engineers hardened it for release in November 2026. The bank learned as much about people as about code. “The engineering challenge was easier than the human challenge,” Baker said. “We weren’t braced for the fact it was going to be successful.”

Delivering better client service on calls

Before Capitec Pulse, every call began with questions to work out why the client was calling.

Capitec Pulse turns that call around. Clients call from inside the app, already logged in, over a voice service built on Amazon Connect. In the seven seconds it takes a caller to move through the menu, agents built mainly on Claude Haiku and Claude Sonnet, running on Amazon Bedrock, assemble a picture of what has probably gone wrong, and the person who answers opens with it. “We would say, hey Eduardo, I see you are trying to increase your limits. Would you like me to help you?” Baker said. Where the system cannot anticipate the problem, it stays quiet. “Let’s either be accurate or say nothing,” Baker said. Capitec Pulse holds that picture in memory and destroys it the moment the call ends.

Leading with prototypes

Across head office, the change is in how an idea travels from the person who has it to the engineer who builds it. “Half the problem of an organization is context transfer,” Baker said. A head of marketing used to describe an idea in a meeting, and engineers would build something that was never quite right. Now marketing arrives with a prototype, built in five hours with Claude, and Baker can see exactly what the team means. HR brought him its idea for performance insights the same way, as a working heat map rather than a requirements document. “We now lead with AI-driven prototypes instead of complex business requirements documents,” he said.

The outcome

Faster for clients, safer for the bank

The clearest results are the ones clients feel. Capitec Pulse cut call-center handling time by about 30%, and client satisfaction rose by roughly 35%. Internet banking reached a staff pilot in four months with a single engineer. Behind both results sits an AI estate that has caused no incident to date across 600 production databases.

Engineering has changed pace as well. Commit and pull request volume has grown roughly tenfold, so Claude screens every code commit before a human reviews it and sends at least half back for falling short of the bank’s standards. “We engineered all of Capitec’s backbone to be AI tolerant,” Baker said. Faults the team would once have left alone now get investigated. When one message out of a billion in a day was delayed by three seconds, Claude Code mapped the environment and found the cause. Auditors now query Capitec’s log systems through Claude themselves rather than waiting for an engineer to find the file.
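
The commit screen amounts to a routing step in front of human review. A minimal sketch, assuming the model is asked for a JSON verdict; the prompt, the verdict format, the names and the stub reviewer are hypothetical, and Capitec’s actual pipeline may differ.

```python
import json
from typing import Callable, List, Tuple

# Hypothetical prompt; a real one would include the bank's standards.
PROMPT = (
    "Review this diff against our standards. Reply with JSON only: "
    '{"pass": true or false, "findings": ["..."]}\n\n'
)


def route_commit(diff: str, ask_model: Callable[[str], str]) -> Tuple[str, List[str]]:
    """Return the commit's next stop and any findings from the screen."""
    try:
        verdict = json.loads(ask_model(PROMPT + diff))
        passed = verdict["pass"]
        findings = list(verdict.get("findings", []))
    except (json.JSONDecodeError, KeyError, TypeError):
        # Assumption: an unreadable verdict goes to a person, not to the author.
        return "human_review", ["screen returned no usable verdict"]
    # Only an explicit false sends the commit back; nothing is merged here.
    if passed is False:
        return "back_to_author", findings
    return "human_review", findings


def fake_model(prompt: str) -> str:
    """Hypothetical stand-in for a model call: flags a hard-coded password."""
    if "password =" in prompt:
        return json.dumps({"pass": False, "findings": ["hard-coded secret"]})
    return json.dumps({"pass": True, "findings": []})


print(route_commit('+ password = "example"', fake_model))
print(route_commit("+ total = a + b", fake_model))
```

In this sketch the screen can only reject or forward, so it reduces the review queue while a human still approves every change.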

Internet banking went to production in November, and the bank is investing heavily in agentic testing, where Claude has already found faults in scenarios no human tester would have tried. “The stuff that we get to now, we couldn’t have dreamt of getting to,” Baker said.
