Case study | Claude Platform

Carta Healthcare cuts clinical data processing time by 66% with Claude

Industry: Healthcare
Company size: Medium
Product: Claude Platform
Partner: AWS
Location: North America

  • Up to 66% reduction in time required for clinical data abstraction
  • +50% cost savings on abstraction work while maintaining the industry’s highest quality data

Carta Healthcare began with a simple frustration at Stanford Children’s Hospital: slow, manual data collection was holding back meaningful progress. That challenge sparked an idea: pair AI with clinical expertise to make clinical data abstraction faster, higher in quality, and lower in cost. Carta calls this approach “hybrid intelligence.”

With Claude, Carta Healthcare:

  • Reduces clinical data abstraction time by up to 66% while improving data quality
  • Processes clinically complex questions that were previously impossible to automate
  • Achieves 98-99% scores on Inter-rater Reliability (IRR), the healthcare industry’s gold standard for data quality
  • Transforms clinicians from manual data hunters into high-value validators who use data to drive healthcare improvement

The problem

Every day, hospitals generate mountains of clinical documentation, including physician notes, lab results, medication records, surgical reports, and more. Buried in these records are answers to critical questions that clinical registries need: Did this surgical patient develop an infection within 30 days? What was their BMI at admission? Were antibiotics administered within the correct window before incision? What was the door-to-balloon time?
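
Several of these questions reduce to simple arithmetic once the right values are in hand. The sketch below illustrates that point with hypothetical function names and made-up patient values. The 60-minute antibiotic window is an assumption for illustration; each registry defines its own rules.

```python
from datetime import datetime, timedelta


def bmi(weight_kg: float, height_m: float) -> float:
    """Body mass index: weight in kilograms divided by height in meters squared."""
    return round(weight_kg / height_m**2, 1)


def minutes_between(start: datetime, end: datetime) -> float:
    """Elapsed minutes from start to end (negative if end comes first)."""
    return (end - start) / timedelta(minutes=1)


def antibiotic_on_time(given: datetime, incision: datetime, window_min: int = 60) -> bool:
    """True if the dose was given no later than incision and inside the window."""
    # Assumption: a 60-minute window; the real limit depends on the registry.
    return 0 <= minutes_between(given, incision) <= window_min


# Hypothetical values an abstractor might pull from a chart.
print(bmi(80, 1.8))  # 24.7
door, balloon = datetime(2024, 3, 1, 14, 5), datetime(2024, 3, 1, 15, 17)
print(minutes_between(door, balloon))  # 72.0
given, incision = datetime(2024, 3, 2, 7, 20), datetime(2024, 3, 2, 8, 5)
print(antibiotic_on_time(given, incision))  # True
```

The calculations are trivial. The hard part is finding the correct weight, timestamp, or diagnosis in the record in order to answer each question.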

Extracting these answers is called clinical data abstraction, and it is painstaking work. Trained abstractors spend, on average, one hour per case manually combing through clinical notes and documents for specific details buried in the electronic medical record. For complex cases, that time can stretch to five or six hours. A single health system might need to abstract more than 22,000 surgical cases per year; even at about 30 minutes per case, that is over 11,000 hours of labor annually.

But the challenge is not only the volume. Clinical documentation is messy, inconsistent, and often scattered across multiple systems and formats. Even within the same hospital, the “right answer” to a registry question may require interpretation, reconciliation of conflicting notes, and deep understanding of clinical intent. That complexity is why traditional automation attempts often fall short, and why purely manual workflows remain expensive and difficult to sustain.

“Hospital information systems are very complex and traditional data extraction and integration workflows inside hospitals are notoriously brittle, vary widely from system to system, and often break when electronic medical records are upgraded,” said Andrew Crowder, Vice President of Engineering and CISO at Carta Healthcare. “We needed an approach that insulated us from these inconsistencies and allowed us to deliver value without being tied to fragile, site-specific processes.”

Choosing Claude

Security was the deciding factor in Carta Healthcare’s model selection. Handling sensitive medical information, including protected health information, requires rigorous data privacy controls. Claude’s availability in Amazon Bedrock gave Carta Healthcare the confidence it needed: data privacy protections and assurance that customer data wouldn’t be used for model training.

“While other models were available in Amazon Bedrock, no other model showed the capability for reasoning and understanding we found in Anthropic’s models,” said Crowder. “In addition, the published research on bias and model alignment has allowed us to pass rigorous hospital AI reviews.”

That combination of security infrastructure, reasoning capability, and documented research on model alignment allowed Carta Healthcare to clear the high bar of hospital IT and AI review boards, a prerequisite for any system handling patient data.

Building a clinical-grade AI system

Claude powers Carta Healthcare’s Lighthouse platform, serving as the AI engine for clinical registry abstraction. Claude interprets both structured and unstructured medical data semantically, understanding the clinical context to formulate answers, provide justifications, and surface direct citations from medical records. The system can find evidence that’s easy to miss in manual reviews, such as documentation buried deep in a chart or originating from encounters years earlier.
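
One way to picture an answer that carries its own justification and citations is the sketch below. It is not Lighthouse’s data model: the classes, fields, sample notes, and the verbatim-match check are all assumptions introduced for illustration.

```python
from dataclasses import dataclass


# Hypothetical schema, not Lighthouse's actual data model.
@dataclass(frozen=True)
class Citation:
    doc_id: str
    quote: str


@dataclass(frozen=True)
class SuggestedAnswer:
    question: str
    answer: str
    justification: str
    citations: tuple[Citation, ...]


def unverified_citations(s: SuggestedAnswer, chart: dict[str, str]) -> list[Citation]:
    """Return citations whose quote is empty or absent from the cited document."""
    # Assumption: a direct citation must appear verbatim in its source.
    return [
        c for c in s.citations
        if not c.quote or c.quote not in chart.get(c.doc_id, "")
    ]


chart = {"followup": "Day 12 visit. Wound culture positive."}
suggestion = SuggestedAnswer(
    question="Infection within 30 days?",
    answer="Yes",
    justification="A positive wound culture was documented on day 12.",
    citations=(
        Citation("followup", "Wound culture positive"),
        Citation("op_note", "Purulent drainage"),  # document not in the chart
    ),
)
print([c.doc_id for c in unverified_citations(suggestion, chart)])  # ['op_note']
```

Tying each answer to quoted source text lets an abstractor check the evidence directly instead of taking the suggestion on trust.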

Carta Healthcare implemented a two-phase extraction pipeline. In the first phase, Claude Haiku 3.5 and Sonnet 4 extracted relevant information from medical documentation, processing both structured data and unstructured clinical notes. In the second phase, Claude Sonnet synthesized all extracted evidence to formulate suggested answers to registry questions, scoring and ranking the evidence. This approach improved accuracy and reduced the validation burden for abstractors. They now validate findings rather than hunt for them.
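
The two-phase flow can be sketched as follows. This is a minimal outline of the control flow only, not Carta’s implementation. All names are hypothetical, and simple keyword rules stand in for the Claude calls so the example runs on its own.

```python
from dataclasses import dataclass


@dataclass(frozen=True)
class Evidence:
    doc_id: str
    quote: str


def abstract_case(question, chart, extract, synthesize):
    """Return a suggested answer and its evidence, strongest first."""
    # Phase 1: pull candidate evidence from each document independently.
    evidence = [
        e for doc_id, text in chart.items() for e in extract(question, doc_id, text)
    ]
    if not evidence:
        return None, []  # nothing found, so leave the case to the abstractor
    # Phase 2: consider all evidence together, then rank it by score.
    answer, scores = synthesize(question, evidence)
    ranked = sorted(zip(scores, evidence), key=lambda pair: pair[0], reverse=True)
    return answer, [e for _, e in ranked]


def stub_extract(question, doc_id, text):
    # Hypothetical stand-in for a phase 1 model call: a keyword match per line.
    return [Evidence(doc_id, ln) for ln in text.splitlines() if "infection" in ln.lower()]


def stub_synthesize(question, evidence):
    # Hypothetical stand-in for the phase 2 model call: favor culture results.
    scores = [1.0 if "culture positive" in e.quote else 0.5 for e in evidence]
    return ("Yes" if max(scores) == 1.0 else "No"), scores


chart = {
    "discharge": "No signs of infection at discharge.",
    "labs": "Sodium 139.",
    "followup": "Wound infection noted, culture positive.",
}
answer, ranked = abstract_case(
    "Infection within 30 days?", chart, stub_extract, stub_synthesize
)
print(answer, [e.doc_id for e in ranked])  # Yes ['followup', 'discharge']
```

Separating the phases means conflicting notes, such as the discharge and follow-up entries here, are weighed together in one step, and the abstractor sees the strongest evidence first.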

Because the system is built around Claude’s ability to understand natural language, clinical experts can improve it directly. When abstractors notice an issue, the team adjusts prompts rather than rewriting code, and those changes can be tested in production the same day. This keeps the people who understand clinical nuance in control of how the system behaves.
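
A small sketch shows why prompt changes can move faster than code changes, assuming prompts are stored as versioned data. The case study does not describe how Carta manages prompts; the registry layout, names, and prompt wording here are hypothetical.

```python
from string import Template

# Hypothetical prompt store keyed by (question, version).
PROMPTS = {
    ("infection_30d", 1): Template(
        "Did the patient develop an infection within 30 days of surgery?\n\n$notes"
    ),
    # Version 2 adds an illustrative clarification suggested by an abstractor.
    ("infection_30d", 2): Template(
        "Did the patient develop an infection within 30 days of surgery? "
        "Ignore infections documented as present before surgery.\n\n$notes"
    ),
}

# Changing this number rolls a prompt forward or back.
ACTIVE_VERSION = {"infection_30d": 2}


def build_prompt(question_id: str, notes: str) -> str:
    """Fill the active template for a question with the case notes."""
    template = PROMPTS[question_id, ACTIVE_VERSION[question_id]]
    return template.substitute(notes=notes)


print(build_prompt("infection_30d", "Day 12 visit. Wound culture positive."))
```

In this arrangement the clinical rule lives in plain language, so refining it leaves `build_prompt` and the rest of the pipeline untouched.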

The outcome

For one large health system abstracting over 22,000 surgical cases annually across 14 hospitals, the results were immediate. Time per routine case dropped from 30 minutes to 15-22 minutes. Complex cases, which used to consume five or six hours of an abstractor’s day, dropped to 90 minutes. Annual time savings reached between 3,667 and 6,050 hours, with Inter-rater Reliability consistently at 99%.
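
A rough calculation shows how these figures relate. It assumes exactly 22,000 cases and a flat 30-minute baseline, which simplifies the reported numbers; the function names are hypothetical.

```python
CASES = 22_000      # assumption: "over 22,000" taken as exactly 22,000
BASELINE_MIN = 30   # assumption: one flat baseline for every case


def hours_saved(new_minutes: float) -> float:
    """Annual hours saved if every case dropped to new_minutes."""
    return CASES * (BASELINE_MIN - new_minutes) / 60


def minutes_saved_per_case(annual_hours: float) -> float:
    """Average per-case saving implied by an annual total."""
    return annual_hours * 60 / CASES


baseline_hours = CASES * BASELINE_MIN / 60
print(baseline_hours)  # 11000.0

# Savings implied by the routine-case range of 15-22 minutes alone.
print(round(hours_saved(22)), round(hours_saved(15)))  # 2933 5500

# Per-case savings implied by the reported range of 3,667 to 6,050 hours.
print(round(minutes_saved_per_case(3667), 1))  # 10.0
print(round(minutes_saved_per_case(6050), 1))  # 16.5
```

Under these assumptions, the reported savings equal about 33% to 55% of the 11,000-hour baseline, somewhat more than the routine-case times alone would yield. For complex cases, a drop from five or six hours to 90 minutes is a 70-75% reduction, though the case mix is not given.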

At a large multi-entity health system, manual abstraction for NSQIP cases was a constant strain. With over 22,000 cases annually across 14 hospitals, each taking about 30 minutes to abstract, the workload was immense leading to more than 11,000 hours of labor every year. The process was slow, expensive, and prone to human error. Before using Carta Healthcare’s Lighthouse platform, one experienced abstractor was quite skeptical of AI. She was experienced and clinically sharp, and worried that AI would not meet her expectations.

But she saw potential. She met with Carta Healthcare’s product team, shared detailed feedback, and worked closely with engineering to refine the platform. Her clinical expertise was critical: she knew when something didn’t look right, and her input helped shape Lighthouse into a tool she could rely on.

Today, she trusts Lighthouse completely. For complex cases, she even uses it as a second set of eyes, double-checking occurrences and catching subtle details, like post-op medications, that might otherwise slip through. As she puts it, “Lighthouse doesn’t replace my judgment, it enhances it.” The impact has been dramatic.

Selecting Claude as the core LLM has fundamentally changed Carta Healthcare’s business model. By automating the cognitive work of abstracting unstructured clinical data, Claude and Lighthouse transformed the company’s clinicians “from manual data hunters into high-value validators,” explained Crowder. Carta Healthcare reports 100% customer retention; 90% of customers also expand their engagement over time.

Looking ahead, Carta Healthcare plans to expand its AI capabilities to handle more complex registry scenarios, including cases with multiple procedures. “We are excited to grow both our usage of Anthropic’s models,” Crowder said. “We also look forward to expanding our technical relationship as we explore new possibilities with Claude.”

“Carta Healthcare’s implementation of Anthropic models via Amazon Bedrock has allowed for rapid and secure deployment of the newest models.”
Andrew Crowder, VP of Engineering, Carta Healthcare