Case study | Claude

Carvana turns Slack alerts into production fixes with Claude Tag

Industry: Retail Services
Company size: Large
Product: Claude Tag
Location: North America

56% fewer alerts after Claude Tag began resolving the root causes behind them
Answers 65% faster for the wholesale platform team's issue and alert triage

A production alert at Carvana, the online car retailer, used to wait for an engineer. Now, Claude Tag can begin investigating as soon as the alert reaches Slack. It identifies the team that owns the affected code and posts a root-cause analysis in the team’s preferred format, all before an engineer starts working through the issue by hand. Carvana built two versions of this kind of Slack-based AI internally before adopting Claude Tag.

With Claude Tag, Carvana:

  • Cut alerts in its retail science channel 56% by resolving their root causes
  • Gets answers 65% faster for its wholesale platform team, because Claude Tag checks tickets and code itself
  • Moves a production monitoring alert automatically from Slack to a pull request, then through human review to production
  • Verifies every release against a log baseline from the hour before it shipped
  • Replaced two homegrown Slackbots while giving each team its own scoped access to the company’s data warehouse
  • Runs hourly checks that catch failing pipelines and stale feature flags, then start the fixes

The challenge

Multiplayer AI that Carvana had to maintain

Carvana wanted AI inside Slack, where entire teams could watch it work and jump in, and it built that capability twice on its own. The first version was a homegrown agent loop: an API call wired to a few tools, sometimes looping back for a second pass. The second, about a year ago, was the Claude Agent SDK wrapped in a Slack app. Both shipped, and both did the job.
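
For a sense of what such a loop involves, here is a minimal sketch of the general pattern, not Carvana's code. The reply format, the search_logs tool, the stub model, and the two-pass limit are all hypothetical, and the stub stands in for a real API call.

```python
from typing import Callable

# Assumption: the model returns {"answer": ...} or {"tool": ..., "input": ...}.
# This shape is hypothetical and does not mirror any real API.
Model = Callable[[list], dict]


def run_agent(model: Model, tools: dict, question: str, max_passes: int = 2) -> str:
    messages = [{"role": "user", "content": question}]
    for _ in range(max_passes):
        reply = model(messages)
        if "answer" in reply:
            return reply["answer"]
        # The model asked for a tool: run it and feed the result back in.
        result = tools[reply["tool"]](reply["input"])
        messages.append({"role": "assistant", "content": reply})
        messages.append({"role": "tool", "content": result})
    return "No answer within the pass limit."


def stub_model(messages: list) -> dict:
    """Hypothetical stand-in: request one tool call, then answer from its result."""
    if messages[-1]["role"] == "user":
        return {"tool": "search_logs", "input": "timeout"}
    return {"answer": f"Found: {messages[-1]['content']}"}


tools = {"search_logs": lambda term: f"3 lines match '{term}'"}  # hypothetical tool
print(run_agent(stub_model, tools, "Why is checkout slow?"))
# prints: Found: 3 lines match 'timeout'
```

The loop itself is short. Hosting, authentication, and permissions all sit outside it, and a team that builds its own bot has to supply them.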

"Our internal tools demonstrated what was possible," said Alex Devkar, SVP of Engineering and Analytics at Carvana, "but maintaining them required time and resources that could be better spent running the business." A small team had to babysit the bots on top of its real work. Access controls presented a bigger challenge. The homegrown bots were limited, especially because connecting them to additional services while preserving team-specific permissions would have required significant additional work. Carvana’s wholesale platform team ultimately chose not to adopt the tools because the team was uncertain how long they would be supported, or whether another migration would soon follow.

The solution

Managed agents with per-team identities

When Claude Tag launched, Carvana didn’t hesitate. "Tag was an obvious next step for us," Devkar said. "It has all the might of Anthropic behind it, from hosting and authentication to the underlying infrastructure, allowing our teams to focus on applying the technology to meaningful business problems." What sold him was one feature in particular: the ability to drop a bundle, a packaged set of instructions, tools, and access scoped to one team's use case, into a single Slack channel. "Bundles are one of Claude Tag’s most valuable capabilities," he said. "They allow us to tailor the instructions, tools, and access to how each team works, making the experience both useful and scalable."
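
One way to picture a bundle is as a small record attached to a channel. The sketch below models only that idea; it is not Claude Tag's configuration format, and the field names, channel names, tool names, and identities are all hypothetical.

```python
from dataclasses import dataclass


@dataclass(frozen=True)
class Bundle:
    """Hypothetical model of a bundle: instructions, tools, and access."""
    instructions: str
    tools: frozenset
    identity: str  # which scoped access the agent uses in this channel


# All names are made up for illustration.
BUNDLES = {
    "#retail-science-alerts": Bundle(
        instructions="Post a root-cause analysis in the team's format.",
        tools=frozenset({"read_code", "open_pull_request"}),
        identity="retail-science",
    ),
    "#wholesale-intake": Bundle(
        instructions="Trace each report to its underlying cause.",
        tools=frozenset({"read_code", "read_tickets"}),
        identity="wholesale",
    ),
}


def can_use(channel: str, tool: str) -> bool:
    """Check whether the channel's bundle includes the tool."""
    return tool in BUNDLES[channel].tools


print(can_use("#retail-science-alerts", "open_pull_request"))  # True
print(can_use("#wholesale-intake", "open_pull_request"))       # False
```

In this model the channel determines the behavior, so the same agent acts differently for each team without a separate bot per team.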

Customization made Claude Tag easy to drop into a single channel; the way it handled access let Carvana deploy it everywhere. Claude Tag can run under its own scoped identities, so Carvana set up one connection to its cloud data warehouse, plus separate identities that give individual teams their own slice of the data. "Claude Tag gives us the flexibility to provide teams with access to the data they need while maintaining appropriate controls," Devkar noted. "Previously, we would have had to build and maintain those protections ourselves." The wholesale platform team now relies on Claude Tag in production. When someone needs a vehicle’s status from an internal system, Claude Tag runs the vehicle identification number (VIN) through Carvana’s data warehouse to trace where the vehicle is in the process and what state it is in.
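
The pattern of one connection with many identities can be sketched as follows. This is an illustration under stated assumptions: SQLite stands in for the cloud warehouse, and the table, columns, identities, grants, and VIN are hypothetical placeholders rather than Carvana's schema.

```python
import sqlite3
from typing import Optional

# One shared connection. SQLite is a stand-in for a cloud data warehouse.
conn = sqlite3.connect(":memory:")
conn.execute("CREATE TABLE vehicle_events (vin TEXT, step INTEGER, stage TEXT, state TEXT)")
conn.executemany(
    "INSERT INTO vehicle_events VALUES (?, ?, ?, ?)",
    [  # hypothetical rows with a placeholder VIN
        ("TESTVIN0000000001", 1, "intake", "complete"),
        ("TESTVIN0000000001", 2, "inspection", "on hold"),
    ],
)

# Assumption: each identity maps to the set of tables it may read.
GRANTS = {"wholesale": {"vehicle_events"}, "verification": {"release_logs"}}


def vehicle_status(identity: str, vin: str) -> Optional[tuple]:
    """Return the latest (stage, state) for a VIN, or None if it is unknown."""
    if "vehicle_events" not in GRANTS.get(identity, set()):
        raise PermissionError(f"{identity} may not read vehicle_events")
    return conn.execute(
        "SELECT stage, state FROM vehicle_events "
        "WHERE vin = ? ORDER BY step DESC LIMIT 1",
        (vin,),
    ).fetchone()


print(vehicle_status("wholesale", "TESTVIN0000000001"))  # ('inspection', 'on hold')
```

The grant check lives in application code here only to keep the example self-contained. A production setup would more likely have the warehouse enforce each identity's permissions itself.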

Carvana’s internal testing group, known as the Pathfinders, has been evaluating Claude models since Sonnet 3.5, using them for coding and other complex, multi-step work. Claude Tag now defaults to Opus 5, which Carvana has found well suited to the range of tasks its teams run through it. Across the company, teams choose among Opus, Sonnet, and Haiku based on the needs of each workflow.

Fable is also available to select power users beyond engineering. In one example, a senior attorney at Carvana used Fable to work across large transaction document sets, maintaining consistency even deep into lengthy reviews. The attorney particularly values Fable’s ability to distinguish between facts and estimates and to identify gaps in the source material rather than fill them with plausible answers. “In my work, a confident wrong answer is far worse than no answer,” the attorney said.

From alert to merged fix

The retail science, verification, and wholesale platform teams all get initial alerts the same way: Slack. Claude Tag monitors the Slack channels where production monitoring warnings show up and automatically begins investigating. "Our teams are using Claude Tag to move from a production alert in Slack to investigation, a pull request, human review, and ultimately resolution," Devkar said.
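
The sequence Devkar describes can be read as a small state machine with one gate that only a person can open. The sketch below uses his stage names; the advance function is a hypothetical helper, not documented Claude Tag behavior.

```python
from enum import Enum, auto


class Stage(Enum):
    ALERT = auto()
    INVESTIGATION = auto()
    PULL_REQUEST = auto()
    HUMAN_REVIEW = auto()
    RESOLVED = auto()


# Transitions that need no approval in this sketch.
NEXT = {
    Stage.ALERT: Stage.INVESTIGATION,
    Stage.INVESTIGATION: Stage.PULL_REQUEST,
    Stage.PULL_REQUEST: Stage.HUMAN_REVIEW,
}


def advance(stage: Stage, approved: bool = False) -> Stage:
    """Hypothetical helper: move one step, waiting at review for approval."""
    if stage is Stage.HUMAN_REVIEW:
        if not approved:
            return stage  # no approval yet, so nothing moves
        return Stage.RESOLVED
    return NEXT.get(stage, stage)  # RESOLVED is terminal


stage = Stage.ALERT
for _ in range(10):
    stage = advance(stage)
print(stage.name)                          # HUMAN_REVIEW
print(advance(stage, approved=True).name)  # RESOLVED
```

However many times the automated steps run, an alert in this model cannot reach resolution until a reviewer approves.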

On the retail science team, that flow runs on a standing prompt and a fixed format for root-cause write-ups. Alerts arrive already investigated: Claude Tag works out who owns the broken code, tags them, and lays out its analysis in the exact shape the team asked for. It picked that format up once, from a single prompt, and has kept to it since. Engineers now ask it to open the pull request straight from the analysis, so fixing a bug turns into one more message in the same thread.

Carvana's customer verification team wired Claude Tag into the Slack channel where software releases and errors already land. Claude Tag checks every release against a baseline from the hour before it shipped, comparing errors, warnings, and log volume without anyone asking. The comparison logic lives as a skill in the team's own repo, next to the runbooks and the notes for each alert, so knowledge that used to sit with a couple of senior engineers is now in version control and applied the same way at 3 a.m. as at noon. One weekend, a deployment behaved in a way the existing logs could not explain. Rather than give up, Claude Tag opened a pull request to add better logging, improving the system it was watching.
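
A comparison of that kind might look like the sketch below. The three metrics and the one-hour baseline come from the description above; the one-hour window after release, the 50% tolerance, the log level names, and the sample logs are assumptions, and this is not the team's actual skill.

```python
from collections import Counter
from datetime import datetime, timedelta


def summarize(logs: list, start: datetime, end: datetime) -> dict:
    """Count errors, warnings, and total lines for start <= timestamp < end."""
    levels = Counter(level for ts, level in logs if start <= ts < end)
    return {
        "errors": levels["ERROR"],   # level names are assumed
        "warnings": levels["WARN"],
        "volume": sum(levels.values()),
    }


def check_release(logs: list, shipped_at: datetime, tolerance: float = 0.5) -> dict:
    """Return {metric: (before, after)} for metrics that moved past tolerance."""
    hour = timedelta(hours=1)
    before = summarize(logs, shipped_at - hour, shipped_at)
    # Assumption: compare against an equal-length window after the release.
    after = summarize(logs, shipped_at, shipped_at + hour)
    flagged = {}
    for metric, base in before.items():
        change = (after[metric] - base) / max(base, 1)  # avoid dividing by zero
        if metric == "volume":
            change = abs(change)  # a sharp drop in volume also counts
        if change > tolerance:
            flagged[metric] = (base, after[metric])
    return flagged


# Hypothetical logs: errors triple after the release while info lines stay flat.
shipped = datetime(2025, 1, 1, 12, 0)
offset = timedelta(minutes=30)
logs = (
    [(shipped - offset, "INFO")] * 20 + [(shipped - offset, "ERROR")] * 2
    + [(shipped + offset, "INFO")] * 20 + [(shipped + offset, "ERROR")] * 6
)
print(check_release(logs, shipped))  # {'errors': (2, 6)}
```

Volume is checked in both directions because a service that stops logging can look healthy if only errors are counted.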

The wholesale platform team gave Claude Tag the hardest test: two weeks in its intake and alert channels. It had read-only access to the same resources an on-call engineer would typically consult, including work tickets, build history, and code. Across five cases, Claude Tag traced the initial report to its underlying cause and identified the relevant code rather than restating the symptom. In one case, it investigated an intermittent reporting gap and determined that the issue originated in a downstream service rather than in the system initially suspected.

It also scoped a feature request down to a precise set of changes, caught a design trap the requester had missed, and triaged a build failure, then walked back its own first conclusion when a retry proved it wrong. Told that an infrastructure outage was the likely cause of one alert, it stood down, checked that nothing bad had slipped through, and flagged a follow-up for after the outage cleared. It closed each case the way a careful engineer would, with a ticket filed, a pull request offered, or a fix deliberately not made. "They're letting Tag be a teammate," Devkar said.

Not every issue needs to interrupt an engineer in real time. Some teams schedule Claude Tag to check pipelines and feature flags hourly, identify problems, and initiate the appropriate follow-up. The approach costs less than continuous monitoring while helping engineers stay focused on higher-priority work, Devkar said.
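
A single pass of such a check could be as small as the sketch below. The input shapes, the pipeline and flag names, and the definition of a stale flag as one unchanged for 90 days are all assumptions made for illustration.

```python
from datetime import datetime, timedelta


def hourly_check(pipelines: dict, flags: dict, now: datetime,
                 stale_after: timedelta = timedelta(days=90)) -> list:
    """Return follow-ups for failed pipelines and stale feature flags.

    Assumptions: pipelines maps name -> last run status, flags maps
    name -> time of last change, and 90 days unchanged counts as stale.
    """
    followups = [
        f"investigate pipeline {name}"
        for name, status in pipelines.items() if status == "failed"
    ]
    followups += [
        f"propose removing flag {name}"
        for name, changed in flags.items() if now - changed > stale_after
    ]
    return followups


now = datetime(2025, 6, 1)
pipelines = {"nightly-etl": "failed", "pricing-refresh": "ok"}                    # hypothetical
flags = {"old-checkout": datetime(2025, 1, 1), "new-search": datetime(2025, 5, 20)}  # hypothetical
print(hourly_check(pipelines, flags, now))
# ['investigate pipeline nightly-etl', 'propose removing flag old-checkout']
```

The trade-off is delay: on an hourly schedule, a failure can go unnoticed for up to an hour, which suits issues that do not need an immediate response.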

The outcome

Alerts that stop firing

Claude Tag spread organically across Carvana. Teams shared successful investigations in open Slack channels, allowing others to see how it worked and identify additional use cases. The wholesale team that had declined to adopt the homegrown bots went all in on Claude Tag. "Once the team saw that Claude Tag had the capabilities and controls it needed, they were able to adopt with confidence," Devkar explained. 

Even the migration off the old bots became a job for Claude Tag. One Pathfinder pointed it at the outgoing chatbot with a single instruction: "Watch all of the answers from that chatbot, which has skills to do the work, and pick up all the things you need to pick up in order to replace it." It spent a week or two working through the old bot's output, and the team switched over soon after. 

In the retail science channel, alert volume declined 56% as Claude Tag helped teams address recurring root causes rather than repeatedly clearing the same alerts. On the wholesale platform team, Claude Tag cut the time required to reach an answer by 65% because it reviews the tickets, build history, and code that an engineer previously would have searched by hand.
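
Both figures read as relative reductions from a baseline. The worked example below shows what they imply; the symbols are introduced here for illustration, and the baselines of 100 alerts and 60 minutes are hypothetical round numbers, not Carvana's data.

```latex
% r is the relative reduction; x_before and x_after are the measured values.
r = \frac{x_{\text{before}} - x_{\text{after}}}{x_{\text{before}}}
\quad\Longrightarrow\quad
x_{\text{after}} = (1 - r)\, x_{\text{before}}

% Hypothetical baseline of 100 alerts, r = 0.56:
(1 - 0.56) \times 100 = 44 \text{ alerts}

% Hypothetical baseline of 60 minutes, r = 0.65:
(1 - 0.65) \times 60 = 21 \text{ minutes}
```

On this reading, an answer takes 35% of the time it used to, or a little over a third.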

The change shows up in more than the two numbers above. People filed issues before Tag, but they raise far more of them now, because they know Claude Tag will pick each one up and carry it toward a fix.

The next frontier for AI coding assistants is bigger than triage. Half a dozen teams inside Carvana are now building multiplayer flows on top of Claude Tag. "This evolution is a more collaborative environment where product managers and engineers can move from identifying a bug or proposing an idea to developing and shipping a solution together," Devkar said. "That work can begin in the tools where teams already collaborate, without every step requiring someone to open a code editor. That's the key in a multiplayer environment."