Case study | Claude Platform

Caylent turns months of migration work into days with Claude Agent SDK

Industry: Professional services
Company size: Medium
Product: Claude Platform
Partner: AWS
Location: North America

90% reduction in engineering hours on a 2,500-procedure database migration

$600,000 in annual licensing eliminated alongside a 58% faster migration

One database migration can cost more than 10,000 hours of engineering work before a single workload is validated. For years, that math priced modernization out of reach. Caylent, a cloud consultancy that helps more than 1,200 customers build and run their systems on Amazon Web Services (AWS), built Caylent Accelerate™ to change it. The agentic delivery system runs hundreds of Claude instances in parallel and finishes migrations in days instead of months.

With Claude, Caylent:

  • Cut engineering hours by 90% on a 2,500-procedure database migration
  • Eliminated $600,000 in annual licensing for a global enterprise SaaS customer
  • Completed database migrations 58% to 82% faster across four additional customer engagements
  • Compressed pre-sales environment analysis from weeks to hours
  • Expedited 70% of cloud operations remediation work and cut mean time to resolution by 40%
  • Reached daily Claude use by more than 85% of its 900-plus-person team, with Claude Code as the primary development environment

The challenge

Migration math that priced out modernization

Caylent's work centers on getting customer systems onto AWS and modernizing what already runs there, and database migration was the sharpest pain point. When a customer moves from a legacy commercial database to a modern open-source one on AWS, thousands of stored procedures have to be translated one by one, at roughly four hours each, by engineers fluent in both platforms. That expertise is rare, and many customers deferred migration entirely, letting technical debt compound.
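
A minimal sketch of that math, using the roughly 2,600 hours of hand translation this case study reports for its 2,500-procedure migration. The five-engineer team and the 40-hour week are assumptions added to turn hours into calendar time, and the function name is hypothetical.

```python
def calendar_weeks(total_hours: float, engineers: int, hours_per_week: float = 40.0) -> float:
    """Elapsed weeks if the work divides evenly across the team."""
    # Assumption: a 40-hour week with no time lost to review or rework.
    return total_hours / (engineers * hours_per_week)


hours = 2600                                # reported hours when translated by hand
weeks = calendar_weeks(hours, engineers=5)  # 13.0, for a hypothetical team of five
```

Under those assumptions, translation alone occupies five specialists for about three months.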

Cloud migration assessments had a parallel problem: mapping application and server dependencies for a mid-sized environment consumed months of analysis before a single server moved. "Human bandwidth set a hard ceiling on how many engagements we could accurately scope," the team explained.
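
To show what dependency mapping feeds into, here is a minimal sketch that groups servers that should probably move together. It assumes observed connections are already available as pairs and treats each connected component as one move group. That technique, the function name, and the server names are illustrative assumptions, not Caylent's method.

```python
from collections import defaultdict


def move_groups(servers: set[str], connections: list[tuple[str, str]]) -> list[list[str]]:
    """Return the connected components of the dependency graph."""
    # Assumption: a dependency in either direction ties two servers together.
    neighbors = defaultdict(set)
    for a, b in connections:
        neighbors[a].add(b)
        neighbors[b].add(a)

    seen: set[str] = set()
    groups = []
    for start in sorted(servers):
        if start in seen:
            continue
        seen.add(start)
        group, stack = [], [start]
        while stack:  # depth-first walk over everything reachable from start
            node = stack.pop()
            group.append(node)
            for nxt in neighbors[node] - seen:
                seen.add(nxt)
                stack.append(nxt)
        groups.append(sorted(group))
    return groups


# Hypothetical inventory and traffic data.
groups = move_groups(
    {"web-1", "app-1", "db-1", "batch-1", "report-1"},
    [("web-1", "app-1"), ("app-1", "db-1"), ("report-1", "batch-1")],
)
# [['app-1', 'db-1', 'web-1'], ['batch-1', 'report-1']]
```

The grouping step is cheap. The slow part is likely upstream: discovering and confirming the connections in the first place.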

Building agents with the Claude Agent SDK

The Claude Agent SDK is a collection of tools that helps developers build powerful agents on top of Claude Code.

The solution

Proven on Caylent first

The route to Accelerate started inside Caylent. "We became our own first customer before we built anything for anyone else," the team said. More than 85% of the company's 900-plus employees use Claude daily, and DevBench, an internal harness for large engineering backlogs, compresses hundreds of hours of effort into 10 to 20 hours.

"Caylent runs on Claude," said Randall Hunt, Chief Technology Officer at Caylent. "We’ve deployed Claude Enterprise company-wide and made Claude Code our engineers’ primary development tooling. We’ve already instrumented Claude Tag in several workstreams across departments and we built our global context management and autonomous backlog development systems entirely on Claude models. This daily operating experience, combined with Anthropic’s pace of innovation, has convinced us that we’re building on a compounding technology stack. Through Caylent Accelerate and ACE, our Anthropic consulting division, we put these same patterns to work for our customers."

Model selection for customer deployments began with one constraint: as an AWS Premier Tier Services Partner, Caylent runs Accelerate inside customers' own AWS environments through Amazon Bedrock, so models unavailable on Bedrock were ruled out immediately. Caylent then tested frontier and fine-tuned open-source models on security, enterprise suitability, and task performance. Claude stood out on instruction-following, code generation across database dialects, and reasoning over the long contexts that migrations produce. "In production, inconsistent outputs are expensive, and Claude's reliability was the deciding factor," the team noted.
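
One way to picture that process is a hard gate followed by a ranking that rewards consistency. In this minimal sketch, Bedrock availability is the gate, as described above. Ranking by each model's worst score across repeated runs is an assumption standing in for "reliability," and the model names and scores are made-up placeholders, not evaluation results.

```python
from dataclasses import dataclass


@dataclass(frozen=True)
class Candidate:
    name: str
    on_bedrock: bool
    run_scores: tuple[float, ...]  # hypothetical: one score per repeat of the same task


def rank(candidates: list[Candidate]) -> list[str]:
    """Drop ineligible models, then order the rest by worst-case score."""
    eligible = [c for c in candidates if c.on_bedrock]
    # Assumption: the lowest run is a usable proxy for reliability.
    eligible.sort(key=lambda c: min(c.run_scores), reverse=True)
    return [c.name for c in eligible]


# Placeholder data for illustration only.
ranking = rank([
    Candidate("model-a", True, (0.95, 0.60, 0.97)),
    Candidate("model-b", True, (0.82, 0.81, 0.83)),
    Candidate("model-c", False, (0.99, 0.99, 0.99)),
])
# ['model-b', 'model-a']
```

Here model-a has the higher average but loses on its one bad run, and model-c is never scored because it fails the gate.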

How it works: Specialized agents inside a customer's own AWS account

With the model chosen, the question became orchestration. The first version of Accelerate ran on a homegrown harness. It proved the concept but was brittle: the custom orchestration code was hard to maintain and slow to extend.

The team rebuilt Accelerate on the Claude Agent SDK, adopting the same agent loop and tool infrastructure that powers Claude Code. Heavier orchestration frameworks added abstraction the pipelines didn't need. The Claude Agent SDK let the team define agent behavior directly in Markdown, keeping orchestration logic in prompts rather than application code. That made Accelerate, in the team's words, "faster to build, easier to iterate, and simpler to debug."
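
A minimal sketch of what a Markdown-defined agent can look like, assuming the frontmatter layout Claude Code uses for subagent files (name, description, tools, and model, followed by the prompt). The agent's wording is hypothetical, and the small parser exists only to show how little application code the definition needs. It is not part of the Claude Agent SDK or of Accelerate.

```python
from dataclasses import dataclass

# Hypothetical agent file: settings in the frontmatter, behavior in the body.
AGENT_MD = """\
---
name: inventory-parser
description: Lists every object in a database export.
tools: Read, Grep, Glob
model: haiku
---
Read the exported schema files.
Report each object's name, type, and source file. Do not modify anything.
"""


@dataclass(frozen=True)
class AgentSpec:
    name: str
    model: str
    tools: tuple[str, ...]
    prompt: str


def parse_agent(text: str) -> AgentSpec:
    """Illustrative parser for flat 'key: value' frontmatter (not full YAML)."""
    _, header, body = text.split("---\n", 2)
    fields = dict(line.split(": ", 1) for line in header.splitlines())
    tools = tuple(tool.strip() for tool in fields["tools"].split(","))
    return AgentSpec(fields["name"], fields["model"], tools, body.strip())


spec = parse_agent(AGENT_MD)
# spec.tools is ('Read', 'Grep', 'Glob'): read-only access
```

With this shape, changing what an agent does means editing prose in a file, and the diff can be reviewed like any other text change.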

Each workflow Accelerate runs for a customer is now a pipeline of stages assigned to specialized Claude agents, each scoped to only the tools it needs: an inventory parser, a dialect translator, a guardrail validator, and a summary generator. An orchestrator routes work between them and selects the right model for each task: Haiku for high-volume parsing, Sonnet for synthesis and executive output.

In database modernization, the pipeline parses the full inventory, classifies every object by complexity, and retires dead code before translation begins. Claude translates the active objects into the target dialect and tests them, the guardrail agent validates each translation before it is committed, and a summary agent turns the results into a business-ready assessment with time and cost projections.

The division of labor is deliberate. "Deterministic scripts handle precision tasks," the team explained. "Claude handles everything requiring reasoning, judgment, or language, which is most of the work." Engineers validate edge cases and final output.
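
The control flow of that pipeline can be sketched as retire, translate, validate, then commit. This minimal version swaps the translator and guardrail agents for plain string functions so it runs offline, and it leaves out complexity classification, model routing, testing, and the summary stage. All names are hypothetical.

```python
from collections.abc import Callable
from dataclasses import dataclass, field


@dataclass(frozen=True)
class DbObject:
    name: str
    source: str
    active: bool


@dataclass
class Outcome:
    retired: list[str] = field(default_factory=list)
    committed: dict[str, str] = field(default_factory=dict)
    rejected: list[str] = field(default_factory=list)


def run_pipeline(
    inventory: list[DbObject],
    translate: Callable[[str], str],
    validate: Callable[[str], bool],
) -> Outcome:
    # Dead code is retired first, so it never reaches the translator.
    outcome = Outcome(retired=[o.name for o in inventory if not o.active])
    for obj in inventory:
        if not obj.active:
            continue
        target = translate(obj.source)
        if validate(target):  # nothing commits without passing the guardrail
            outcome.committed[obj.name] = target
        else:
            outcome.rejected.append(obj.name)
    return outcome


def stub_translate(sql: str) -> str:
    """Hypothetical stand-in for the translator agent (T-SQL to PostgreSQL)."""
    return sql.replace("GETDATE()", "now()").replace("ISNULL(", "COALESCE(")


def stub_validate(sql: str) -> bool:
    """Hypothetical stand-in for the guardrail agent: rejects leftover T-SQL."""
    return not any(token in sql for token in ("GETDATE(", "ISNULL(", "@@ROWCOUNT"))


result = run_pipeline(
    [
        DbObject("get_now", "SELECT GETDATE()", active=True),
        DbObject("old_report", "SELECT 1", active=False),
        DbObject("count_rows", "SELECT @@ROWCOUNT", active=True),
    ],
    stub_translate,
    stub_validate,
)
# retired: ['old_report'], committed: {'get_now': 'SELECT now()'}, rejected: ['count_rows']
```

Even the passing case hides a judgment call: PostgreSQL's now() returns the start time of the current transaction, so it is not always a drop-in match for GETDATE(). Differences like that are why token substitution alone is not enough.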

Everything stays inside the customer's AWS account: no data moves to external systems, no customer data is used for model training, and an AWS CloudTrail audit log captures every AI-assisted action.

Accelerate also runs before a contract is signed. In hours rather than weeks, it produces a complexity breakdown, a time estimate, and projected savings, so the first sales conversation starts from evidence.
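
Returning to the audit log, a minimal sketch of how a customer might pull model calls out of a CloudTrail log file. It assumes the standard "Records" layout and that Bedrock invocations appear under the event source and event names listed in the code, which should be checked against current AWS documentation. The sample records and the role name are hypothetical.

```python
import json

# Assumption: these event names cover the Bedrock calls worth auditing.
INVOKE_EVENTS = {"InvokeModel", "InvokeModelWithResponseStream", "Converse", "ConverseStream"}


def model_calls(log_json: str) -> list[tuple[str, str, str]]:
    """Return (time, caller ARN, event name) for each Bedrock invocation."""
    return [
        (r["eventTime"], r["userIdentity"].get("arn", "unknown"), r["eventName"])
        for r in json.loads(log_json)["Records"]
        if r["eventSource"] == "bedrock.amazonaws.com" and r["eventName"] in INVOKE_EVENTS
    ]


# Hypothetical log content, trimmed to the fields used above.
CALLER = "arn:aws:sts::111122223333:assumed-role/migration-agent/run-1"
sample_log = json.dumps({"Records": [
    {"eventTime": "2025-01-01T00:00:00Z", "eventSource": "bedrock.amazonaws.com",
     "eventName": "InvokeModel", "userIdentity": {"arn": CALLER}},
    {"eventTime": "2025-01-01T00:00:05Z", "eventSource": "s3.amazonaws.com",
     "eventName": "ListBuckets", "userIdentity": {"arn": CALLER}},
]})

calls = model_calls(sample_log)  # keeps only the InvokeModel record
```

A log like this answers who called a model and when. Capturing prompt and response content is a separate Bedrock setting, model invocation logging.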

"Caylent runs on Claude."
Randall Hunt, Chief Technology Officer, Caylent

The outcome

90% fewer hours and a cleaner database

The flagship engagement, one of Accelerate's earliest, cut migration hours by 90% for Arborgold. The software company had carried its SQL Server estate for more than a decade: 2,500 stored procedures across five database clusters, the kind of technical debt a founder-owned software business keeps deferring because the cost never seems justified. The target was Amazon Aurora PostgreSQL, and translating by hand would have taken roughly 2,600 hours.

Accelerate started by reading the whole estate, and the first finding changed the project: 1,850 of the 2,500 procedures were dead code that no workload had touched in years, objects a manual team would have translated anyway. Claude classified every object, retired the dead ones, translated the 650 active procedures, and validated each through the guardrail agent. The migration finished in about 220 hours instead of 2,600, with active procedures translated 66% faster than with the general-purpose AI tools tried without Accelerate. With projected database costs down 77%, Arborgold ended up with a cleaner database than it started with and a modernization path that had been out of reach the week before.
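
The case study does not say how dead code was identified, so this is a minimal sketch of one plausible rule: a procedure counts as active if it ran after a cutoff date or if an active procedure can call it. The rule, the cutoff, the inputs, and the procedure names are all assumptions.

```python
from datetime import date
from typing import Optional


def split_inventory(
    last_run: dict[str, Optional[date]],
    calls: dict[str, set[str]],
    cutoff: date,
) -> tuple[set[str], set[str]]:
    """Return (active, dead) procedure names."""
    # Assumption: anything executed on or after the cutoff is a live entry point.
    stack = [name for name, ran in last_run.items() if ran is not None and ran >= cutoff]
    active: set[str] = set()
    while stack:
        name = stack.pop()
        if name in active:
            continue
        active.add(name)
        stack.extend(calls.get(name, ()))  # callees of live code stay live
    return active, set(last_run) - active


# Hypothetical usage data and call graph.
active, dead = split_inventory(
    last_run={
        "bill_customer": date(2025, 6, 1),
        "apply_refund": date(2019, 3, 2),
        "legacy_export": None,
    },
    calls={"bill_customer": {"apply_refund"}},
    cutoff=date(2023, 1, 1),
)
# dead == {'legacy_export'}; apply_refund survives because live code can call it
```

Following the call graph protects procedures behind rarely taken branches. The usage data needs care too: SQL Server's sys.dm_exec_procedure_stats view only covers procedures whose plans are still cached, so it cannot prove years of disuse on its own.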

A software asset management company brought a smaller version of the same problem: 257 Oracle objects scoped at roughly 1,486 hours. Accelerate finished in about 268 hours, an 82% cut that saved $202,000. "The economics hold whether the migration is large or small," the team said. The pattern held elsewhere: migrations ran 73% faster at a healthcare IT provider, 75.7% faster at a data services firm that saved 2,374 engineering hours, and 58% faster at a global enterprise SaaS company that also eliminated $600,000 in annual licensing.
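
Two of the reported percentages can be recomputed from the hours given above. This minimal sketch computes the share of baseline hours removed.

```python
def reduction_pct(baseline_hours: float, actual_hours: float) -> float:
    """Share of baseline hours removed, as a percentage."""
    return round(100 * (baseline_hours - actual_hours) / baseline_hours, 1)


arborgold = reduction_pct(2600, 220)   # 91.5, reported as 90%
asset_mgmt = reduction_pct(1486, 268)  # 82.0
```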

Looking ahead: A practice built on Claude from day one

The architecture also reaches past migration. In Accelerate for Agentic Cloud Operations, Caylent's new managed services offering, Claude on Amazon Bedrock AgentCore expedites 70% of remediation work and has cut mean time to resolution by 40%, leaving Caylent's engineers to focus on the work that moves the business forward.

Caylent's newest practice has been Claude-powered from day one: in April 2026, the company launched ACE (Anthropic Consulting and Engineering), advancing its role as a Preferred Services Partner in the Claude Partner Network. Forward-deployed teams embed inside customer organizations to build the integrations and internal capabilities that make AI adoption stick. Every stage of an engagement runs on Claude Code, and DevBench is now available to ACE customers. Demand for that work is concentrating among software-intensive enterprises, and the team sees the question changing: "They have stopped asking whether AI belongs in the software development lifecycle and started asking how to operationalize it."