Case study | Claude Platform

Charm Industrial accelerates carbon removal operations with Claude

Industry: Beneficial Deployments
Company size: Small
Product: Claude Platform
Location: North America

3-6 months to days: carbon credit verification time

Geological research and permitting acceleration

Charm Industrial uses Claude to transform their carbon removal operations, from accelerating scientific research to automating verification processes critical to reversing climate change.

With Claude, Charm Industrial:

  • Reduced carbon credit verification time from 3-6 months to just days
  • Accelerated geological site research and permitting processes
  • Automated marketing operations through AI agents

Managing massive data complexity in carbon removal

Charm Industrial removes carbon from the atmosphere using agricultural and forestry residues, such as corn stover and wildfire mitigation thinnings, which hold carbon that plants captured from the air. Specialized fast pyrolysis machines convert this biomass into a stable, carbon-rich bio-oil, which is then permanently stored in underground wells overseen by the Environmental Protection Agency.

Charm Industrial sells carbon removal credits to companies seeking to offset their emissions. Each credit is a verified certificate representing one ton of CO₂ permanently removed from the atmosphere. With customers like Stripe, JP Morgan, and Google relying on these credits, Charm processes tens of thousands of data points, spanning dozens of systems and hundreds of components, for every ton of carbon removed.
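To see how stored bio-oil relates to one-ton credits, here is a minimal sketch of the arithmetic. The CO₂-to-carbon mass ratio (44.01 / 12.011) is standard chemistry. Everything else is an assumption for illustration: the function names, the 40% carbon fraction, the emissions figure, and the simplification of subtracting a single lump of process emissions. It is not Charm’s accounting methodology.

```python
from math import floor

# Molar mass of CO2 divided by molar mass of carbon (about 3.664).
CO2_PER_CARBON = 44.01 / 12.011


def net_removal_tons(bio_oil_tons: float, carbon_fraction: float,
                     process_emissions_tons: float) -> float:
    """Hypothetical helper: CO2 equivalent stored, minus CO2 emitted."""
    gross = bio_oil_tons * carbon_fraction * CO2_PER_CARBON
    return gross - process_emissions_tons


def whole_credits(net_tons: float) -> int:
    """Hypothetical rule: one credit per full ton, never below zero."""
    return max(0, floor(net_tons))


# Assumed, illustrative inputs; these are not Charm figures.
net = net_removal_tons(bio_oil_tons=100, carbon_fraction=0.40,
                       process_emissions_tons=30)
print(round(net, 1), whole_credits(net))  # 116.6 116
```

Each input in this sketch would itself come from many underlying measurements, which suggests why a single credit can depend on so many data points.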

[Image: Charm Pyrolyzer]

“We collect everything from meter readings on our pyrolyzers to truck scale tickets, all of which must be meticulously tracked and verified for carbon credit certification,” said Kevin Niparko, Head of Product at Charm Industrial.

This data complexity compounds throughout their operations: site selection requires analyzing geological data fragmented across state and county databases, while their chemistry lab generates thousands of experimental data points that need rapid analysis.

The traditional approach to managing this data created a significant bottleneck. Carbon audits that took three to six months meant work completed in January wouldn’t generate revenue until mid-year. Manual data collection and processing also increased the risk of delays in identifying errors, making corrections difficult and costly.

“To achieve our ambitious mission and create the global impact we’re targeting, we need to leverage AI and new technologies to scale effectively,” Niparko explained.

Choosing Claude for intelligence and speed

After evaluating multiple AI models, Charm chose Claude for what Niparko described as “the optimal balance of intelligence and speed.” The decision came down to Claude’s ability to process diverse data types accurately and deliver results quickly.

“Claude delivers exactly what we need—high intelligence that consistently provides accurate answers without the long wait times we’ve seen with other models,” Niparko explained.

This balance proved critical for Charm’s diverse use cases, from analyzing complex geological surveys to generating code for system migrations.

[Image: Charm Carbon Removal Process]

How Claude powers carbon removal at scale

Claude’s most notable impact has been on one of Charm’s most pressing operational challenges: carbon credit verification. Their automated verification system cut audit completion time from months to days, enabling faster revenue recognition and improved cash flow.

This acceleration benefits Charm’s customers too. Major corporations purchasing carbon removal credits receive their verified credits sooner, helping them meet their sustainability commitments on schedule. Better data quality also strengthens trust, which is critical when customers are paying for a removal product they can track and measure but will never physically see.

Charm also integrated Claude across their operations through several key implementations:

  • Accelerated research and development: Charm’s chemistry lab uses Claude to design experiments and analyze results faster. For geological research, Claude assembles fragmented data from state and county databases to identify potential carbon storage sites, dramatically reducing the time needed to evaluate new sites and prepare permitting documentation.
  • Field operations support: Charm has integrated Claude into Slack, giving field operators instant access to operational knowledge. Workers can query safety protocols, maintenance procedures, and technical specifications directly where they work.
  • Marketing automation: Charm uses marketing operations agents powered by Claude to manage marketing backlogs, generate blog post drafts, and support outbound communications, automating tasks that previously required dedicated staff time.
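The geological research task above, assembling fragmented state and county data, can be sketched as a normalize-and-merge step. This is a rough sketch under stated assumptions, not Charm’s pipeline: the field names, well identifiers, sample rows, helper functions, and 1,000 m depth cutoff are all hypothetical.

```python
import re

METERS_PER_FOOT = 0.3048


def normalize_id(raw: str) -> str:
    """Hypothetical rule: uppercase, then drop everything but letters and digits."""
    return re.sub(r"[^A-Z0-9]", "", raw.upper())


def merge_records(state_rows, county_rows):
    """Join two assumed schemas into one record per normalized well id."""
    wells = {}
    for row in state_rows:
        record = wells.setdefault(normalize_id(row["well_id"]), {})
        record["depth_m"] = round(row["depth_ft"] * METERS_PER_FOOT, 1)
    for row in county_rows:
        record = wells.setdefault(normalize_id(row["id"]), {})
        record["status"] = row["status"]
    return wells


def shortlist(wells, min_depth_m=1000.0):
    """Keep wells found in both sources that meet the assumed depth cutoff."""
    return sorted(
        well for well, record in wells.items()
        if "status" in record and record.get("depth_m", 0.0) >= min_depth_m
    )


# Assumed sample rows, invented for illustration only.
state = [{"well_id": "W-001", "depth_ft": 5000}, {"well_id": "W-002", "depth_ft": 2000}]
county = [{"id": "w001", "status": "open"}, {"id": "W 003", "status": "open"}]
wells = merge_records(state, county)
print(shortlist(wells))  # ['W001']
```

In a setup like this, a model could plausibly help most with the messy part: working out which fields and identifiers in one database correspond to those in another.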

Importantly, Claude helps Charm’s team focus on their core mission.

“We’ve eliminated much of the routine work that consumed our scientists’ time, allowing them to focus on advancing our carbon removal technology,” said Niparko.

Six months ago, Charm’s leadership launched a company-wide AI initiative that transformed their culture. Employees now share AI discoveries in dedicated Slack channels, and teams across the organization experiment with new use cases and learn from each other’s successes.

Building the future of climate technology

Looking ahead, Charm sees AI as essential to scaling climate solutions globally. The company envisions integrating AI models directly into their manufacturing operations, helping injection teams work faster and collect field data with minimal manual input. This vision extends beyond office work to the heart of their carbon removal operations.

As Charm expands their fleet of pyrolyzers and develops new carbon storage sites nationwide, Claude will continue powering the operational improvements needed to scale carbon removal technology. “AI models like Claude are enabling climate tech companies to scale at the pace required to address climate change effectively,” reflected Niparko.

With Claude accelerating operations, Charm is demonstrating how AI can amplify human efforts to reverse climate change, allowing more companies to join the carbon removal movement and create measurable impact on our planet’s future.