Case study | Claude Platform

ChatAndBuild democratizes AI development globally with Claude

Industry: Software
Company size: Small
Product: Claude Platform
Location: Europe

140,000 users across 111 countries

$84M projected Year 1 revenue from user-created AI agents

ChatAndBuild, an AI-powered no-code app development platform, helps 140,000 users across 111 countries create sophisticated AI applications using natural language. With ChatAndBuild, everyday people, from PE teachers to entrepreneurs, can build AI products without any coding experience.

With Claude, ChatAndBuild:

  • Helps users build 100+ AI applications daily across 40+ languages with production-quality code generation
  • Empowers users to build and monetize AI products, with $84M in projected Year 1 revenue
  • Reduces app development time by 90% for users building AI-powered platforms

Breaking the barriers between human ambition and digital creation

Before Claude, AI development was out of reach for many people. Traditional platforms required extensive coding knowledge, limiting AI creation to technical specialists. Non-English speakers faced the additional barrier of inconsistent language support. Meanwhile, users who invested time building AI expertise lost everything when they switched platforms, leaving them trapped in a rental economy with no ownership of their digital intelligence.

“We faced three seemingly impossible challenges,” explained Christel Buchanan, Founder and CEO of ChatAndBuild. “How do you enable a grandmother in rural Thailand to build sophisticated AI applications using her native language with the same power as a Stanford CS graduate? How do you create AI agents that don’t just respond but actually learn, remember, and grow more valuable over time? And how do you scale this to support millions of cognitive assets while maintaining safety and performance?”

These weren’t just technical hurdles; solving them required reimagining how humans interact with AI.

Choosing Claude for universal language understanding and code generation

After rigorously testing every major AI model, ChatAndBuild concluded that Claude was the only one capable of supporting its vision. Claude’s capabilities aligned with the company’s mission of democratizing AI development.

“Choosing Claude wasn’t just a technical decision. It was a strategic bet on the future of human-AI collaboration,” Buchanan emphasized. “While other models struggled with multilingual consistency or generated brittle code, Claude delivered production-quality applications from natural language across 40+ languages.”

The selection process also revealed an unexpected economic advantage. ChatAndBuild found that users working in information-dense languages like Japanese could express complex application requirements in 40-60% fewer tokens than the English equivalents.

“A Japanese user can express complex application requirements in significantly fewer tokens than the English equivalent,” Buchanan noted. “What takes 200 tokens to describe in English might only require 80-100 tokens in Japanese due to the language’s information density.”

This linguistic efficiency creates a built-in economic advantage for non-English speakers. Better token utilization means longer conversation histories, more complex context, and richer agent training, all for the same cost.
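The arithmetic behind this claim can be sketched with Buchanan’s figures (200 tokens in English, 80-100 in Japanese). The 10,000-token budget and the function names are illustrative assumptions, as is the simplification that every message has the same length.

```python
ENGLISH_TOKENS = 200               # figure quoted by Buchanan
JAPANESE_TOKEN_RANGE = (80, 100)   # range quoted by Buchanan
BUDGET = 10_000                    # assumption: hypothetical fixed token budget


def token_savings(baseline: int, alternative: int) -> float:
    """Return the fraction of tokens saved relative to the baseline."""
    return 1 - alternative / baseline


def messages_per_budget(budget: int, tokens_per_message: int) -> int:
    """Return how many whole messages fit, assuming equal-length messages."""
    return budget // tokens_per_message


english_messages = messages_per_budget(BUDGET, ENGLISH_TOKENS)
for tokens in JAPANESE_TOKEN_RANGE:
    saved = token_savings(ENGLISH_TOKENS, tokens)
    fitted = messages_per_budget(BUDGET, tokens)
    print(f"{tokens} tokens: {saved:.0%} fewer, {fitted} messages vs {english_messages}")
# 80 tokens: 60% fewer, 125 messages vs 50
# 100 tokens: 50% fewer, 100 messages vs 50
```

Under these figures, the same budget holds 2 to 2.5 times as many messages. Real counts depend on the tokenizer and the text, so they are best measured rather than assumed.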

Creating measurable economic impact through AI democratization

ChatAndBuild’s impact with Claude goes beyond individual success stories.

“The most profound capability? We’ve made entrepreneurship accessible to anyone with domain expertise,” Buchanan said. “A therapist can create and monetize therapeutic AI agents. A fitness trainer can build personalized workout applications. A financial analyst can create DeFi strategy agents. Claude transformed us from a development platform into an entrepreneurship enablement engine.”

The economic potential is significant. With 140,000 users able to sell the AI agents they create, ChatAndBuild estimates that agent sales could generate $84M in revenue in Year 1, growing to $500M+ by Year 3. Each agent represents human expertise converted into an appreciating digital asset.
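A back-of-the-envelope sketch shows what these projections imply per seller and per year. It is not ChatAndBuild’s revenue model: the share of users who sell agents, the steady annual growth rate, and the function names are all assumptions made for illustration.

```python
USERS = 140_000
YEAR_1_REVENUE = 84_000_000
YEAR_3_REVENUE = 500_000_000   # lower bound of the "$500M+" estimate


def revenue_per_seller(revenue: float, users: int, seller_share: float) -> float:
    """Return average revenue per seller if only a share of users sell agents."""
    return revenue / (users * seller_share)


def annual_growth(start: float, end: float, years: int) -> float:
    """Return the constant yearly growth rate that takes start to end."""
    return (end / start) ** (1 / years) - 1


# Assumption: hypothetical seller shares, not figures from ChatAndBuild.
for share in (1.0, 0.1):
    average = revenue_per_seller(YEAR_1_REVENUE, USERS, share)
    print(f"{share:.0%} of users selling: ${average:,.0f} per seller")

# Assumption: steady growth over the two years from Year 1 to Year 3.
growth = annual_growth(YEAR_1_REVENUE, YEAR_3_REVENUE, 2)
print(f"Implied annual growth: {growth:.0%}")
# 100% of users selling: $600 per seller
# 10% of users selling: $6,000 per seller
# Implied annual growth: 144%
```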

Architecting the future of the cognitive economy

ChatAndBuild’s vision reaches past its current achievements. The company is developing a Language-Optimized AI Development Suite that will automatically optimize developers’ prompts and agent training across languages to maximize capability per token.
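One plausible reading of “capability per token” is a quality score divided by a token count. The minimal sketch here picks the prompt translation with the best ratio, subject to a quality floor. It is not the suite’s design: the class, the function, the 0-1 quality scale, the scores, and the floor are hypothetical, and the token counts loosely follow Buchanan’s earlier example.

```python
from dataclasses import dataclass


@dataclass(frozen=True)
class PromptVariant:
    """Hypothetical record for one translation of the same prompt."""
    language: str
    tokens: int      # token count of this translation
    quality: float   # assumption: evaluation score between 0 and 1


def best_variant(variants: list[PromptVariant], min_quality: float) -> PromptVariant:
    """Return the variant with the highest quality per token above the floor."""
    eligible = [v for v in variants if v.quality >= min_quality]
    if not eligible:
        raise ValueError("no variant meets the quality floor")
    return max(eligible, key=lambda v: v.quality / v.tokens)


# Placeholder scores for illustration only, not measured results.
candidates = [
    PromptVariant("en", tokens=200, quality=0.90),
    PromptVariant("ja", tokens=90, quality=0.85),
]
print(best_variant(candidates, min_quality=0.80).language)  # ja
print(best_variant(candidates, min_quality=0.88).language)  # en
```

The quality floor matters because a pure ratio would favor very short prompts even when they produce poor results.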

“Linguistic diversity is becoming a competitive advantage, challenging English dominance in AI,” Buchanan explained. “We’re creating cognitive derivatives: financial instruments based on agent performance. Imagine AI agent futures markets, or insurance products for cognitive assets.” As ChatAndBuild scales to millions of non-fungible agents (NFAs), it is pushing Claude’s capabilities in novel directions: persistent learning, cross-agent collaboration, and complex reasoning chains.