Case study | Claude Platform

Chatbase helps companies deliver instant, personalized customer support with Claude

Industry: Software
Company size: Small
Product: Claude Platform
Location: North America

Tripled user adoption since integration

60-70% of customers in US/Canada

Chatbase uses Claude for AI-driven customer service, helping businesses provide instant, personalized support across web chat, WhatsApp, Slack, and Instagram. Its platform lets customer service teams automate routine inquiries while maintaining their brand voice and professional standards.

With Claude, Chatbase:

  • Supports B2B and B2C companies, from startups to enterprises like PwC
  • Tripled user adoption
  • Provides support across multiple languages and regions, with 60-70% of customers in US/Canada and a growing presence in Brazil
  • Enables seamless customer support across web chat, WhatsApp, Instagram, and Slack

Building an AI-first customer support platform

Yasser Elsaid founded Chatbase after seeing how emerging AI technologies like vector databases could reshape customer support. Demos of AI holding meaningful conversations about data convinced Elsaid that the same approach could transform customer service.

What began as a document chat interface evolved as enterprise customers pushed for more sophisticated features. Today, Chatbase helps companies automate support across multiple channels while maintaining their brand voice. The platform integrates with business systems so AI agents can take actions, from checking order status in Stripe to processing refunds with human oversight.

Why Chatbase chose Claude for natural customer conversations

Chatbase built a comparison tool that lets customers test different AI models side by side, and Claude’s conversational style stood out in those tests. Elsaid said, “Claude is more conversational and provides more details - it asks questions at the end, trying to see if the problem was solved. Other models are less warm, just straight to the point, not really conversing with the person.”
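
A side-by-side test of this kind can be pictured with a minimal sketch: send the same prompt to each model, then show the replies next to two rough signals that echo Elsaid’s observations (reply length and whether the reply ends with a question). The `compare` function, the model names, the canned replies, and both signals are hypothetical stand-ins, not Chatbase’s actual tool.

```python
from concurrent.futures import ThreadPoolExecutor
from typing import Callable

# Assumption: each model is wrapped as a function from prompt to reply text.
Model = Callable[[str], str]


def compare(prompt: str, models: dict[str, Model]) -> dict[str, dict]:
    """Hypothetical helper: run one prompt through every model."""
    with ThreadPoolExecutor() as pool:
        # Submit all calls first so they can run concurrently.
        futures = {name: pool.submit(fn, prompt) for name, fn in models.items()}
        replies = {name: fut.result() for name, fut in futures.items()}
    return {
        name: {
            "reply": reply,
            "words": len(reply.split()),  # crude proxy for level of detail
            "asks_follow_up": reply.rstrip().endswith("?"),
        }
        for name, reply in replies.items()
    }


# Hypothetical stubs with canned replies in place of real model calls.
models = {
    "model_a": lambda p: "Your order has shipped. Does that answer your question?",
    "model_b": lambda p: "Your order has shipped.",
}

results = compare("Where is my order?", models)
for name, row in results.items():
    print(name, row["words"], row["asks_follow_up"])
# model_a 9 True
# model_b 4 False
```

Signals like these only help sort replies for review; judging warmth still comes down to a person reading the responses.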

Customers who adopt Claude consistently stick with it. Its natural tone and grasp of context make it effective for customer support without extensive customization.

How Chatbase uses Claude to transform customer support

Chatbase’s platform deploys AI agents across multiple communication channels to meet customers where they are. It covers B2C channels like Instagram, Messenger, and WhatsApp, and offers a Slack integration for B2B customers. Elsaid highlighted how companies can customize the AI’s personality and tone, saying, “A few people use their AI agent as their brand mascot to communicate with customers.”
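
One plausible way to keep a single brand voice across those channels is to define the persona once and add a short per-channel hint when building the agent’s instructions. The sketch below assumes that design; `Persona`, `CHANNEL_HINTS`, `build_system_prompt`, the mascot name, and the hint wording are all hypothetical.

```python
from dataclasses import dataclass


@dataclass(frozen=True)
class Persona:
    """Hypothetical brand-level settings shared by every channel."""
    name: str
    tone: str


# Assumption: illustrative style hints, one per supported channel.
CHANNEL_HINTS = {
    "instagram": "Keep replies to a sentence or two.",
    "messenger": "Keep replies short and conversational.",
    "whatsapp": "Keep replies short and easy to read on a phone.",
    "slack": "Include technical detail when it helps resolve the issue.",
}


def build_system_prompt(persona: Persona, channel: str) -> str:
    """Combine the shared persona with the hint for one channel."""
    hint = CHANNEL_HINTS.get(channel.lower())
    if hint is None:
        raise ValueError(f"unsupported channel: {channel}")
    return (
        f"You are {persona.name}, a customer support agent. "
        f"Tone: {persona.tone}. {hint}"
    )


mascot = Persona(name="Pip", tone="playful and upbeat")  # hypothetical mascot
prompt = build_system_prompt(mascot, "WhatsApp")
print(prompt)
```

With this split, a company edits the persona in one place and the change carries over to every channel.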

The platform goes beyond simple chat by connecting to business systems through APIs, which lets AI agents take direct actions. Through integrations like Stripe, agents can check invoices and process refunds, with optional human oversight for sensitive operations. For e-commerce customers, Chatbase is expanding into Shopify integrations so AI agents can serve as shopping assistants, an example of how simple instruction changes adapt the platform to different business needs.
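
Optional oversight of this kind could be sketched as a dispatcher that runs read-only actions immediately and holds sensitive ones until a person approves them. Everything here is an assumption for illustration: `Dispatcher`, the tool names, and the in-memory `INVOICES` table stand in for a real billing integration and make no Stripe calls.

```python
from dataclasses import dataclass, field

# Assumption: an in-memory stand-in for a billing system (amounts in cents).
INVOICES = {"inv_1": {"amount": 4900, "status": "paid"}}


def check_invoice(invoice_id: str) -> dict:
    """Hypothetical read-only tool: return a copy of the invoice."""
    return dict(INVOICES[invoice_id])


def process_refund(invoice_id: str) -> dict:
    """Hypothetical sensitive tool: mark a paid invoice as refunded."""
    invoice = INVOICES[invoice_id]
    if invoice["status"] != "paid":
        raise ValueError("only paid invoices can be refunded")
    invoice["status"] = "refunded"
    return dict(invoice)


TOOLS = {"check_invoice": check_invoice, "process_refund": process_refund}
SENSITIVE = {"process_refund"}


@dataclass
class Dispatcher:
    """Hypothetical gate between the agent's requests and the tools."""
    require_approval: bool = True
    pending: dict[int, tuple[str, dict]] = field(default_factory=dict)
    next_id: int = 1

    def request(self, tool: str, args: dict) -> dict:
        if tool not in TOOLS:
            raise ValueError(f"unknown tool: {tool}")
        if self.require_approval and tool in SENSITIVE:
            # Queue the action instead of running it.
            action_id = self.next_id
            self.next_id += 1
            self.pending[action_id] = (tool, args)
            return {"state": "pending", "action_id": action_id}
        return {"state": "done", "result": TOOLS[tool](**args)}

    def resolve(self, action_id: int, approved: bool) -> dict:
        # pop() removes the entry, so each action is resolved at most once.
        tool, args = self.pending.pop(action_id)
        if not approved:
            return {"state": "rejected"}
        return {"state": "done", "result": TOOLS[tool](**args)}


dispatcher = Dispatcher()
lookup = dispatcher.request("check_invoice", {"invoice_id": "inv_1"})
queued = dispatcher.request("process_refund", {"invoice_id": "inv_1"})
refund = dispatcher.resolve(queued["action_id"], approved=True)
print(lookup["state"], queued["state"], refund["result"]["status"])
# done pending refunded
```

Keeping the approval check in the dispatcher rather than in the agent’s instructions means a refund waits for a person no matter what the model asks for.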

Delivering measurable impact for support teams and customers

Chatbase has transformed customer support operations by combining AI automation with analytics. As its own first customer, the team discovered how AI could both handle routine inquiries and surface insights about customer sentiment and product feedback. “The AI can summarize exactly what customers want, what parts of the product they dislike, and how their sentiment changes over time,” said Elsaid.

The platform helps support teams identify and address issues more efficiently. Managers can quickly spot trends, such as multiple customers having trouble with a specific integration, and drill down into the relevant tickets to understand root causes. Moving from manual review to AI-powered analysis lets teams focus on solving strategic problems instead of sifting through conversations. Beyond agent efficiency, the analytics help product teams find areas to improve and help executives make data-driven decisions about the customer experience.
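
The trend-then-drill-down workflow can be illustrated with a minimal sketch, assuming a model has already labeled each ticket with a topic and a sentiment. The `Ticket` fields, `find_trends`, the `min_customers` threshold, and the sample tickets are hypothetical and do not reflect Chatbase’s data or analytics pipeline.

```python
from collections import defaultdict
from dataclasses import dataclass


@dataclass(frozen=True)
class Ticket:
    """Hypothetical record; topic and sentiment are assumed model labels."""
    ticket_id: int
    customer: str
    topic: str
    sentiment: str


def find_trends(tickets: list[Ticket], min_customers: int = 2) -> dict[str, list[int]]:
    """Map each topic with enough unhappy customers to its negative ticket IDs."""
    by_topic: dict[str, list[Ticket]] = defaultdict(list)
    for ticket in tickets:
        if ticket.sentiment == "negative":
            by_topic[ticket.topic].append(ticket)
    return {
        topic: [t.ticket_id for t in group]
        for topic, group in by_topic.items()
        # Count distinct customers so one repeat reporter is not a trend.
        if len({t.customer for t in group}) >= min_customers
    }


# Made-up sample data for illustration only.
tickets = [
    Ticket(1, "acme", "slack_integration", "negative"),
    Ticket(2, "globex", "slack_integration", "negative"),
    Ticket(3, "acme", "billing", "negative"),
    Ticket(4, "acme", "billing", "negative"),
    Ticket(5, "initech", "billing", "positive"),
]

trends = find_trends(tickets)
print(trends)  # {'slack_integration': [1, 2]}
```

Returning ticket IDs along with each topic gives a manager a direct path from the trend to the underlying conversations.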

Reimagining customer service with AI

While AI continues to transform customer service, Chatbase recognizes that human connection remains essential. The company is streamlining its human-in-the-loop approach so people can oversee agent actions with simple one-click confirmations, and it is working with Anthropic on more sophisticated ways to evaluate and optimize AI interactions. As Elsaid notes, “You need humans for the human aspect. Customers want to know there is a human on the other side they can reach if they need to.” This balance of AI capabilities and human insight points toward a future where technology enhances rather than replaces meaningful customer relationships.