Case study | Claude Platform

ChatPlace gives solo creators an AI marketing team with Claude

Industry: Software
Company size: Startup
Product: Claude Platform
Location: EMEA

15-20 hours saved per creator per week across content and DMs

2x user growth in the two months following the launch of Virale, its AI content agent

ChatPlace is an AI growth platform for content creators: bloggers, coaches, fitness trainers, beauty experts, and small business owners who run their businesses primarily from a phone. Its products analyze creators’ Instagram accounts and run content production, audience communication, and lead conversion on autopilot for 100,000 monthly active users.

With Claude, ChatPlace achieved:

  • 2x user growth in the two months following its content agent launch, including reactivation of users who had churned due to content creation friction
  • 15-20 hours saved per creator per week across content production and DM management
  • 15-40% revenue increases for active users from consistent output and faster lead response
  • Five separate tools consolidated into one conversation for content production and publication
  • 3x higher internal engineering velocity with Claude Code across architecture, code generation, and debugging

The challenge

Beyond generic content creation

A creator running a solo business on Instagram has to produce expert content to build credibility, publish viral content to grow reach, sustain the engagement that turns an audience into customers, and still deliver the actual product or service. “Doing all of that at a high level, alone, is simply not realistic,” said Ilia Pankratov, CEO of ChatPlace. The team felt AI was failing creators in two specific ways.

The first failure was voice. ChatPlace’s early experiments with other models produced responses that creators’ audiences immediately read as robotic. Once that happened, paying customers and followers began to lose trust in the creator. The team found that generic chatbot text was worse than no chatbot at all.

The second failure was access. The AI tools that could theoretically help required extensive prompt engineering, a skill most creators didn’t have time to develop. “Few people understand how to do this well,” Pankratov noted, referring to the coaches, nutritionists, and beauty bloggers ChatPlace serves.

The solution

From five tools to a single chat thread

ChatPlace tested multiple model providers before settling on Claude Opus, Sonnet, and Haiku. The decision came down to three capabilities: conversational authenticity, multi-step workflow execution, and context retention across long sessions. In a blind comparison with early testers of the product, nine out of ten users preferred Claude’s responses. Other models lost context mid-sequence in agentic workflows or degraded over long conversations. Claude held up on all three capabilities.

“Our entire product is text: carousels, DM responses, Reels scripts,” said Pankratov. “The quality of that text is our value proposition. Claude models come at a premium, and we chose them anyway. When AI represents a creator to their paying customers, poor quality doesn’t just reduce results, it destroys trust and kills retention.”

The architecture is tiered. Claude Sonnet 4.6 powers the primary experience, Claude Haiku 4.5 is used heavily for sub-agent and intent-routing layers across the platform, and Claude Opus 4.7 runs the most complex reasoning tasks. The split keeps quality high where it matters most and cost manageable at scale.
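
A minimal sketch of what such a tiered split can look like, assuming a static lookup from task type to model tier. The task names, the short tier labels, and the `pick_tier` helper are hypothetical illustrations, not ChatPlace’s actual routing logic or real model identifiers.

```python
from collections import Counter

# Assumption: short labels stand in for real model identifiers.
FAST_TIER = "haiku"       # sub-agent and intent-routing work
DEFAULT_TIER = "sonnet"   # the primary, creator-facing experience
REASONING_TIER = "opus"   # the most complex reasoning tasks

# Hypothetical task names; only exceptions to the default tier are listed.
TIER_BY_TASK = {
    "intent_routing": FAST_TIER,
    "sub_agent": FAST_TIER,
    "complex_reasoning": REASONING_TIER,
}


def pick_tier(task: str) -> str:
    """Return the tier for a task, falling back to the default tier."""
    return TIER_BY_TASK.get(task, DEFAULT_TIER)


# A made-up request: one routing call, two sub-agent calls, one visible reply.
tasks = ["intent_routing", "sub_agent", "sub_agent", "dm_reply"]
usage = Counter(pick_tier(task) for task in tasks)
print(dict(usage))  # {'haiku': 3, 'sonnet': 1}
```

Defaulting to the middle tier means a new task type gets the model that powers the primary experience until someone deliberately moves it up or down.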

On top of that architecture, ChatPlace built a system that handles the entire Instagram growth workflow. Virale, its content agent built with Claude Code, scans live Instagram data in the creator’s niche, language, and country to find what’s performing well this week. The agent then runs the full production sequence in one conversation: niche research, script writing, cover image generation, chatbot creation, and publication to Instagram. The workflow used to require five separate tools and several hours; it now runs from a single chat thread.
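
One way to picture the five-step sequence is as a pipeline over a single shared context, sketched here under that assumption. The step functions, field names, and sample posts are hypothetical stubs standing in for model calls and Instagram requests; they are not Virale’s implementation.

```python
# All step functions are hypothetical stubs for model or Instagram calls.

def research(ctx: dict) -> str:
    """Pick the topic of the best-performing post matching the creator's profile."""
    keys = ("niche", "language", "country")
    matches = [p for p in ctx["posts"] if all(p[k] == ctx[k] for k in keys)]
    return max(matches, key=lambda p: p["engagement"])["topic"]


def write_script(ctx: dict) -> str:
    return f"Script about {ctx['topic']}"


def make_cover(ctx: dict) -> str:
    return f"Cover for: {ctx['script']}"


def build_chatbot(ctx: dict) -> str:
    return f"Bot answering questions on {ctx['topic']}"


def publish(ctx: dict) -> dict:
    """Bundle earlier outputs into the post that would be published."""
    return {key: ctx[key] for key in ("script", "cover", "chatbot")}


# Each entry names the context key that the step's result is stored under.
STEPS = [("topic", research), ("script", write_script), ("cover", make_cover),
         ("chatbot", build_chatbot), ("post", publish)]


def run_pipeline(initial: dict) -> dict:
    """Run the steps in order so each one can read everything produced so far."""
    ctx = dict(initial)  # copy, leaving the caller's input unchanged
    for key, step in STEPS:
        ctx[key] = step(ctx)
    return ctx


# Made-up sample data for illustration only.
profile = {"niche": "fitness", "language": "en", "country": "UK"}
posts = [
    {**profile, "topic": "meal prep", "engagement": 120},
    {**profile, "topic": "mobility drills", "engagement": 340},
    {**profile, "country": "US", "topic": "home gyms", "engagement": 900},
]
result = run_pipeline({**profile, "posts": posts})
print(result["topic"])  # mobility drills
```

The shared context is what replaces copying outputs between separate tools: the cover and chatbot steps see the same topic the research step found.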

Virale’s memory accumulates real data from audience conversations, automation interactions, and content performance over time. A creator can ask “research my audience, what are their main pain points?” and receive a structured breakdown by audience segment, derived from actual subscriber interactions rather than templates. The longer the account is connected, the more interactions Virale has to draw on and the more precise these breakdowns become.
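
A minimal sketch of a per-segment breakdown, assuming each interaction has already been tagged with a segment and a pain point (for example, by a model) and that simple frequency counts are enough to rank them. The `AudienceMemory` class and the sample records are hypothetical.

```python
from collections import Counter, defaultdict


class AudienceMemory:
    """Hypothetical store that counts tagged pain points per audience segment."""

    def __init__(self) -> None:
        self._counts = defaultdict(Counter)

    def record(self, segment: str, pain_point: str) -> None:
        # Assumption: tagging happened upstream of this call.
        self._counts[segment][pain_point] += 1

    def breakdown(self, top_n: int = 2) -> dict:
        """Return the most frequent (pain point, count) pairs for each segment."""
        return {seg: counts.most_common(top_n) for seg, counts in self._counts.items()}


# Made-up interactions for illustration only.
memory = AudienceMemory()
for segment, pain_point in [
    ("beginners", "no time"),
    ("beginners", "no time"),
    ("beginners", "cost"),
    ("returning", "plateau"),
]:
    memory.record(segment, pain_point)

print(memory.breakdown())
# {'beginners': [('no time', 2), ('cost', 1)], 'returning': [('plateau', 1)]}
```

Because the counts only grow, a ranking built on more interactions is less likely to be swayed by a single unusual conversation.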

The second product, AI Agent, handles Instagram DMs and comments in the creator’s documented voice. It reads text, voice messages, images, videos, and forwarded content; qualifies leads against the creator’s actual products and pricing; re-engages conversations that go quiet; books meetings in Google Calendar; passes lead data into CRMs; and processes payments. The full sales loop closes without the creator needing to be online.
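
The sales loop can be sketched as a rule that picks the next action from a lead’s current state. This is an illustration under assumed rules: the `Lead` fields, the action names, the 48-hour quiet threshold, the order of the checks, and the sample catalog are all hypothetical rather than taken from AI Agent.

```python
from dataclasses import dataclass
from datetime import datetime, timedelta
from typing import Optional

QUIET_AFTER = timedelta(hours=48)  # assumed threshold for a quiet conversation


@dataclass
class Lead:
    """Hypothetical lead state extracted from a DM conversation."""
    last_message_at: datetime
    product: Optional[str] = None
    budget: Optional[float] = None
    meeting_booked: bool = False
    paid: bool = False


def next_action(lead: Lead, catalog: dict, now: datetime) -> str:
    """Choose one next step; catalog maps product names to prices."""
    if lead.paid:
        return "sync_to_crm"              # sale closed, hand off the record
    if now - lead.last_message_at > QUIET_AFTER:
        return "re_engage"                # conversation went quiet
    if lead.product not in catalog or lead.budget is None:
        return "ask_qualifying_question"  # not enough to qualify yet
    if lead.budget < catalog[lead.product]:
        return "sync_to_crm"              # below the price, keep for later
    if not lead.meeting_booked:
        return "book_meeting"
    return "request_payment"


# Made-up catalog and lead for illustration only.
catalog = {"coaching": 200.0}
now = datetime(2025, 1, 10, 12, 0)
lead = Lead(last_message_at=now - timedelta(hours=1), product="coaching", budget=250.0)
print(next_action(lead, catalog, now))  # book_meeting
```

Checking the budget against the catalog keeps qualification tied to the creator’s real prices instead of the model’s guess at them.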

ChatPlace also built an MCP connector that lets Claude act directly inside Instagram. A creator can ask Claude to research their audience, build an automation, or analyze content performance, and the actions execute on their live account.
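
In MCP, a server advertises tools through the JSON-RPC method `tools/list` and runs them through `tools/call`. A minimal sketch of that exchange, leaving out transport, initialization, and authentication; the `top_posts` tool, its schema, and the in-memory data are hypothetical stand-ins, not ChatPlace’s connector.

```python
import json

# Made-up engagement numbers standing in for live account data.
ENGAGEMENT = {"post_a": 120, "post_b": 340, "post_c": 75}

# Hypothetical tool definition returned to the client by tools/list.
TOOLS = [{
    "name": "top_posts",
    "description": "Return the best-performing posts on the connected account.",
    "inputSchema": {
        "type": "object",
        "properties": {"limit": {"type": "integer"}},
        "required": ["limit"],
    },
}]


def top_posts(limit: int) -> list:
    """Return post ids sorted by engagement, highest first."""
    return sorted(ENGAGEMENT, key=ENGAGEMENT.get, reverse=True)[:limit]


HANDLERS = {"top_posts": top_posts}


def handle(request: dict) -> dict:
    """Answer a single JSON-RPC request for tools/list or tools/call."""
    reply = {"jsonrpc": "2.0", "id": request["id"]}
    if request["method"] == "tools/list":
        return {**reply, "result": {"tools": TOOLS}}
    if request["method"] == "tools/call":
        params = request["params"]
        handler = HANDLERS.get(params["name"])
        if handler is None:
            return {**reply, "error": {"code": -32602, "message": "Unknown tool"}}
        output = handler(**params.get("arguments", {}))
        # The tool output is serialized into a text content block.
        content = [{"type": "text", "text": json.dumps(output)}]
        return {**reply, "result": {"content": content}}
    return {**reply, "error": {"code": -32601, "message": "Method not found"}}


response = handle({"jsonrpc": "2.0", "id": 1, "method": "tools/call",
                   "params": {"name": "top_posts", "arguments": {"limit": 2}}})
print(response["result"]["content"][0]["text"])  # ["post_b", "post_a"]
```

The description and input schema are what let the model map a plain-language request such as “analyze my content performance” onto a concrete call.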

“It’s like I finally hired a team, except it’s just me and AI, and the AI already knows my business.”
Ilia Pankratov CEO, ChatPlace

The outcome

Double the user base

User growth doubled in the two months after Virale launched, including reactivation of users who had previously churned because of content creation friction. Active creators report saving 15-20 hours per week across content production and DM management, along with revenue increases of 15-40% attributed to consistent posting and faster lead response.

“It’s like I finally hired a team, except it’s just me and AI, and the AI already knows my business,” one creator told the company. Creators got their evenings and weekends back, and their leads stopped going cold.

Internally, ChatPlace runs on the same AI it sells. Engineering velocity is roughly 3x higher, with Claude Code working across architecture, code generation, debugging, and documentation. The marketing team uses Virale to produce ChatPlace’s content. Customer support runs on Claude connected to the live backend. “We built the tools, and we run on them ourselves,” said Pankratov.

Next is video. The natural extension of the script-to-publication pipeline is generating short-form Reels from the same conversation that today produces a carousel post, completing the loop from idea to published video. ChatPlace is also working on knowledge retrieval architectures as the AI Agent scales across thousands of concurrent accounts and millions of conversations. “We’re figuring out how to surface the most relevant context from large, multi-account databases without sacrificing response quality or speed,” said Pankratov.
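
This case study does not describe ChatPlace’s retrieval design, but the problem can be sketched under one common assumption: partition stored context by account first, then rank only within that partition. Plain keyword overlap is swapped in as the scoring method for brevity, and the `ContextStore` class and sample entries are hypothetical.

```python
import heapq
import re
from collections import defaultdict


def terms(text: str) -> set:
    """Lowercase the text and split it into a set of alphanumeric words."""
    return set(re.findall(r"[a-z0-9]+", text.lower()))


class ContextStore:
    """Hypothetical store that keeps each account's snippets separate."""

    def __init__(self) -> None:
        self._by_account = defaultdict(list)

    def add(self, account: str, snippet: str) -> None:
        self._by_account[account].append(snippet)

    def search(self, account: str, query: str, k: int = 3) -> list:
        """Return up to k snippets from one account, ranked by shared words."""
        wanted = terms(query)
        candidates = self._by_account.get(account, [])
        # Assumption: keyword overlap stands in for a real relevance score.
        return heapq.nlargest(k, candidates, key=lambda s: len(wanted & terms(s)))


# Made-up entries for illustration only.
store = ContextStore()
store.add("coach_a", "Coaching package price is 200")
store.add("coach_a", "Refund policy is 14 days")
store.add("coach_b", "Coaching package price is 90")
print(store.search("coach_a", "what is the coaching price", k=1))
# ['Coaching package price is 200']
```

Partitioning first keeps one creator’s data out of another’s replies and makes search cost depend on the size of one account rather than the whole database.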

“Claude models come at a premium, and we chose them anyway.”
Ilia Pankratov, CEO, ChatPlace