Case study | Claude Enterprise

Chronograph scales operations and accelerates decision-making with Claude

Industry: Financial services
Company size: Medium
Product: Claude Enterprise
Location: North America

Week 2 productivity for new hires vs. 2+ months previously

100% adoption across 150+ employees with 80% daily active usage

Chronograph is a leading portfolio monitoring and analytics platform for institutional private equity investors. The company supports more than $4 trillion in client capital and serves a majority of the world’s largest General Partners and Limited Partners.

With Claude, Chronograph:

  • Achieves 100% employee adoption with 80% daily active usage across all 150+ team members
  • Enables new hires to contribute in Week 2 versus 2+ months previously
  • Replaces expensive vendor tools with custom AI-powered lead generation workflows
  • Enables non-technical teams to build real-time dashboards and analyze data without engineering bottlenecks
  • Launched the Chronograph MCP (Model Context Protocol) server, enabling private equity clients to connect portfolio data directly to Claude

The problem

Like many growing SaaS companies, Chronograph faced resource constraints: limited engineering capacity, competing product priorities, and critical business knowledge scattered across systems. The company had accumulated valuable data in HubSpot, Notion, Linear, and internal databases, but teams couldn’t efficiently draw insights from these silos.

The 150-person team spent significant time on repetitive tasks such as client research, document analysis, and meeting preparation, which crowded out high-value strategic work. Customer success teams manually searched multiple systems before client calls. Sales representatives spent dozens of hours weekly on lead generation. Product and engineering teams relied on lengthy specification documents that slowed development cycles.

Claude enables AI-first operations across the entire organization

Chronograph selected Claude Enterprise after evaluating alternative platforms. The team identified several key factors: Anthropic’s commitment to AI safety aligned with strict security requirements for financial services, Claude’s reliability for mission-critical applications, and the Model Context Protocol’s ability to connect multiple business systems.

“Anthropic’s commitment to AI safety makes them the partner we want for long-term LLM implementation across our company and client use cases,” said Charlie Tafoya, Co-Founder and CEO at Chronograph. “Claude for Financial Services enables us to provide seamless, secure data exchange for our mutual clients within a trusted technology ecosystem.”

Transforming collaboration through Projects, Artifacts, and MCP integrations

Chronograph implemented Claude Enterprise through a structured two-month rollout. Productivity gains came immediately as teams began using Claude for email drafting, data analysis, and document review. During the first month, Chronograph established knowledge-sharing systems with searchable databases of successful prompts, Projects, and Artifacts. In the second month, the company launched “AI Salons,” sessions where colleagues demonstrate real-world applications, which accelerated adoption across teams.

Claude Artifacts transformed Product-Engineering collaboration. “Product can now create working Claude Artifact prototypes that efficiently convey the key capabilities of new features to engineering, turning PRDs into prototypes at speed,” said Michael Bridge, Co-Founder and CTO.

The Customer Success team now manages clients proactively at scale by bringing internal notes, email context, CRM data, and product usage metadata together in Claude’s context window. Within two weeks of starting, a junior Client Management team member successfully explained Chronograph’s GraphQL API to a client by combining client context from the HubSpot MCP integration, internal documentation from the Notion MCP integration, and Claude’s understanding of GraphQL.

Sales teams built custom workflows using Claude to monitor media sources and industry announcements for leads, saving dozens of hours weekly. “Integrating Claude and especially its MCP integrations into our workflows helps our sales reps save significant time on administrative tasks before and after meetings—giving us more time for building relationships and driving outcomes for our revenue pipeline,” said Michael Santos, Global Head of Sales.

Non-technical teams now build real-time dashboards using Claude Artifacts and shared prompts that capture business systems and data relationships, so they no longer wait on the Analytics team. Previously siloed systems (HubSpot, Notion, Gmail, and Google Calendar) now work together through Claude’s MCP integrations.

Chronograph launches MCP for private equity investors

Building on its success using Claude Enterprise to scale operations, Chronograph has launched an MCP server that lets clients connect the private capital portfolio data they manage on Chronograph’s platforms directly to Claude.

Chronograph’s MCP server is available as a Claude direct connector in the Claude Partners Directory. Through Claude, private equity professionals can instantly analyze fund performance, underlying company metrics, and exposures across their complete private investment portfolio.
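
To make the connection concrete, here is a minimal sketch of how an MCP server could answer an exposure question. MCP messages use JSON-RPC 2.0, and a client invokes a server’s tool with a “tools/call” request. The tool name (get_exposure), its group_by argument, the field names, and the holdings are hypothetical illustrations, not Chronograph’s actual tools or data. Transport, initialization, tool discovery, and authentication are left out.

```python
import json
from collections import defaultdict

# Hypothetical holdings with made-up values; not Chronograph data.
HOLDINGS = [
    {"fund": "Fund A", "sector": "Software", "nav": 60.0},
    {"fund": "Fund A", "sector": "Healthcare", "nav": 15.0},
    {"fund": "Fund B", "sector": "Healthcare", "nav": 25.0},
]


def get_exposure(group_by):
    """Hypothetical tool: share of total NAV for each value of `group_by`."""
    totals = defaultdict(float)
    for holding in HOLDINGS:
        totals[holding[group_by]] += holding["nav"]
    portfolio_nav = sum(totals.values())
    return {key: nav / portfolio_nav for key, nav in totals.items()}


def handle_request(raw):
    """Answer one JSON-RPC 2.0 request; only "tools/call" is handled here."""
    request = json.loads(raw)
    reply = {"jsonrpc": "2.0", "id": request["id"]}
    params = request.get("params", {})
    if request["method"] != "tools/call":
        reply["error"] = {"code": -32601, "message": "Method not found"}
    elif params.get("name") != "get_exposure":
        reply["error"] = {"code": -32602, "message": "Unknown tool"}
    else:
        shares = get_exposure(**params["arguments"])
        # Return the tool output as a text content block for the model to read.
        reply["result"] = {
            "content": [{"type": "text", "text": json.dumps(shares)}]
        }
    return json.dumps(reply)


# A request a client might send for "What is my exposure by sector?"
question = json.dumps({
    "jsonrpc": "2.0",
    "id": 1,
    "method": "tools/call",
    "params": {"name": "get_exposure", "arguments": {"group_by": "sector"}},
})
response = json.loads(handle_request(question))
print(response["result"]["content"][0]["text"])
# {"Software": 0.6, "Healthcare": 0.4}
```

In this sketch the aggregation runs on the server, so the model receives computed figures to interpret instead of raw holdings to add up.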

“The private capital industry generates massive amounts of portfolio data, but traditional tools often create friction in accessing insights,” said Nicholas Lin, Head of Product for Financial Services, Anthropic. “By connecting Chronograph’s comprehensive portfolio monitoring platform with Claude’s interface, we’re enabling institutional investors to unlock the full potential of their data—moving from data retrieval to strategic insight in seconds.”

The outcome

Claude has become a core problem-solving tool at Chronograph through a combination of reasoning capabilities, Projects for collaboration, Artifacts for rapid prototyping, and MCP for seamless integration. The company now operates with speed and capabilities that previously would have required larger teams and budgets.

“Claude has changed what’s possible for a company our size. I am especially pleased to see how Claude’s capabilities have helped our junior employees ramp up and deliver impact beyond their traditional role boundaries,” said Tafoya.

The AI-first operating model has become a competitive advantage in client pitches, enabling faster turnaround times and more responsive service. Chronograph handles more complex client needs and product development without the headcount growth such work traditionally requires, improving unit economics as the company grows.

“Claude has changed what’s possible for a company our size.”
Charlie Tafoya, Co-Founder and CEO, Chronograph