Case study | Claude Platform

Circleback transforms meetings into structured insights with Claude

Industry: Software
Company size: Small
Product: Claude Platform
Location: North America

Hours saved daily through automated meeting insights

Shared source of truth replacing siloed tools

Circleback helps teams generate more value from meetings by transforming conversations into structured, actionable insights that save hours and eliminate information silos.

With Claude, Circleback:

  • Saves customers hours each day while providing peace of mind
  • Enables companies to replace siloed tools with a shared source of truth
  • Delivers the overall quality and ease of use that earned it recognition as a top pick by TIME

Helping organizations keep critical context

Before founding Circleback, Kevin Jacyna and his co-founder, Ali Haghani, saw critical information slip away because it was not being captured effectively. “As a software engineer, I’d call someone who understood a problem, get the context I needed, but then lose critical details after we hung up. Meanwhile, critical information was constantly disappearing into Slack threads across the organization.”

The challenge stemmed from teams writing meeting documents in isolation, which made it nearly impossible to connect related work or build on previous conversations. When AI models emerged, Jacyna and Haghani saw an opportunity to transform these scattered conversations into structured, actionable organizational knowledge.

Choosing Claude for human-like writing and precise instruction following

Circleback tested multiple AI models, including open-source alternatives, before choosing Claude. The deciding factor was quality rather than efficiency. Jacyna said, “Claude’s writing feels more human and is nicer to read.”

The founders also noted that Claude offered large context windows and superior instruction following. According to the Circleback team, that instruction following gave them the precision they needed for automated workflows, while the large context windows and consistent performance made Claude ideal for their core product functionality.
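
To see why instruction following matters for automation, consider a step where code, rather than a person, reads the model’s reply. The following is a minimal sketch, assuming a hypothetical prompt, a hypothetical two-field action item format, and a stub in place of a real model call; none of these names come from Circleback’s product.

```python
import json
from dataclasses import dataclass
from typing import Callable

# Hypothetical prompt: asks for a strict, machine-readable reply.
PROMPT = (
    "Read the transcript and reply with only a JSON array. Each element must "
    'have exactly two string fields, "owner" and "task".\n\nTranscript:\n'
)


@dataclass(frozen=True)
class ActionItem:
    """Hypothetical shape of one extracted action item."""
    owner: str
    task: str


def parse_action_items(reply: str) -> list[ActionItem]:
    """Accept the reply only if it matches the requested format exactly."""
    # json.JSONDecodeError is a ValueError, so any extra prose fails here.
    data = json.loads(reply)
    if not isinstance(data, list):
        raise ValueError("expected a JSON array")
    items = []
    for entry in data:
        if not isinstance(entry, dict) or set(entry) != {"owner", "task"}:
            raise ValueError(f"unexpected fields: {entry!r}")
        if not all(isinstance(value, str) for value in entry.values()):
            raise ValueError(f"fields must be strings: {entry!r}")
        items.append(ActionItem(**entry))
    return items


def extract(transcript: str, call_model: Callable[[str], str]) -> list[ActionItem]:
    """Send the prompt and transcript to a model, then validate the reply."""
    return parse_action_items(call_model(PROMPT + transcript))


def stub_model(prompt: str) -> str:
    """Hypothetical stand-in for a model call; returns a canned reply."""
    return '[{"owner": "Dana", "task": "Send the pricing deck"}]'


items = extract("Dana: I'll send the pricing deck.", stub_model)
print(items)
```

In a setup like this, a reply that adds a friendly preamble or renames a field is rejected, so every formatting slip becomes a retry or a failed run. The more reliably a model follows the requested format, the fewer of those the workflow has to absorb.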

Powering meeting intelligence across all touchpoints

Circleback integrates Claude Haiku 3.5 and Sonnet 4 throughout its platform to power comprehensive meeting intelligence. Its meeting processing pipelines transform conversations into clear, actionable outcomes, while agentic search helps teams find specific information across their entire meeting history. The platform’s custom automations identify feature requests, create Linear tasks, update CRMs, and route product feedback to the right teams. This functionality works across all major meeting platforms, including Zoom, Google Meet, and Slack huddles, and extends to in-person meetings captured via mobile apps.
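
One way to picture these automations is as a routing table that maps each kind of meeting insight to one or more actions. The following is a minimal sketch, assuming a model has already labeled each insight; the labels, handler names, and in-memory outbox are hypothetical stand-ins for real Linear, CRM, and messaging integrations, not Circleback’s implementation.

```python
from dataclasses import dataclass
from typing import Callable


@dataclass(frozen=True)
class Insight:
    """Hypothetical record for one labeled takeaway from a meeting."""
    kind: str
    summary: str


# Hypothetical outbox: records (destination, text) instead of calling APIs.
outbox: list[tuple[str, str]] = []


def create_task(insight: Insight) -> None:
    """Stand-in for creating a Linear task."""
    outbox.append(("linear", insight.summary))


def update_crm(insight: Insight) -> None:
    """Stand-in for writing a note to a CRM record."""
    outbox.append(("crm", insight.summary))


def notify_product_team(insight: Insight) -> None:
    """Stand-in for forwarding feedback to the product team."""
    outbox.append(("product-team", insight.summary))


# Hypothetical labels mapped to the handlers that should run for each.
ROUTES: dict[str, list[Callable[[Insight], None]]] = {
    "feature_request": [create_task, notify_product_team],
    "account_update": [update_crm],
    "product_feedback": [notify_product_team],
}


def dispatch(insights: list[Insight]) -> list[Insight]:
    """Run every handler for each known label; return insights with no route."""
    unrouted = []
    for insight in insights:
        handlers = ROUTES.get(insight.kind)
        if handlers is None:
            unrouted.append(insight)
            continue
        for handler in handlers:
            handler(insight)
    return unrouted


leftover = dispatch([
    Insight("feature_request", "Export notes as PDF"),
    Insight("account_update", "Renewal moved to March"),
    Insight("small_talk", "Weekend plans"),
])
print(outbox)
print(leftover)
```

Keeping the routes in a table separates the model’s job (labeling) from the automation’s job (acting), so a new destination can be added without changing the prompt. Returning unrouted insights, rather than discarding them, leaves them available for review.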

Transforming how organizations capture and use meeting insights

Circleback’s platform has changed how customers approach meeting productivity and knowledge management. Customers report saving hours each day and redirecting that time to higher-impact work. “We’re giving customers time back for high-leverage tasks, giving them peace of mind knowing that details from calls can be easily found and referenced,” Jacyna explained.

Companies are deploying Circleback organization-wide, replacing specialized tools that create information silos. This adoption creates a shared source of truth that improves collaboration across departments.

Building the future of organizational knowledge management

Circleback’s long-term vision goes beyond individual meeting notes to organizational intelligence. As co-founder Ali Haghani explains, “What people say in conversations represents the most current reality of what’s happening in an organization—it’s more up-to-date than anything written in documentation.” This philosophy drives their approach to making Circleback the default source of truth for organizations.

Jacyna said, “We’re excited to continue building an insanely good experience for larger teams where content is categorized and surfaced to the right people, at the right time.”

That goal is why the Circleback team values what it describes as Claude’s nuanced understanding and reliable performance. Rather than building another AI tool that impresses initially but fails to deliver lasting value, Circleback focuses on perfecting the details that make its platform useful. With Claude as its foundation, Circleback is working toward a future where human conversation becomes a structured, searchable, and actionable organizational asset.