Case study | Claude Platform

How CircleCI built a code validation agent with Claude

Industry: Software
Company size: Medium
Product: Claude Platform
Location: North America

90% of the engineering team uses Claude Code, with daily usage jumping 9x since structured adoption began

75% reduction in average test run time when customers use CircleCI’s Smarter Testing feature

Building agents with the Claude Agent SDK

The Claude Agent SDK is a collection of tools that helps developers build powerful agents on top of Claude Code.

CircleCI, whose CI/CD platform processes billions of jobs annually for teams at Okta, Hinge, and Hugging Face, set out to tackle the growing maintenance burden that slows engineering teams down. The result is Chunk, an autonomous AI agent built with Claude that identifies and resolves CI/CD maintenance issues with minimal human intervention.

With Claude, CircleCI achieved:

  • 75% reduction in average test run time when customers use CircleCI’s Smarter Testing feature
  • 90% of the engineering team on Claude Code, with daily usage jumping 9x since structured adoption began
  • 90%+ prompt cache efficiency in production, meaning context is reused rather than reprocessed across workflows
  • Multi-quarter internal projects completed in weeks, including an AI-powered PR review system
  • More than 4 in 5 agent tasks now triggered automatically at the point of failure, with the rate of tasks converted into completed pull requests more than doubling since launch
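
The case study does not say how CircleCI calculates prompt cache efficiency. One plausible definition, assumed here, is the share of all input tokens served from the cache. The sketch below mirrors the token counts in the Anthropic Messages API usage object; the Usage class, the cache_efficiency function, and the token numbers are hypothetical.

```python
from dataclasses import dataclass


@dataclass
class Usage:
    """Hypothetical per-request record of input token counts."""
    input_tokens: int                 # uncached input, processed fresh
    cache_creation_input_tokens: int  # input written to the cache
    cache_read_input_tokens: int      # input served from the cache


def cache_efficiency(usages: list[Usage]) -> float:
    """Assumed metric: cache reads divided by all input tokens."""
    read = sum(u.cache_read_input_tokens for u in usages)
    total = sum(
        u.input_tokens + u.cache_creation_input_tokens + u.cache_read_input_tokens
        for u in usages
    )
    return read / total if total else 0.0


# Illustrative numbers: a 20,000-token prefix is cached once, then reused 19 times.
run = [Usage(500, 20_000, 0)] + [Usage(500, 0, 20_000) for _ in range(19)]
print(f"{cache_efficiency(run):.1%}")  # prints 92.7%
```

Under this definition, a high score comes from a large, stable prefix that many requests share, with only a small amount of new input per request.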

The challenge: Maintenance backlogs that slow teams

CircleCI’s customers are engineering teams whose delivery speed directly determines competitive outcomes. Those teams face a persistent tension: test optimization, build fixes, and pipeline improvements pile up in backlogs while everyone focuses on shipping new features. Technical debt compounds, gradually eroding the velocity those teams are trying to protect.

CircleCI sees this problem intensifying across the industry as AI tools generate code faster than teams can maintain it. The company needed to solve the problem internally before it could credibly help customers solve it too. The goal: build an autonomous agent that could pick up routine maintenance and validate its own fixes before a human ever saw them.

A decision driven by developer experience

CircleCI’s work with Claude started broadly. The company encouraged teams across engineering, operations, and go-to-market to experiment with it for prototyping, iteration, and analysis. “We encouraged teams to use AI to reimagine the art of what’s possible,” said JP Leblanc, SVP Engineering. “By providing a single, robust platform for AI exploration, we saw adoption numbers soar.”

When the team selected Claude to power Chunk, the deciding factor was the Claude Agent SDK’s developer experience: a clean, well-documented interface that was fast to build on. Model Context Protocol (MCP) integration let the team connect to existing development tools without coordination overhead. The team also found that Claude’s security posture met its enterprise requirements, and it rated Claude the strongest general-purpose model available.

A closed loop from task to validated pull request

Chunk operates as a closed loop: a natural language task goes in, and a validated pull request comes out. Because customers have already described their build environments in their CI configuration, Chunk can spin up those environments as sandboxes, confident that Claude has access to the right dependencies and tools. For build failures, Claude receives logs as context. For tests, it gets results from previous runs. Claude generates a fix, and CircleCI pipelines validate it. If the pipeline fails, Claude tries again. The customer receives a PR that is already “green,” with the CI pipeline serving as attestation that the change meets testing, linting, and static analysis standards.
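
The loop described above can be sketched as a bounded retry. This is a minimal illustration, not Chunk’s implementation: all names are hypothetical, propose_fix stands in for the call to Claude, and run_pipeline stands in for CircleCI’s validation. The attempt cap and the choice to feed each failure’s logs into the next attempt are assumptions.

```python
from dataclasses import dataclass
from typing import Callable, Optional


@dataclass
class PipelineResult:
    """Hypothetical outcome of one CI run (tests, linting, static analysis)."""
    passed: bool
    logs: str


def fix_until_green(
    task: str,
    initial_context: str,  # build logs or results from previous test runs
    propose_fix: Callable[[str, list[str]], str],
    run_pipeline: Callable[[str], PipelineResult],
    max_attempts: int = 3,  # assumed cap; the case study gives no limit
) -> Optional[str]:
    """Return a patch that passed CI, or None if every attempt failed."""
    context = [initial_context]
    for _ in range(max_attempts):
        patch = propose_fix(task, context)
        result = run_pipeline(patch)
        if result.passed:
            return patch  # only a green patch would become a pull request
        context.append(result.logs)  # assumed: retries see the failure logs
    return None


# Hypothetical stubs so the sketch runs without a model or a CI system.
def stub_propose_fix(task: str, context: list[str]) -> str:
    return f"patch-{len(context)}"


def stub_run_pipeline(patch: str) -> PipelineResult:
    if patch == "patch-2":
        return PipelineResult(True, "all checks passed")
    return PipelineResult(False, f"lint failed for {patch}")


green_patch = fix_until_green(
    "fix the failing build", "initial build log", stub_propose_fix, stub_run_pipeline
)
print(green_patch)  # prints patch-2
```

The key design choice is that the pipeline, not the model, decides when the work is done, so an unvalidated patch never reaches a reviewer.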

“We could not have built Chunk without the Claude Agent SDK,” explained Michael Webster, Principal Engineer at CircleCI. “If we had tried to do this three years ago, the amount of work to support all the language variations, framework integrations, and toolchain connections would have been prohibitive. Now we can build really powerful tools very quickly without all the traditional coordination overhead and custom integration work.”

A team of eight engineers built Chunk, producing working prototypes in days and production-ready capabilities in weeks. Tasks can be triggered automatically (periodic runs to fix flaky tests), initiated by a user (fixing a failed build), or submitted as ad hoc prompts through Chunk’s chat interface. Predictive test selection, which CircleCI calls Smarter Testing, runs only the tests that are new or impacted by a change. It has cut time-to-feedback by an average of 75% and by up to 97%.
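
The case study does not describe how Smarter Testing decides which tests are impacted. As a stand-in, the sketch below uses a simple coverage-based rule, assuming a map from each test to the files it touched on a previous run. The function, test names, and file paths are all hypothetical.

```python
def select_tests(
    all_tests: list[str],
    coverage: dict[str, set[str]],  # assumed: test -> files touched last run
    changed_files: set[str],
) -> set[str]:
    """Select tests that are new or that touch a changed file."""
    selected = set()
    for test in all_tests:
        touched = coverage.get(test)
        # No coverage history means the test is treated as new and always runs.
        if touched is None or touched & changed_files:
            selected.add(test)
    return selected


# Hypothetical data; each test's own file is listed so edits to it count as impact.
coverage = {
    "test_billing": {"billing.py", "db.py", "test_billing.py"},
    "test_auth": {"auth.py", "db.py", "test_auth.py"},
}
all_tests = ["test_billing", "test_auth", "test_export"]
print(sorted(select_tests(all_tests, coverage, {"billing.py"})))
# prints ['test_billing', 'test_export']
```

Here test_auth is skipped because nothing it touches changed, while test_export runs because it has no history. A change to a widely shared file such as db.py would select every test in this example, so the savings depend on how localized a change is.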

Beyond Chunk, Claude Code has become the daily driver for CircleCI’s engineering team, with 90% of engineers using it. Daily usage has jumped 9x since structured adoption began. One team built an AI-powered PR review system that scans for code issues, analyzes downstream SQL dependencies, flags query optimizations, and generates impact summaries. The team deployed it in weeks rather than the multiple quarters it would previously have required.
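
One piece of such a review system, finding downstream SQL dependencies, can be illustrated as a breadth-first walk over a dependency graph. This is a sketch rather than CircleCI’s method: it assumes the graph of which table or view reads from which has already been extracted from the SQL, and all names are hypothetical.

```python
from collections import defaultdict, deque


def downstream_of(changed: set[str], reads_from: dict[str, set[str]]) -> set[str]:
    """Return everything that directly or transitively reads a changed object."""
    # Invert the assumed graph: source -> objects that read from it.
    readers: defaultdict[str, set[str]] = defaultdict(set)
    for name, sources in reads_from.items():
        for source in sources:
            readers[source].add(name)

    impacted: set[str] = set()
    queue = deque(changed)
    while queue:
        for reader in readers.get(queue.popleft(), set()):
            if reader not in impacted:  # visit each object once
                impacted.add(reader)
                queue.append(reader)
    return impacted


# Hypothetical schema: each key reads from the tables or views in its value.
reads_from = {
    "daily_jobs": {"jobs"},
    "org_usage": {"daily_jobs", "orgs"},
    "signups": {"orgs"},
}
print(sorted(downstream_of({"jobs"}, reads_from)))
# prints ['daily_jobs', 'org_usage']
```

A list like this could then be passed to the model as context for writing an impact summary.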

The results

More than 4 in 5 Chunk tasks now trigger automatically at the point of failure, without a human needing to step in. The rate at which Chunk converts tasks into completed pull requests has more than doubled since launch, meaning Chunk is getting better at knowing when it has enough confidence to propose a fix. For one large enterprise customer, analysis time dropped from 14 hours to 18 minutes. A team that previously waited until the following morning to know whether a change was safe now gets that answer in minutes.
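
Putting the two analysis times in the same unit shows the scale of that change, assuming both figures measure the same workload:

$$
14\ \text{h} = 840\ \text{min}, \qquad 1 - \frac{18}{840} \approx 0.979, \qquad \frac{840}{18} \approx 46.7
$$

On those figures, analysis time fell by about 98%, a speedup of roughly 47x.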

CircleCI’s roadmap builds on Claude’s advancing reasoning capabilities and includes automated test management, build optimization, and predictive maintenance that anticipates issues before they affect workflows. As code output accelerates, autonomous validation is what keeps the system from falling behind.

“Claude allowed us to bring Chunk to market faster than we would have otherwise,” said Webster. “We’ve put autonomous maintenance, test optimization, and continuous improvement within reach of every developer by giving them an agent that picks up these tasks automatically. Issues that would sit in backlogs for months are now resolved automatically, and customers can stay in flow and focus on innovation rather than dealing with toil.”
