Case study | Claude Platform

ClassDojo saves teachers time with Claude

Industry: Education
Company size: Small
Product: Claude Platform
Location: North America

45 million users

kids, families, and teachers in 180 countries

90% of US elementary schools

where teachers save hours weekly

ClassDojo uses Claude to power AI teaching assistants that take on planning and administrative work, so teachers can focus on what matters most: teaching children.

With Claude, ClassDojo:

  • Reaches 45 million kids, families, and teachers in 180 countries
  • Helps teachers in 90% of US elementary schools save hours each week on instructional content, behavior management, and administrative work
  • Enables class roster setup in seconds instead of 20-30 minutes
  • Processes entire school directories instantly, matching and updating existing records

Combating classroom exhaustion

Every day, teachers face an avalanche of administrative tasks that keep them from doing what they love—teaching children. Brendan Kereiakes, Product Lead for Core, Growth & Teacher AI at ClassDojo, says, “We talk to teachers every day and one thing is clear—they’re overwhelmed and under-supported. When we examined where their time was going, we identified the major time-consuming activities: lesson planning, developing behavior interventions, and writing communications both internally and to parents. Many teachers report spending half their time on paperwork instead of instruction, leading to twelve-hour workdays and burnout.”

ClassDojo’s bottom-up approach left it well placed to address these challenges. Tom Pryor, Head of Product at ClassDojo, says, “Unlike most education companies, we started small, one teacher and classroom at a time. Instead of going top-down to school districts, we built a simple, helpful communication app that teachers, kids and families could start using right away.” This grassroots growth gave the company a deep understanding of classroom needs and built trust with millions of users, both essential for introducing AI responsibly.

Why Claude stood out for the classroom

After evaluating multiple AI models, ClassDojo selected Claude because three factors set it apart for educational use: tone, accuracy, and safety.

Brendan explained, “Many AI models struggle with humor, emotion, and conversation. Claude consistently produced responses that felt warm, thoughtful, and aligned with the way teachers and families naturally communicate. This was particularly important since teachers aren’t professional prompt engineers—they need tools that work intuitively.”

Another decisive factor was educational accuracy. Tom shared, “We really prioritized consistency and accuracy. We can’t have hallucinations and factually wrong output—especially in areas like math, where precision is non-negotiable. Claude generated materials that aligned with teaching standards and created accurate assessments that teachers could actually use.”

Brendan added that safety was paramount, given ClassDojo’s responsibility to protect children’s data and maintain trust. “Claude handles inappropriate prompts gracefully, maintaining context better and staying within age-appropriate guardrails without constant supervision.”

How Claude powers the classroom experience

ClassDojo uses Claude across several products that serve teachers, tutors, and families.

Sidekick: Every teacher gets an AI teaching assistant powered by Claude that helps plan lessons, create activities, and develop interventions for individual students, eliminating hours of administrative work. For example, teachers can now snap a photo of their class roster, or even their entire school directory, instead of entering student information by hand. Claude makes sense of the different ways the data is structured and processes the content instantly, turning a 20-30 minute task into one that takes seconds.

Dojo Tutor: Claude helps tutors prepare by analyzing previous sessions and creating custom lesson plans. It also generates highlight reels from tutoring sessions so families can see their children’s progress.

Safety and Identity Verification: Claude powers conversational verification flows that ensure only authorized users can access school spaces, improving security while creating a more natural user experience.

Future Innovations: ClassDojo is expanding its AI offerings with initiatives like Dojo Sparks (an AI reading tutor), Enhanced Dojo Tutor (hybrid AI-human tutoring), and Diagnostic Helper (personalized academic assessment).
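
To make Sidekick’s photo-based roster import concrete, here is a minimal sketch of one way such a flow could work: send the photo to Claude with a request for structured rows, then match those rows against existing records. This is not ClassDojo’s implementation. The prompt, field names, function names, sample students, and name-based matching rule are all hypothetical, and it assumes the reply text is valid JSON. The request body follows the Messages API format for base64 images, with the model ID left to the caller.

```python
import base64
import json
from collections import defaultdict

# Hypothetical prompt and field names, for illustration only.
PROMPT = (
    "Extract every student in this roster photo. Reply with only a JSON array "
    "of objects with the keys first_name, last_name, and class_name."
)


def build_roster_request(image_bytes, media_type, model):
    """Hypothetical helper: build a request body pairing the photo with the prompt."""
    image_data = base64.b64encode(image_bytes).decode("ascii")
    return {
        "model": model,
        "max_tokens": 4096,  # assumed limit; a full directory may need more
        "messages": [{
            "role": "user",
            "content": [
                {"type": "image", "source": {
                    "type": "base64", "media_type": media_type, "data": image_data}},
                {"type": "text", "text": PROMPT},
            ],
        }],
    }


def match_key(student):
    """Assumed matching rule: full name, ignoring case and extra whitespace."""
    full_name = f"{student['first_name']} {student['last_name']}"
    return " ".join(full_name.split()).casefold()


def plan_roster_changes(existing, reply_text):
    """Sort extracted rows into add, update, and review lists without saving anything."""
    index = defaultdict(list)
    for record in existing:
        index[match_key(record)].append(record)

    plan = {"add": [], "update": [], "review": []}
    for row in json.loads(reply_text):  # assumes the reply is a bare JSON array
        matches = index.get(match_key(row), [])
        if not matches:
            plan["add"].append(row)  # no existing record has this name
        elif len(matches) > 1:
            plan["review"].append(row)  # shared name, so a person should decide
        elif matches[0]["class_name"] != row["class_name"]:
            # Keep the existing record (including its id) and change only the class.
            plan["update"].append({**matches[0], "class_name": row["class_name"]})
    return plan


# Made-up records and a made-up reply standing in for a real API call.
existing = [
    {"id": 1, "first_name": "Ana", "last_name": "Diaz", "class_name": "2A"},
    {"id": 2, "first_name": "Sam", "last_name": "Lee", "class_name": "2A"},
    {"id": 3, "first_name": "Sam", "last_name": "Lee", "class_name": "3B"},
]
reply = json.dumps([
    {"first_name": "ana ", "last_name": "Diaz", "class_name": "3B"},
    {"first_name": "Sam", "last_name": "Lee", "class_name": "3B"},
    {"first_name": "Noor", "last_name": "Khan", "class_name": "3B"},
])
plan = plan_roster_changes(existing, reply)
print({action: len(rows) for action, rows in plan.items()})
# {'add': 1, 'update': 1, 'review': 1}
```

Returning a plan rather than writing to the database gives the teacher a chance to confirm changes first, which matters when two students share a name or a photo is hard to read.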

Transforming education for teachers, students, and families

Claude-powered features benefit teachers, school leaders, and families alike. For teachers, AI now serves as an essential assistant. “It’s like having a colleague who’s always available, works tirelessly to help me, and never judges my questions,” reports one teacher. Another explains, “When I’m having one of those overwhelming days where I’m completely stretched, Claude helps me articulate my thoughts in professional ‘teacher’ language.”

School leaders also benefit from streamlined administrative processes. Tasks that once consumed hours now take seconds, which reduces stress as well. The photo-based roster import is a clear example: ClassDojo has seen teachers create a half-dozen full classes in under two minutes, an experience teachers find both delightful and efficient.

Families gain better tools to support their children’s education. Tom explains, “For parents, Claude helps them stay connected to and monitor their child’s education. Homework Helper breaks concepts down in a way that empowers parents to support learning without doing the work for their child.” Parents notice the difference. One says of the video highlights feature in Dojo Tutor, “I love seeing their interactions because when I’m present, my child often hesitates before responding to the tutor. This feature gives me insight into their sessions without having to be there.”

Building AI for the future of education

ClassDojo envisions an educational future where AI closes opportunity gaps and makes high-quality learning accessible to all. Brendan shared, “We’re building an ecosystem of AI-powered experiences for kids, families, and teachers. These products will be smarter, more helpful, and more joyful because AI is at their core.”

ClassDojo also sees Claude helping break down language barriers through real-time translation and resources in families’ native languages, a critical need when one in five US families doesn’t speak English at home.

“These AI tools fundamentally change how we approach personalized learning,” says Tom. “We can now provide truly adaptive experiences that respond to a child’s unique needs, while also giving teachers back the time they need to focus on building relationships.”

Through its work with Anthropic, ClassDojo is pursuing its mission “to give every child on Earth an education they love.” By combining Claude’s intelligence with a deep understanding of classroom needs, the company is creating AI tools that free teachers to teach, engage students more effectively, and strengthen the connection between school and home.