Japanese cloud integrator Classmethod helps its engineering teams overcome chronic labor shortages, achieving productivity gains of up to 10x through AI-driven development with Claude Code.
With Claude Code, Classmethod achieved:
- Up to 90% reduction in development time for specific coding tasks
- Up to 80% reduction in time spent reviewing code
- 96% reduction in Google Apps Script task processing time, from 24 hours to 1 hour
- More code shipped to production (from 108 merged pull requests in January to 165 in May-June), enabling the team to deliver features and fixes faster
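
The headline figures above can be cross-checked with a little arithmetic. This minimal sketch uses only the reported numbers; the helper names are hypothetical.

```python
def percent_change(before: float, after: float) -> float:
    """Relative change from `before` to `after`, in percent (negative = reduction)."""
    return (after - before) / before * 100


def speedup(time_reduction: float) -> float:
    """Throughput multiplier implied by cutting task time by a fraction (0.9 = 90%)."""
    return 1 / (1 - time_reduction)


# Google Apps Script tasks: 24 hours down to 1 hour.
print(f"{percent_change(24, 1):+.1f}%")     # -95.8%
# Merged pull requests: 108 in January to 165 in May-June.
print(f"{percent_change(108, 165):+.1f}%")  # +52.8%
# A task that takes 90% less time fits ten times into the same hours.
print(f"{speedup(0.90):.0f}x")              # 10x
```

The last line shows that a 90% time reduction is arithmetically consistent with a 10x gain, although the 10x figure may have been measured differently.
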
Efficient utilization of limited engineering resources
Demand for skilled engineers in Japan’s technology sector continues to grow, and development teams are looking for new ways to streamline their workflows and meet expanding business needs. At Classmethod, the team saw an opportunity to change how engineers allocate their time, freeing them to focus more on strategic and creative initiatives alongside their core development work.
“Engineers were unable to dedicate sufficient time to the tasks they should be focusing on,” the team said. The gap between available developer hours and project requirements continued to widen, threatening Classmethod’s ability to meet client expectations while maintaining code quality.
Selecting Claude Code for superior code generation
After evaluating multiple agentic AI coding tools, Classmethod chose Claude Code because “the quality of the generated code was significantly superior to that of other products.” During an initial pilot, Claude Code followed instructions accurately and faithfully, generating practical code suited to the team’s technology stack.
Because Claude Code is a command-line tool, developers already comfortable with terminal workflows had little new to learn. “It has a low learning curve as a CLI tool,” the team said, noting that it integrated smoothly with their existing development environments.
Transforming the development lifecycle across various projects
Classmethod integrated Claude Code across its coding workflows, from initial implementation to final review.
The tool generates entire logic blocks from detailed designs, helps developers understand existing codebases 90% faster, and creates comprehensive test suites. “Claude Code handles GitHub Issues-based implementation and test descriptions,” the team said. It supports their full technology stack, including Ruby on Rails, Next.js, and Terraform.
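
One way an issue-driven workflow like this could be wired up is sketched below; it is an illustration, not Classmethod’s tooling. It assumes the GitHub CLI (`gh`) and Claude Code (`claude`) are installed and authenticated. The function names, the prompt wording, and the sample issue are all hypothetical.

```python
import json
import subprocess


def fetch_issue(number: int) -> dict:
    """Read an issue's title and body with the GitHub CLI (assumed installed)."""
    result = subprocess.run(
        ["gh", "issue", "view", str(number), "--json", "title,body"],
        capture_output=True, text=True, check=True,
    )
    return json.loads(result.stdout)


def build_prompt(number: int, issue: dict) -> str:
    """Turn the issue into an instruction (hypothetical prompt wording)."""
    return (
        f"Implement GitHub issue #{number}: {issue['title']}\n\n"
        f"{issue['body'].strip()}\n\n"
        "Add tests that cover the behavior described in the issue."
    )


def implement_issue(number: int) -> None:
    """Open an interactive Claude Code session seeded with the issue prompt."""
    prompt = build_prompt(number, fetch_issue(number))
    subprocess.run(["claude", prompt], check=True)


# Hypothetical issue, used only to preview the prompt without calling either CLI.
sample = {"title": "Add dark mode", "body": "Respect the OS color scheme.\n"}
print(build_prompt(1, sample))
```

Starting an interactive session, rather than a fully unattended run, keeps the engineer available to approve file edits as they are proposed.
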
Their use of Claude Code extends beyond writing code. Several projects are gradually adopting mandatory AI-powered self-reviews before pull requests, in which Claude Code flags security risks and violations of the DRY (don’t repeat yourself) and YAGNI (you aren’t gonna need it) principles, catching redundant code and unnecessary complexity before they reach production. The /explain-pr and /review-pr commands provide instant context and feedback, raising code quality across the organization.
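
A mandatory self-review could be enforced with a small gate that runs before a pull request is opened. The sketch below is not the implementation of /review-pr; it pipes the branch diff to Claude Code’s non-interactive print mode (`claude -p`) and blocks on any finding. The base branch name `main`, the prompt, the tagged reply format, and the function names are assumptions.

```python
import subprocess

TAGS = ("SECURITY:", "DRY:", "YAGNI:")  # Hypothetical reply format.
PROMPT = (
    "Review the diff on stdin. Print one finding per line, starting with "
    "SECURITY:, DRY:, or YAGNI:. If there are no findings, print only OK."
)


def parse_review(reply: str) -> list[str]:
    """Return tagged findings; fail closed if the reply is not recognizable."""
    lines = [line.strip() for line in reply.splitlines() if line.strip()]
    findings = [line for line in lines if line.startswith(TAGS)]
    if not findings and lines != ["OK"]:
        raise ValueError("unrecognized review output")
    return findings


def self_review(base: str = "main") -> int:
    """Review changes since `base` (assumed name); return a process exit code."""
    diff = subprocess.run(
        ["git", "diff", f"{base}...HEAD"],
        capture_output=True, text=True, check=True,
    ).stdout
    reply = subprocess.run(
        ["claude", "-p", PROMPT],
        input=diff, capture_output=True, text=True, check=True,
    ).stdout
    findings = parse_review(reply)
    for finding in findings:
        print(finding)
    return 1 if findings else 0


# Hypothetical replies, parsed without calling git or claude.
print(parse_review("OK"))                            # []
print(parse_review("DRY: tax logic is duplicated"))  # ['DRY: tax logic is duplicated']
```

Raising an error on an unrecognized reply matters here: model output is not guaranteed to follow the requested format, and a gate that treated free-form text as a pass would silently let changes through.
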
Achieving multi-service development with small teams
The transformation at Classmethod goes beyond raw productivity metrics.
“Parallelization of thinking enables simultaneous progress on multiple projects,” the team said, describing development structures that were previously impossible at their team size. Engineers now handle multiple services concurrently without losing focus.
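
One possible shape for this kind of parallel work, offered as a sketch rather than Classmethod’s actual setup, is to run a separate non-interactive Claude Code session per repository and collect the replies. It assumes `claude` is installed; the repository names, prompts, worker count, and function names are hypothetical.

```python
import subprocess
from concurrent.futures import ThreadPoolExecutor
from typing import Callable


def ask_claude(repo: str, prompt: str) -> str:
    """Run one print-mode session with `repo` as the working directory."""
    return subprocess.run(
        ["claude", "-p", prompt],
        cwd=repo, capture_output=True, text=True, check=True,
    ).stdout


def run_parallel(
    tasks: dict[str, str],
    runner: Callable[[str, str], str] = ask_claude,
    max_workers: int = 3,  # Assumed limit on concurrent sessions.
) -> dict[str, str]:
    """Submit one task per repository, then gather replies keyed by repository."""
    with ThreadPoolExecutor(max_workers=max_workers) as pool:
        futures = {
            repo: pool.submit(runner, repo, prompt)
            for repo, prompt in tasks.items()
        }
        return {repo: future.result() for repo, future in futures.items()}


# Hypothetical repositories; a stub runner stands in for the real CLI call.
tasks = {"rails-api": "Plan the refactor", "nextjs-web": "Plan dark mode"}
replies = run_parallel(tasks, runner=lambda repo, prompt: f"{repo}: {prompt}")
print(replies["nextjs-web"])  # nextjs-web: Plan dark mode
```

Threads are sufficient because each worker only waits on an external process, and giving every session its own directory keeps the sessions from working on the same files.
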
When Classmethod developed “rulesync,” an open-source project for its development workflows, 99% of the codebase was implemented with Claude Code. Long-standing backlog items such as rich admin dashboards, Grafana MCP chat applications, and dark mode support were finally delivered.
Google Apps Script (GAS) automation shows the efficiency gains most clearly: tasks that previously took 24 hours are now completed in one hour. “The implementation accuracy is particularly excellent in GAS,” the team said, highlighting how well Claude Code understands and generates code across frameworks and environments.
Pioneering the future of Japan’s AI-driven development
Claude Code has enabled Classmethod to drive productivity gains both internally and for its clients. The team intends to expand into development-adjacent tasks such as library updates and detailed design generation, while exploring sub-agents for further automation.
Planned technical work includes infrastructure integration for automatic Cloud Run Functions upgrades and improved UI implementation that adheres to design systems. The team is also working to extend these capabilities beyond its own engineers, giving clients access to AI-powered development tools.
By sharing its AI-driven development know-how and deployment strategies, Classmethod is positioning itself to help other Japanese companies make the transition to AI-augmented engineering.
Its vision is clear: transform how software gets built in Japan, using Claude Code to help small teams match the productivity of much larger organizations.

