Case study | Claude Platform
Clay generates personalized sales outreach at scale with Claude
Clay, a platform for RevOps and growth teams, uses Claude to meet user demand for high-quality, cost-effective AI-powered sales outreach. Within weeks of Clay adding Claude to its platform, Claude 3 Haiku became a top model choice for customers identifying leads, enriching data, and generating highly personalized sales messaging.
- Hundreds of hours saved with automated data collection
- Improved performance in generating copy and creative messaging
- Increased user satisfaction and engagement
Empowering sales teams with AI-driven personalization
Clay’s AI-powered platform helps RevOps and growth teams run highly personalized outreach at scale. Matthew Quan, Clay’s enterprise growth lead, explains, “We’re automating the mundane. 80% of sales work today is manual, laborious data work. In the era of AI, humans can focus on truly human, creative work, and we can leave the data work in the hands of AI.”
The platform streamlines sales processes in several ways. Claygent, its AI research agent, helps build and enrich lead lists. The data organization feature turns broad CRM segments into specific, targeted lists. The platform also generates personalized messaging for cold calls and email campaigns, helping teams increase revenue at lower cost.

Meeting user demand for Claude
Clay’s user community of AI enthusiasts played a crucial role in bringing Claude models to the platform. Clay lets users choose their preferred model, and demand for Claude was overwhelming.
“Users were begging us to implement Claude,” says software engineer Adam Eldefrawy. Yash Tekriwal, Head of Education, adds, “Hundreds of customers asked us when we were going to add the models.”
Rapid adoption and impressive results
Once the Claude models were available, users quickly embraced them, particularly Claude 3 Haiku for its balance of cost and quality. “Our most advanced users were really excited when we were able to ship Claude,” Eldefrawy explains. “You can scale and do a lot more volume on Haiku a lot more cheaply than any other model.”
The Claude integration has led to several notable improvements. Clay customers often report that Claude is the best-performing model for crafting reliable, personalized email messaging. “Customers regularly mention that emails generated via Claude sound more human and natural as compared to those written by other LLMs,” shares Mishti Sharma, Head of Product Marketing.
Tekriwal shares an example of Claude’s capabilities: “With Claude, Claygent can scrape the public web to find a prospect’s thought leadership: podcast appearances, blog posts, media mentions, and so on. Then, using a tailored prompt that includes instructions on tone and examples of good copy, it generates a highly personalized email that references the lead’s thought leadership.” Adoption started high and has steadily increased since Claude’s addition in April.
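The prompting step Tekriwal describes might look roughly like the sketch below, which combines scraped findings, tone instructions, and examples of good copy into one request body. This is an illustration, not Clay’s implementation: the `Finding` schema, the `build_email_request` helper, the prompt wording, the token limit, and the sample prospect are all hypothetical, and the model ID is assumed to be the one for Claude 3 Haiku.

```python
from dataclasses import dataclass


@dataclass
class Finding:
    """One piece of thought leadership found on the web (hypothetical schema)."""
    kind: str     # e.g. "podcast", "blog post", "media mention"
    title: str
    summary: str


def build_email_request(prospect, findings, tone, examples):
    """Hypothetical helper: assemble a request body; it makes no API call."""
    if not findings:
        # Without research there is nothing to personalize.
        raise ValueError("no findings to reference")

    # Tone and sample copy are reused across prospects, so they go in the system prompt.
    example_block = "\n".join(f"<example>{e}</example>" for e in examples)
    system = (
        f"You write short sales emails. Tone: {tone}. "
        f"Reference only the research provided.\n{example_block}"
    )

    # Prospect-specific research goes in the user turn, one finding per line.
    research = "\n".join(f"- [{f.kind}] {f.title}: {f.summary}" for f in findings)
    return {
        "model": "claude-3-haiku-20240307",  # assumed model ID
        "max_tokens": 400,                   # illustrative limit
        "system": system,
        "messages": [
            {"role": "user", "content": f"Write an email to {prospect}.\n{research}"}
        ],
    }


# Placeholder prospect and research, invented for illustration.
request = build_email_request(
    "Jane Doe",
    [Finding("podcast", "Scaling RevOps", "Argues for cleaner CRM data")],
    tone="warm and concise",
    examples=["Hi Sam, your post on pipeline reviews stuck with me."],
)
print(request["messages"][0]["content"])
```

Keeping tone and examples separate from the research means one tuned prompt can serve an entire lead list while only the findings change per prospect.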
Seamless implementation and internal use
Integrating Claude into Clay’s product suite was straightforward, according to software engineer Maggie Williams. “People love Anthropic. Claude’s creative ability and speed outperform a lot of the other models we’re looking at.” She also notes that Anthropic’s error messages were helpful for debugging during the implementation.
Clay has also found internal use cases for Claude:
- Market landscape categorization: Parsing Slack messages for URLs of relevant tools, scraping information about them with Claygent, and using Claude to categorize the results in a Notion database
- Data collection and resource optimization: Saving hundreds of hours by using Claygent and Claude to automatically gather 10-K URLs, LinkedIn profile summaries, and contact research (podcasts, events, panels)
- Feedback insights: Categorizing and tagging feedback for product analysis
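The market landscape workflow can be sketched as a short pipeline: extract URLs, scrape, then categorize. This is a minimal sketch rather than Clay’s code. It assumes message text uses Slack’s `<url|label>` link format; the category list and function names are hypothetical, `scrape` and `classify` stand in for Claygent and Claude, and the write to Notion is left out.

```python
import html
import re

# Assumption: links arrive as <https://...> or <https://...|label>.
LINK = re.compile(r"<(https?://[^|>]+)(?:\|[^>]*)?>")
CATEGORIES = {"CRM", "Enrichment", "Outreach"}  # hypothetical taxonomy


def extract_urls(messages):
    """Return unique URLs in first-seen order, with HTML entities unescaped."""
    urls = (html.unescape(u) for m in messages for u in LINK.findall(m))
    return list(dict.fromkeys(urls))


def categorize_tools(messages, scrape, classify):
    """Build one row per URL; scrape and classify are caller-supplied stand-ins."""
    rows = []
    for url in extract_urls(messages):
        label = classify(scrape(url), CATEGORIES).strip()
        # Labels outside the taxonomy are flagged instead of stored as-is.
        category = label if label in CATEGORIES else "Uncategorized"
        rows.append({"url": url, "category": category})
    return rows


# Placeholder messages and stubs so the sketch runs without external services.
messages = [
    "Worth a look: <https://crm.example.com|CRM tool>",
    "Also <https://misc.example.com> and <https://crm.example.com>",
]
rows = categorize_tools(
    messages,
    scrape=lambda url: f"Page text from {url}",
    classify=lambda text, cats: "CRM" if "crm" in text else "unknown",
)
print(rows)
```

Checking each label against a fixed list keeps the database consistent and leaves a small set of uncategorized rows for a person to review. The same pattern could apply to tagging feedback.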
Tekriwal says, “Retaining and categorizing data accurately is a major challenge. Manual processes are time-consuming and prone to human error, with accuracy rates often between 50-70% even with incentives for quality.” He emphasizes that AI is better suited to these repetitive tasks, freeing people to focus on more complex, creative work.
Looking ahead
Clay’s goal in using AI models like Claude 3 Haiku, both internally and for its customers, is to maximize efficiency and quality.
As Clay continues to refine and expand its AI-powered offerings, Claude plays a crucial role in meeting user demand and pushing the boundaries of what’s possible in personalized sales outreach.
“AI-powered tooling has definitely been a multiplicative force for where we’re at size-wise. It’s about how you help people do more with the same level of resources, and do better, at a higher quality.”
– Yash Tekriwal, Head of Education
