Case study | Claude Platform

CodeRabbit revolutionizes code review with Claude

Industry: Software
Company size: Small
Product: Claude Platform
Location: North America

86% faster code delivery, from days to hours

60% reduction in code review issues

CodeRabbit uses Claude to transform code review for development teams. Its AI-powered analysis and feedback help them ship higher-quality code faster while maintaining rigorous standards.

With Claude, CodeRabbit:

  • Speeds up code delivery by 86%, from days to hours
  • Reduces code review issues by over 60%
  • Reports a 70% implementation rate for AI-powered fixes
  • Processes millions of pull requests monthly, enabling unified quality assurance and automated security checks

The challenge of maintaining code quality at scale

CodeRabbit's mission is to accelerate software development by automating code review for organizations ranging from open-source projects to Fortune 500 enterprises. Modern development teams need to maintain consistent code quality while shortening delivery cycles. They wrestle with fragmented quality assurance processes that require multiple specialized tools across languages and frameworks, and with security scanners that overwhelm them with false positives while missing context-dependent vulnerabilities.

"Teams struggled with manual review bottlenecks, inconsistent quality checks, and growing technical debt," said Aravind Putrevu, Developer Relations Lead at CodeRabbit. "While basic linting (automated checks for programming style and errors) and static analysis tools helped, they couldn't understand code context or provide nuanced feedback, unlike human reviewers."

Why CodeRabbit chose Claude

CodeRabbit's journey to Claude began with a fundamental observation: traditional code review tools weren't keeping pace with modern development velocity. After experimenting with rule-based systems and basic machine learning models, the team realized it needed an AI solution that could understand code semantics, programming patterns, and developer intent.

When CodeRabbit evaluated multiple AI models, Claude stood out for its human-like comprehension of code. "Claude demonstrates an exceptional ability to grasp not just syntax, but underlying architectural patterns and implementation nuances," said Putrevu. Claude's superior context management across large repositories, clear explanations of complex technical concepts, and exceptional security reasoning with minimal false positives made it the clear choice.

Integration was smooth. Anthropic's modern SDK architecture and clear API specifications let CodeRabbit adopt Claude's capabilities rapidly while maintaining reliable infrastructure and consistent performance at scale.
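
To give a sense of what an SDK integration can look like, here is a minimal sketch that sends a diff and related repository files to Claude through the Messages API. It is not CodeRabbit's implementation: the prompt wording, the token limit, and the helpers `build_review_request` and `review_diff` are hypothetical, and the caller is assumed to supply a client from Anthropic's Python SDK along with a model name.

```python
from typing import Any

# Assumption: illustrative prompt, not CodeRabbit's actual prompt.
SYSTEM_PROMPT = (
    "You are a code reviewer. Summarize the change, then list bugs and "
    "security risks, using the related files as context."
)


def build_review_request(
    model: str, diff: str, related_files: dict[str, str]
) -> dict[str, Any]:
    """Hypothetical helper: assemble Messages API arguments for one review."""
    # Sort by path so the same inputs always produce the same prompt.
    context = "\n\n".join(
        f"File: {path}\n{source}"
        for path, source in sorted(related_files.items())
    )
    return {
        "model": model,
        "max_tokens": 1024,  # Assumption: arbitrary cap on review length.
        "system": SYSTEM_PROMPT,
        "messages": [
            {
                "role": "user",
                "content": f"Related files:\n{context}\n\nDiff:\n{diff}",
            }
        ],
    }


def review_diff(
    client: Any, model: str, diff: str, related_files: dict[str, str]
) -> str:
    """Hypothetical helper: send the request and return the review text."""
    request = build_review_request(model, diff, related_files)
    message = client.messages.create(**request)
    # A response is a list of content blocks; keep only the text blocks.
    return "".join(block.text for block in message.content if block.type == "text")
```

With the SDK installed, `client` could be `anthropic.Anthropic()`. Sending related files alongside the diff is one simple way to give the model the surrounding context that a linter lacks.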

How Claude powers intelligent code review

CodeRabbit uses Claude to deliver:

  • Real-time code reviews with contextual feedback during development
  • Instant understanding of complex code changes through clear summaries
  • Impact assessments that help teams grasp architectural implications
  • Early error and bug detection with improvement suggestions
  • Unified quality assurance combining linting and security tools
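
As a rough illustration of unified quality assurance, the sketch below merges linter and security scanner reports into one deduplicated list ordered by severity. It is a sketch under stated assumptions rather than CodeRabbit's method: the `Finding` record, the three severity levels, the `merge_findings` function, and the rule that findings are duplicates when they share a file, line, and category are all hypothetical.

```python
from dataclasses import dataclass, replace

# Assumption: every tool's severity is already mapped onto this scale.
SEVERITY_RANK = {"low": 0, "medium": 1, "high": 2}


@dataclass(frozen=True)
class Finding:
    """Hypothetical common format for one issue reported by any tool."""

    path: str
    line: int
    category: str
    severity: str
    tools: tuple[str, ...]


def merge_findings(*reports: list[Finding]) -> list[Finding]:
    """Hypothetical helper: deduplicate findings and put the worst first."""
    merged: dict[tuple[str, int, str], Finding] = {}
    for report in reports:
        for finding in report:
            # Assumption: same file, line, and category means the same issue.
            key = (finding.path, finding.line, finding.category)
            seen = merged.get(key)
            if seen is None:
                merged[key] = finding
                continue
            # Keep the higher severity and record every tool that flagged it.
            merged[key] = replace(
                seen,
                severity=max(
                    seen.severity, finding.severity, key=SEVERITY_RANK.__getitem__
                ),
                tools=tuple(sorted(set(seen.tools) | set(finding.tools))),
            )
    # Highest severity first, then by location for a stable reading order.
    return sorted(
        merged.values(),
        key=lambda f: (-SEVERITY_RANK[f.severity], f.path, f.line),
    )


# Hypothetical reports from two tools that overlap on one issue.
lint = [
    Finding("app.py", 3, "unused-import", "low", ("linter",)),
    Finding("db.py", 10, "sql-injection", "medium", ("linter",)),
]
security = [Finding("db.py", 10, "sql-injection", "high", ("scanner",))]
unified = merge_findings(lint, security)
```

A merged list like this could then be passed to the model with the diff, so that it can weigh each finding in context and flag likely false positives.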

Transforming development team productivity

Integrating Claude has improved efficiency and code quality for CodeRabbit's customers. The platform's one-click fixes enable rapid decision-making and faster bug resolution, while ticketing integrations with tools like Jira and Linear streamline workflows. Analytics dashboards and customizable reports support data-driven engineering leadership. Senior-level review insights bridge knowledge gaps between junior and senior developers and make code reviews more educational and accessible.

"Claude empowers developers by delivering insights into architectural patterns and code dependencies," said Putrevu. "Its contextual explanations accelerate developer learning while proactively identifying security vulnerabilities."

Building the future of AI-powered development

CodeRabbit envisions a future where AI seamlessly augments every aspect of the software development lifecycle. Its roadmap focuses on autonomous code improvements, predictive quality insights, and intelligent knowledge systems that evolve alongside codebases. "Engineering teams today manage a maze of tools for code quality – our vision is to unify this through AI that thinks like your best senior developer," said Harjot Gill, CEO of CodeRabbit AI.

Through its continued partnership with Anthropic, CodeRabbit is poised to transform how teams collaborate on code, making high-quality software development more accessible and efficient.