Case study | Claude Platform

CodeWords enables non-technical users to build workflow automations with Claude

Industry: Software
Company size: Small
Product: Claude Platform
Location: Europe

92% of non-technical users successfully build automations in a single session (up from 43% in open beta)

6 minutes to build complex multi-source automations, down from 25 minutes

CodeWords, built by Agemo, is an AI workflow automation platform that lets non-technical users create automations through chat. The company serves professionals in operations, marketing, and administrative roles at startups and small businesses, as well as solopreneurs and freelancers who need powerful automation tools.

With Claude, CodeWords:

  • Increased first-session success rates from 43% to 92% for non-technical users building workflows
  • Reduced build time for complex automations from 25 minutes to 6 minutes
  • Cut simple automation build time from 11 minutes to 115 seconds
  • Enabled non-technical users to automate complex use cases, such as multi-source knowledge aggregators that combine Jira, internal documentation, Salesforce, and Supabase
  • Self-improves by reviewing product usage and suggesting updates to its own context

Automation platforms still require technical expertise

Workflow automation has remained stubbornly technical despite decades of attempts at simplification. While tools have emerged that make website creation easy for non-technical users, automation platforms still require significant technical knowledge. Operations teams, marketers, and small business owners who need to automate workflows often have to choose between making expensive technical hires and abandoning automation altogether.

“Automation still requires a technical mindset and has a high barrier to entry even with visual no-code builders,” said Aymeric Zhuo, Co-Founder of Agemo.

The challenge extends beyond just building automations. Users need systems that can understand their intent through natural conversation, generate clean code that adheres to best practices, and improve themselves over time without requiring technical intervention. Traditional automation platforms force users to think like programmers, mapping out logic flows and error handling manually.

Claude powers CodeWords to generate production-ready complex workflows

Agemo chose Claude for its exceptional code generation capabilities. “By building the agentic architecture around Claude, we designed Cody, our AI workflow builder, to excel at producing clean, community-adopted code that aligns with our best practices,” said Osman Ramadan, Co-Founder of Agemo.

Cody pairs Claude with CodeWords’ context intelligence. It improves continuously as it orchestrates new workflows and generates code that follows CodeWords’ rules and standards, so non-technical users can build sophisticated automations at the speed of a conversation.
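
One simple version of reviewing usage and suggesting context updates can be sketched: review past builds, find failures that recur, and suggest a rule to add to the context. This is a minimal sketch, not CodeWords’ implementation. The BuildRecord type, the failure tags, the rule texts, and the min_count threshold are all hypothetical, and a fixed lookup table supplies the rules.

```python
from collections import Counter
from dataclasses import dataclass
from typing import Optional


@dataclass(frozen=True)
class BuildRecord:
    """Hypothetical log entry for one workflow build."""
    succeeded: bool
    failure_tag: Optional[str] = None


# A fixed table of candidate rules keeps this runnable.
CANDIDATE_RULES = {
    "missing_retry": "Retry transient HTTP failures with backoff.",
    "unpaginated_list": "Follow pagination when listing records.",
}


def suggest_context_updates(records, current_rules, min_count=2):
    """Return rules for recurring failures that the context does not cover yet."""
    failures = Counter(
        r.failure_tag for r in records if not r.succeeded and r.failure_tag
    )
    suggestions = []
    for tag, count in failures.most_common():
        rule = CANDIDATE_RULES.get(tag)
        # Skip rare failures, unknown tags, and rules already in the context.
        if count >= min_count and rule and rule not in current_rules:
            suggestions.append(rule)
    return suggestions


# Made-up history for illustration only.
history = [
    BuildRecord(False, "missing_retry"),
    BuildRecord(True),
    BuildRecord(False, "missing_retry"),
    BuildRecord(False, "unpaginated_list"),
]
print(suggest_context_updates(history, current_rules=[]))
# ['Retry transient HTTP failures with backoff.']
```

The function returns suggestions instead of editing the context directly, which leaves room for a review step before a rule affects future builds.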

Building CodeWords: Treating LLMs as infrastructure stakeholders

Agemo started as an applied AI lab building a system that could generate the back end for workflow automations. The company worked with pioneers like François Chollet, inventor of Keras, and Mike Knoop, co-founder of Zapier, to develop AI reasoning capabilities. This year, its focus shifted to CodeWords, bringing that technical foundation into a product anyone can use.

CodeWords treats LLMs as stakeholders in its infrastructure design. “We built the environment for LLMs from the beginning, considering them as stakeholders in our infrastructure,” Ramadan explained. “This enables us to focus on increasing intelligence rather than model-specific plumbing.”
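
The sketch below shows an environment that talks to any model through a narrow interface and reports problems in a form the model can act on. It is not CodeWords’ actual architecture. The CodeModel interface, the build function, the retry limit, and the ScriptedModel stub are hypothetical, and a syntax check stands in for whatever validation a real platform would run.

```python
from typing import Protocol


class CodeModel(Protocol):
    """Hypothetical interface: provider-specific details live behind it."""

    def generate(self, prompt: str) -> str: ...


def build(model: CodeModel, request: str, max_attempts: int = 3) -> str:
    """Ask for code, check it, and feed any error back to the model as text."""
    prompt = request
    for _ in range(max_attempts):
        source = model.generate(prompt)
        try:
            # A syntax check is the only validation. Nothing is executed.
            compile(source, "<workflow>", "exec")
        except SyntaxError as err:
            prompt = (
                f"{request}\n"
                f"Previous attempt failed on line {err.lineno}: {err.msg}"
            )
        else:
            return source
    raise RuntimeError(f"no valid code after {max_attempts} attempts")


class ScriptedModel:
    """Hypothetical stub that replays fixed replies instead of calling an LLM."""

    def __init__(self, replies):
        self._replies = iter(replies)
        self.prompts = []

    def generate(self, prompt: str) -> str:
        self.prompts.append(prompt)
        return next(self._replies)


# The first reply has a syntax error; the second one is valid.
model = ScriptedModel(["def run(:\n    pass\n", "def run():\n    return 'ok'\n"])
workflow = build(model, "Post a daily summary")
print(len(model.prompts))  # 2
```

Because build depends only on the generate method, changing models would mean writing one adapter while the checking and feedback logic stays the same.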

CodeWords combines Claude’s code generation with its own context intelligence to understand what users want to build. When a user describes an automation in plain language, CodeWords interprets the request, generates the necessary code, and deploys it, all within the conversation. The system handles complex scenarios, like building a multi-source knowledge aggregator that combines data from Jira, internal documentation, Salesforce, and Supabase to answer support tickets directly in Slack.
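
The core of such an aggregator might look like the following: query every source concurrently, label each result with its origin, and keep going if one source fails. This is a rough sketch, not code generated by CodeWords. The function names and records are hypothetical, in-memory keyword search replaces the real Jira, documentation, Salesforce, and Supabase clients, and posting to Slack is left out.

```python
from concurrent.futures import ThreadPoolExecutor


def make_source(records):
    """Hypothetical stand-in for an API client: case-insensitive keyword search."""
    def search(query):
        return [r for r in records if query.lower() in r.lower()]
    return search


def gather(query, sources):
    """Query all sources concurrently; return (labeled hits, failed source names)."""
    with ThreadPoolExecutor() as pool:
        futures = {name: pool.submit(fn, query) for name, fn in sources.items()}
    # Leaving the with-block waits for every future to finish.
    hits, failed = [], []
    for name, future in futures.items():
        if future.exception() is not None:
            failed.append(name)
        else:
            hits.extend(f"[{name}] {item}" for item in future.result())
    return hits, failed


# Made-up records for illustration only.
sources = {
    "jira": make_source(["Login timeout bug is under review"]),
    "docs": make_source(["Reset a password in Settings", "Login sessions can expire"]),
    "salesforce": make_source(["Customer reported a login issue"]),
    "supabase": make_source(["Billing row updated"]),
}

hits, failed = gather("login", sources)
print("\n".join(hits))
# [jira] Login timeout bug is under review
# [docs] Login sessions can expire
# [salesforce] Customer reported a login issue
```

In a fuller version, the labeled hits would likely be passed to the model to draft the ticket reply, and the list of failed sources would let that reply state what could not be checked.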

“We’re using the Claude Agent SDK as our starting point and are in active discussions with Anthropic’s API team about how we can contribute our work back to benefit the broader developer community,” said Ramadan.

Agemo uses CodeWords internally to build automations for their own product, operations, and marketing workflows, replacing manual processes and reducing reliance on SaaS tools. The company even drafts emails for new feature launches and pushes code for review using AI. “We’ve never been a pre-AI company,” Zhuo noted. “We started in the AI phase and our product has AI at its core.”

The outcome

CodeWords’ traction demonstrates the power of combining conversational AI with production-ready code generation. Success rates for non-technical users building workflows in a single session jumped from 43% during open beta to 92%, driven by Claude’s intelligence and CodeWords’ surrounding context systems.

Build times dropped dramatically. Simple automations that took 11 minutes now complete in 115 seconds. Complex automations decreased from 25 minutes to 6 minutes, largely because fewer iterations are needed to fix issues.
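
The reported times mix minutes and seconds, so a quick conversion to a common unit makes them easier to compare. The calculation below uses only the figures quoted above and assumes they are exact rather than rounded; the improvement helper is hypothetical.

```python
def improvement(before_s, after_s):
    """Hypothetical helper: return (speedup factor, fraction of time saved)."""
    return before_s / after_s, 1 - after_s / before_s


# Assumption: the reported build times are exact. All values are in seconds.
build_times = {
    "simple": (11 * 60, 115),
    "complex": (25 * 60, 6 * 60),
}

for kind, (before, after) in build_times.items():
    speedup, saved = improvement(before, after)
    print(f"{kind}: {speedup:.1f}x faster, {saved:.0%} less time")
# simple: 5.7x faster, 83% less time
# complex: 4.2x faster, 76% less time
```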

Customer feedback highlights an unexpected benefit: emotional connection. “Claude Sonnet 4.5 has the best emotional maturity compared to other models,” Ramadan explained. “It knows how to empathize with the user, and that created stickiness for us.” Anecdotally, Zhuo reported users saying that “CodeWords knows me” and describing conversations as being like talking to “a workflow therapist” or someone “with so much wisdom and experience.”

This combination of technical capability and conversational quality drives retention. Users see the platform improve with each visit, creating a feedback loop that keeps them engaged.

Looking ahead, Agemo aims to disrupt the workflow automation space by building AI-native products that remove technical barriers. “We want to be known for making automation accessible to everyone,” said Zhuo. “Everyone should be able to build an automation, whether from WhatsApp, for personal productivity, time management, or things related to work. Lovable managed to make accessible website creation—everyone can build a website now. We want to do that for automation.”

“Claude Sonnet 4.5 has the best emotional maturity compared to other models. It knows how to empathize with the user, and that created stickiness...”
Osman Ramadan, Co-Founder, Agemo