Case study | Claude Platform

Cogent resolves security threats 97% faster with Claude

Industry: Cybersecurity
Company size: Startup
Product: Claude Platform
Location: North America

97% reduction in time critical vulnerabilities remain open
Exposure-to-remediation compressed from days or weeks to minutes

Response time to zero-day vulnerabilities reduced to 30 minutes
Down from days of manual investigation and coordination

Cogent is an applied AI lab building agents to automate critical security tasks for Fortune 1000 enterprises. Where many security tools focus on finding vulnerabilities, Cogent focuses on fixing them, automating investigation, prioritization, and remediation across the full vulnerability lifecycle.

With Claude, Cogent achieved:

  • 97% reduction in time that critical vulnerabilities remain open, compressing remediation cycles from days or weeks to minutes
  • Response time to zero-day vulnerabilities reduced to 30 minutes, down from days of manual investigation and coordination
  • 90% reduction in vulnerability noise requiring human review
  • Average investigation time reduced from days to minutes
  • 40+ hours per month, per enterprise customer, reclaimed from manual reporting

The challenge

97% reduction in time that critical vulnerabilities remain open

The gap between finding and fixing

Security teams at large enterprises are generally effective at discovering vulnerabilities: scanners can surface thousands of findings daily. The hard part is the tedious, time-consuming work that follows: determining which findings actually matter, who owns the fix, and what the exact remediation steps are. Answering those questions means pulling data from scanners, endpoint detection tools, asset inventories, threat intelligence feeds, and configuration databases, then synthesizing it by hand.
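
To make that synthesis concrete, here is a minimal sketch of joining scanner findings against the other four kinds of sources. It is an illustration, not Cogent's code: the host names, vulnerability IDs, field names, and the `enrich` helper are all hypothetical, and each source is reduced to an in-memory lookup.

```python
# Assumption: all records below are hypothetical stand-ins for real systems.
findings = [  # scanner output
    {"vuln": "VULN-1", "host": "web-01"},
    {"vuln": "VULN-2", "host": "db-07"},
]
inventory = {"web-01": "web-team"}        # asset inventory: host -> owner
edr_hosts = {"db-07"}                     # hosts with endpoint detection
exploited_in_wild = {"VULN-1"}            # threat intelligence feed
config_db = {"web-01": "1.2", "db-07": "3.4"}  # host -> installed version


def enrich(finding):
    """Attach context from every other source to one scanner finding."""
    host = finding["host"]
    record = {
        **finding,
        "owner": inventory.get(host),
        "edr": host in edr_hosts,
        "exploited": finding["vuln"] in exploited_in_wild,
        "version": config_db.get(host),
    }
    # List the lookups that returned nothing, so they can be chased down.
    record["gaps"] = [k for k in ("owner", "version") if record[k] is None]
    return record


enriched = [enrich(f) for f in findings]
for record in enriched:
    print(record)
```

The join itself is simple. The `gaps` field marks where time tends to go: db-07 has no owner in the inventory, so someone has to track one down before a fix can be assigned.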

The work is slow and often inconsistent. High-severity vulnerabilities can sit open for days or weeks. “AI has shifted the balance of power in cybersecurity,” said Geng Sng, Cogent's CTO. “Attackers now automate most of the attack lifecycle, compressing what once took weeks into hours. Meanwhile, defenders still rely on fragmented tools and manual coordination.” Cogent's founders wanted to build a system that could do this work continuously and at machine speed, across the full vulnerability lifecycle.

The solution

30 minutes: response time to zero-day vulnerabilities

Cogent selects Claude for agentic reliability

Cogent evaluated multiple model providers using internal security-focused benchmarks. The decisive factor was performance on complex, multi-step agentic workflows.

In vulnerability investigation, an agent needs to follow a chain of evidence across disparate systems without losing the thread: a vulnerability surfaces in a scanner, which points to a specific software version, which maps to a set of assets, which have varying levels of exposure depending on compensating controls. In workflows involving 10-15 sequential tool calls, Claude maintained coherence and instruction-following where alternatives lost context.
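
That chain of evidence can be sketched as a sequence of dependent lookups, where each result becomes the input to the next call. This is a minimal sketch under stated assumptions: the tables, IDs, and `investigate` function are hypothetical, and the call order is hard-coded, whereas an agent would choose each call itself.

```python
# Assumption: each dict is a hypothetical stand-in for a tool the agent calls.
SCANNER = {"F-1": "VULN-1"}                            # finding -> vulnerability
AFFECTED = {"VULN-1": ("libexample", "1.2")}           # vulnerability -> version
ASSETS = {("libexample", "1.2"): ["web-01", "db-07"]}  # version -> hosts
CONTROLS = {"web-01": [], "db-07": ["segmentation"]}   # host -> controls


def investigate(finding_id):
    """Return the uncovered hosts plus a trace of every tool call made."""
    trace = []

    def call(tool, table, key):
        # Stop on a broken link instead of continuing with partial evidence.
        if key not in table:
            raise LookupError(f"{tool} has no record for {key!r}")
        trace.append((tool, key, table[key]))
        return table[key]

    vuln = call("scanner", SCANNER, finding_id)
    version = call("advisory", AFFECTED, vuln)
    hosts = call("inventory", ASSETS, version)
    # Simplification: a host counts as exposed when it has no controls at all.
    exposed = [h for h in hosts if not call("controls", CONTROLS, h)]
    return exposed, trace


exposed, trace = investigate("F-1")
print(exposed)  # ['web-01']
```

Because each call depends on the previous one, errors compound. If every step succeeded independently with a hypothetical probability of 0.95, a 15-call chain would complete cleanly only about 46% of the time (0.95 raised to the 15th power).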

That reliability made Claude Opus and Haiku models the clear choice for production deployment in enterprise security environments, where incomplete reasoning has real consequences. 

"Claude consistently performed best on complex, agentic workflows, especially multi-step investigations requiring policy adherence and sustained reasoning across multiple tools," said Anirudh Ravula, Cogent's Head of AI.

The outcome

How Cogent uses Claude across the vulnerability lifecycle

Fixing a vulnerability requires three things to go right in sequence: understanding what’s actually exploitable, deciding which issues deserve immediate attention, and resolving them. Most security teams do all three manually. Cogent automates the full chain by building the end-to-end remediation stack and embedding Claude as the reasoning layer at each step.

Investigation: Cogent's platform continuously pulls from scanners, logs, asset inventories, and threat feeds, assembling context that no single system in a customer's environment provides ready-made. From there, Cogent's investigative agent works autonomously: tracing asset ownership across systems, synthesizing threat intelligence and business context into a risk score, and mapping the remediation processes that apply to each asset. For issues that warrant deeper analysis, security teams can ask questions in plain language and get back clear, explainable findings. Investigations that once took days now happen in minutes.
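
One plausible way to trace ownership across systems is to check each source in priority order and, when none has an answer, move up to the asset's parent (container to host to service). The sketch below assumes that fallback strategy; the source names, asset names, and `trace_owner` helper are hypothetical and do not describe Cogent's actual method.

```python
# Assumption: hypothetical ownership sources, listed from most to least trusted.
SOURCES = [
    ("asset inventory", {"db-07": "data-team"}),
    ("config database", {"checkout": "payments-team"}),
]
# Assumption: hypothetical child -> parent relationships between assets.
PARENTS = {"container-9": "web-01", "web-01": "checkout"}


def trace_owner(asset, sources, parents):
    """Return (owner or None, human-readable evidence for the answer)."""
    evidence = []
    seen = set()  # guards against cycles in the parent data
    node = asset
    while node is not None and node not in seen:
        seen.add(node)
        for name, table in sources:
            if node in table:
                evidence.append(f"{name}: {node} is owned by {table[node]}")
                return table[node], evidence
        evidence.append(f"no owner recorded for {node}")
        node = parents.get(node)  # fall back to the parent asset
    return None, evidence


owner, evidence = trace_owner("container-9", SOURCES, PARENTS)
print(owner)  # payments-team
```

Returning the evidence alongside the owner is what keeps the finding explainable: a reviewer can see that ownership was inherited from the checkout service rather than recorded on the container itself.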

Prioritization: A large enterprise typically faces millions of vulnerability-asset combinations at any given time. Traditional risk scoring treats them uniformly, assigning severity based on the vulnerability itself rather than the environment it lives in. Cogent's agents assess real-world exploitability, how critical the affected asset is to the business, whether it's exposed to the internet, and what compensating controls are already in place. The result is a ranked list that reflects actual business risk, not a generic severity label. False positives drop; the issues that truly matter surface.
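
A small example shows how environmental context can reorder a queue that severity alone would sort differently. This is a minimal sketch, assuming a simple multiplicative score over the four factors above; the formula, the 0.5 discount for internal assets, the field names, and all values are hypothetical rather than Cogent's scoring model.

```python
from dataclasses import dataclass


@dataclass(frozen=True)
class Exposure:
    """One vulnerability-asset combination (all fields are assumptions)."""
    name: str
    severity: float          # generic severity, 0 to 10
    exploitability: float    # real-world exploitability, 0 to 1
    criticality: float       # business criticality of the asset, 0 to 1
    internet_facing: bool
    control_coverage: float  # share of risk mitigated by controls, 0 to 1


def contextual_risk(e):
    """Scale generic severity by the environment the vulnerability lives in."""
    reach = 1.0 if e.internet_facing else 0.5  # assumed internal discount
    return (e.severity * e.exploitability * e.criticality
            * reach * (1 - e.control_coverage))


exposures = [
    Exposure("lab-box", 9.8, 0.2, 0.2, False, 0.8),
    Exposure("checkout-api", 7.0, 0.9, 1.0, True, 0.1),
]

by_severity = sorted(exposures, key=lambda e: e.severity, reverse=True)
by_context = sorted(exposures, key=contextual_risk, reverse=True)
print([e.name for e in by_severity])  # ['lab-box', 'checkout-api']
print([e.name for e in by_context])   # ['checkout-api', 'lab-box']
```

Multiplying the factors means any single one near zero (a well-controlled or unimportant asset, for instance) pulls the whole score down, which is how a high-severity finding can drop below a lower-severity one on an exposed, critical system.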

Remediation: Once vulnerabilities are prioritized, Cogent's agents generate action plans, identify the responsible owner, and draft implementation steps. Cogent is advancing toward fully autonomous remediation: agents that execute fixes directly within defined guardrails, with verification loops and policy controls at each step.
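
The pattern of guardrails plus verification at each step might look like the loop below: check policy, apply the change, verify, and roll back on failure. It is a sketch under stated assumptions, with system state modeled as a dictionary; the `Step` type, the allow-list policy, and the `remediate` function are hypothetical.

```python
from dataclasses import dataclass


@dataclass(frozen=True)
class Step:
    """One hypothetical change in an action plan."""
    action: str
    key: str
    value: str


def remediate(plan, state, allowed_actions, verify):
    """Apply steps in order; return (outcome, the step that stopped the run)."""
    for step in plan:
        # Policy control: hand anything outside the allow-list to a human.
        if step.action not in allowed_actions:
            return "escalated", step
        snapshot = dict(state)
        state[step.key] = step.value
        # Verification loop: undo this step if the check fails.
        if not verify(state):
            state.clear()
            state.update(snapshot)
            return "rolled_back", step
    return "fixed", None


# Assumption: version 1.2 is the vulnerable one and reboots need approval.
state = {"libexample": "1.2"}
plan = [Step("upgrade", "libexample", "1.3"), Step("reboot", "host", "pending")]
outcome, stopped_at = remediate(
    plan, state, {"upgrade"}, lambda s: s["libexample"] != "1.2"
)
print(outcome, state)  # escalated {'libexample': '1.3'}
```

Checking policy before each step, rather than once per plan, lets the permitted upgrade proceed while the reboot waits for approval.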

The results are measurable. Customers have reduced the time critical vulnerabilities remain open by 97%. Response time to zero-day vulnerabilities has dropped to 30 minutes. Vulnerability noise requiring human review has fallen by 90%, freeing security teams to focus on findings that genuinely require attention. Individual analysts have reclaimed more than 40 hours per month previously consumed by manual reporting.

One enterprise customer at a large hospitality brand put it simply: "In meetings, I used to say 'I'll get back to you on that' and spend hours in BI tools and Excel. Now I ask Cogent in plain language and generate charts in seconds. Executive questions get answered in real time, not days later."

Claude is also embedded in how Cogent builds its own product. The team developed an AI-driven software development lifecycle, integrating Claude into engineering workflows from specification through implementation and review. Smaller teams can now move faster while maintaining the high security standards Cogent's enterprise customers require.

Looking ahead: Fully autonomous systems

Cogent is working toward two capabilities next: fully autonomous remediation, where systems identify and fix vulnerabilities with minimal intervention, and offensive security simulation, where agents replicate attacker behavior.

“We are exploring Claude-powered agents that simulate sophisticated attackers, chaining misconfigurations and privilege escalations to uncover attack paths before adversaries do,” said CTO Geng Sng. “Our goal is fully autonomous systems, reducing millions of exploitable issues toward zero.”
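
Chaining weaknesses into an attack path can be pictured as a graph search, where nodes are systems or identities and edges are misconfigurations or privilege escalations. The minimal sketch below uses plain breadth-first search as a stand-in for the agents described above; the graph, the node names, and `shortest_attack_path` are hypothetical.

```python
from collections import deque

# Assumption: hypothetical graph of node -> [(reachable node, weakness used)].
EDGES = {
    "internet": [("web-01", "exposed admin port")],
    "web-01": [
        ("logs", "open read access"),
        ("svc-account", "credentials in config file"),
    ],
    "svc-account": [("db-07", "over-broad role")],
}


def shortest_attack_path(edges, start, goal):
    """Return the fewest-hop chain of (from, weakness, to), or None."""
    queue = deque([(start, [])])
    seen = {start}
    while queue:
        node, path = queue.popleft()
        if node == goal:
            return path
        for nxt, weakness in edges.get(node, []):
            if nxt not in seen:
                seen.add(nxt)
                queue.append((nxt, path + [(node, weakness, nxt)]))
    return None  # the goal is unreachable from the start


path = shortest_attack_path(EDGES, "internet", "db-07")
for src, weakness, dst in path:
    print(f"{src} -> {dst} via {weakness}")
```

In this toy graph there is only one route to db-07, so fixing any one of its three weaknesses breaks the chain. Rerunning the search after a fix shows whether another route remains.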