Q&A | Claude Platform

Building an autonomous AI engineer: A Q&A with Cognition

Industry: Software
Company size: Startup
Product: Claude Platform
Location: North America
3.5x increase in merged PRs per week after adopting Claude Sonnet 3.6

"There’s so much more for us to do together than separate, and that’s what we’re excited about." —Scott Wu

Cognition is the company behind Devin, one of the first AI software engineers. Devin launched in early 2024 and has since become an established name in AI engineering and enterprise AI transformation. The early move into the emerging AI software engineering space drove explosive demand; Cognition has deployed its AI engineers across enterprises including Goldman Sachs, Mercedes-Benz, and the US Army.

Scott Wu, CEO, and Walden Yan, co-founder and CPO, sat down with Anthropic to discuss what makes autonomous agents fundamentally different from code-completion tools, how Claude's capabilities have shaped Devin's evolution, and what's ahead for software engineering. 

Anthropic: You've always had a bet on autonomous agents, going back to early 2024 when the technology was much earlier. What's uniquely challenging about powering an agent that works autonomously?

Scott Wu, Cognition: The bar for an autonomous agent is fundamentally different from the bar for a code-completion tool. Users systematically under-specify tasks. They have context the agent doesn't. The agent has to clarify, ask the right questions back, and infer intent correctly, because a wrong starting point means the entire trajectory goes off course.

The agent also has to stay focused over long horizons without drifting. A lot of our engineering work goes into trajectory monitoring, which means detecting when an agent is going off track, and steering it back. Before today's frontier models, the primary failure mode was consistency. Some trajectories would work, but the output quality degraded over long contexts, variance was high, and it just wasn't reliable enough to trust autonomously.

Real-world success for us looks like this: a well-scoped ticket comes in, the agent ships it, the PR gets merged. That's the bar our customers hold us to.
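
Wu doesn't detail how the trajectory monitoring he mentions is built. Here is a minimal sketch of the general idea, assuming a simple rule-based monitor that inspects the agent's most recent steps for loops, repeated failures, and out-of-scope edits. The `Step` schema, the three rules, and the thresholds are all hypothetical, not Cognition's design.

```python
from collections import Counter
from dataclasses import dataclass


@dataclass(frozen=True)
class Step:
    """One agent action (hypothetical schema)."""
    action: str  # e.g. "edit" or "run_tests"
    target: str  # file or test suite the action touched
    ok: bool     # whether the action succeeded


def check_trajectory(steps, in_scope, window=6, max_repeats=3, max_failures=4):
    """Return a steering message if recent steps look off track, else None.

    The thresholds are illustrative assumptions.
    """
    recent = steps[-window:]
    if not recent:
        return None

    # Rule 1: the same action on the same target keeps recurring.
    pairs = Counter((s.action, s.target) for s in recent)
    if pairs.most_common(1)[0][1] >= max_repeats:
        return "loop: try a different approach"

    # Rule 2: too many recent steps failed.
    if sum(not s.ok for s in recent) >= max_failures:
        return "stuck: re-read the ticket and replan"

    # Rule 3: the agent edited a file the ticket does not cover.
    if any(s.action == "edit" and s.target not in in_scope for s in recent):
        return "drift: return to the files in scope"

    return None


steps = [Step("run_tests", "auth", False)] * 3
print(check_trajectory(steps, {"auth/session.py"}))
# loop: try a different approach
```

A returned message could be fed back into the agent's context as a correction, while `None` lets the run continue uninterrupted.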

Walden Yan, Cognition: Claude models were very early on, natively agentic. Devin has a lot of particular behaviors that we like to keep around for our users. Having a long set of evals allows us to have the confidence that when we swap a new model in, we don't regress on any important product behaviors, which is really important for us. We want to be able to speak definitively internally about which models we think are best and use those for our capabilities. 
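
To make the regression check concrete, here is a rough sketch, assuming each product behavior can be written as a prompt plus a pass/fail check on the reply. The two behaviors and both stub models are hypothetical stand-ins for a real eval suite and real model calls.

```python
# Hypothetical behavior suite: name -> (prompt, check applied to the reply).
BEHAVIORS = {
    "asks_when_ambiguous": ("fix it", lambda reply: reply.endswith("?")),
    "opens_pr": ("fix the login typo", lambda reply: "PR" in reply),
}


def run_suite(model):
    """Map each behavior name to whether the model's reply passes its check."""
    return {name: check(model(prompt))
            for name, (prompt, check) in BEHAVIORS.items()}


def find_regressions(current, candidate):
    """List behaviors the current model passes but the candidate fails."""
    before, after = run_suite(current), run_suite(candidate)
    return sorted(name for name in before if before[name] and not after[name])


# Stub models standing in for real model calls (assumption).
def current_model(prompt):
    return "Which bug do you mean?" if prompt == "fix it" else "Opened a PR."


def candidate_model(prompt):
    return "Opened a PR."


print(find_regressions(current_model, candidate_model))
# ['asks_when_ambiguous']
```

Comparing behavior by behavior matters because an aggregate score can rise even while one behavior users rely on disappears.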

How would you describe what the overall experience of working with Devin is like? 

Scott: The whole idea is getting you to a point where you as a human can operate in terms of higher level decisions and trade-offs and not have to think about every single little detail in the code. Devin will send you a screen video recording of ‘You told me to fix a bug, I fixed it, here's the PR, but by the way, I actually went through and clicked through myself to make sure it works now.’ And here's like a video of that working.

"The far-out vision is Devin not just being an IC engineer, but giving it much higher-level goals." —Walden Yan

Cognition routes across multiple models. What specifically makes Claude well-suited for the autonomous, long-horizon work you route to it?

Scott: One is just the ability to do long-running tasks. With a lot of models, you generally see that after enough time, they get confused or forget what they were doing. Claude models have been ahead of the curve at being able to follow through and consistently work on a longer-running task.

Two is having intelligent usage of the tools available to it. With Devin, we give the model access to all sorts of different things: the PR itself, the commit history, different files of the codebase, the ability to ask a clarifying question. It takes a certain kind of intelligence to know how to use the different tools at your disposal, or when to use a tool at all.

The third is more subjective. You want to be able to give the agent a two-line description of what you think needs to happen and have it expand from there and already know what you mean about the other details. It’s a little different from the binary of ‘Did it do the task or not?’ We've often found that Claude models perform particularly well at that.
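
The tool-use point can be sketched as a loop in which the model picks, at each step, between calling a tool, asking a clarifying question, or answering directly. This is a minimal illustration under stated assumptions: the tool names, the decision format, the sample data, and the scripted policy are hypothetical, not Devin's actual interface.

```python
# Hypothetical repository state.
FILES = {"app.py": "print('hello')"}
COMMITS = ["Add login form", "Add signup form"]

# Hypothetical tool registry: name -> callable returning text.
TOOLS = {
    "read_file": lambda path: FILES.get(path, f"error: no file {path}"),
    "commit_history": lambda: "\n".join(COMMITS),
}


def run_agent(policy, max_steps=10):
    """Run until the policy asks, answers, or exhausts its step budget."""
    history = []
    for _ in range(max_steps):
        decision = policy(history)
        if decision["type"] in ("ask", "answer"):
            # Both hand control back to the user without running a tool.
            return decision["type"], decision["text"]
        # Otherwise run the chosen tool and record its output as context.
        output = TOOLS[decision["name"]](**decision.get("args", {}))
        history.append((decision["name"], output))
    return "budget_exhausted", ""


def scripted_policy(history):
    """Stand-in for a model handling the vague request 'fix the form'."""
    if not history:
        return {"type": "tool", "name": "commit_history"}
    # The history mentions two forms, so the request is still ambiguous.
    return {"type": "ask", "text": "Login form or signup form?"}


print(run_agent(scripted_policy))
# ('ask', 'Login form or signup form?')
```

The loop itself is simple; the hard part Wu describes lives in the policy, which has to judge which branch fits the situation.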

"Claude models have been ahead of the curve at being able to follow through and consistently work on a longer-running task."
Scott Wu
CEO, Cognition

When you get access to a new model, what does the evaluation process look like?

Scott: We have our own set of internal evals that cover all the different parts of software engineering. We have an eval for how good you are mechanically at performing an edit in a file. We have one for how good you are at locating the right files in the codebase that correspond to this issue the user described. And then we have end-to-end evals for what we'd expect a software engineer to do.

When Claude Sonnet 3.6 came out in 2024, that was the biggest leap we'd seen in that benchmark score. We started using it internally, and we 3.5xed merged PRs per week because there were just so many more tasks you could start to work with that model on.
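
The interview names these eval types but not their scoring. One plausible way to score the two narrower ones, offered only as a sketch, is an exact match for file edits and precision and recall for file localization. The metrics, function names, and file paths here are assumptions.

```python
def score_edit(actual, expected):
    """Edit eval (assumed metric): 1.0 if the edited file matches exactly."""
    return 1.0 if actual == expected else 0.0


def score_localization(predicted, relevant):
    """Localization eval (assumed metric): return (precision, recall)."""
    predicted, relevant = set(predicted), set(relevant)
    hits = len(predicted & relevant)
    # Precision: share of the named files that were actually relevant.
    precision = hits / len(predicted) if predicted else 0.0
    # Recall: share of the relevant files that were named.
    recall = hits / len(relevant) if relevant else 0.0
    return precision, recall


# Hypothetical case: the model finds the right file plus one extra.
print(score_localization(["auth/session.py", "auth/views.py"],
                         ["auth/session.py"]))
# (0.5, 1.0)
```

Scoring the stages separately helps explain an end-to-end failure: the model may have edited the wrong file, or edited the right file badly.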

How quickly does a new Claude model typically make it into Devin's production workflows?

Walden: We try to implement it as soon as we have access. If we're confident the model is strictly better than what we have out there, we'll usually straight swap out on day one. The feedback loop goes both ways. Anthropic has sent engineers to work with us to try new capabilities with models. And then the feedback we gave and sent a lot of examples on—that did improve the future models, which was really nice to see.
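
One way to read "strictly better" is Pareto dominance: no worse on any eval and better on at least one. That reading is an assumption rather than Cognition's stated rule, and the eval names and scores below are made up for illustration.

```python
def strictly_better(candidate, current):
    """True if candidate Pareto-dominates current (higher scores are better)."""
    no_worse = all(candidate[name] >= current[name] for name in current)
    some_better = any(candidate[name] > current[name] for name in current)
    return no_worse and some_better


# Hypothetical scores, not real benchmark results.
current = {"edit": 0.80, "localize": 0.70, "end_to_end": 0.40}
clean_win = {"edit": 0.85, "localize": 0.70, "end_to_end": 0.50}
trade_off = {"edit": 0.90, "localize": 0.65, "end_to_end": 0.50}

print(strictly_better(clean_win, current))  # True
print(strictly_better(trade_off, current))  # False
```

Under this rule, the second candidate fails despite improving on two evals, because it gives up ground on the third.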

You've talked about how much engineering sits in the harness around the models. Can you give a sense of what that infrastructure looks like?

Scott: Every time we change which model handles which part of the workflow, the harness has to change with it. Prompts, tool definitions, context management, trajectory monitoring, and guardrails are all tuned to the specific model behind them. Keeping that surface area stable while the underlying model mix evolves is a constant engineering investment. Roughly 50 to 70 engineers work on the model integration surface across the full product.
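
A minimal sketch of that coupling, assuming each model carries its own tuned settings and a routing table maps workflow stages to models. The model names, stages, fields, and values are hypothetical.

```python
from dataclasses import dataclass


@dataclass(frozen=True)
class Harness:
    """Settings tuned to one specific model (hypothetical fields)."""
    system_prompt: str
    tools: tuple
    max_messages: int  # crude stand-in for context management


HARNESSES = {
    "model_a": Harness("Plan first, then act.", ("read", "edit", "ask"), 4),
    "model_b": Harness("Be brief.", ("read",), 2),
}
ROUTES = {"search": "model_b", "implement": "model_a"}


def build_request(stage, messages):
    """Stable entry point: callers name a stage, never a model."""
    model = ROUTES[stage]
    harness = HARNESSES[model]
    return {
        "model": model,
        "system": harness.system_prompt,
        "tools": list(harness.tools),
        # Keep only the most recent messages this harness allows.
        "messages": messages[-harness.max_messages:],
    }


print(build_request("search", ["m1", "m2", "m3"])["messages"])  # ['m2', 'm3']
```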

And there's so much depth in software engineering as a whole. VM sandboxing alone is something we've rebuilt many times. How fast is the VM ready from the moment you kick off the agent? That's a really hard problem, because it's not just the actual spin up. The agent has to be ready to go with the latest code, the latest dependencies, the right repos. 
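
The interview doesn't say how Cognition solves this. As one common approach, here is a sketch that assumes the VM can be restored from a snapshot and then refreshes only what has gone stale. The `Snapshot` fields and step names are hypothetical.

```python
import hashlib
from dataclasses import dataclass


def digest(text):
    """Fingerprint a dependency lockfile so changes are cheap to detect."""
    return hashlib.sha256(text.encode()).hexdigest()


@dataclass(frozen=True)
class Snapshot:
    """What a saved VM image already contains (hypothetical fields)."""
    repo: str
    commit: str
    lock_digest: str


def plan_startup(snapshot, repo, head_commit, lockfile):
    """List the steps needed before the agent can start working."""
    if snapshot is None or snapshot.repo != repo:
        # No usable snapshot: take the full cold path.
        return ["boot", "clone", "install_deps"]
    steps = ["restore_snapshot"]
    if snapshot.commit != head_commit:
        steps.append("fetch_latest_code")
    if snapshot.lock_digest != digest(lockfile):
        steps.append("install_deps")
    return steps


snap = Snapshot("shop", "abc123", digest("requests==2.0"))
print(plan_startup(snap, "shop", "def456", "requests==2.0"))
# ['restore_snapshot', 'fetch_latest_code']
```

Time to readiness is then the cost of every step in the plan, so a fast boot helps little if the code or dependencies still need refreshing.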

Enterprise usage of Devin has been accelerating. What's driving that growth?

Walden:  I think our usage of Devin since late last year is up at least 7x. It's partially new use cases like debugging and security scanning. It's also partially that greater long-horizon consistency means people can let these agents run for longer and trust them.
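
A back-of-the-envelope model suggests why consistency translates into longer runs. It assumes, as a simplification, that each step succeeds independently with probability p and that one failed step sinks the run. The symbols and values are illustrative, not measurements.

```latex
% Assumption: independent steps, no recovery from a failed step.
P_{\text{success}}(n) = p^{\,n},
\qquad
n_{\max} = \left\lfloor \frac{\ln P_{\min}}{\ln p} \right\rfloor

% Longest run that keeps the success probability at or above one half:
P_{\min} = 0.5:\qquad
p = 0.99 \;\Rightarrow\; n_{\max} = 68,
\qquad
p = 0.999 \;\Rightarrow\; n_{\max} = 692
```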

So much of software engineering is actually maintenance and fixing bugs, not building new software. If you can free up their time by having Devin automatically start responding to bugs, that would be massively helpful. We are seeing the new Claude models getting quite good at using third-party MCPs to look at logs and incidents.
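
A rough sketch of the first step in that kind of automatic response: grouping recurring errors into tasks an agent could pick up. `fetch_error_logs` is a hypothetical stub standing in for whatever a third-party MCP server would return, and the log lines, grouping rule, and threshold are assumptions.

```python
import re
from collections import Counter


def fetch_error_logs():
    """Hypothetical stub; a real setup would query a logging tool."""
    return [
        "TimeoutError: order 101 took too long",
        "TimeoutError: order 202 took too long",
        "KeyError: 'email'",
    ]


def signature(line):
    """Replace digit runs so errors differing only by ID group together."""
    return re.sub(r"\d+", "N", line)


def propose_tasks(lines, min_count=2):
    """Turn each error seen at least min_count times into a task description."""
    counts = Counter(signature(line) for line in lines)
    return [f"Investigate ({count} occurrences): {sig}"
            for sig, count in counts.most_common() if count >= min_count]


print(propose_tasks(fetch_error_logs()))
# ['Investigate (2 occurrences): TimeoutError: order N took too long']
```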

As coding itself gets easier with AI, how do you think about where Cognition focuses?

Scott: One thing that happens now that the part of writing the code gets so much easier is you actually start thinking about all the other parts of the process and how to really optimize this. 

I really don't believe that there's just a single product for all of code or all of software engineering. The question for us has always been, what is the thing that we really want to narrow in on and focus on above all else? And how are we going to make that into a true best-in-the-world experience? For us, that is largely the entire flow of how you work with and use a full remote agent.

Looking ahead, what are you most excited about?

Scott: I love typing code, but I don't think it's something that we'll need to do for all that much longer. Right now, our engineers at Cognition don't type code anymore. You can just give instructions and prompts to your agents and have them go work on it. We're pretty quickly getting to a world where you can really just work with the specs and diagrams of what you want your product to be, and English can be the source of truth of how we build software. 

That's exciting because it means way more people will get the chance to build software of their own. Walden has this line I've always loved: for so long we've all been living in survival mode of Minecraft, and pretty soon we're going to be in creative mode. It really feels like we’re living in the golden age of software engineering. There’s so much more for us to do together than separate, and that’s what we’re excited about. 

Walden: The far-out vision is Devin not just being an IC engineer, but giving it much higher-level goals, having it come up with its own tasks, and spin up its own engineering team to go execute on. 
