Case study | Claude Platform

Coinbase enhances customer support and operational efficiency with Claude

Industry: Financial services
Company size: Medium
Product: Claude Platform
Partner: Google
Location: North America

99.9999% availability target for customer fund access

35-50 apps built with the internal CB-GPT platform

Coinbase, a leading cryptocurrency exchange, uses Claude to power its AI-driven customer support chatbot, agent assist tool, and help center search. These tools improve customer experience and operational efficiency across a platform that supports over 100 geographies and $226 billion in quarterly trading volume.

With Claude, Coinbase saw:

  • A higher automation rate for its customer-facing chatbot
  • Reduced customer service handling time
  • Significantly better search relevance in its AI-powered help center
  • Capacity to handle thousands of messages per hour
  • Support for several million users

Addressing scalability and consistency in crypto customer support

Facing unpredictable spikes in trading volume and customer inquiries, Coinbase needed a flexible AI solution that could automate routine inquiries, assist human agents, improve help center functionality, scale rapidly during demand surges, and meet strict security and compliance standards.

Varsha Mahadevan, Senior Engineering Manager at Coinbase, explains, “The crypto economy presents a distinct challenge due to its unpredictable nature. Traffic patterns are volatile, with sudden and intense spikes in activity. This demanded a solution that prioritized high availability to handle these surges seamlessly.”

Selecting Claude for performance, flexibility, and security

Coinbase chose Claude for its performance, multi-cloud flexibility, and robust security features. Mahadevan emphasizes, “Claude outperformed all competitors in our internal tests, making it the top choice for our needs. Its performance and availability in AWS Bedrock and Google Cloud were key in our decision.”

Running Claude across multiple clouds helps Coinbase cope with the volatility of the crypto market. Mahadevan explains, “In our industry, it’s essential that customers have uninterrupted access to their funds. We’re committed to achieving 99.9999% availability for near-constant uptime and reliability.” The multi-cloud approach supports high availability and effective load balancing, and its redundancy strengthens security. It also lets Coinbase optimize performance and cost by managing AI model quotas across cloud platforms.
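
To put 99.9999% in concrete terms, the sketch below converts an availability figure into a yearly downtime budget and shows how redundancy raises combined availability. It assumes a 365-day year, fully independent failures, and instant failover; the 99.9% per-provider figure is hypothetical and is not a number reported by Coinbase or any cloud provider.

```python
import math

SECONDS_PER_YEAR = 365 * 24 * 60 * 60  # assumption: 365-day year


def downtime_seconds_per_year(availability: float) -> float:
    """Seconds per year a service can be down at the given availability."""
    return (1 - availability) * SECONDS_PER_YEAR


def combined_availability(availabilities: list[float]) -> float:
    """Chance that at least one provider is up.

    Assumption: providers fail independently and failover is instant.
    """
    all_down = math.prod(1 - a for a in availabilities)
    return 1 - all_down


print(f"{downtime_seconds_per_year(0.999999):.1f}")  # 31.5
# Hypothetical: two providers, each 99.9% available.
print(f"{combined_availability([0.999, 0.999]):.4%}")  # 99.9999%
```

Six nines leaves roughly half a minute of downtime per year. Real outages can be correlated and failover takes time, so the combined figure is best read as an upper bound.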

Mahadevan adds, “Anthropic’s multi-cloud solution stands out for its scale, performance and security, aligning with our operational needs and customer expectations. It exceeded our performance benchmarks and met all our security requirements, making it the ideal solution.”
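
One plausible way to combine load balancing, quota management, and failover across clouds is sketched below. This is not Coinbase’s router: the Provider class, the quota counts, the “most remaining quota first” policy, and the stub functions standing in for real cloud SDK calls are all assumptions for illustration.

```python
from dataclasses import dataclass
from typing import Callable


class ProviderError(Exception):
    """Hypothetical error for an outage or throttled request."""


@dataclass
class Provider:
    name: str
    call: Callable[[str], str]  # hypothetical wrapper around a cloud SDK
    remaining_quota: int        # requests left in the current window


def route(prompt: str, providers: list[Provider]) -> tuple[str, str]:
    """Try providers in order of remaining quota, failing over on error."""
    candidates = sorted(
        (p for p in providers if p.remaining_quota > 0),
        key=lambda p: p.remaining_quota,
        reverse=True,
    )
    for provider in candidates:
        provider.remaining_quota -= 1  # assumption: failed attempts use quota
        try:
            return provider.name, provider.call(prompt)
        except ProviderError:
            continue  # fall through to the next cloud
    raise ProviderError("no provider available")


def failing_stub(prompt: str) -> str:
    raise ProviderError("simulated outage")


def working_stub(prompt: str) -> str:
    return f"reply to: {prompt}"


providers = [
    Provider("bedrock", failing_stub, remaining_quota=100),
    Provider("google-cloud", working_stub, remaining_quota=50),
]
result = route("hi", providers)
print(result)  # ('google-cloud', 'reply to: hi')
```

Sorting by remaining quota steers traffic toward the cloud with the most headroom. A production router would likely also weigh cost and latency, apply timeouts, and refresh quotas on a schedule.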

Implementing Claude across customer-facing and internal systems

Before releasing its conversational AI system, Coinbase held several working sessions with the Anthropic team. Coinbase walked Anthropic through its system architecture and shared the prompts used in its AI chain. Anthropic responded with feedback, best practices, and tips for optimizing Claude prompts, which Coinbase folded into its implementation. Anthropic also shared examples of its own complex internal prompts, which helped Coinbase structure its instructions to Claude more effectively.
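
Neither company’s prompts are published here, so the sketch below only illustrates one common way to structure instructions: separating the role, the rules, and the customer’s text into tagged sections. The tag names, rule wording, and build_prompt helper are hypothetical.

```python
from xml.sax.saxutils import escape


def build_prompt(role: str, rules: list[str], question: str) -> str:
    """Assemble a prompt from tagged sections (tag names are assumptions)."""
    rule_lines = "\n".join(f"- {escape(rule)}" for rule in rules)
    return (
        f"<role>{escape(role)}</role>\n"
        f"<rules>\n{rule_lines}\n</rules>\n"
        # Escaping &, < and > keeps customer text from closing the tag early.
        f"<question>{escape(question)}</question>"
    )


prompt = build_prompt(
    role="You are a customer support assistant for a crypto exchange.",
    rules=["Do not give investment advice.", "Escalate account security issues."],
    question="Why is my transfer still pending?",
)
print(prompt)
```

Keeping trusted instructions apart from untrusted input makes each section easier to review and revise, though escaping alone does not prevent prompt injection.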

Coinbase integrated Claude into three key systems:

  • Customer support chatbot: An agentic system that uses Claude for query rephrasing, response generation, and output styling, with robust financial compliance guardrails.
  • Agent assist tool: Helps human agents draft responses, explain procedures, and access relevant information. Mahadevan notes, “It’s highly efficient to not spend time or effort refining responses in multiple languages for the customer.”
  • Help center search: Uses Claude to improve result relevance and generate concise answers, drawing on Coinbase’s existing knowledge bases and customer data.
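
The chatbot stages named above (rephrase, generate, style, with compliance guardrails) can be sketched as a simple prompt chain. This fixed sequence is a simplification of the agentic system described; the stage prompts, the regex guardrail, the escalation message, and the echo_llm stub that stands in for a Claude call are all assumptions.

```python
import re
from typing import Callable

LLM = Callable[[str], str]  # hypothetical: prompt in, completion out

# Hypothetical compliance rules; a real system would need far more than regexes.
BLOCKED = [
    re.compile(r"\byou should (buy|sell)\b", re.IGNORECASE),
    re.compile(r"\bguaranteed returns?\b", re.IGNORECASE),
]
ESCALATE = "Let me connect you with a support agent."


def violates_guardrails(text: str) -> bool:
    return any(pattern.search(text) for pattern in BLOCKED)


def answer(message: str, llm: LLM) -> str:
    """Rephrase, generate, then style; escalate if a guardrail trips."""
    query = llm(f"Rephrase as a standalone support question:\n{message}")
    draft = llm(f"Answer this support question:\n{query}")
    if violates_guardrails(draft):
        return ESCALATE
    styled = llm(f"Rewrite in a concise, friendly tone:\n{draft}")
    # Check again, since the styling step can change the wording.
    return ESCALATE if violates_guardrails(styled) else styled


def echo_llm(prompt: str) -> str:
    """Stub model: returns everything after the instruction line."""
    return prompt.split("\n", 1)[1]


print(answer("How do I reset my password?", echo_llm))  # How do I reset my password?
print(answer("You should buy now", echo_llm))  # Let me connect you with a support agent.
```

Splitting the work into stages lets each prompt be tested on its own, and checking the final text means nothing reaches the customer without passing the guardrail.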

Coinbase also created CB-GPT (Coinbase GPT), an internal platform for rapidly experimenting with and building AI-powered applications. Mahadevan reports, “We’ve built over 35 to 50 applications.” CB-GPT lets teams quickly prototype and launch new AI use cases, supporting the company’s vision of AI assistance for all employees and customers.

Improving support efficiency and customer experience

The customer support chatbot has increased automation, resolving more inquiries without human intervention. The AI assistant has also improved average handling time for human agents, enabling faster customer service.

Claude has successfully managed unpredictable cryptocurrency trading volumes and support demands. This has given Coinbase flexibility to handle traffic spikes while maintaining high-quality support.

Coinbase’s AI tools have also sped up onboarding and increased support staff productivity. Mahadevan highlights the benefit: “New agents join weekly and require proper training and familiarity with procedures. This Agent Assist chatbot streamlines onboarding by enabling them to query knowledge bases, offering multi-lingual support, and efficiently processing a wide range of unstructured text inputs.”
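
Querying a knowledge base through a model typically means retrieving relevant articles and passing them in as context. A minimal sketch follows, using plain keyword overlap as a stand-in for whatever retrieval method Coinbase uses; the sample articles, function names, and prompt wording are hypothetical.

```python
import re

# Hypothetical knowledge base: article id -> text.
KB = {
    "password-reset": "To reset a password, open settings and follow the emailed link.",
    "deposit-delay": "Deposit delays: check the transfer status before escalating.",
}


def tokens(text: str) -> set[str]:
    return set(re.findall(r"\w+", text.lower()))


def retrieve(question: str, kb: dict[str, str], k: int = 1) -> list[str]:
    """Return ids of up to k articles sharing the most words with the question."""
    words = tokens(question)
    scored = [(len(words & tokens(body)), doc_id) for doc_id, body in kb.items()]
    scored.sort(key=lambda pair: pair[0], reverse=True)
    return [doc_id for score, doc_id in scored[:k] if score > 0]


def grounded_prompt(question: str, kb: dict[str, str], language: str) -> str:
    """Build a prompt asking the model to answer only from retrieved articles."""
    context = "\n".join(f"[{doc_id}] {kb[doc_id]}" for doc_id in retrieve(question, kb))
    return (
        f"Answer in {language} using only these articles. "
        f"If they do not cover the question, say so.\n"
        f"{context}\nQuestion: {question}"
    )


print(retrieve("how to reset password", KB))  # ['password-reset']
```

Passing the reply language as a parameter lets one set of articles serve customers in several languages. Keyword overlap only matches questions written in the same language as the articles, so cross-language lookup would need a translation step or multilingual embeddings.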

Expanding AI capabilities to transform the crypto experience

Coinbase is excited about generative AI’s potential to transform its business. Future plans include expanding personalized support enriched with customer data, applying AI across more business functions, developing custom fine-tuned models for specialized tasks, and exploring AI applications in crypto trading, security, and product development.

Mahadevan outlines AI’s impact on Coinbase and its customers: “AI frees up hours each week for employees across various roles. It’s not just about doing more of the same work; it’s about exploring new frontiers. It’s about unlocking new value and possibilities for our employees. Our vision is two-fold: AI support for every customer and employee.”

Coinbase sees Claude as a key partner in achieving its mission.

“Once in three decades a technology emerges that impacts every function in an enterprise. I’m optimistic about this and excited to bring this power to Coinbase. We think Claude will help Coinbase build solutions for different customer segments and bring a billion customers to the crypto economy.”

— Varsha Mahadevan, Senior Engineering Manager at Coinbase