Case study | Claude Platform

Copy.ai accelerates content creation and reduces costs with Claude

Industry: Software
Company size: Small
Product: Claude Platform
Location: North America

4x increase in content output

75% reduction in content creation costs

Copy.ai, a leading go-to-market (GTM) AI platform, uses Claude to help marketing teams generate high-quality content faster and at lower cost. With Claude’s advanced language capabilities, Copy.ai customers streamline their content workflows and significantly reduce outsourcing costs.

  • 4x increase in content output
  • 75% reduction in content creation costs
  • 40% of content generation powered by Claude
  • Improved brand voice consistency across content

Empowering marketers with AI-driven content creation

Copy.ai helps go-to-market teams concentrate on strategy rather than routine, time-consuming tasks. Millions of professionals use the company’s AI-powered platform to simplify their most critical GTM workflows, from content creation and localization to outbound prospecting and deal coaching.

Many of these capabilities are powered by Claude. Copy.ai chose Anthropic because Claude goes beyond simple text generation to handle the complex cognitive tasks involved in marketing and content creation, where creativity and brand consistency matter.

“As early adopters of Claude, we’ve been significantly impressed with every version Anthropic releases,” says Chris Lu, Co-founder at Copy.ai. “Each version of Claude has delivered more accuracy, speed, and task performance. Now, we’re excited to be using all Claude 3 models: Opus, Sonnet, and Haiku.”

Enhancing content quality and creativity with Claude

Copy.ai has incorporated the Claude 3 model family across most of its generative AI products, especially to transform unstructured information into polished, on-brand content for marketers.

For example, Copy.ai uses Claude for the following:

  • Long-form content generation: Claude powers the creation of blog posts, articles, and thought leadership pieces from interview transcripts or brief outlines.
  • Brand voice adaptation: The platform uses Claude to maintain consistent brand voice across various content types and authors.
  • Research and fact-checking: Claude helps gather and incorporate relevant statistics and facts to substantiate content claims.

[Image: App screen from the Copy.ai platform]
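
To make the first two uses more concrete, here is a minimal sketch of how a transcript and a brand voice guide might be combined into a single request for Anthropic’s Messages API. It is not Copy.ai’s implementation: the helper name, prompt wording, tag names, token limit, and sample inputs are all illustrative assumptions. The code only builds the request and does not send it.

```python
import json


def build_draft_request(transcript: str, voice_guide: str,
                        model: str = "claude-opus-5-6") -> dict:
    """Hypothetical helper: package a transcript and voice guide as a request body."""
    # Assumed prompt wording: the brand voice goes in the system prompt,
    # so every draft built with the same guide gets the same instructions.
    system = (
        "You write blog posts in the brand voice described below. "
        "Use only facts that appear in the transcript.\n"
        f"<voice_guide>\n{voice_guide}\n</voice_guide>"
    )
    # The unstructured source material goes in the user turn.
    user = (
        f"<transcript>\n{transcript}\n</transcript>\n"
        "Turn this interview into a blog post with a title and subheadings."
    )
    return {
        "model": model,
        "max_tokens": 2048,  # assumed upper bound on draft length
        "system": system,
        "messages": [{"role": "user", "content": user}],
    }


# Made-up sample inputs, for illustration only.
request = build_draft_request(
    transcript="Q: What changed this year? A: We publish far more often.",
    voice_guide="Plain, friendly, short sentences. No jargon.",
)
print(json.dumps(request, indent=2))
```

With Anthropic’s Python SDK, a request like this could be sent with client.messages.create(**request). Keeping the voice guide separate from the transcript is one way to reuse the same guide across content types and authors.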

“In the content creation field, quality and creativity are critical. Marketers need to have confidence in the outputs being generated,” says Kyle Coleman, Chief Marketing Officer at Copy.ai. “Claude enhances our content solutions at Copy.ai by helping us deliver more human-like, creative content and empowering marketers to produce crucial materials that can significantly impact their marketing efforts.”

Claude also meets the security and ethical AI standards Copy.ai needs to keep customer information safe. This makes it a strong fit for Copy.ai’s clients, who require both creative output and responsible AI use.

“We take security and ethics extraordinarily seriously,” says Lu. “We realize the tremendous trust that our clients place in us by choosing to put their brand information into our systems. Security and responsible AI were first and foremost when we chose AI technology, and Claude’s robust features have consistently exceeded our expectations.”

Reducing content creation costs while boosting output and quality

Claude has benefited both Copy.ai’s internal operations and its customers. Trust is paramount in the marketing industry, and with Claude the company can offer AI technology that clients rely on without hesitation. Claude produces high-quality, creative content that minimizes the need for extensive editing and revision.

Claude models are also adept at maintaining brand consistency and uncovering creative angles that humans may overlook, which can completely change how a marketing team approaches its content strategy.

Copy.ai has also boosted client productivity since integrating its solution with Claude models. With tools powered by Claude, marketing professionals can complete routine content creation tasks much faster and at a fraction of the cost. “Some of our customers have gone from spending $15,000 to $20,000 a month on content creation with writers, freelancers, and agencies to now spending less than 20% of that,” says Coleman.

Copy.ai’s tools lighten the workload for marketing teams, enabling them to produce four times the output for a quarter of the cost. Companies also save by relying less on expensive outsourcing and cutting the overhead of content production.
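
As a rough back-of-the-envelope reading, assume both figures apply to the same team over the same period, and let C be the original spend and N the original number of pieces (symbols introduced here for illustration). The implied cost per piece would then be:

$$
\frac{C/4}{4N} = \frac{1}{16} \cdot \frac{C}{N}
$$

Under that assumption, each piece would cost about one sixteenth of what it did before. Separately, the customers Coleman describes would now be spending under roughly $3,000 to $4,000 a month, since 20% of $15,000 is $3,000 and 20% of $20,000 is $4,000.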

“We’re seeing customers go from publishing one blog post a month to a blog post a day,” says Lu. “That’s a massive difference in terms of content output and potential marketing impact.”

Looking ahead

Copy.ai hopes to further improve content workflows by adding advanced features to its platform. Claude will continue to serve as the foundation of the company’s AI capabilities, powering increasingly sophisticated and creative content generation tools.

“I envision a day where a marketer could make a note in Copy.ai, and then an AI assistant could ask, ‘Would you like me to draft content for these topics?’” says Coleman. “Once we get to that level of intuitive, AI-driven content creation, we’re going to see even more efficiencies and creative possibilities for marketers.”