Case study | Claude Platform
Cove creates the future of visual AI collaboration with Claude
Cove is pioneering a new way to interact with AI: a visual workspace where users think alongside an AI collaborator. Unlike traditional chatbots or AI assistants, Cove provides a canvas-like environment for exploring ideas visually and non-linearly, mirroring the way people naturally think. By combining multiple Claude models, Cove has built an intelligent thought partner that helps users tackle complex projects and ideas.
By integrating Claude, Cove:
- Improved response accuracy and context understanding
- Saw 30% faster response times compared to previous solutions
- Achieved optimal performance by matching each use case with the best-fit Claude model
Reimagining human-AI collaboration
Founded by veterans from Google Maps, Uber Eats, and Stripe, Cove aims to create a new paradigm for human-AI interaction.
Instead of a single chat thread, each Cove session takes place in a visual workspace. When a user asks a question, the AI streams its answer into the workspace as cards. The user can also add cards containing text, tables, images, webpages, and PDFs, and each one becomes shared context between the user and the AI.
Both the user and the AI can edit any content in the workspace, so they can build on each other’s ideas. Cove’s AI can even make precise edits without re-streaming a whole answer. At every step, Cove suggests several possible next moves, so users are never stuck.
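One way to picture cards as shared context is a workspace that serializes every card into the prompt on each turn. The sketch below is a minimal illustration of that idea, not Cove’s implementation: the Card and Workspace classes, their fields, and the tag format are all hypothetical, and it assumes non-text cards (images, webpages, PDFs) have already been reduced to text.

```python
from dataclasses import dataclass, field
from html import escape


# Hypothetical data model, for illustration only.
@dataclass
class Card:
    card_id: str
    kind: str    # e.g. "text", "table", "image", "webpage", "pdf"
    author: str  # "user" or "ai"
    body: str    # assumption: already converted to text


@dataclass
class Workspace:
    cards: dict = field(default_factory=dict)  # card_id -> Card, in insertion order

    def add(self, card: Card) -> None:
        self.cards[card.card_id] = card

    def to_context(self) -> str:
        """Serialize every card, whoever wrote it, into one prompt string."""
        # Escaping keeps card content from being mistaken for a tag boundary.
        return "\n".join(
            f'<card id="{escape(c.card_id)}" kind="{escape(c.kind)}" '
            f'author="{escape(c.author)}">{escape(c.body)}</card>'
            for c in self.cards.values()
        )


workspace = Workspace()
workspace.add(Card("c1", "text", "user", "Plan a birthday party"))
workspace.add(Card("c2", "table", "ai", "Item | Status\nCake & candles | To do"))
print(workspace.to_context())
```

Giving each card a stable ID would let the model refer back to a specific card later instead of describing it in prose.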
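A common way to make a precise edit without regenerating everything is a find-and-replace patch, where the model emits only the text to change. This is a minimal sketch of that technique; the apply_edit function and its parameters are hypothetical.

```python
# Hypothetical helper: applies a small patch instead of replacing the whole card.
def apply_edit(body: str, find: str, replace: str) -> str:
    """Replace `find` with `replace`, provided it occurs exactly once in `body`."""
    if not find:
        raise ValueError("find must not be empty")
    matches = body.count(find)
    if matches != 1:
        # Zero matches suggests the card changed; several make the edit ambiguous.
        raise ValueError(f"expected exactly one match, found {matches}")
    return body.replace(find, replace, 1)


card = "Monday: rest day. Tuesday: 5 km run. Wednesday: yoga."
print(apply_edit(card, "5 km run", "30 min swim"))
# Monday: rest day. Tuesday: 30 min swim. Wednesday: yoga.
```

Requiring a unique match matters when both parties can edit the same card: if the user has already changed the target text, the patch fails rather than overwriting their work.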
“People come to Cove to collaborate with AI on a variety of personal and work projects,” says Stephen Chau, co-founder of Cove. “Just some examples include planning kids’ birthday parties, building exercise and meal plans, working on business plans, finding sales prospects, designing home renovations, and more.”

Why Cove chose Claude
Cove evaluated various large language models before selecting Claude. “We were initially uncertain if LLMs could support our ambitious product vision,” explains Chau.
Fulfilling this vision required complex prompting. Andy Szybalski, co-founder and design lead, explains, “Our prompt is complex because there are many commands we want the LLM to access for manipulating the workspace—creating cards, editing text, adding columns to tables. We need to be very prescriptive about syntax in some places while requiring extreme creativity in others. Finding a model that excels at both was crucial.”
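The split between strict syntax and creative content can be sketched as a validator that checks the shape of each command while leaving its text fields open. The three commands mirror the ones Szybalski mentions, but the JSON format, command names, and fields below are assumptions for illustration, not Cove’s actual syntax.

```python
import json

# Hypothetical command schemas: command name -> required fields and their types.
SCHEMAS = {
    "create_card": {"card_id": str, "body": str},
    "edit_text": {"card_id": str, "find": str, "replace": str},
    "add_column": {"card_id": str, "header": str},
}


def parse_command(line: str) -> tuple:
    """Validate one JSON command from the model and return (name, arguments)."""
    data = json.loads(line)  # malformed JSON raises a ValueError subclass
    if not isinstance(data, dict):
        raise ValueError("command must be a JSON object")
    name = data.pop("command", None)
    if not isinstance(name, str) or name not in SCHEMAS:
        raise ValueError(f"unknown command: {name!r}")
    schema = SCHEMAS[name]
    # Prescriptive part: no missing fields, no extra fields, correct types.
    if set(data) != set(schema):
        raise ValueError(f"{name} expects fields {sorted(schema)}")
    for key, expected in schema.items():
        if not isinstance(data[key], expected):
            raise ValueError(f"{key} must be {expected.__name__}")
    # Creative part: the string values themselves are unconstrained.
    return name, data


print(parse_command('{"command": "add_column", "card_id": "c2", "header": "Budget"}'))
# ('add_column', {'card_id': 'c2', 'header': 'Budget'})
```

Under a scheme like this, a single misnamed field makes an otherwise good answer unusable, which is why reliable instruction following weighs so heavily in model selection.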
Throughout the team’s rigorous testing, Claude consistently outperformed the alternatives.
“Having worked with many different models, sometimes you reach a point where no matter how you phrase something, the model just stops listening and feels like it has a mind of its own. With Claude 3.5 Sonnet, it keeps listening and follows instructions more reliably.”
— Mike Chu, co-founder and engineering lead
Chu also highlights Claude’s large context window and prompt caching as key differentiators. “Claude’s larger context window allows for nuanced steering of responses in a cost-effective way,” Chu says. “We cache about 70% of our prompt, mostly examples that drive good outcomes for our users.” The Cove Sidebar browser extension also relies on the large context window, letting users tap into Claude’s reasoning alongside their existing workflows.
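Prompt caching works on a stable prefix, so static instructions and examples go first and per-request content goes last. The sketch below builds a Messages API request body in that order, without sending it, and estimates the effect of caching 70% of a prompt. The helper names, the model placeholder, the token limit, and the cached-read price ratio are assumptions for illustration, not Cove’s configuration.

```python
# Hypothetical helper: places the stable prefix before the changing content.
def build_request(model: str, instructions: str, examples: str,
                  workspace_context: str, question: str) -> dict:
    return {
        "model": model,
        "max_tokens": 1024,  # assumed limit
        "system": [
            {"type": "text", "text": instructions},
            # The breakpoint marks the prompt up to and including this block as cacheable.
            {"type": "text", "text": examples,
             "cache_control": {"type": "ephemeral"}},
        ],
        # Content after the breakpoint can change without invalidating the prefix.
        "messages": [
            {"role": "user", "content": f"{workspace_context}\n\n{question}"},
        ],
    }


def relative_input_cost(cached_fraction: float, read_ratio: float) -> float:
    """Input cost on a cache hit, relative to an uncached prompt (1.0)."""
    # Simplification: ignores the cost of writing the cache and of output tokens.
    return cached_fraction * read_ratio + (1 - cached_fraction)


request = build_request("model-id-placeholder", "Workspace rules...",
                        "Worked examples...", "Current cards...", "What next?")

# 0.7 is the cached share quoted above; 0.1 is an assumed cached-read price ratio.
print(f"{relative_input_cost(0.7, 0.1):.2f}")  # 0.37
```

Under those assumptions, a cache hit would cost a little over a third of the uncached input price. Real prefixes must also meet a minimum length before they are cached, so the short placeholder strings here only show the layout.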
Finally, Chau highlights the importance of Claude’s tone, saying, “We think of Cove as your AI thought partner. In considering the best collaborative partnerships you’ve had, the tonality is a big part.”
Inside Cove’s dual-model architecture
One challenge is that Cove needs both advanced reasoning and fast response times. To balance these needs, the team uses two Claude models, each with its own role.
Claude 3.5 Sonnet is used for much of the core reasoning:
- Interprets user input and determines how to respond
- Edits and manipulates items in the workspace
- Generates new content in the workspace
- Example: When a user starts a new project, Sonnet analyzes the request and determines the initial cards, content, and other visual elements needed
Claude 3 Haiku is used for real-time interactions where speed and cost are key:
- Provides contextual suggestions as users work
- Generates low-latency responses for dynamic interface updates
- Example: As a user edits a table, Haiku might suggest adding relevant columns or expanding certain points
“After Claude 3.5 Sonnet generates an answer, we immediately trigger Claude 3 Haiku for quick suggestions, creating a seamless experience for users,” explains Chu.
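The handoff Chu describes can be sketched as two event handlers: a new request goes to the reasoning model and then to the fast model, while a user edit goes straight to the fast model. This is a minimal sketch, not Cove’s code. The model names are placeholders, call_model is a stub standing in for a real API call, and the handlers, prompts, and render callback are hypothetical.

```python
import asyncio
from typing import Callable

# Placeholder names, not real model IDs.
REASONING_MODEL = "sonnet-placeholder"
FAST_MODEL = "haiku-placeholder"

Render = Callable[[str, str], None]  # (kind, text) -> update the workspace UI


async def call_model(model: str, prompt: str) -> str:
    """Stub for a network call: echoes the model name and the prompt."""
    await asyncio.sleep(0)
    return f"[{model}] {prompt}"


async def handle_request(request: str, render: Render) -> None:
    """Core reasoning first, then quick suggestions based on the answer."""
    answer = await call_model(REASONING_MODEL, request)
    render("answer", answer)  # shown before the suggestions call starts
    suggestions = await call_model(FAST_MODEL, f"Suggest next steps for: {answer}")
    render("suggestions", suggestions)


async def handle_edit(edit: str, render: Render) -> None:
    """Latency-sensitive path: only the fast model is called."""
    suggestions = await call_model(FAST_MODEL, f"Suggest additions after: {edit}")
    render("suggestions", suggestions)


def show(kind: str, text: str) -> None:
    print(f"{kind}: {text}")


asyncio.run(handle_request("Draft a weekly meal plan", show))
asyncio.run(handle_edit("User added a row to the table", show))
```

Rendering the answer before requesting suggestions means the second call adds no delay to the main response, and routing edits to the smaller model keeps frequent interactions fast and inexpensive.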
The future of collaborative thinking
Cove envisions a future where AI is integral to complex thinking and problem-solving. “Imagine having an AI thought partner with all the helpful context you need. You also have a workspace to workshop ideas and problems, one that is transforming and improving based on how you’re interacting with AI.” As Cove helps more users work through complex tasks, the team will be able to use data from those interactions to make the AI a better thought partner.
As Cove evolves, the team remains focused on its core mission: empowering people to think brilliantly. Chau emphasizes, “We are excited to see models like Claude continue to advance their capabilities in reasoning and thinking. We hope Cove will be the user interface that complements these model advances so that people can get the most out of AI.” With Claude at its core, Cove is poised to redefine human-AI collaboration so that, in the future, no one has to think alone.
