Case study | Claude

Cox Communications drives a 7x return on AI across its B2B funnel with Claude and Accenture

Industry: Telecommunications
Company size: Large
Partner: AWS
Location: North America

7x ROI on Cox Communications’ first year of AI investment

55% faster speed to market, an early indication of a 2-point lift in B2B conversion, and 40% higher efficiency

June 29, 2026

Cox Communications is the largest private broadband provider in the United States, with 15,000 employees serving six million customers over a fiber network that reaches roughly 12 million homes and businesses. Its commercial business sells broadband, wireless, and connectivity to companies of every size. Cox set out to rebuild how it markets and sells, using Claude and working with Accenture, its strategic transformation partner.

With Claude, Cox Communications:

  • Achieved a 7x return on its first year of AI investment
  • Drove 55% faster speed to market, an early indication of a 2-point lift in B2B marketing conversion, and 40% higher campaign efficiency
  • Cut the cost of validating and enriching sales leads by 86%, with accuracy up from 18% to 97%
  • Generated personalized campaign content across 120 micro-industries and eight customer segments
  • Cut the prep a seller does before a sales call from hours to minutes
  • Scaled to ~2,500 Claude Code users, more than half of them outside engineering

The challenge

A growth engine that had run out of room

Adopting AI across a company of this size was a challenge in itself: standardizing on tools teams could trust, enabling people who had never written code to build safely, and deciding what was worth building at all. Leadership set three priorities: revenue growth, customer experience, and cost. Growth was the top priority, and the hardest to deliver.

In the B2B segment, growth had slowed and the business needed a new playbook. For years, Cox had pushed the same broad campaigns to everyone. “The one-to-many marketing approach was no longer delivering the growth we needed,” said Sarah Kim, Head of Marketing for Cox Business. “To meet our revenue ambitions, we had to shift to a more targeted, personalized approach and orchestrate engagement seamlessly from awareness through close. AI became essential to operationalize and scale this new go-to-market model across marketing and sales.”

Field sales ran largely on manual effort. A seller heading to a street of small businesses would open Salesforce, research each prospect by hand, and assemble a prep sheet, sometimes printing it to carry to sales meetings. The data underneath was the real problem: lead lists were expensive to build and only about 13% accurate, which sent sellers and marketers chasing prospects that went nowhere.

Eric Pace, who leads Cox’s AI Center of Excellence, had been fielding the same request from leadership for five years. “We want actual marketing automation,” he said, “not automated steps in the flow, not more SaaS applications that make it easier for humans to do what they’re already doing.” Until recently, the building blocks for that kind of automation did not exist.

Q&A: Cox Communications

Cox Communications President Mark Greatrex sat down with Anthropic to talk about rolling out AI to 15,000 people.

The solution

A trusted partner, a default model, and a stack they could monitor and control

To rebuild its B2B marketing and sales, Cox worked with Accenture, a strategic transformation partner already embedded across the company. Before building any product, the two settled on an operating model: how execution would run between the traditional IT teams and the new AI Center of Excellence. “We had to make the operating model concrete, down to almost a task level, across the AI product development life cycle,” said Katherine Mohrig, who leads the Cox engagement at Accenture, “vs. high-level, directional hub-and-spoke.”

Accenture’s approach was to expand the foundation Cox already had rather than impose a top-down program, seeding champions across the company’s different technology stacks and training teams to train others. From there, Accenture built the products: the marketing and sales agents, along with their harnesses and the context and data systems behind them. Cox steered the work toward its highest-value priorities.

Claude Code changed how fast that building went. “Only about 25% of our time is spent on actual development,” Mohrig said. “The majority of our effort is data enrichment, validation and cleansing, security gateways, and partnering with the business for testing and buy-in.”

A default model, accessed with control

Cox runs primarily on Amazon Web Services (AWS), and Claude was the natural default. The team’s side-by-side comparisons on its own use cases confirmed it. “If you’re going to work in AWS, use Anthropic by default,” Pace said. “The outputs are more aligned to the business problems we’re trying to solve, and they align to our responsible AI principles.” For a 128-year-old family business, that responsible-AI focus mattered as much as performance. “We do good, we don’t do harm,” said Mark Greatrex, the company’s president.

Cox accesses Claude through Amazon Bedrock, which Matthew Shorts, who runs the infrastructure organization at Cox, chose because it “already extended our existing footprint, and it fit very well into our security and observability principles that we already had across the organization.” Amazon Bedrock let Cox apply the same tooling and governance to Claude that it used for its other models, including the open-weight models it runs and fully controls on-prem. “We have a strong runtime security requirement, so we can view all calls in and out and potentially jump in and stop if it starts to drift from standards,” Shorts said, whether that meant straying off-brand or against the company’s data-protection rules. Building on Amazon Bedrock kept Claude inside the observability and guardrails Cox applied everywhere else.
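
The runtime requirement Shorts describes (see every call in and out, and stop one that drifts) can be pictured as a thin wrapper around the model. This is a minimal sketch, not Cox’s gateway or a Bedrock API: the function names, the blocked terms, and the stub model are all hypothetical, and simple keyword matching stands in for whatever policy checks run in production.

```python
from typing import Callable

# Hypothetical brand and data-protection rules, for illustration only.
BLOCKED_TERMS = ("social security number", "guaranteed lowest price")


class PolicyViolation(Exception):
    """Raised when a request or response contains a blocked term."""


def check(text: str) -> None:
    """Raise PolicyViolation if the text contains any blocked term."""
    for term in BLOCKED_TERMS:
        if term in text.lower():
            raise PolicyViolation(term)


def governed_call(model: Callable[[str], str], prompt: str, audit_log: list) -> str:
    """Log and check traffic in both directions around a single model call."""
    audit_log.append(("request", prompt))
    check(prompt)  # stop before the model sees a disallowed request
    reply = model(prompt)
    audit_log.append(("response", reply))
    check(reply)  # stop before the caller sees a disallowed reply
    return reply


def stub_model(prompt: str) -> str:
    """Hypothetical stand-in for a hosted or on-prem model."""
    return f"Draft for: {prompt}"


log = []
print(governed_call(stub_model, "dental office outreach", log))
# Draft for: dental office outreach
```

Because the model is passed in as a parameter, the same logging and checks would apply to a hosted model and an on-prem one alike.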

Marketing: the CAMI agents

With the model and its controls settled, the work turned to the products themselves. The first was a family of marketing and sales agents the team named “ami,” French for friend. Cox’s B2B unit markets across 120 micro-industries and eight customer segments, a level of personalization the legacy one-to-many campaigns could not reach. Working from a shared knowledge base, the marketing member of the suite, CAMI (Content and Audience Mapping Intelligent assistant), generates the campaign brief, plans the work, and produces content tailored to each micro-industry and segment, factoring in how many products a customer already has, how they use them, and what competitive intelligence suggests about their area.
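
One way to picture this kind of tailoring is a single brief fanned out into one prompt per micro-industry and segment pair, each filled in from the shared knowledge base. The sketch below assumes that structure; it is not CAMI’s implementation, and the industry names, segment names, field names, and values are all hypothetical.

```python
from itertools import product

# Hypothetical audience dimensions (two of each instead of 120 and eight).
INDUSTRIES = ("dental", "auto_repair")
SEGMENTS = ("small_office", "multi_site")

# Hypothetical knowledge base keyed by (micro-industry, segment).
KNOWLEDGE = {
    ("dental", "small_office"): {
        "products_held": 1,
        "usage": "heavy uploads",
        "competition": "local fiber promotion",
    },
}
UNKNOWN = {"products_held": 0, "usage": "unknown", "competition": "unknown"}


def build_prompt(brief: str, industry: str, segment: str) -> str:
    """Combine the shared brief with audience-specific context."""
    facts = KNOWLEDGE.get((industry, segment), UNKNOWN)
    return (
        f"Brief: {brief}\n"
        f"Audience: {industry} / {segment}\n"
        f"Products held: {facts['products_held']}\n"
        f"Usage: {facts['usage']}\n"
        f"Competition: {facts['competition']}"
    )


# One prompt per audience pair; each would be sent to the model separately.
prompts = {
    pair: build_prompt("Promote wireless add-on", *pair)
    for pair in product(INDUSTRIES, SEGMENTS)
}
print(len(prompts))  # 4
```

If every pairing were in play, 120 micro-industries and eight segments would yield up to 960 audiences.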

A single campaign can produce roughly 32 pieces of marketing content and sales collateral, all of it flowing into Salesforce, across 50-100 campaigns a year. The B2B marketing team now runs its campaigns through CAMI, which gets them to market faster, and the personalized content has begun lifting conversion where the broad approach had stalled.
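
As a rough sense of scale, and assuming every campaign produces about 32 pieces (the figure is approximate and may vary by campaign), the annual volume N would fall in this range:

```latex
% Assumption: about 32 pieces for every campaign
N_{\min} \approx 32 \times 50 = 1{,}600
\qquad
N_{\max} \approx 32 \times 100 = 3{,}200
```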

Sales: SAMI, from prep to order fulfillment

Sales came next. SAMI, the sales side of the suite, picks up where CAMI leaves off, running on Claude through Amazon Bedrock like the rest of the “ami” agents. SAMI can proactively identify high-priority opportunities for a seller and then help the seller pursue them. Where a seller once built a prep document, a call script, or a customer email by hand, SAMI assembles it automatically, drawing on account history, product usage, prior call-center sentiment, propensity to buy, and competitive intelligence pulled from public signals, and recommending a script specific to the micro-industry.
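
The two steps (surface the best opportunities, then assemble the prep material) can be sketched as follows. This is an illustration rather than SAMI’s design: ranking purely by propensity score is an assumption, and every record, field name, and script is hypothetical.

```python
from dataclasses import dataclass


@dataclass
class Account:
    """Hypothetical record holding the signals a prep document draws on."""
    name: str
    micro_industry: str
    history: str
    usage: str
    sentiment: str
    propensity: float  # assumed to be a 0-1 score from an existing model
    competition: str


# Hypothetical scripts; in practice a model would draft these.
SCRIPTS = {"dental": "Lead with uptime for patient scheduling."}


def prioritize(accounts: list[Account], top_n: int) -> list[Account]:
    """Return the top_n accounts with the highest propensity to buy."""
    return sorted(accounts, key=lambda a: a.propensity, reverse=True)[:top_n]


def prep_document(account: Account) -> str:
    """Flatten one account's signals into a single prep sheet."""
    script = SCRIPTS.get(account.micro_industry, "Open with discovery questions.")
    return "\n".join([
        f"Account: {account.name}",
        f"History: {account.history}",
        f"Usage: {account.usage}",
        f"Sentiment: {account.sentiment}",
        f"Propensity: {account.propensity:.0%}",
        f"Competition: {account.competition}",
        f"Script: {script}",
    ])


accounts = [
    Account("Shop A", "auto_repair", "new", "light", "neutral", 0.30, "none seen"),
    Account("Clinic B", "dental", "3 years", "heavy", "positive", 0.80, "fiber promo"),
]
best = prioritize(accounts, top_n=1)[0]
sheet = prep_document(best)
print(best.name)  # Clinic B
```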

New capabilities in development let a seller dictate notes between visits and have the system enrich the opportunity and update Salesforce. The suite reaches further down the funnel, too, helping order-fulfillment specialists organize and execute their work. All of it shares the knowledge base and connects to Cox’s tools through the Model Context Protocol (MCP).
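
MCP messages use JSON-RPC 2.0, and a client invokes a tool with the tools/call method, passing the tool’s name and its arguments. The sketch below shows what a request for the dictated-notes case might look like. The tool name update_opportunity, its argument names, and the record ID are hypothetical, not part of MCP or of Cox’s actual setup.

```python
import json


def tool_call(request_id: int, name: str, arguments: dict) -> str:
    """Serialize an MCP tools/call request as a JSON-RPC 2.0 message."""
    return json.dumps({
        "jsonrpc": "2.0",
        "id": request_id,
        "method": "tools/call",
        "params": {"name": name, "arguments": arguments},
    })


# Hypothetical tool name, argument names, and values.
message = tool_call(1, "update_opportunity", {
    "opportunity_id": "EXAMPLE-001",
    "notes": "Owner asked about adding wireless lines.",
})
print(json.loads(message)["method"])  # tools/call
```

The appeal of a shared protocol is that each agent can reach a tool through the same message shape instead of a custom integration per agent.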

A cleaner data layer: The Cube and lead validation

The agents were only as good as the data beneath them, so the team rebuilt that layer too. The result is an AI-curated, six-layer data architecture Cox calls The Cube. The lower layers draw on the classic machine learning the company already has and add new signals and feature stores. The upper layers, Pace said, are “where we inject Claude models behind the scenes to drive insights or intelligence that we couldn’t get before.”
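
A layered design of this kind can be sketched as a record passing upward through functions that each add fields. The three layers here are hypothetical simplifications, not The Cube’s six; the scoring rule, field names, and the stub standing in for a Claude call are all assumptions.

```python
def feature_layer(record: dict) -> dict:
    """Hypothetical lower layer: derive a new signal from raw usage."""
    return {**record, "utilization": record["used_mbps"] / record["plan_mbps"]}


def classic_ml_layer(record: dict) -> dict:
    """Hypothetical lower layer: a threshold stands in for an existing ML model."""
    return {**record, "upgrade_likely": record["utilization"] >= 0.8}


def insight_layer(record: dict) -> dict:
    """Hypothetical upper layer: a stub where a language model call would go."""
    advice = "Discuss a faster plan" if record["upgrade_likely"] else "No action"
    return {**record, "insight": advice}


LAYERS = (feature_layer, classic_ml_layer, insight_layer)


def enrich(record: dict) -> dict:
    """Run the layers bottom to top; each sees every field added below it."""
    for layer in LAYERS:
        record = layer(record)
    return record


result = enrich({"used_mbps": 450, "plan_mbps": 500})
print(result["insight"])  # Discuss a faster plan
```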

On that foundation, Cox built data products to fix specific problems, starting with the unreliable, expensive-to-build lead lists. A validation pipeline now uses Claude to research and verify each lead, turning messy lists into clean, usable records. To keep costs down, Cox matches the model to the task: Haiku for retrieval and summarization, Opus for the heaviest reasoning, and Sonnet in between.
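
Matching the model to the task amounts to a small routing table. A minimal sketch, assuming a static lookup: the tier mapping follows the description above, while the task labels and pipeline steps are hypothetical, and the tier names are shorthand rather than Amazon Bedrock model IDs.

```python
# Tier shorthand, not real model IDs. Task labels are hypothetical.
ROUTES = {
    "retrieval": "haiku",
    "summarization": "haiku",
    "heavy_reasoning": "opus",
}


def pick_model(task: str) -> str:
    """Return the tier for a task, defaulting to the middle tier."""
    return ROUTES.get(task, "sonnet")


# Hypothetical lead-validation steps, as (step name, task type) pairs.
PIPELINE = [
    ("fetch public listings", "retrieval"),
    ("condense findings", "summarization"),
    ("normalize the record", "extraction"),
    ("resolve conflicting evidence", "heavy_reasoning"),
]

plan = [pick_model(task) for _, task in PIPELINE]
print(plan)  # ['haiku', 'haiku', 'sonnet', 'opus']
```

Defaulting to the middle tier keeps an unrecognized task from landing on the most expensive model by accident.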

Citizen development with Claude Code

The enterprise products were only part of the build. Cox opened Claude Code to its broader workforce, and adoption ran well past engineering to roughly 2,500 people, more than half of them in non-technical roles. Employees built their own agents with Claude Code, separate from the enterprise systems built with Accenture. The marketing team, for one, used it to fill the gaps those systems left. Cox kept that work governed, with guardrails and open visibility into usage and spend, rather than letting it become shadow IT.
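
Visibility into usage and spend can be as simple as rolling up usage events by team and comparing totals to a budget. The sketch below is one possible shape, not Cox’s tooling; the teams, event format, and dollar amounts are all hypothetical.

```python
from collections import defaultdict

# Hypothetical usage events as (team, cost in dollars) and monthly budgets.
EVENTS = [("marketing", 120), ("finance", 40), ("marketing", 95)]
BUDGETS = {"marketing": 200, "finance": 100}


def spend_by_team(events: list[tuple[str, int]]) -> dict[str, int]:
    """Total the cost of all events per team."""
    totals: dict[str, int] = defaultdict(int)
    for team, cost in events:
        totals[team] += cost
    return dict(totals)


def over_budget(totals: dict[str, int], budgets: dict[str, int]) -> list[str]:
    """List teams above budget; a team with no budget is flagged on any spend."""
    return [team for team, spent in totals.items() if spent > budgets.get(team, 0)]


totals = spend_by_team(EVENTS)
print(over_budget(totals, BUDGETS))  # ['marketing']
```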

An agentic engine for the whole funnel, now in pilot

The most ambitious system is still in pilot. Cox and Accenture are building an agentic go-to-market capability that runs from a prospect’s first signal all the way to contract close. It generates and places ads through Amazon Ads, builds a tailored landing page for each prospect, and moves the opportunity along on its own. Rather than script every step, the team gave the agent room to define its own process. It tunes itself against goals like qualified-opportunity conversion and velocity, and carries lessons forward through persistent memory. Humans don’t run the funnel; they validate, oversee, and audit it.
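
To make “tunes itself against goals” and “persistent memory” concrete, here is a toy version. It swaps in a simple greedy rule (try each action once, then pick the best observed qualification rate) and a JSON file for memory. Neither is the pilot’s method, and the action names and outcomes are hypothetical.

```python
import json
import tempfile
from pathlib import Path

# Hypothetical actions the agent can choose from.
ACTIONS = ("place_ad", "tailor_landing_page", "send_follow_up")


def load_memory(path: Path) -> dict:
    """Read past outcomes, or start empty on the first run."""
    return json.loads(path.read_text()) if path.exists() else {}


def choose(memory: dict) -> str:
    """Pick the first untried action, else the best qualification rate so far."""
    for action in ACTIONS:
        if action not in memory:
            return action
    return max(ACTIONS, key=lambda a: memory[a]["wins"] / memory[a]["tries"])


def record(path: Path, action: str, qualified: bool) -> None:
    """Write the outcome to disk so later runs and human auditors can read it."""
    memory = load_memory(path)
    stats = memory.setdefault(action, {"tries": 0, "wins": 0})
    stats["tries"] += 1
    stats["wins"] += int(qualified)
    path.write_text(json.dumps(memory))


with tempfile.TemporaryDirectory() as tmp:
    memory_path = Path(tmp) / "memory.json"
    for qualified in (False, True, False):  # made-up outcomes
        record(memory_path, choose(load_memory(memory_path)), qualified)
    next_action = choose(load_memory(memory_path))

print(next_action)  # tailor_landing_page
```

A purely greedy rule stops exploring early, so a real system would likely keep testing alternatives and weigh velocity alongside conversion.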

Guardrails were added around brand, action, profitability, and spend. “You can’t spend $10,000 on Amazon ads to acquire this customer who will spend $1,000 total,” Mohrig said. “But the agent can choose to place an ad if it believes that will further its goals, and it will generate content for that ad.”
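
A spend guardrail like the one Mohrig describes can be expressed as a cap on acquisition cost relative to expected revenue. This is a sketch under assumed numbers: the 25% cap and the function name are hypothetical, and only the $10,000 and $1,000 figures come from her example.

```python
MAX_SPEND_RATIO = 0.25  # hypothetical cap: spend as a share of expected revenue


def may_place_ad(spent: float, ad_cost: float, expected_revenue: float) -> bool:
    """Allow an ad only if cumulative spend stays within the cap."""
    return spent + ad_cost <= MAX_SPEND_RATIO * expected_revenue


print(may_place_ad(0, 10_000, 1_000))  # False
print(may_place_ad(100, 50, 1_000))    # True
```

The check bounds what the agent may spend without telling it whether to advertise, which leaves that choice to the agent.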

To capture the judgment that used to live only in people’s heads, Accenture also built a “Skill Studio” where business users document tacit knowledge as reusable skills the agent calls on when it needs them. One skill, for example, covers how to interpret competitive data and turn it into actions. Most skills are optional: the agent can use them but is not required to. It can also modify skills over time as it optimizes its actions and learns from the results.
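
A skill library with optional entries and agent-made revisions might be modeled as below. This is a minimal sketch, not Skill Studio’s data model: the class, the required flag, the version history, and the sample skill text are all assumptions.

```python
from dataclasses import dataclass


@dataclass
class Skill:
    """Hypothetical skill: written guidance plus its revision history."""
    name: str
    versions: list[str]  # oldest first; the last entry is the current text
    required: bool = False

    def revise(self, new_text: str) -> None:
        """Append a new version and keep earlier ones for review."""
        self.versions.append(new_text)


def skills_for_task(library: list[Skill], chosen: set[str]) -> list[str]:
    """Return the current text of required skills plus any the agent chose."""
    return [s.versions[-1] for s in library if s.required or s.name in chosen]


# Hypothetical skill names and text.
library = [
    Skill("brand_voice", ["Use approved product names."], required=True),
    Skill("competitive_read", ["Compare local offers."]),
]
library[1].revise("Compare local offers, then propose one action.")

print(len(skills_for_task(library, set())))                  # 1
print(len(skills_for_task(library, {"competitive_read"})))   # 2
```

Keeping earlier versions is one way to let people audit how the agent changed a skill.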

Cox is running the pilot on a broader segment of small-business buyers who purchase a single product digitally, a group that is hard to serve with dedicated human attention. The target is on the order of 1,000 new customers in four to six weeks. Pace frames it as a chance to “push the envelope and test our chops” on what an agentic system can do.

“We inject Claude models behind the scenes to drive insights or intelligence that we couldn’t get before.”
Eric Pace, Head of AI, Cox Communications

The outcome

Tangible returns, and a template to scale them

The clearest proof is the headline number. Cox saw a 7x return on its first year of AI investment, a figure Greatrex’s team tracked deliberately by building business cases and then checking the realized ROI against them. That result, and the ones beneath it, kept the company investing even as other discretionary work was trimmed.
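
A multiple like 7x can be read two ways, and Cox’s exact definition is not given here. As a sketch, assuming V is the value attributed to AI in the first year and C is the first-year investment (both symbols are introduced for illustration):

```latex
% Assumed symbols: V = attributed value, C = investment
\text{gross: } \frac{V}{C} = 7 \;\Rightarrow\; V = 7C
\qquad
\text{net: } \frac{V - C}{C} = 7 \;\Rightarrow\; V = 8C
```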

Underneath that return are the operational gains. The marketing suite drove 55% faster speed to market, 40% higher efficiency, and an early indication of a 2-point lift in conversion. Cox redeployed the freed capacity toward new growth rather than cutting it. Lead validation got cheaper and more reliable at once: the cost to validate and enrich a lead fell by 86%, accuracy climbed from 18% to 97%, and each lead is now processed in under a minute, so sellers spend their time on prospects worth pursuing. On the sales side, SAMI cut the time a seller spends preparing for a call from hours to minutes.
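
The cost and accuracy gains compound. A back-of-the-envelope sketch, assuming both figures describe the same leads and that the old cost per lead is normalized to 1.0, estimates the cost per accurate lead. The derived ratio is an illustration, not a number Cox reported.

```python
def cost_per_accurate_lead(cost_per_lead: float, accuracy: float) -> float:
    """Spread the cost of all processed leads over the accurate ones."""
    return cost_per_lead / accuracy


# Assumption: old cost normalized to 1.0; both metrics cover the same leads.
before = cost_per_accurate_lead(1.0, 0.18)
after = cost_per_accurate_lead(1.0 - 0.86, 0.97)

print(f"{before:.2f} -> {after:.2f}")   # 5.56 -> 0.14
print(f"{before / after:.1f}x lower")   # 38.5x lower
```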

The cost of running these systems is real, and so far the value has outrun it. “Every time we show up, we say, ‘Yes, this sounds expensive, but look at the value it’s producing,’” Pace said. “And they say, ‘Okay, keep going.’”

Iteration sped up too. “You’re not doing traditional A/B testing where you do a hundred a year,” Shorts said. “You’re doing a hundred or more a day, because you’ve been able to make those changes that much quicker and with less risk.”

The agentic go-to-market pilot is meant to prove a pattern the company can repeat across every function. “It’s a blueprint we can apply everywhere,” Pace said, “ultimately driving toward our goal, which is to make the company 10x what it is.”
