Case study | Claude Platform

Cox Automotive transforms car sales with Claude in Amazon Bedrock

Industry: Professional services
Company size: Large
Product: Claude Platform
Partner: AWS
Location: North America

2x increase in consumer lead responses and test drives

80% positive feedback from sellers using AI listings

Cox Automotive, the world’s largest automotive services and technology provider, uses Claude in Amazon Bedrock to generate high-quality, tailored content across its software portfolio, helping dealers and consumers save time on marketing, vehicle merchandising, and routine communications.

With Claude, Cox Automotive is delivering client and consumer benefits, including:

  • More than doubling consumer lead responses and test drive appointments through the VinSolutions CRM platform.
  • Achieving 80% positive feedback from sellers using AI-generated listing descriptions.
  • Reducing dealer website content creation time through its managed services platform, with same-day delivery of blog posts and landing pages, sustained SEO performance, and more than 9,000 client deliverables generated to date.

Meeting modern automotive industry challenges

Fueled by the largest breadth of first-party data and fed by 2.3 billion online interactions a year, Cox Automotive tailors leading solutions for car shoppers, auto manufacturers, dealers, lenders, and fleets. Its portfolio of industry-leading brands includes Autotrader®, Kelley Blue Book®, Manheim®, vAuto®, Dealertrack®, NextGear Capital™, CentralDispatch®, and FleetNet America®.

Over the past decade, the company’s data teams moved from siloed operations focused primarily on vehicle valuations to a centralized, governed data platform that powers AI applications across all of its solutions.

Why Cox Automotive chose Claude

When Cox Automotive started exploring generative AI, it needed a solution that met its rigorous standards for enterprise deployment. Early on, the team built a sandbox environment to methodically evaluate major large language model providers through direct API testing.

Claude stood out for its strong performance across three critical metrics: latency, cost, and accuracy. Ben Flusberg, Chief Data Officer at Cox Automotive, said, “Claude consistently ranks among the most advanced generative AI models available, and continues to push innovation forward with each update.” The team particularly valued Claude’s model family approach. “The flexibility of having Sonnet and Haiku models easily available via API in Amazon Bedrock lets us optimize for latency, cost, and accuracy based on each specific use case.”
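
The case study does not describe the sandbox itself, but an evaluation across those three metrics could look like the minimal sketch below. `Candidate`, `evaluate`, the flat per-call cost, the exact-match scoring, and the test cases are all hypothetical, and a stub function stands in for a real provider API call.

```python
import time
from dataclasses import dataclass
from statistics import mean
from typing import Callable


@dataclass
class Candidate:
    """Hypothetical wrapper around one model under evaluation."""
    name: str
    call: Callable[[str], str]  # prompt in, answer out
    cost_per_call: float        # assumption: flat cost (real pricing is often per token)


def evaluate(candidate: Candidate, cases: list[tuple[str, str]]) -> dict:
    """Run every (prompt, expected) case and report latency, cost, and accuracy."""
    latencies = []
    correct = 0
    for prompt, expected in cases:
        start = time.perf_counter()
        answer = candidate.call(prompt)
        latencies.append(time.perf_counter() - start)
        # Assumption: case-insensitive exact match counts as correct.
        if answer.strip().lower() == expected.strip().lower():
            correct += 1
    return {
        "model": candidate.name,
        "mean_latency_s": mean(latencies),
        "total_cost": candidate.cost_per_call * len(cases),
        "accuracy": correct / len(cases),
    }


# Illustrative cases and a stub model that always gives the same answer.
cases = [
    ("How many characters are in a modern VIN?", "17"),
    ("How many doors does a typical sedan have?", "4"),
]
stub = Candidate(name="stub-model", call=lambda prompt: "17", cost_per_call=0.5)
report = evaluate(stub, cases)
print(report["accuracy"])  # 0.5
```

Running the same cases against every candidate keeps the comparison fair. Free-form marketing copy would likely need human or rubric-based grading instead of exact matching.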

Cox Automotive could select Claude 3.5 Sonnet for complex tasks requiring deeper comprehension, such as analyzing its internal data catalog and generating detailed table and column descriptions, while using Claude 3.5 Haiku for high-volume, rapid-response scenarios. This flexibility let the company balance performance and cost across its diverse automotive use cases.
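
One simple way to express this split is a lookup from task type to model. In this minimal sketch, the task names, the routing table, and `build_request` are hypothetical, and the model IDs are placeholders. The request is shaped for the Amazon Bedrock Converse API, which is an assumption here because the case study does not say which Bedrock API Cox Automotive calls.

```python
# Placeholders: substitute the model IDs enabled in your Bedrock account.
MODEL_IDS = {
    "complex": "<sonnet-model-id>",
    "high_volume": "<haiku-model-id>",
}

# Hypothetical mapping from task type to model tier.
TASK_TIERS = {
    "catalog_analysis": "complex",
    "column_description": "complex",
    "quick_reply": "high_volume",
}


def build_request(task: str, prompt: str, max_tokens: int = 512) -> dict:
    """Pick a model for the task and build Converse-style request arguments."""
    # Assumption: unknown tasks fall back to the more capable tier.
    tier = TASK_TIERS.get(task, "complex")
    return {
        "modelId": MODEL_IDS[tier],
        "messages": [{"role": "user", "content": [{"text": prompt}]}],
        "inferenceConfig": {"maxTokens": max_tokens},
    }


request = build_request("quick_reply", "Draft a short follow-up text.")
print(request["modelId"])  # <haiku-model-id>
```

Keeping the routing in a table means a use case can move between models by changing one entry, without touching the calling code.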

As a long-time AWS customer, Cox Automotive also found that accessing Claude models through Amazon Bedrock significantly streamlined its generative AI deployment. “Integrating Claude through our established technology infrastructure made everything easier,” said Flusberg.

How Claude powers automotive content creation and personalized communications

Cox Automotive currently uses Claude to enhance three key products:

  • VinSolutions CRM transforms dealer-consumer communications by generating personalized emails and texts based on real consumer shopping interests. The system verifies vehicle information against Cox Automotive’s proprietary database, keeping messages accurate while driving more engaging interactions that lead to appointments and sales.
  • Autotrader Private Seller Exchange (PSX) powers consumer peer-to-peer vehicle sales by automatically generating compelling used vehicle listing descriptions. The system combines seller input with verified vehicle data and keeps human review and editing in the loop to ensure quality and accuracy. This enables private parties to market their vehicles more effectively while preserving marketplace trust.
  • Dealer.com managed services creates SEO-optimized blog posts and landing pages for dealer websites, content that previously took multiple days to produce manually. The content maintains each dealership’s unique voice, can be tailored for specific audiences, and draws on Cox Automotive’s deep vehicle knowledge for technical accuracy. As a result, Cox Automotive clients get high-quality marketing content online faster than before.
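
The step of combining seller input with verified vehicle data might be sketched as follows. The field names, sample values, helper functions, and the rule that verified data wins a conflict are all assumptions for illustration, not Cox Automotive’s implementation.

```python
def merge_listing_facts(seller: dict, verified: dict) -> tuple[dict, dict]:
    """Combine both sources and report fields where they disagree."""
    conflicts = {
        key: {"seller": seller[key], "verified": verified[key]}
        for key in seller.keys() & verified.keys()
        if seller[key] != verified[key]
    }
    # Assumption: verified values override seller values on conflict.
    facts = {**seller, **verified}
    return facts, conflicts


def build_listing_prompt(facts: dict) -> str:
    """Hypothetical prompt that limits the model to the merged facts."""
    lines = "\n".join(f"- {key}: {value}" for key, value in sorted(facts.items()))
    return (
        "Write a used vehicle listing description.\n"
        "Use only the facts below and do not add features.\n"
        f"{lines}"
    )


# Illustrative input only.
seller_input = {"year": 2019, "notes": "one owner"}
verified_record = {"year": 2018, "fuel": "gasoline"}

facts, conflicts = merge_listing_facts(seller_input, verified_record)
prompt = build_listing_prompt(facts)
print(conflicts)  # {'year': {'seller': 2019, 'verified': 2018}}
```

Returning the conflicts separately gives a human reviewer a short list of fields to check before the listing goes live.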

Cox Automotive also uses Claude to improve its internal data governance processes. Starting from sparse metadata, the system generates comprehensive descriptions of datasets within the company’s enterprise data platform. Better-documented data helps teams across Cox Automotive understand and use data assets, which reduces friction and creates a flywheel effect that powers further AI applications.
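
A minimal sketch of that workflow, assuming the sparse metadata is only a table name plus column names and types, is to request structured descriptions and then check the reply against the real schema. The table, columns, prompt wording, JSON shape, and function names are hypothetical, and a hard-coded string stands in for the model’s reply.

```python
import json


def build_catalog_prompt(table: str, columns: dict[str, str]) -> str:
    """Turn sparse metadata (names and types) into a description request."""
    listing = "\n".join(f"- {name} ({dtype})" for name, dtype in columns.items())
    return (
        f"Describe the table '{table}' and each of its columns.\n"
        'Reply as JSON with the keys "table" and "columns".\n'
        'Write "unknown" if a meaning cannot be inferred.\n'
        f"{listing}"
    )


def parse_descriptions(reply: str, columns: dict[str, str]) -> dict:
    """Parse the reply and reject it if columns were skipped or invented."""
    data = json.loads(reply)
    described, expected = set(data["columns"]), set(columns)
    if described != expected:
        raise ValueError(
            f"missing: {sorted(expected - described)}, "
            f"unexpected: {sorted(described - expected)}"
        )
    return data


# Hypothetical metadata and a stand-in for the model's reply.
columns = {"vin": "varchar", "list_dt": "date"}
prompt = build_catalog_prompt("vehicle_listings", columns)
reply = json.dumps({
    "table": "One row per vehicle listing.",
    "columns": {
        "vin": "Vehicle identification number.",
        "list_dt": "Date the vehicle was listed.",
    },
})
catalog_entry = parse_descriptions(reply, columns)
print(catalog_entry["columns"]["vin"])  # Vehicle identification number.
```

The schema check catches missing or invented columns, but it cannot confirm that a description is correct, so a data owner would still need to review it.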

In all of these cases, Cox Automotive’s systems present the AI-generated content to the user for validation and acceptance, adding a layer of human oversight to ensure accuracy.
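
This kind of approval gate can be modeled as a small state machine in which nothing is published until a person accepts it. In this sketch, `Status`, `Draft`, `publish`, and the rule that an edit resets approval are hypothetical choices rather than details from the case study.

```python
from dataclasses import dataclass
from enum import Enum


class Status(Enum):
    PENDING = "pending"
    ACCEPTED = "accepted"
    REJECTED = "rejected"


@dataclass
class Draft:
    """Hypothetical container for one piece of AI-generated content."""
    text: str
    status: Status = Status.PENDING

    def edit(self, new_text: str) -> None:
        # Assumption: any change requires a fresh approval.
        self.text = new_text
        self.status = Status.PENDING

    def accept(self) -> None:
        self.status = Status.ACCEPTED

    def reject(self) -> None:
        self.status = Status.REJECTED


def publish(draft: Draft) -> str:
    """Release the text only if the user has accepted it."""
    if draft.status is not Status.ACCEPTED:
        raise PermissionError(f"draft is {draft.status.value}, not accepted")
    return draft.text


draft = Draft("Well-kept sedan.")
draft.edit("Well-kept sedan with new tires.")
draft.accept()
published = publish(draft)
print(published)  # Well-kept sedan with new tires.
```

Enforcing the check inside `publish`, rather than only in the user interface, means no calling code can skip the review step.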

Building an AI-powered future for the automotive industry

Cox Automotive sees AI as key to transforming the automotive industry through differentiated customer experiences and more streamlined operations. The company invests heavily in maintaining a high-quality data foundation, generating actionable intelligence across automotive domains, and fostering a data-driven culture of testing and learning.

A methodical approach to AI innovation guides this strategy. Flusberg said, “Driving value for our customers and for consumers is our North Star. We seek ways to improve processes using data and AI, and then we prove it out through rapid prototyping.” This focused experimentation allows Cox Automotive to move from successful pilots to broader implementations that benefit its entire ecosystem.

By combining its automotive expertise, vast connected data resources, and Claude’s cutting-edge capabilities in Amazon Bedrock, Cox Automotive is well positioned to continue leading an AI-driven transformation across the automotive industry.