Q&A | Claude Code

Cox Communications on scaling Claude across the largest privately held telecom company in the US

Industry: Telecommunications
Company size: Large
Partner: Accenture, AWS
Location: North America

7x ROI on the first year of AI investment

~2,500 Claude Code users, more than half of them outside engineering

June 25, 2026

Cox Communications is a family-owned company and the third-largest cable provider in the United States, serving six million customers over a fiber-powered network that reaches roughly 12 million homes and businesses. Mark Greatrex, the company’s president, and Eric Pace, who leads its Center of Excellence for AI, sat down with Anthropic to talk about rolling out AI to 15,000 colleagues, why leadership and values shaped the path, and what they are building next.

Anthropic: Cox has been around for a long time, serving millions of residential and commercial customers across the country. How has your approach to AI evolved to get you here?

Mark Greatrex, President, Cox Communications: When I arrived as chief marketing and sales officer, we had a big focus on data, marketing and sales science, and on ROI. We then applied machine learning to network management, to real-time decisioning for revenue growth, and to retention, which built the capability to embrace AI early. We created our Center of Excellence for AI in 2024, and I asked for three things: AI to accelerate profitable revenue growth, which is our number one priority; AI to step-change customer experience; and AI to take real cost out of operations.

What’s the biggest barrier to getting 15,000 people to actually adopt AI?

Eric Pace, Head of AI, Cox Communications: The first barrier to adoption is literacy, and the second is leadership support. If your leaders aren’t talking about it, using it, and demonstrating publicly that these things are okay, and that they’re not here to take jobs but to amplify the work people do, you won’t see the adoption you need. Without Mark standing up and showing we’re behind it, it would be very hard to sell our value proposition to the rest of the company.

With so many possible places to apply AI, how did you decide where to focus?

Pace: Mark created a space where he said: revenue growth, experience, and expense are our focus, but you have carte blanche to find the best ways to get the benefits. When you give a team that kind of freedom inside a clear framework, you can run with it in really innovative ways. Most companies we talk to are going after efficiency AI, which everyone needs. But Mark pushed us to pay attention to top-line growth and experience too. The governance we had in place let us say no to a lot of ideas and focus only on the ones we believed would drive real benefit.

Greatrex: I trust our teams: We set a high bar, create a framework, and in return Eric and the team gave us security, governance, and the discipline to build the business cases. They’ve earned the credibility to decide which are the best tools.

How much do the values of an AI partner factor into which AI companies Cox works with?

Greatrex: As a business leader, I’ve become much more discerning about the values of the LLM partners we work with. When I look at who’s in the consideration set, I ask who is going to shape and steer a path to the responsible use of AI. Anthropic comes to the fore. That matters enormously to us. We’re a family-owned business focused on doing good. The responsible use of AI is huge, and I lean toward the partners where I see that values alignment.

Pace: That alignment of company values made it easy. Our default guidance to teams is: if you’re going to use an LLM in the cloud, use Anthropic through Amazon Bedrock unless there’s a specific reason to deviate. A lot of what we need in order to adhere to our responsible AI principles comes out of the box. With other options, we’d have to go double down on some of that. There’s a trust layer with Anthropic that makes the alignment to those values very easy for us. When teams run their own comparisons, the results back it up. I’ve never seen anybody say, “I was using Claude and I found this other model was better.”
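
The "default unless there’s a specific reason" guidance can be read as a small routing policy. The sketch below is one possible encoding, assuming a deviation only needs a written reason. The route labels, the `LlmRequest` type, and `choose_route` are hypothetical; they are not Bedrock identifiers or Cox’s tooling.

```python
from dataclasses import dataclass
from typing import Optional

# Hypothetical label for the default route, not a real Bedrock model ID.
DEFAULT_ROUTE = "anthropic-via-bedrock"


@dataclass(frozen=True)
class LlmRequest:
    """Hypothetical description of a team's request to use a cloud LLM."""
    team: str
    route: Optional[str] = None  # None means "no preference"
    reason: str = ""             # justification for deviating


def choose_route(request: LlmRequest) -> str:
    """Return the default route unless a non-empty reason backs a deviation."""
    if request.route in (None, DEFAULT_ROUTE):
        return DEFAULT_ROUTE
    if not request.reason.strip():
        raise ValueError(f"{request.team}: deviating from the default needs a reason")
    return request.route


print(choose_route(LlmRequest(team="sales-ops")))  # anthropic-via-bedrock
```

Making the default free and the exception explicit keeps most teams on one reviewed path while still leaving room to deviate.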

What has your team actually built with Claude so far?

Pace: We’ve built a set of multi-agent systems, all backed by Claude through Bedrock, against our B2B marketing and sales funnel: lead validation and enrichment, campaign creation and brief execution, and seller enablement. Those are running in production now and starting to scale. On top of them, we’re building our most ambitious piece: an agentic system that can take a whole sales segment from the first signal to a closed order.
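
One simple way to picture agents arranged along a sales funnel is a sequential pipeline in which each agent sees the output of the ones before it. This is a minimal sketch under that assumption, not Cox’s architecture: the prompts, field names, and helpers are hypothetical, and `stub_model` stands in for a call to Claude through Bedrock.

```python
from dataclasses import dataclass, field
from typing import Callable, Optional

Model = Callable[[str], str]  # prompt in, text out


@dataclass
class Lead:
    """Hypothetical lead record; agents write their output into `notes`."""
    company: str
    email: str
    notes: dict[str, str] = field(default_factory=dict)


# Hypothetical agents, run in funnel order after validation.
AGENTS = [
    ("enrichment", "Summarize what is known about this company."),
    ("campaign_brief", "Draft a campaign brief for this lead."),
    ("seller_notes", "Write talking points for the seller."),
]


def run_funnel(lead: Lead, model: Model) -> Optional[Lead]:
    """Drop leads that fail validation, then pass the rest through each agent."""
    verdict = model(f"Validate this B2B lead, yes or no: {lead.company}, {lead.email}")
    if not verdict.strip().lower().startswith("yes"):
        return None
    for name, instruction in AGENTS:
        # Each agent receives the notes accumulated so far as context.
        lead.notes[name] = model(f"{instruction}\n{lead.company}\n{lead.notes}")
    return lead


def stub_model(prompt: str) -> str:
    """Assumed stand-in for the real model, so the sketch runs offline."""
    if prompt.startswith("Validate"):
        return "yes" if "@" in prompt else "no"
    return f"draft for: {prompt.splitlines()[0]}"


result = run_funnel(Lead("Example Co", "buyer@example.com"), stub_model)
print(list(result.notes))  # ['enrichment', 'campaign_brief', 'seller_notes']
```

Validating first means no model calls are spent enriching leads that would be discarded anyway.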

Claude Code is one of your biggest use cases. How is it being used, and has it spread beyond engineering?

Pace: We did an enterprise rollout of Claude Code before we ever gave anyone access to Chat or Cowork. So many employees were building their own agents on other platforms that when we told them we also had Claude Code, they rebuilt those workflows in it and started handing the hardest tasks off to richer environments Claude could help them build.

We’re on our way to 2,500 Claude Code users and climbing, more than half of them non-development engineers, business folks building their own agents to see what happens in the “software for me” era. We give them guardrails and say, so long as you stay in this frame, happy hunting. Because we proxy all the calls through our gateway, we have visibility into everything they’re doing. The way we put it: You have an everything maker and an anything doer, and you just have to be clear about what you want. If you’re comfortable in an IDE, use Claude Code; if not, Cowork will get you there.
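
A gateway gives both guardrails and visibility because every call passes through one place. The sketch below shows that idea in-process, assuming an approved-model list and a blocked-term check as the guardrails. The `Gateway` class, its rules, and the model label are hypothetical; a real gateway would be a network proxy with richer policies.

```python
from typing import Callable


class Gateway:
    """Hypothetical choke point: check every call, log it, then forward it."""

    def __init__(self, upstream: Callable[[str, str], str],
                 allowed_models: set[str], blocked_terms: set[str]) -> None:
        self.upstream = upstream
        self.allowed_models = allowed_models
        self.blocked_terms = {term.lower() for term in blocked_terms}
        self.audit_log: list[dict[str, str]] = []

    def call(self, user: str, model: str, prompt: str) -> str:
        # Assumed guardrails: an allow-list of models and a simple term filter.
        if model not in self.allowed_models:
            outcome = "denied: model not approved"
        elif any(term in prompt.lower() for term in self.blocked_terms):
            outcome = "denied: blocked term"
        else:
            outcome = "allowed"
        # Log before forwarding so denied calls are visible too.
        self.audit_log.append({"user": user, "model": model, "outcome": outcome})
        if outcome != "allowed":
            raise PermissionError(outcome)
        return self.upstream(model, prompt)


# The lambda stands in for the real model provider.
gateway = Gateway(lambda model, prompt: f"{model} replied",
                  allowed_models={"approved-model"},
                  blocked_terms={"password"})
print(gateway.call("analyst", "approved-model", "Summarize this report"))
# approved-model replied
```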

Are the two of you using these tools in your own work?

Pace: The last 12 months have completely inverted how much I do with AI versus without, just because of how comfortable I’ve gotten in the CLI and the IDE. I use Claude Code for pretty much everything. I’ve also moved back upstream and started using Cowork for long-running research tasks. I built a personal-brand engine the other day in Cowork. After a couple of months, there’s infinite power there for the everyday person.

Greatrex: I try to model behavior, and first and foremost that means being curious. I use Claude all the time now as my thought partner. It broadens my field of view, makes me a lot more creative, and a heck of a lot more productive.

What results have convinced the business to keep investing?

Greatrex: We now know we got a 7x ROI on our first year of investment. And we’ve kept up the pace of AI investment even as a lot of our other discretionary development has been trimmed. The belief in AI has remained because of the results.
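
A "7x ROI" can be computed in two common ways, and the interview does not say which one Cox uses. Assuming $C$ is the first-year investment and $B$ the measured benefit (symbols introduced here for illustration), the two readings are:

$$
\text{gross: } \frac{B}{C} = 7 \;\Rightarrow\; B = 7C,
\qquad
\text{net: } \frac{B - C}{C} = 7 \;\Rightarrow\; B = 8C.
$$

Under either convention, each dollar invested corresponds to seven or eight dollars of benefit.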

How did you bring skeptical leaders along?

Greatrex: We’re pioneering a new frontier, so it’s natural to have some healthy skepticism. But it’s important to stay curious and open your mind to what’s possible. Eric and his team took building the business cases and reading back the ROI very seriously. I spent enough time with Eric to see the vision and the value, and I knew there was a real “there” there.

Pace: For example, we have a project we call The Cube. The Cube is a six-layer set of data and AI-generated inferences about customer behavior, built on top of the classic machine learning and data science we already had. What Claude adds is the layer on top. It’s one thing for a classic machine-learning model to give you a churn prediction. It’s another to extend that prediction, make it situational and context-aware, and then lay out all the situations in which we need to treat that churn, because churn isn’t treated equally in every scenario. When you tell people you’re going to extend ML models, they ask what you’re even talking about. So you tell the same story a thousand times, you get Claude to help you rewrite it, and you have the conversation once more. Once you see it click in the room, the ideas start flowing, and that’s when you go build something together.
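
"Extending" a churn model can be pictured as handing its score, plus customer context, to a language model that proposes situation-specific treatments. This is a rough sketch of that top layer only, not The Cube itself. The threshold, context fields, prompt, and treatments are all hypothetical, and `stub_model` replaces a call to Claude.

```python
import json
from typing import Callable

CHURN_THRESHOLD = 0.5  # assumed cutoff for acting on a prediction


def propose_treatments(churn_score: float, context: dict[str, str],
                       model: Callable[[str], str]) -> list[str]:
    """Turn a classic ML churn score plus context into a list of treatments."""
    if churn_score < CHURN_THRESHOLD:
        return []  # low risk: skip the model call entirely
    prompt = (
        f"Churn probability: {churn_score:.2f}\n"
        f"Context: {json.dumps(context, sort_keys=True)}\n"
        "Return a JSON list of situation-specific treatments."
    )
    return json.loads(model(prompt))


def stub_model(prompt: str) -> str:
    """Assumed stand-in that keys on words in the context."""
    if "moving" in prompt:
        return json.dumps(["offer a service transfer to the new address"])
    if "outage" in prompt:
        return json.dumps(["schedule a technician visit"])
    return json.dumps(["route to a general retention review"])


# Same score, different situations, different treatments.
print(propose_treatments(0.8, {"signal": "moving"}, stub_model))
print(propose_treatments(0.8, {"signal": "repeated outage"}, stub_model))
```

The classic model still decides who is at risk; the added layer decides what to do about it in each situation.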

With 15,000 colleagues full of ideas, how do you keep the work from fragmenting into disconnected projects?

Pace: We’re a company of 15,000 colleagues full of ideas, so we put them through a funnel: latitude to build, but in the construct we provide, where we can gate the use cases. I don’t need a thousand flowers to bloom, I need 10 that produce value. We bring people together and say, before you build the thing, go talk to the team that already built it, and you can both use it.
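
The funnel can be sketched as three gates: does the idea serve revenue, experience, or expense; has someone already built it; and is it among the few with the most value. The `Idea` fields, the value estimates, and `triage` are hypothetical, and the limit of 10 simply borrows Pace’s figure.

```python
from dataclasses import dataclass

GOALS = {"revenue", "experience", "expense"}


@dataclass(frozen=True)
class Idea:
    """Hypothetical intake record for a proposed use case."""
    name: str
    goal: str
    capability: str   # what the idea needs built
    est_value: float  # assumed business-case estimate


def triage(ideas: list[Idea], existing: dict[str, str], limit: int = 10):
    """Split ideas into build, reuse (with the owner to talk to), and declined."""
    build, reuse, declined = [], [], []
    owners = dict(existing)  # capability -> owning team or project
    for idea in sorted(ideas, key=lambda i: i.est_value, reverse=True):
        if idea.goal not in GOALS:
            declined.append(idea.name)
        elif idea.capability in owners:
            reuse.append((idea.name, owners[idea.capability]))
        elif len(build) < limit:
            build.append(idea.name)
            owners[idea.capability] = idea.name  # later duplicates reuse this one
        else:
            declined.append(idea.name)
    return build, reuse, declined


ideas = [
    Idea("renewal helper", "revenue", "quote_drafting", 5.0),
    Idea("ticket summarizer", "experience", "summarization", 3.0),
    Idea("slide themes", "novelty", "styling", 4.0),
]
build, reuse, declined = triage(ideas, {"summarization": "care team"})
print(build, reuse, declined)
```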

What are you most excited to build next?

Greatrex: One of the toughest challenges is finding new sources of profitable growth. If we can restart growth in our core business—whether residential broadband, wireless and video, or commercial services—that would be huge.

The one I want to crack is the revenue side. My expectation is that 70 to 80% of the value will come through effectiveness, not efficiency. We sell high-margin services, so if we can drive volume and revenue growth, that will dwarf any cost savings. I’m looking for demand generation and sales conversion.
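
A simple model shows what a 70 to 80% effectiveness share would imply. Assume (symbols introduced here for illustration) that total value $V$ is the margin $m$ earned on added revenue $\Delta R$ plus cost savings $\Delta S$, and that $s$ is the effectiveness share:

$$
V = m\,\Delta R + \Delta S,
\qquad
s = \frac{m\,\Delta R}{V}
\;\Rightarrow\;
\frac{m\,\Delta R}{\Delta S} = \frac{s}{1 - s}.
$$

For $s = 0.7$ the ratio is $7/3 \approx 2.3$, and for $s = 0.8$ it is $4$. Since $\Delta R = \frac{s}{1-s}\cdot\frac{\Delta S}{m}$, a higher margin lowers the revenue growth needed to reach that share.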

Pace: The moment that proves the investment paid off is the prospect-to-order agentic function we’re building for B2B marketing, where we go full lifecycle against an entire segment. Not with humans at the helm, but with humans auditing the right parts of the flow. We want the next three months to show us what the next three years could look like. Once we prove the pattern, we have a template we can take to any department in the company. I’m over the moon excited about it.
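
The difference between humans at the helm and humans auditing can be sketched as a flow that runs end to end on its own while queuing selected steps for review. The step names, the discount logic, and the audit rule below are hypothetical, and plain functions stand in for agents.

```python
from typing import Callable

State = dict[str, object]
Step = Callable[[State], State]


def run_flow(prospect: State, steps: list[tuple[str, Step]],
             needs_audit: Callable[[str, State], bool]):
    """Run every step without waiting for approval; snapshot the audited ones."""
    state, audit_queue = dict(prospect), []
    for name, step in steps:
        state = step(state)
        if needs_audit(name, state):
            audit_queue.append((name, dict(state)))
    return state, audit_queue


# Hypothetical stand-ins for agents along a prospect-to-order flow.
STEPS = [
    ("qualify", lambda s: {**s, "qualified": True}),
    ("quote", lambda s: {**s, "discount": 0.15 if s["seats"] >= 100 else 0.05}),
    ("order", lambda s: {**s, "status": "ordered"}),
]


def audit_rule(name: str, state: State) -> bool:
    """Assumed policy: review every order and any quote discounted over 10%."""
    return name == "order" or (name == "quote" and state["discount"] > 0.10)


final, queue = run_flow({"company": "Example Co", "seats": 150}, STEPS, audit_rule)
print([name for name, _ in queue])  # ['quote', 'order']
```

Keeping the steps and the audit rule as inputs is what would let the same loop serve as a template for another department.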
