CRED accelerates fintech development workflows with Claude

Industry: Software
Company size: Large
Product: Claude Platform
Location: Asia Pacific

2x faster execution speed for feature delivery and fixes
10% increase in test coverage across codebases

CRED, a fintech platform serving over 15 million users across India, uses Claude to transform its software development lifecycle and deliver features faster without compromising quality.

With Claude, CRED achieved:

  • 2x faster execution speed for delivering features and fixes
  • 10% increase in test coverage across existing codebases
  • Greater testing and observability coverage
  • Independent end-to-end project delivery for previously lower-priority initiatives

Streamlining development cycles with agentic coding

CRED operates a financial technology platform that enables customers to manage credit cards, track credit scores, and monitor financial activity while earning rewards for timely payments.

The engineering team needed to accelerate development cycles while maintaining the high quality standards that financial services demand.

"Our approach to AI at CRED was to rethink our core workflows to create a flywheel of faster research and decision-making cycles, driving higher-quality execution," the team explained.

CRED needed an agentic coding solution to streamline the entire software development lifecycle, from solution discovery and design to implementation and testing.

Choosing Claude for superior programming performance

After evaluating alternatives, CRED selected Anthropic's Claude models.

"We chose Anthropic's Claude models for their performance in programming-related tasks," the team said.

Two model releases marked inflection points, driving broader adoption and deeper usage across the development team.

The first, Claude Sonnet 3.7, significantly improved instruction handling and reasoning. The second, Claude Sonnet 4.0, delivered the performance CRED needed.

"With Claude Sonnet 4.0's enhanced ability to follow instructions and act with precision, we've seen both broader adoption and deeper usage," they shared. Sonnet 4's ability to break down complex problems into actionable steps proved essential for their workflows.

It also outperformed other models in iterative development workflows, particularly the Build-Test-Fix loop. That meant greater accuracy and reliability, both critical for a fintech platform handling sensitive financial data.
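
To make the shape of such a loop concrete, here is a minimal sketch, assuming it means building, running tests, and feeding any failure log back to whatever proposes the next change. It is not CRED's pipeline or Claude Code's internals: every name below, the attempt limit, and the toy fixer standing in for a model are hypothetical.

```python
from dataclasses import dataclass
from typing import Callable


@dataclass
class StepResult:
    ok: bool
    log: str = ""


def build_test_fix(
    source: str,
    build: Callable[[str], StepResult],
    test: Callable[[str], StepResult],
    propose_fix: Callable[[str, str], str],
    max_attempts: int = 5,  # assumption: cap retries so the loop always ends
) -> tuple[str, int]:
    """Return passing source and the number of attempts it took."""
    for attempt in range(1, max_attempts + 1):
        result = build(source)
        if result.ok:
            result = test(source)  # only test code that builds
        if result.ok:
            return source, attempt
        if attempt < max_attempts:
            source = propose_fix(source, result.log)
    raise RuntimeError(f"still failing after {max_attempts} attempts")


# Hypothetical stand-ins for a real build, test suite, and model call.
def toy_build(source: str) -> StepResult:
    try:
        compile(source, "<candidate>", "exec")
    except SyntaxError as err:
        return StepResult(False, f"build: {err}")
    return StepResult(True)


def toy_test(source: str) -> StepResult:
    namespace: dict = {}
    exec(source, namespace)  # acceptable only for this trusted toy input
    got = namespace["add"](2, 3)
    return StepResult(got == 5, f"test: add(2, 3) returned {got}")


def toy_fix(source: str, log: str) -> str:
    # Hard-coded repairs chosen by failure type; a model would read the log.
    if log.startswith("build"):
        return source.replace(") return", "): return")
    return source.replace("a - b", "a + b")


fixed, attempts = build_test_fix(
    "def add(a, b) return a - b", toy_build, toy_test, toy_fix
)
print(fixed, attempts)  # def add(a, b): return a + b 3
```

In a loop like this, the build and the tests decide when the work is done, so a model that proposes more accurate fixes needs fewer attempts.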

Accelerating delivery while improving code quality

After successfully using the API to power parts of their design automation suite, the team tested Claude Code and saw strong results. Claude Code is Anthropic's command line tool that enables developers to delegate coding tasks directly from their terminal. CRED used it to improve its development process in several ways:

  • End-to-end development lifecycle: Developers rely on Claude Code for everything from identifying incremental solutions to writing, testing, and committing code, across both new and existing projects
  • Complex task breakdown: Claude Code breaks complex problems into manageable steps while keeping context structured through features like CLAUDE.md
  • Repository documentation: The tool generates clear, structured documentation for existing codebases, making them easier to understand and maintain across teams
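
The last two points share an idea: project context written down in a structured file. As a rough illustration of what such a file might hold, the sketch below assembles commands and a module outline into Markdown. It swaps in plain syntax-tree parsing of Python source, which is not how Claude Code writes documentation, and the project name, command, file, layout, and helpers are all hypothetical.

```python
import ast

DEFINITIONS = (ast.FunctionDef, ast.AsyncFunctionDef, ast.ClassDef)


def summarize_module(path: str, source: str) -> list[str]:
    """List a module's public top-level definitions with one-line summaries."""
    tree = ast.parse(source)
    lines = [f"### {path}", ast.get_docstring(tree) or "(no module docstring)"]
    for node in tree.body:
        # Assumption: a leading underscore marks a name as private.
        if isinstance(node, DEFINITIONS) and not node.name.startswith("_"):
            doc = ast.get_docstring(node) or "undocumented"
            lines.append(f"- {node.name}: {doc.splitlines()[0]}")
    return lines


def render_context(
    project: str, commands: dict[str, str], modules: dict[str, str]
) -> str:
    """Build Markdown in a hypothetical layout: commands first, then modules."""
    lines = [f"# {project}", "", "## Commands"]
    lines += [f"- {name}: {cmd}" for name, cmd in commands.items()]
    lines += ["", "## Modules"]
    for path in sorted(modules):  # stable order keeps diffs small
        lines += summarize_module(path, modules[path])
    return "\n".join(lines)


# Hypothetical module used only for this example.
rewards_py = (
    '"Reward rules."\n'
    "def points(amount):\n"
    '    "Points earned for an on-time payment."\n'
    "    return amount // 100\n"
    "def _round(x):\n"
    "    return x\n"
)
context = render_context(
    "example-service", {"test": "pytest"}, {"rewards.py": rewards_py}
)
print(context)
```

Keeping a file like this in the repository lets teammates and the coding agent start from the same description of the project.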

Claude Code's capabilities translated into immediate productivity gains and shifted CRED's development approach toward agentic coding, solution discovery, and documentation.

"Our execution speed has improved by 2x, allowing us to deliver features and fixes faster," the team reported.

This acceleration didn't compromise quality. With Claude Code powered by Sonnet 4.0, the team increased test coverage by 10% across existing codebases, making the software more robust. Better solution documentation also led to more reliable commits.

Perhaps most significantly, individual team members gained more autonomy.

"Claude Code has empowered team members to independently drive projects end-to-end," they explained. "As a result, initiatives that were previously lower on the priority list are now being taken up and completed faster, helping us accelerate delivery on work that might have remained on hold."

Building toward agentic development workflows

CRED envisions a future where AI transforms not just individual coding tasks but entire development methodologies.

"Next, our goal is to move toward agentic execution, where developers primarily focus on reviewing pull requests while Claude Code takes on the bulk of coding and testing," the team said.

Their roadmap includes repository-level knowledge indexing, so the system can understand and draw on the context of complex, multi-repository environments. Ultimately, they aim to train Claude Code to make coordinated changes across multiple repositories written in different programming languages, allowing developers to work end-to-end more efficiently and deliver greater impact across CRED's platform. CRED's results underscore why Anthropic is growing its investments in India this year, enabling deeper partnerships with the country's most innovative enterprises.
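
This page does not describe how CRED's knowledge index will work, so the sketch below shows only one simple possibility: an inverted index from identifiers to the files that mention them, used to list what a cross-repository change might touch. The repository names, files, and helper functions are hypothetical.

```python
import re
from collections import defaultdict

# Assumption: this pattern is a good enough identifier match across languages.
IDENTIFIER = re.compile(r"[A-Za-z_][A-Za-z0-9_]*")


def build_index(
    repos: dict[str, dict[str, str]],
) -> dict[str, set[tuple[str, str]]]:
    """Map each identifier to the (repository, path) pairs that mention it."""
    index: dict[str, set[tuple[str, str]]] = defaultdict(set)
    for repo, files in repos.items():
        for path, text in files.items():
            for token in IDENTIFIER.findall(text):
                index[token].add((repo, path))
    return dict(index)


def candidate_changes(
    index: dict[str, set[tuple[str, str]]], symbol: str
) -> dict[str, list[str]]:
    """Group the files mentioning a symbol by repository."""
    grouped: dict[str, list[str]] = defaultdict(list)
    for repo, path in sorted(index.get(symbol, set())):
        grouped[repo].append(path)
    return dict(grouped)


# Hypothetical repositories in two languages that share a field name.
repos = {
    "payments-api": {"Bill.kt": "data class Bill(val dueDate: String)"},
    "web-client": {
        "bill.ts": "const due = bill.dueDate;",
        "theme.ts": "export const color = 'black';",
    },
}
index = build_index(repos)
print(candidate_changes(index, "dueDate"))
# {'payments-api': ['Bill.kt'], 'web-client': ['bill.ts']}
```

Token matching works across languages but cannot tell apart unrelated symbols that share a name, so a real index would likely add language-aware parsing and treat results like these as candidates for review.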
