Case study | Claude Platform

Crunched transforms Excel modeling for investors and advisors with Claude

Industry: Software
Company size: Small
Product: Claude Platform
Location: North America

>50% time savings

on Excel modeling for finance and consulting workflows by leveraging Claude Opus 4.5 and Sonnet 4.5

10+ hours reduced to 1 hour

for the core workflows of a $100M real estate transaction analysis, including tenant research, valuation model building, and error validation

Crunched is an AI Excel analyst built for Excel power users, serving management consulting, investment banking, private equity, and investment firms.

With Claude, Crunched:

  • Delivers up to 50% time savings across Excel modeling tasks for investor and advisor workflows, by leveraging Sonnet and Opus 4.5
  • Error-checks models of any size, catching linking mistakes, logical flaws, and finance-specific methodology errors
  • Enables autonomous model building and template linking that delivers up to 10x speed improvements on complex workflows
  • Integrates data from PDFs, images, web sources, third-party financial data providers, and customer-specific databases

The problem

Consulting and finance professionals working on high-stakes deals face a persistent challenge: Excel modeling is manual, error-prone, and slow. Private equity associates spend days building financial models from investment memorandums under tight deadlines. Investment banking analysts waste iteration cycles when VPs catch linking errors and logical flaws in first-pass reviews. Consultants building market sizing models or business cases need granular, verifiable assumptions but lack time to gather and structure data from multiple sources.

Philip Borge and Michael Sakowski built Crunched after running into these exact problems over 10,000+ hours in Excel at McKinsey’s private equity practice. For the top 1% of Excel users worldwide, models are either the main deliverable or the backbone of every presentation. These professionals needed speed and accuracy to complete more deals, dive deeper into analysis, and deliver outputs their clients could trust.

“Excel modeling is too slow and too error-prone,” said Borge, CEO and co-founder. “We were solving our own problem, and we knew millions of other finance and consulting professionals faced the same challenges.”

Claude enables high-speed, accurate modeling for power users

Crunched needed an AI foundation that could handle complex Excel models (workbooks with 50+ tabs and thousands of formulas) while staying accurate on finance-specific calculations such as discounted cash flow (DCF) and leveraged buyout (LBO) modeling. Before Sonnet 4.5, the team built its core differentiator: a context search and management system that gathers precisely the right information for each task, enabling accurate operations on workbooks of any size.
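Crunched’s context system is proprietary, but one simple way to gather only the relevant cells is to trace a target cell’s precedents across tabs. The following is a minimal sketch of that idea, not Crunched’s method. The dictionary workbook, the sheet names, the values, and the functions `precedents` and `gather_context` are all hypothetical, and the reference pattern assumes single-cell references with unquoted sheet names.

```python
import re
from collections import deque

# Assumption: single-cell references with an optional unquoted sheet prefix.
# Ranges, named ranges, and quoted sheet names are not handled.
REF = re.compile(r"(?:([A-Za-z_]\w*)!)?\$?([A-Z]{1,3})\$?(\d+)")


def precedents(address, formula):
    """Hypothetical helper: list the full addresses a formula refers to."""
    home_sheet = address.split("!")[0]
    return [f"{sheet or home_sheet}!{col}{row}"
            for sheet, col, row in REF.findall(formula)]


def gather_context(workbook, target):
    """Breadth-first walk collecting every cell the target depends on."""
    seen = {target}
    queue = deque([target])
    while queue:
        address = queue.popleft()
        content = workbook.get(address)
        if isinstance(content, str) and content.startswith("="):
            for ref in precedents(address, content):
                if ref not in seen:  # also stops circular references looping
                    seen.add(ref)
                    queue.append(ref)
    return {address: workbook.get(address) for address in sorted(seen)}


# Hypothetical workbook with placeholder values.
workbook = {
    "Inputs!B1": 100.0,
    "Inputs!B2": 0.25,
    "Inputs!B9": 7,  # unrelated to the target, so it is left out
    "Ops!B2": "=Inputs!B1",
    "Ops!B3": 60.0,
    "Ops!B4": "=B2-B3",
    "DCF!B5": "=Ops!B4*(1-Inputs!B2)",
}

context = gather_context(workbook, "DCF!B5")
print(list(context))
```

With this approach, the context grows with the length of the dependency chain rather than with the size of the workbook.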

Sonnet 4.5 dramatically extended what that system could do. The model’s parallel tool calling lets Crunched gather context from multiple workbook locations simultaneously, while its extended context window allows the system to process more information at once, reducing the risk of missing critical dependencies. Low latency enables the real-time iteration speed that power users demand. “Sonnet 4.5 is the best booster of our context searching system—it increased its range by a lot,” said Sakowski.
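When a model requests several lookups in one turn, the application can run them concurrently instead of one after another. This is a rough sketch of that application-side step, using a hypothetical `read_cells` tool, the `type`, `id`, `name` and `input` fields of the Claude API’s `tool_use` blocks, and placeholder workbook data.

```python
import asyncio

# Hypothetical workbook contents with placeholder values.
WORKBOOK = {
    "Revenue": {"B2": 100.0, "C2": 110.0},
    "Costs": {"B2": 60.0},
    "Inputs": {"B2": 0.25},
}


async def read_cells(sheet, cells):
    """Hypothetical tool: return the requested cells from one sheet."""
    await asyncio.sleep(0.05)  # stands in for I/O latency
    return {cell: WORKBOOK[sheet].get(cell) for cell in cells}


async def run_tool_calls(calls):
    """Run all requested lookups concurrently and key results by call id."""
    # gather returns results in the same order as its inputs
    results = await asyncio.gather(
        *(read_cells(**call["input"]) for call in calls)
    )
    return {call["id"]: result for call, result in zip(calls, results)}


# tool_use blocks with placeholder ids.
calls = [
    {"type": "tool_use", "id": "toolu_01", "name": "read_cells", "input": {"sheet": "Revenue", "cells": ["B2", "C2"]}},
    {"type": "tool_use", "id": "toolu_02", "name": "read_cells", "input": {"sheet": "Costs", "cells": ["B2"]}},
    {"type": "tool_use", "id": "toolu_03", "name": "read_cells", "input": {"sheet": "Inputs", "cells": ["B2"]}},
]

results = asyncio.run(run_tool_calls(calls))
print(results)
```

For I/O-bound lookups like these, the total wait is roughly that of the slowest call rather than the sum of all calls.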

Crunched builds on Claude’s foundation with deep domain expertise in Excel modeling best practices, finance methodologies, and consulting frameworks. This includes proprietary logic and a dedicated system for detecting finance-specific errors that generalist Excel AI solutions wouldn’t catch, such as flawed logic in net working capital estimates, missing add-backs in cash flow calculations, or revenue assumptions mislinked across tabs. The team evaluated multiple LLMs before choosing Claude for its combination of speed, accuracy on quantitative tasks, and reliable performance on complex, multi-step financial modeling workflows.
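To show what a finance-specific check can look like, the sketch below recomputes unlevered free cash flow using the textbook definition (EBIT after tax, plus depreciation and amortization, minus capital expenditure, minus the increase in net working capital) and matches the gap against two known mistakes. It is an illustration rather than Crunched’s detection logic; the function `diagnose_ufcf`, its tolerance, and the figures are hypothetical.

```python
import math


def diagnose_ufcf(reported, ebit, tax_rate, d_and_a, capex, nwc_increase,
                  tol=0.01):
    """Hypothetical check: compare a model's UFCF with a recomputed value."""
    expected = ebit * (1 - tax_rate) + d_and_a - capex - nwc_increase
    gap = expected - reported

    if math.isclose(gap, 0.0, abs_tol=tol):
        return "ok"
    # Omitting the non-cash add-back understates UFCF by exactly D&A.
    if math.isclose(gap, d_and_a, abs_tol=tol):
        return "missing D&A add-back"
    # Adding the NWC increase instead of subtracting it overstates UFCF
    # by twice that increase.
    if math.isclose(gap, -2 * nwc_increase, abs_tol=tol):
        return "net working capital sign flipped"
    return "unexplained difference"


# Placeholder figures: expected UFCF is 75 + 20 - 30 - 5 = 60.
inputs = dict(ebit=100.0, tax_rate=0.25, d_and_a=20.0, capex=30.0,
              nwc_increase=5.0)

print(diagnose_ufcf(40.0, **inputs))  # missing D&A add-back
print(diagnose_ufcf(70.0, **inputs))  # net working capital sign flipped
```

Both faulty values could come from formulas that Excel evaluates without complaint, which is why catching them takes finance knowledge rather than syntax checking.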

Crunched brings AI-powered Excel analysis to finance workflows

Backed by First Round Capital, Y Combinator, 20VC, and others, Crunched took a different approach to AI implementation. While generalist AI tools are increasingly adding spreadsheet capabilities, Crunched is purpose-built for the top 1% of Excel power users in investment banking, private equity, and consulting. It combines Claude’s foundation with proprietary solutions and forward-deployed tailoring to each firm’s modeling and data integration needs.

“Driving Excel productivity is not only about building models from scratch,” Sakowski explained. “Professionals aren’t asking AI to create another DCF template—they already have those. They need help solving firm-specific pain points one at a time to drive productivity.”

The forward-deployed model means Crunched solves concrete problems. For understanding and error-checking models, Crunched analyzes workbooks of any size, identifying everything from linking mistakes to logical flaws and finance-specific methodology errors. Customers use the error check as a review layer between analysts and VPs, with Crunched handling the first-pass model review. This saves iteration cycles, spares analysts embarrassing mistakes, and gives VPs higher confidence in the work they receive.
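One common heuristic for finding linking mistakes is that formulas copied across a projection row should be identical once column references are written relative to their own cell. The sketch below applies that heuristic and is not a description of Crunched’s error check. The row format, the functions `col_index`, `relative_form`, and `flag_row`, and the sample formulas are hypothetical, and it assumes no sheet or function name looks like a cell reference.

```python
import re
from collections import Counter

# Assumption: no sheet or function name resembles a cell reference (e.g. Q1).
REF = re.compile(r"(\$?)([A-Z]{1,3})\$?(\d+)")


def col_index(letters):
    """Convert column letters to a number: A -> 1, Z -> 26, AA -> 27."""
    index = 0
    for ch in letters:
        index = index * 26 + ord(ch) - ord("A") + 1
    return index


def relative_form(formula, home_col):
    """Rewrite unanchored column references as offsets from home_col."""
    def rewrite(match):
        anchor, letters, row = match.groups()
        if anchor:  # a $-anchored column does not shift when copied
            return match.group(0)
        return f"C[{col_index(letters) - col_index(home_col)}]R{row}"
    return REF.sub(rewrite, formula)


def flag_row(row):
    """Hypothetical check: flag cells that differ from the row's main pattern."""
    forms = {
        col: relative_form(value, col)
        if isinstance(value, str) and value.startswith("=") else None
        for col, value in row.items()
    }
    formulas = [form for form in forms.values() if form is not None]
    if not formulas:
        return {}
    majority = Counter(formulas).most_common(1)[0][0]
    return {
        col: "hardcoded value" if form is None else "breaks row pattern"
        for col, form in forms.items() if form != majority
    }


# Hypothetical revenue row: each year should grow from the previous column.
revenue_row = {
    "C": "=B5*(1+Inputs!$B$2)",
    "D": "=C5*(1+Inputs!$B$2)",
    "E": "=C5*(1+Inputs!$B$2)",  # links two columns back instead of one
    "F": 133.1,                  # pasted number instead of a formula
    "G": "=F5*(1+Inputs!$B$2)",
}

print(flag_row(revenue_row))
```

Flags from a heuristic like this are prompts for review, since some breaks in a row’s pattern are intentional.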

For financial model building and editing, Crunched fills out templates, links them to input sheets, and builds valuation models, business cases, and analyses from scratch. When a private equity associate receives a counterpart’s model and needs to link a “management scenario” into their own LBO model, Crunched handles it. When a consultant needs a fully linked model sizing the total addressable market for online beauty products in Florida, Crunched builds it with granular assumptions, verifiable rationales, and clickable links.
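As a minimal sketch of how such a market model can stay verifiable, the example below computes a top-down market size as a product of drivers, each carrying its own rationale and source field. The `Assumption` structure, the choice of drivers, and every number are hypothetical placeholders, not Florida market data or Crunched output.

```python
import math
from dataclasses import dataclass


@dataclass(frozen=True)
class Assumption:
    """Hypothetical structure: one driver with its supporting evidence."""
    name: str
    value: float
    rationale: str
    source: str = ""  # a link would go here; empty means unverified


def market_size(drivers):
    """Top-down estimate: the product of all driver values."""
    return math.prod(driver.value for driver in drivers)


def unsourced(drivers):
    """Names of drivers that still lack a source."""
    return [driver.name for driver in drivers if not driver.source]


# Placeholder values chosen only to make the arithmetic easy to follow.
drivers = [
    Assumption("adults in region", 1_000_000, "placeholder", "source-a"),
    Assumption("share buying beauty products", 0.5, "placeholder", "source-b"),
    Assumption("annual spend per buyer", 200, "placeholder", "source-c"),
    Assumption("share of spend online", 0.25, "placeholder"),
]

print(market_size(drivers))  # 25000000.0
print(unsourced(drivers))    # ['share of spend online']
```

Keeping the evidence next to each value lets a reviewer challenge one driver without rebuilding the estimate.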

“Anthropic allowed us to be more specific in the workflows we tailor to, delivering higher time savings on tasks like building business case projections across all three financial statements for private companies based on Crunched’s own research and uploaded investment presentations,” Sakowski said.

For data gathering, Crunched pulls information from PDFs, images, web sources, and customer-specific external and internal databases. A private equity associate can upload an information memorandum and build an LBO with granular drivers and assumptions tailored to the specific case, arriving well-prepared for a first meeting. A consultant tasked with reviewing a business model can have Crunched scan all assumptions and assess whether they’re optimistic, realistic, or pessimistic, complete with rationales and verifiable links to sources.
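One plausible way to frame that assessment is to compare each assumption with a benchmark range while tracking whether a higher value helps or hurts the business case. This sketch assumes the ranges have already been researched; the `rate_assumption` function and all figures are hypothetical and do not reflect how Crunched makes the call.

```python
def rate_assumption(value, low, high, higher_is_better):
    """Hypothetical rule: label a value against a benchmark range."""
    if low <= value <= high:
        return "realistic"
    above_range = value > high
    # Above range flatters growth or margins; below range flatters costs.
    return "optimistic" if above_range == higher_is_better else "pessimistic"


# Placeholder rows: name, value, benchmark low, benchmark high, direction.
assumptions = [
    ("revenue growth", 0.15, 0.04, 0.08, True),
    ("cost of goods share", 0.30, 0.35, 0.45, False),
    ("customer churn", 0.20, 0.08, 0.12, False),
    ("gross margin", 0.60, 0.55, 0.65, True),
]

ratings = {name: rate_assumption(value, low, high, direction)
           for name, value, low, high, direction in assumptions}
print(ratings)
```

The direction flag matters because a below-benchmark cost is optimistic, while below-benchmark growth is pessimistic.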

The outcome

Customers report over 50% time savings on Excel modeling tasks with Claude Sonnet 4.5, with some workflows showing dramatic improvements: financial spreads that took 8+ hours now take 1 hour, and company write-ups dropped from 8 hours to 20 minutes. Crunched implemented the Claude integration in less than a day.

For an investment banking team, first-pass model reviews that typically required VP oversight now happen in minutes, reducing iteration cycles and accelerating deal timelines. A management consulting firm uses Crunched to build fully linked market sizing models in hours instead of days, arriving at client meetings with granular, verifiable assumptions that strengthen its recommendations.

For one real estate investor, the impact was immediate and measurable. A deal-specific task combining automated model building and web-based company research dropped from 10 hours to 1 hour, a 10x speed improvement.

Transactions happen under tight deadlines with finite resources. Senior dealmakers constantly identify analyses that would be valuable but remain too expensive given time and capacity constraints, because the transaction size often doesn’t justify allocating more associates to a deal.

With Claude Opus 4.5, Crunched makes this previously cost-prohibitive work affordable, and the pattern extends across project and deal types. Private equity teams bring full analytical rigor to early-stage deals that used to receive deep analysis only at later stages. Investment bankers run additional scenarios that strengthen client recommendations. Being able to run valuable analyses earlier, more comprehensively, and at lower cost resonates with senior dealmakers across finance and consulting.

“We’re fundamentally changing how power users work in Excel,” Borge said, “automating all grunt work, one pain point at a time, tailoring Crunched to each firm’s specific needs.”

“Anthropic allowed us to be more specific in the workflows we tailor to, delivering higher time savings.”
Michael Sakowski, Co-Founder, Crunched