Case study | Claude Platform

cubic ships code 60x faster with Claude

Industry: Software
Company size: Small
Product: Claude Platform
Location: North America

60x faster feedback cycle (2 min vs 2 hours)
28% faster code shipping after 2 weeks

cubic, an AI-powered code review platform founded by former Instagram and Meta engineers, uses Claude to help engineering teams ship high-quality code faster in an AI-first development world.

Key results with Claude

  • First review delivered in 2 minutes instead of 2 hours, a 60x faster feedback cycle
  • Teams ship code 28% faster after two weeks of using cubic
  • 98% of AI-generated comments receive positive developer feedback
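
The 60x figure follows from the two review times reported above. As a quick check, taking both times at face value and writing them as t_before and t_after (symbols introduced here for illustration):

$$
\text{speedup} = \frac{t_{\text{before}}}{t_{\text{after}}} = \frac{2 \times 60\ \text{min}}{2\ \text{min}} = 60
$$

This ratio describes time to first review only; overall shipping speed is the separate 28% figure.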

When AI coding creates new bottlenecks

As AI tools transformed software development, cubic founders Allis Yao and Paul Sanglé-Ferrière noticed code review becoming the new bottleneck. Developers could generate features at unprecedented speed, but review of that code couldn’t keep pace.

“Code review became the biggest bottleneck for engineering teams,” said Yao, who previously led engineering teams at Instagram and Meta. “Before it was always about how quickly you could write a feature. Now, with autogenerated code, the focus shifts to quality—ensuring the architecture is sound, the code is bug-free, and it actually does what you intended.”

This shift created new challenges. Traditional code review processes, designed for human-written code, couldn’t keep up with AI’s rapid output. More concerning, developers began assuming AI-generated code was correct and trusting it without proper review. The speed that made AI coding attractive was creating quality and oversight problems that existing tools couldn’t address.

Selecting Claude for superior code understanding

cubic chose Claude Sonnet 4 for two critical capabilities: its ability to work with development tools and its well-calibrated confidence assessment. Calibration means that when Claude reports being 80% confident about something, it is correct about 80% of the time, so teams can treat its confidence levels as reliable indicators.
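
One common way to check this property is to group findings by stated confidence and compare each group’s average confidence with how often its findings turned out to be right. The following is a minimal sketch of that check, not cubic’s evaluation method; the calibration_table function, the ten-bin default, and the sample data are all hypothetical.

```python
from collections import defaultdict


def calibration_table(findings, num_bins=10):
    """Hypothetical helper: bin (confidence, was_correct) pairs.

    Returns {bin_index: (mean_confidence, observed_accuracy, count)}.
    """
    bins = defaultdict(list)
    for confidence, was_correct in findings:
        # Clamp so a confidence of exactly 1.0 falls in the last bin.
        index = min(int(confidence * num_bins), num_bins - 1)
        bins[index].append((confidence, was_correct))

    table = {}
    for index in sorted(bins):
        items = bins[index]
        mean_confidence = sum(c for c, _ in items) / len(items)
        accuracy = sum(1 for _, ok in items if ok) / len(items)
        table[index] = (mean_confidence, accuracy, len(items))
    return table


# Made-up data: ten findings at 80% confidence, eight of them correct.
sample = [(0.8, True)] * 8 + [(0.8, False)] * 2
for index, (conf, acc, n) in calibration_table(sample).items():
    print(f"bin {index}: confidence {conf:.2f}, accuracy {acc:.2f}, n={n}")
# bin 8: confidence 0.80, accuracy 0.80, n=10
```

A model is well calibrated when the two numbers stay close in every bin; accuracy below confidence indicates overconfidence.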

Claude’s ability to use tools enables cubic’s unique approach to automated code review. “We give Claude essentially an IDE, just like a human would be reviewing code on their laptop,” explained Sanglé-Ferrière. “It has a bunch of tools that allow it to navigate through the codebase and find problems.”
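
To make the idea concrete, here is a minimal sketch of read-only navigation tools and a dispatcher that runs whichever tool a model requests. The tool names (list_files, read_file, search), the run_tool dispatcher, and the in-memory codebase are assumptions for illustration, not cubic’s actual tool set or the Claude API.

```python
import re

# Hypothetical codebase held in memory as {path: source text}.
CODEBASE = {
    "app/billing.py": "from app.tax import rate\n\ndef total(x):\n    return x * rate()\n",
    "app/tax.py": "def rate():\n    return 1.2\n",
}


def list_files(prefix=""):
    """Return the sorted paths that start with prefix."""
    return sorted(p for p in CODEBASE if p.startswith(prefix))


def read_file(path, start=1, end=None):
    """Return lines start..end (1-indexed, inclusive) of a file."""
    return "\n".join(CODEBASE[path].splitlines()[start - 1:end])


def search(pattern):
    """Return (path, line_number, line) for each line matching a regex."""
    regex = re.compile(pattern)
    return [
        (path, number, line)
        for path, text in sorted(CODEBASE.items())
        for number, line in enumerate(text.splitlines(), start=1)
        if regex.search(line)
    ]


# Hypothetical registry mapping tool names to functions.
TOOLS = {"list_files": list_files, "read_file": read_file, "search": search}


def run_tool(name, arguments):
    """Run a requested tool, returning errors as data instead of raising."""
    if name not in TOOLS:
        return {"error": f"unknown tool: {name}"}
    try:
        return {"result": TOOLS[name](**arguments)}
    except (KeyError, TypeError, re.error) as exc:
        return {"error": repr(exc)}


# A reviewer looking at a change to rate() can find every line that mentions it.
print(run_tool("search", {"pattern": r"\brate\b"}))
```

Returning errors as data lets the model see a bad path or pattern and retry, much as a person would in an editor.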

Claude’s confidence calibration also matches different teams’ needs. “Different teams have different tolerances for what they like or what they don’t,” said Yao. “Having a model that can say ‘I’m very confident in this but less confident in that’ is really important.”
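
One simple way to act on those tolerances is a per-team confidence threshold. This is a sketch under that assumption, not cubic’s implementation; the Comment type, team names, threshold values, and sample comments are hypothetical.

```python
from dataclasses import dataclass


@dataclass(frozen=True)
class Comment:
    """Hypothetical review comment with a model-reported confidence in [0, 1]."""
    text: str
    confidence: float


# Hypothetical settings: one team wants little noise, the other wants coverage.
TEAM_THRESHOLDS = {"low-noise": 0.9, "thorough": 0.5}


def comments_to_post(comments, threshold):
    """Keep comments at or above the threshold, most confident first."""
    kept = [c for c in comments if c.confidence >= threshold]
    return sorted(kept, key=lambda c: c.confidence, reverse=True)


drafts = [
    Comment("Name could be clearer", 0.4),
    Comment("Possible race condition", 0.6),
    Comment("Null dereference", 0.95),
]

for team, threshold in TEAM_THRESHOLDS.items():
    print(team, [c.text for c in comments_to_post(drafts, threshold)])
# low-noise ['Null dereference']
# thorough ['Null dereference', 'Possible race condition']
```

A threshold like this is only meaningful when the scores are calibrated: raising it should then trade some missed issues for fewer false positives.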

Reimagining code review as an AI-native experience

Claude powers cubic’s approach to modernizing code review through several key capabilities:

  • Intelligent file organization: Claude groups and orders pull request files by dependency rather than alphabetically, letting developers review code in a logical sequence from top to bottom
  • Automated quality analysis: Claude runs comprehensive tests on code changes, checking for bugs and quality issues while learning from codebase patterns and user feedback
  • Architecture visualization: When data flows change, Claude automatically generates architecture diagrams to show reviewers the broader impact
  • Multi-language support: Claude delivers consistent review quality across programming languages, from TypeScript and Python to less common ones like Elixir
  • Smart suggestions: Claude proposes code improvements when its confidence is high, helping teams maintain quality while moving faster
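
The dependency-based file ordering in the first item can be approximated with a topological sort, which places each file after the files it depends on. The case study does not say how Claude derives its ordering, so this is only a sketch of the general idea using Python’s standard graphlib module (3.9+); review_groups, the file names, and the dependency map are hypothetical.

```python
from graphlib import TopologicalSorter


def review_groups(changed_files, deps):
    """Hypothetical helper: group changed files into dependency layers.

    deps maps each file to the set of files it imports.
    """
    changed = set(changed_files)
    # Keep only direct dependencies between files in this pull request.
    graph = {f: deps.get(f, set()) & changed for f in changed}

    sorter = TopologicalSorter(graph)
    sorter.prepare()  # Raises CycleError on circular dependencies.
    groups = []
    while sorter.is_active():
        # Files whose changed dependencies are all in earlier groups.
        ready = sorted(sorter.get_ready())
        groups.append(ready)
        sorter.done(*ready)
    return groups


# Made-up pull request; db.py is imported but not changed.
changed = ["api.py", "config.py", "models.py", "service.py"]
deps = {
    "api.py": {"service.py"},
    "service.py": {"config.py", "db.py", "models.py"},
}
print(review_groups(changed, deps))
# [['config.py', 'models.py'], ['service.py'], ['api.py']]
```

Alphabetical order would open with api.py, the file that depends on everything else; here it comes last. The sketch ignores indirect links through unchanged files and does not break cycles, both of which a real tool would need to handle.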

Transforming engineering velocity and code quality

cubic’s AI-powered approach delivers measurable improvements. Teams using the platform ship code 28% faster after two weeks while maintaining high quality standards, and first reviews arrive in minutes instead of hours.

The impact extends beyond speed metrics. “We tell customers to do a two-week free trial and compare us against competitors,” said Yao. “The real data is when people choose to buy us over other tools.” The quality improvements are tangible. “We’re catching more bugs and there’s fewer false positives,” she added.

For developers, cubic removes mental overhead that traditionally slowed code reviews. Instead of scrolling through files to figure out where to start and how the pieces connect, reviewers get changes already organized in a logical order. “Developers don’t even realize this is a problem until they experience cubic,” said Sanglé-Ferrière. “You realize you don’t need to do mental gymnastics to figure out what’s going on because the AI has organized everything for you. You just scroll down, read the architecture diagrams and understand what’s happening.”
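
As a rough illustration of how a data-flow change could become such a diagram, the sketch below compares the flows before and after a pull request and emits Mermaid flowchart text. The choice of Mermaid, the flow_diagram function, and the component names are assumptions; the case study does not describe cubic’s diagram format.

```python
def flow_diagram(before, after):
    """Hypothetical helper: render a diff of (source, target) edge sets.

    Returns Mermaid flowchart text, or None if the data flow is unchanged.
    """
    if before == after:
        return None
    lines = ["flowchart LR"]
    for src, dst in sorted(before | after):
        if (src, dst) not in before:
            arrow = "-->|added|"
        elif (src, dst) not in after:
            arrow = "-.->|removed|"  # Dotted link for flows that went away.
        else:
            arrow = "-->"
        lines.append(f"    {src} {arrow} {dst}")
    return "\n".join(lines)


# Made-up change: a cache now sits between the API and the database.
before = {("api", "db")}
after = {("api", "cache"), ("cache", "db")}
print(flow_diagram(before, after))
# flowchart LR
#     api -->|added| cache
#     api -.->|removed| db
#     cache -->|added| db
```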

Building the future of AI-native development

As AI transforms software development, cubic expects fundamental changes in how teams work together, with the traditional boundary between writing and reviewing code beginning to blur. AI is also enabling more people to write code, including non-developers, which increases the need for effective code review tools.

cubic sees enormous opportunity ahead as AI capabilities grow. The company believes code review will remain essential because software development requires collaboration and shared understanding across teams. As AI writes increasingly sophisticated code, cubic will continue building tools with Claude that help human teams understand, improve, and ship that code with confidence.