Q&A | Claude Platform

A conversation with Cursor on building coding agents for professional developers

Industry: Software
Company size: Large
Product: Claude Code
Location: North America

60% of the Fortune 500 builds software with Cursor

15 to 700 people in two years

Cursor is an AI coding platform used by software engineers at more than 60% of the Fortune 500 to build and ship production software, increasingly by directing coding agents rather than writing every line by hand. Co-founder Michael Truell sat down with Anthropic to talk about the role Claude plays in the product, how the work of building software has changed, and where coding is headed next. The following conversation has been edited for length and clarity.

How do you describe Cursor these days?

Michael Truell, Cursor: For the longest time, building software was about writing in a language that only computers could understand. You write very basic statements: if this then that, loop over this many times, take this piece of data and move it over there. The thing that made it hard is that computers couldn't fill in the gaps. You had to spell out everything exactly for them. What's changed over the past few years is that building software is starting to feel like working with a human colleague. With Cursor, it looks like asking a bunch of helpers to go and build parts of your software. People with no engineering background at all can build their own internal tools, purpose-built for their workflow.

Plenty of people try coding and bounce right off it. What made it stick for you?

Truell: I started coding when I was 12 and rapidly became obsessed with it. That came from the feeling of being able to build without barriers, which I think is one of the special things about programming. In so many other domains, you're limited by the people you know, or the resources you can pull together, or even lab space. But with coding, you just need a computer, and you can build things that you dream up in your mind.

Early on, Cursor ran on other models by default. Sonnet 3.5 was the model that changed that. What did you see in it back then?

Truell: We started working on Cursor at the end of 2022, and the premise was that eventually all of software was going to flow through models. We were a very scrappy team back then, and we were using some other models by default. A couple of folks went and really went deep on evaluating the various models in the market, through offline evals, through internal dogfooding, and then also through A/B tests. They came back surprised. Sonnet 3.5 was this big jump, and so we moved quickly on it. That was the start of a multi-year run of improvements with each model since.
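
Truell doesn't say which metric or statistical test the team used in its A/B tests. As a rough illustration of how two models might be compared, here is a minimal sketch that assumes the metric is the share of suggestions users accept and applies a standard two-proportion z-test. The function name, the metric, and the counts are all hypothetical.

```python
from math import erfc, sqrt


def compare_models(accepted_a, shown_a, accepted_b, shown_b):
    """Return (lift of B over A, two-sided p-value) from a two-proportion z-test.

    Assumption: acceptance rate is the metric. The interview does not name one.
    """
    rate_a = accepted_a / shown_a
    rate_b = accepted_b / shown_b
    # Pooled rate under the null hypothesis that both models perform the same.
    pooled = (accepted_a + accepted_b) / (shown_a + shown_b)
    std_err = sqrt(pooled * (1 - pooled) * (1 / shown_a + 1 / shown_b))
    if std_err == 0:
        # Everything (or nothing) was accepted in both arms: no difference to test.
        return 0.0, 1.0
    z = (rate_b - rate_a) / std_err
    # Two-sided tail probability of the standard normal distribution.
    return rate_b - rate_a, erfc(abs(z) / sqrt(2))


# Made-up counts, for illustration only.
lift, p_value = compare_models(400, 1000, 460, 1000)
print(f"lift={lift:.3f}, p={p_value:.4f}")
```

The test treats each suggestion as independent, which is optimistic when one user sees many of them, so a real experiment would likely aggregate per user first.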

What is it about the models, specifically, that's mattered most for what Cursor can build?

Truell: Sonnet 3.5, then 3.7, then Sonnet 4 were big step-ups. They improved in intelligence, but also in things like the UX of the model, its personality, and its ability to write clean code. The most important one was the ability to take action and take on whole tasks instead of just answering queries. A lot of that capability now arrives inside the models themselves, so each release is a moment where new things become possible in the product.

Over the last 12 months, the models have gotten capable enough to do longer and longer range work, which has been really consequential for us. Beyond the models themselves, a few of Anthropic's API features have mattered for agentic coding. Prompt caching is incredibly important for models doing longer and longer range work. And having access to fast versions of Anthropic models has been big for making coding agents useful, including one of our earliest features, called Tab, which predicts the next set of things a programmer is going to do across a codebase.
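
A back-of-the-envelope count suggests why prompt caching matters more as tasks get longer. This minimal sketch assumes an agent resends its whole history on every step, that the history only grows by appending a fixed number of tokens, and that the previous prompt is always still in the cache. The function name and the token counts are hypothetical, not figures from Cursor or Anthropic.

```python
def count_input_tokens(prefix_tokens, tokens_per_step, steps):
    """Return (tokens sent in total, tokens not served from a prefix cache).

    Assumptions: history is append-only, grows by a fixed amount per step,
    and the previous step's prompt is always a cache hit.
    """
    total_sent = 0
    uncached = 0
    cached_len = 0  # Length of the prompt prefix already in the cache.
    for step in range(1, steps + 1):
        prompt_len = prefix_tokens + tokens_per_step * step
        total_sent += prompt_len             # Without caching, all of this is processed anew.
        uncached += prompt_len - cached_len  # With caching, only the new suffix is.
        cached_len = prompt_len
    return total_sent, uncached


# Hypothetical run: 20,000 tokens of instructions and code, then 50 steps of 1,000 tokens.
total, fresh = count_input_tokens(20_000, 1_000, 50)
print(total, fresh)  # 2275000 70000
```

Under these assumptions the total sent grows quadratically with the number of steps, while the uncached portion grows linearly. Cached reads are not free and cache entries expire, so the real saving would be smaller than this ratio implies.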

Models aside, what made you decide to build on Anthropic?

Truell: Anthropic’s commitment to principles is well known when it comes to the safety side of things. But it also extends to how you serve customers. From the start, there's been a commitment to really being a platform that folks can build lasting businesses on top of, and that comes from being principled.

What does the newest generation of coding agents look like?

Truell: AI coding has moved through a few eras: the tab era, the assistive editor era, the coding agents era, and now remote agents. One of the important blockers to tackle is giving coding agents their own computer. We've been doing a bunch of recent product work on remote coding agents that can run for long periods of time. The agents can come back to you and show their work with a video of what they've run and tested. That work is enabled by the computer use capabilities coming out of new Claude model releases.

We're also seeing folks use coding agents programmatically, not just interactively. They fix issues in an issue tracker automatically, address customer bugs as they come in, upgrade dependencies as they need to be upgraded, and patch security issues as they're found.
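
One way to picture programmatic use is an agent triggered by events rather than by a person typing a prompt. The sketch below maps the four cases Truell lists to task prompts and only forwards a patch when its tests pass. Every name here (Event, AgentResult, run_agent, the prompt wording) is hypothetical and does not reflect Cursor's or Anthropic's API, and the test gate is an added assumption.

```python
from dataclasses import dataclass


@dataclass(frozen=True)
class Event:  # Hypothetical: something that should trigger agent work.
    kind: str
    summary: str


@dataclass(frozen=True)
class AgentResult:  # Hypothetical: what an agent run hands back.
    patch: str
    tests_passed: bool


# Assumed prompt wording for the four cases mentioned in the interview.
TASK_TEMPLATES = {
    "issue": "Fix this tracked issue: {}",
    "customer_bug": "Reproduce and fix this customer bug: {}",
    "dependency": "Upgrade this dependency: {}",
    "security": "Patch this security issue: {}",
}


def dispatch(events, run_agent):
    """Run the agent on known event kinds; return (ready patches, events for a human)."""
    ready, needs_human = [], []
    for event in events:
        template = TASK_TEMPLATES.get(event.kind)
        if template is None:
            needs_human.append(event)  # Unknown kind: the agent is not called.
            continue
        result = run_agent(template.format(event.summary))
        if result.tests_passed:
            ready.append((event, result.patch))
        else:
            needs_human.append(event)  # Failing tests: the patch is not forwarded.
    return ready, needs_human


def fake_agent(task):
    # Stand-in for a remote agent: pretends that only upgrades pass their tests.
    return AgentResult(patch=f"diff for: {task}", tests_passed=task.startswith("Upgrade"))


incoming = [Event("dependency", "example-lib"), Event("issue", "flaky login"), Event("other", "?")]
ready, needs_human = dispatch(incoming, fake_agent)
print(len(ready), len(needs_human))  # 1 2
```

Passing the agent in as a function keeps the trigger logic separate from wherever the agent actually runs, whether locally or on its own remote machine.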

Cursor has grown incredibly fast. What does this moment feel like from the inside?

Truell: This is a great time to be working on a company, because a whole new set of companies have been made possible that have different business physics. Two years ago, we were 15 people in a room, and now we're 700 people and serve over 60% of the Fortune 500. It’s not lost on us just how special and unprecedented it is historically.

Coding has changed faster than almost any other kind of work. Where do you think this goes next?

Truell: Coding has been a bellwether for what's going to happen in a lot of other spaces. The move from asking questions to really taking on action is fertile ground for people who want to build companies in other fields. For us, we want to give folks more autonomy and help them be more empowered. The biggest trend we're excited about is coding agents that can run for hours or days productively and really work with you. We're also excited about companies starting to have software factories internally that are always improving their software on autopilot.

You're helping run a 700-person company now. Do you still build things yourself?

Truell: I do, regularly, each week. One of the fun things about AI coding getting so good is that people can build their own personal tools. I'm kind of an infovore, so I've built utilities that pull from our wikis and team communication systems and keep me in touch with projects as they move. It's amazing how much you can see into what's going on across the company.
