Case study | Claude Enterprise

Cyera scales agentic AI across 1,500 employees with Claude Enterprise

Industry: Cybersecurity
Company size: Large
Partner: AWS
Location: North America

88% weekly active usage of Claude across roughly 1,500 employees

40 tools connected to Claude Cowork, making one agent the front door to company systems

Cyera’s AI Security platform gives organizations the confidence to embrace AI by making data the foundation of security. It discovers and classifies data everywhere it lives, and knows which AI agents and identities can reach it. Internally, Claude is the default way its 1,500 employees work: Claude Code for R&D, Cowork for everyone else.

With Claude, Cyera:

  • Reached 88% weekly active usage of Claude across roughly 1,500 employees
  • Connected 40 tools and seven homegrown MCP servers to Claude Cowork
  • Opened self-service data analytics to the whole company over a governed Snowflake semantic layer
  • Cut daily triage of its internal Ask Claude channel from five or six hours to roughly 30 minutes
  • Gave its legal team a Cowork plugin with 20 playbooks that pre-reviews inbound NDAs

The challenge

Everyone wanted what R&D had, but not the terminal

Most of Cyera’s employees could see what agentic AI was doing for the engineering org but had no access to it themselves. Claude Code had spread across most of R&D, and the engineers driving that adoption began teaching go-to-market leaders to install it. A few took to it; most stalled at the command line.

“I spent a lot of time teaching non-technical folks how to get into the terminal,” said Joe Tustin, Principal Technologist, Applied AI at Cyera. “It was great to see them navigate their computers using the command line and understand where they are from a file directory perspective, but they were uncomfortable to run commands and connect to Snowflake through an API. These were all new things for them.”

Cyera’s own customers show where that leads: employees without an AI tool at work find one anyway, without their security team’s oversight. “Saying no AI is not a strategy,” Tustin added. “You end up with people that use AI on their own, completely outside their company’s network. If you’re worried about shadow AI, you need to give them a sandbox environment to test in.”

The solution

One governed agent connected to 40 tools

The team considered building its own wrapper around Claude Code, an app it would maintain and push to laptops, and surveyed the open-source projects appearing around agentic AI. Everything required an engineer at the keyboard: the interfaces made sense to someone who already knew what a cron job was, but at the time there was little else built for business users.

The answer was Claude Cowork. “We knew we wanted a general-purpose agentic tool so that people could solve their own workflows,” Cyera VP of AI Steve Klementowski said, and Cowork put that capability behind an interface the whole company could use.

“I test as many models as possible,” Tustin said. “I look for how models keep the thread through the task and how it handles arriving at crossroads—does it take the distraction bait or evaluate when to stop? Claude holds context, follows instructions, and has been consistent as my daily driver.”

The Cyera team paired that hands-on impression with concrete criteria.

“One thing that doesn’t get talked about enough is model knowledge cutoff dates: the time elapsed between the first day of the models’ training and when the user is interacting with it,” Tustin said. “Claude Opus 5 has the most recent training data of any major model. That matters because when the model already knows about a recent API change or a new library version, you skip the step where you have to explain it. That new information is exactly where models get in trouble and trapped. It prevents delays, wasted time, and tokens.”

Cyera then connected Claude to Slack, Salesforce, Asana, Google Drive, Notion, and dozens of other systems. “We’ve connected 40 tools now to Claude Cowork, and we have built four or five homegrown MCP servers,” he added. “It’s tough to replicate that. You can only create so many central focal points.”

The wiring came with rules. Before rollout, the team ran data-mapping exercises: which systems Claude would connect to, which contained production data, and how Cyera would maintain observability.

To settle questions about access, Cyera relied on what Tustin calls “Cyera on Cyera”: using its own platform to map who could reach which Snowflake tables, then re-scoping permissions where needed. A rollout to 1,500 employees raised the stakes: opening analytics company-wide put Snowflake in front of people who had never queried it. Agents raised them further. Cyera’s research across 2.4 million workers found that employees typically access only 4% of the data they’re granted, but an agent can use whatever its permissions allow. To make the newly governed data usable, the data engineering team built a semantic layer of 40 documented tables organized by department, paired with a built-in skill covering company-specific definitions and conventions.
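
One way to picture the re-scoping step is as a comparison between what each identity is granted and what it actually queries. The minimal sketch below assumes both lists have already been exported; the identities, table names, and the unused_grants helper are hypothetical, and this is not how Cyera’s platform is implemented.

```python
from collections import defaultdict


def unused_grants(grants, access_log):
    """Hypothetical helper: map each identity to tables it can reach but never queried."""
    used = defaultdict(set)
    for identity, table in access_log:
        used[identity].add(table)

    idle = {}
    for identity, tables in grants.items():
        never_queried = tables - used[identity]
        if never_queried:
            idle[identity] = sorted(never_queried)
    return idle


# Assumption: made-up identities and table names, for illustration only.
grants = {
    "analyst": {"PIPELINE", "CUSTOMERS", "PAYROLL"},
    "marketer": {"EVENTS"},
}
access_log = [("analyst", "PIPELINE"), ("marketer", "EVENTS")]

print(unused_grants(grants, access_log))
# → {'analyst': ['CUSTOMERS', 'PAYROLL']}
```

An idle grant is not proof that access is unnecessary, so the output is better treated as a review list than as an automatic revocation. It does show the extra data an agent acting as that identity could reach.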

After a brief pilot to iterate on feedback from cross-departmental leaders, Cyera’s AI team rolled out Cowork to the entire company in just 17 days. A full-day livestream showing off the tool’s capabilities, twice-weekly office hours, and 20 department-specific sessions all helped drive rapid adoption. So did close partnership with the data and RevOps teams to make sure the tool would deliver real value to a wide range of employees.

“We had to do a lot of work with the system and business owners for each system we connected to in order to understand what people wanted to use it for, what type of data they needed, and how Claude could access it,” Tustin said. “So that was a huge unlock.”

“I test as many models as possible. Claude Opus 5 has the most recent training data of any major model.”
Joe Tustin, Principal Technologist, Applied AI

The outcome

88% of the company, every week

Weekly active usage of Claude Enterprise across Cyera’s 1,500 employees has reached 88%, including the newest hires. “We had someone three weeks into the job respond to a 60-page RFP using Claude to give it an initial pass,” Klementowski said. Behind the number, the workflows share a shape: an agent takes the repetitive first pass, and a person reviews before anything ships.

Employee questions about Claude flow into an internal Ask Claude channel. A scheduled task checks it about every 30 minutes, reads new messages against Cyera’s knowledge bases and past answers, and drafts replies for the owner’s review, turning five or six hours of daily triage into roughly 30 minutes.
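
A single run of that kind of task can be sketched as: skip messages already seen, look each new one up, and queue a draft rather than post it. The sketch assumes messages carry increasing IDs, and it swaps in simple keyword overlap where the real task uses Claude; every name and reply in it is hypothetical.

```python
import re


def words(text):
    """Lowercase the text and return its set of alphabetic words."""
    return set(re.findall(r"[a-z]+", text.lower()))


def best_match(question, knowledge):
    """Stand-in for the model: return the entry sharing the most words, or None."""
    asked = words(question)
    topic = max(knowledge, key=lambda t: len(asked & words(t)), default=None)
    if topic is None or not asked & words(topic):
        return None
    return knowledge[topic]


def triage_run(messages, last_seen, knowledge):
    """Hypothetical helper: draft replies for unseen messages. Nothing is sent."""
    drafts = []
    for msg_id, text in sorted(messages):
        if msg_id <= last_seen:
            continue  # handled by an earlier run
        drafts.append((msg_id, best_match(text, knowledge)))
        last_seen = msg_id
    return drafts, last_seen


# Assumption: made-up knowledge base entry and channel messages.
knowledge = {"connect snowflake": "See the Snowflake setup guide."}
messages = [
    (1, "Old question"),
    (2, "How do I connect Snowflake?"),
    (3, "Can Claude book travel?"),
]

drafts, cursor = triage_run(messages, last_seen=1, knowledge=knowledge)
print(drafts, cursor)
# → [(2, 'See the Snowflake setup guide.'), (3, None)] 3
```

Saving the returned cursor between runs keeps the next check from drafting the same reply twice, and a None draft marks a question the owner has to answer from scratch.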

On the marketing side, the team runs more than 1,000 events a year, from CISO dinners to DataSecAI gatherings with hundreds of executives. Ahead of a New York event, the team used Cowork to query Salesforce for every tri-state opportunity and contact, build a 3,500-person list matching the target demographic, and reach out to every salesperson and their manager. Registrations went from 105 to more than 400 overnight.

The team used to review its Asana tickets and requests in a weekly meeting that ran an hour or more, and tickets bounced back and forth when a Figma file or a URL was missing. Now every member has an Asana agent: gatekeepers catch the missing pieces before a ticket is submitted, and the marketer who runs the review has an agent that polls the others to keep everything current. “It saved her maybe 12 hours a week, which is insane,” Tustin added.
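
The gatekeeper idea amounts to a completeness check that runs before submission. Here is a minimal sketch, assuming a ticket is a plain dictionary; the field names and helpers are hypothetical and do not reflect Asana’s API or Cyera’s agents.

```python
from urllib.parse import urlparse

# Assumption: hypothetical required fields for a marketing request.
REQUIRED_FIELDS = ("title", "figma_url", "landing_url")


def is_url(value):
    """Accept only http(s) links that include a host."""
    parts = urlparse(value)
    return parts.scheme in ("http", "https") and bool(parts.netloc)


def missing_pieces(ticket):
    """Hypothetical helper: list what must be fixed before the ticket is submitted."""
    problems = []
    for field in REQUIRED_FIELDS:
        value = (ticket.get(field) or "").strip()
        if not value:
            problems.append(f"missing {field}")
        elif field.endswith("_url") and not is_url(value):
            problems.append(f"invalid {field}")
    return problems


ticket = {"title": "Event banner", "landing_url": "tbd"}
print(missing_pieces(ticket))
# → ['missing figma_url', 'invalid landing_url']
```

Reporting every problem at once, rather than stopping at the first, lets the requester fix the ticket in one pass instead of several round trips.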

Sales took the same idea to outreach. BDRs build targeted prospect lists for upcoming events and webinar follow-ups, then draft with a skill built from the top performers: intros that “memorialize the best work from the best BDRs” reach Gmail in minutes instead of hours. “It’s not only a time-saving thing,” Klementowski noted. “It’s also trying to drive quality improvements.”

The legal team launched a Claude plugin with 20 playbooks on day one. Inbound vendor NDAs are assessed against Cyera’s positions to flag terms that overstep or run too weak, and response bullets are drafted for a lawyer to review and send.
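
For clauses that reduce to a number, a playbook can be pictured as an acceptable range per clause. The rough sketch below assumes the values have already been extracted from the NDA and that a higher value is the more burdensome one; the clause names and ranges are invented for illustration and are not Cyera’s positions.

```python
# Assumption: hypothetical clauses and (lowest, highest) acceptable values.
PLAYBOOK = {
    "confidentiality_years": (2, 5),
    "non_solicit_months": (0, 12),
}


def review_bullets(terms, playbook):
    """Hypothetical helper: draft one bullet per clause that needs a lawyer's attention."""
    bullets = []
    for clause, (low, high) in playbook.items():
        value = terms.get(clause)
        if value is None:
            bullets.append(f"{clause}: not found, check manually")
        elif value > high:
            bullets.append(f"{clause}: {value} oversteps, propose {high}")
        elif value < low:
            bullets.append(f"{clause}: {value} is too weak, propose {low}")
    return bullets


nda_terms = {"confidentiality_years": 1, "non_solicit_months": 24}
for bullet in review_bullets(nda_terms, PLAYBOOK):
    print(bullet)
# → confidentiality_years: 1 is too weak, propose 2
# → non_solicit_months: 24 oversteps, propose 12
```

Most contract language does not reduce to a range.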

Individual workflows stack underneath the team ones. Cyera’s privacy and GRC analyst pointed an agent at his own back catalog: whenever he publishes something new, it scans everything he has ever posted in the domain, flags what newer policies have invalidated, and opens tickets assigned to him. A cleanup he’d get to maybe once a month now runs every week.
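
The shape of that scan might look like the sketch below. It substitutes a crude rule (same topic, older date) for the agent’s judgment about what a newer policy invalidates; the Doc type, titles, dates, and ticket fields are all hypothetical.

```python
from dataclasses import dataclass
from datetime import date


@dataclass(frozen=True)
class Doc:
    """Hypothetical record for one published item."""
    title: str
    topic: str
    published: date


def stale_tickets(new_doc, catalog, already_ticketed, assignee):
    """Build tickets for older same-topic items that have no ticket yet."""
    tickets = []
    for doc in catalog:
        # Assumption: same topic plus an earlier date means "possibly invalidated".
        superseded = doc.topic == new_doc.topic and doc.published < new_doc.published
        if superseded and doc.title not in already_ticketed:
            tickets.append({
                "title": doc.title,
                "reason": f"possibly superseded by {new_doc.title}",
                "assignee": assignee,
            })
    return tickets


catalog = [
    Doc("Retention FAQ", "retention", date(2024, 3, 1)),
    Doc("Vendor checklist", "vendors", date(2024, 5, 1)),
]
new_doc = Doc("Retention policy v2", "retention", date(2025, 1, 15))

tickets = stale_tickets(new_doc, catalog, already_ticketed=set(), assignee="analyst")
print([ticket["title"] for ticket in tickets])
# → ['Retention FAQ']
```

Passing in the titles that already have tickets keeps a frequent scan from reopening the same item on every run.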

Klementowski runs one too: a DM triage that reads his Slack messages, checks whether he has replied, researches his calendar, Google Drive, Notion, past call recordings, and Snowflake, and drafts responses he sends with a click, saving up to 30 minutes per run.

The broadest effect runs through Snowflake. “Everyone in the company is doing self-service analytics now,” he added, and the analytics team spends less time producing reports and more time improving the data and context people query against.

The same reallocation shows up company-wide. “People are finding it’s not that it was never part of their job, but they never had time to do that part of their job,” Tustin explained. “Once people get to that point where they’re like, now I’m creating things because I’m having fun, I think people are enjoying it a lot more.”

With access solved, attention turns to what teams do with it. “Learning these tools requires time in them, so we have to invest in enablement,” Klementowski said. “Now we’re focusing on the most strategic projects that we can take on, and how we can help level up our teams.”

“Saying no AI is not a strategy. You end up with people that use AI on their own, completely outside their company’s network.”
Joe Tustin, Principal Technologist, Applied AI