
Read how Cyera scales agentic AI across 1,500 employees with Claude Enterprise.

Cyera's AI security platform finds and classifies an enterprise's data, mapping what's sensitive, where it lives, and who can access it. Inside the company, everyone has Claude access: R&D primarily uses Claude Code, and everyone else uses Claude Cowork, which Cyera has connected to 40 tools across its stack. We spoke with Joe Tustin, Cyera's Principal Technologist for Applied AI, and Steve Klementowski, VP of AI, about why the company standardized on Cowork, the workflows teams have built with it, and what it takes to bring 1,500 people along.
Joe Tustin, Cyera: When I joined last year, it was R&D folks internally on Claude Code. I started bringing it over to non-R&D, and the challenge is education: how do you get non-technical people in the terminal? It was great to see them understand where they were from a file directory perspective, but they were scared to run commands and connect to Snowflake through an API. These were all new things for them.
I constantly say that if the only thing you have is a hammer, everything looks like a nail. In this new AI world, to have a toolbox that meets users where they are is incredibly important, so they can know how to use it and it just feels intuitive.
Steve Klementowski, Cyera: We knew AI adoption was important to the company. We wanted a general-purpose agentic tool so that people could solve their own workflows. And the cat was out of the bag with Claude Code: it started to leak into non-R&D, they saw the promise of it, and they were asking for it. Cyera’s technical teams were already heavy Claude users, so it made the most sense to expand that tool to the whole company. There were some other tools out there, but there was not much for business users.
Tustin: I took a first stab at it and found some open-source projects. There's no shortage of code harnesses, but a UI that's not very clearly built by engineers is pretty hard to find. It makes a lot of sense for someone who understands what a routine is or what a cron job is. These things appear obvious, but if you've never done that before, you won't know how to use the tool. Once I saw Cowork, I said to myself, ‘Okay, this meets us exactly where we are.’
Tustin: Claude is now the aggregator. Claude knows everything about me as an employee, and connected to the Snowflake tables and Salesforce data that we already have, all the Google Drive files, all the Slack conversations, along with everything else. Having Claude as the central force between everything, and the context of how they work, makes it much more powerful.
Klementowski: It's true of any tool that has AI built in: it's good for working in that tool sometimes. But we've connected 40 tools now to Claude, and we have built four or five homegrown MCP servers. It's tough to replicate that. You can only create so many central focal points.
Klementowski: A few things really made it successful. First was investing in employee enablement: about 20 department-specific sessions, office hours twice a week, as well as someone on call from the AI engineering and data side 24/7 to fix pressing issues. We even got creative with a day-long livestreaming session with Joe showing off all these capabilities of Cowork. Executive buy-in was also big, I had the chance to speak at a few all-hands about why we were doing this and when it was happening so everyone was prepared.
Tustin: Our marketing team runs everything from exec dinners to lunch and learns, all the way up to DataSecAI events, which include hundreds of executives, all over the country. Imagine running more than a thousand events: it’s a lot of spreadsheets and a lot of Slack messages.
A recent one was in New York. Marketing leadership queried all of Salesforce for the tri-state area, every single opportunity, every single contact, created a list of 3,500 people that fit the demographic we're going after, and then reached out to every single salesperson with their list. And now that's reported publicly within the Slack channel for the event. We went from maybe 105 attendee confirmations to over 400 in one day.
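The filter-and-route step Tustin describes can be sketched in a few lines. This is a minimal illustration, not Cyera's workflow: the field names, title keywords, and sample contacts are hypothetical, reading "tri-state" as NY, NJ, and CT is an assumption, and a plain list of dicts stands in for the Salesforce query.

```python
from collections import defaultdict

# Assumption: "tri-state" means NY, NJ, and CT for a New York event.
TRI_STATE = {"NY", "NJ", "CT"}
# Hypothetical stand-in for the target demographic.
TARGET_TITLES = ("ciso", "vp")


def build_invite_lists(contacts):
    """Group matching contacts by the salesperson who owns them."""
    lists = defaultdict(list)
    seen = set()  # emails already placed on a list
    for contact in contacts:
        email = contact["email"].lower()
        if contact["state"] not in TRI_STATE or email in seen:
            continue
        title = contact["title"].lower()
        if any(keyword in title for keyword in TARGET_TITLES):
            seen.add(email)
            lists[contact["owner"]].append(contact["name"])
    return dict(lists)


# Made-up sample rows; the field names are hypothetical.
contacts = [
    {"name": "Ana", "email": "ana@example.com", "state": "NY", "title": "CISO", "owner": "rep_1"},
    {"name": "Ana", "email": "ANA@example.com", "state": "NY", "title": "CISO", "owner": "rep_1"},
    {"name": "Ben", "email": "ben@example.com", "state": "CA", "title": "CISO", "owner": "rep_2"},
    {"name": "Cy", "email": "cy@example.com", "state": "NJ", "title": "VP Security", "owner": "rep_2"},
]
print(build_invite_lists(contacts))  # {'rep_1': ['Ana'], 'rep_2': ['Cy']}
```

Deduplicating on email guards against inviting the same person twice when a contact appears on more than one opportunity.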
Tustin: Every week we'd have at least an hour-long meeting going through all the different tickets. Now everyone has their Asana agent, and the person who manages the Asana call, her agent goes out, hits everyone else's agents, and makes sure everything's up to date. That call runs so much smoother now. It saved her around 12 hours a week, which is insane, on top of everything else that she's doing. Communication is flowing, and Claude's doing that heavy lifting.
One thing I'm pushing very hard is that there are no more errors in tickets when they get submitted. I started to see, specifically for the design team, people were not attaching their Figma files, and this ticket that was supposed to be quite easy has now been back and forth four times because I didn't go and add in a URL. Now we have gatekeeper agents that check to see if there are any errors before the ticket is allowed to go into Asana.?
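A gatekeeper of this kind might look like the sketch below, which swaps in fixed rules where an agent could apply judgment. The ticket fields, the required-link rule, and the `create_task` callback are hypothetical; `create_task` stands in for whatever actually files the ticket in Asana.

```python
from urllib.parse import urlparse

# Hypothetical rule: design tickets must link to a Figma file.
REQUIRED_LINK_HOSTS = {"design": "figma.com"}


def has_link_to(links, host):
    """Return True if any link points at host or one of its subdomains."""
    for link in links:
        name = urlparse(link).hostname or ""
        if name == host or name.endswith("." + host):
            return True
    return False


def gatekeep(ticket):
    """Return a list of problems; an empty list means the ticket may pass."""
    errors = []
    for field in ("title", "description", "team"):  # hypothetical fields
        if not ticket.get(field, "").strip():
            errors.append(f"missing {field}")
    host = REQUIRED_LINK_HOSTS.get(ticket.get("team"))
    if host and not has_link_to(ticket.get("links", []), host):
        errors.append(f"missing {host} link")
    return errors


def submit(ticket, create_task):
    """File the ticket only if it passes; always return the errors found."""
    errors = gatekeep(ticket)
    if not errors:
        create_task(ticket)  # hypothetical stand-in for the tracker call
    return errors


filed = []
ticket = {"title": "Banner", "description": "New event banner", "team": "design"}
print(submit(ticket, filed.append))  # ['missing figma.com link']
```

Returning every problem at once, rather than stopping at the first, lets the submitter fix the ticket in a single pass.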
Tustin: One of my favorites is our privacy and GRC analyst. He generates a ton of content, and it's extremely technical, but it becomes outdated quickly whenever a new policy is released, and it invalidates something he posted a while ago that he won’t think to update. Sales reaches out and lets him know that the content is now incorrect. Now he has his Claude agent. Anytime he posts something new, it scans every possible thing that's ever been posted within this domain, calls it out, opens up tickets, and assigns them to him to fix. Something he'd maybe do once a month is now running automatically every week.
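The scan-and-ticket loop can be sketched as follows, under the assumption that each post records which policy versions it cites. That metadata, the ticket shape, and the version comparison are hypothetical; in practice a model reading both posts would more likely decide whether they conflict, so the check is passed in as a function.

```python
def cites_older_version(new_post, old_post):
    """Hypothetical conflict check: old_post cites an earlier policy version."""
    return any(
        policy in old_post["policies"] and old_post["policies"][policy] < version
        for policy, version in new_post["policies"].items()
    )


def find_stale(new_post, archive, conflicts=cites_older_version):
    """Return one ticket per same-domain post that conflicts with new_post."""
    tickets = []
    for old in archive:
        if old["id"] == new_post["id"] or old["domain"] != new_post["domain"]:
            continue
        if conflicts(new_post, old):
            tickets.append({
                "title": f"Update post {old['id']} (superseded by {new_post['id']})",
                "assignee": new_post["author"],
            })
    return tickets


# Made-up sample posts; "policies" maps a policy name to the version cited.
archive = [
    {"id": 1, "domain": "privacy", "policies": {"retention": 1}},
    {"id": 2, "domain": "privacy", "policies": {"retention": 2}},
    {"id": 3, "domain": "sales", "policies": {"retention": 1}},
]
new_post = {"id": 4, "domain": "privacy", "author": "analyst", "policies": {"retention": 2}}
for item in find_stale(new_post, archive):
    print(item["title"])  # Update post 1 (superseded by 4)
```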
Klementowski: I have a DM triage that I run manually. It looks through all of my DMs: has Steve responded yet? Does he need to respond? If I need to respond, it will go and do research in my calendar and Google Drive and Notion, past call recordings, and Snowflake, and it will draft a response for me. Then I just go into Slack and hit send. Per run it probably saves me 30 minutes.
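A rough sketch of that triage flow: skip threads already answered, gather context, and draft without sending. The thread format, the question-mark heuristic, and the `sources` and `draft` callbacks are all hypothetical stand-ins for the connectors and the model call, not real Slack or Claude APIs.

```python
def needs_reply(thread, me):
    """Hypothetical heuristic: someone else spoke last and asked a question."""
    if not thread["messages"]:
        return False
    last = thread["messages"][-1]
    return last["sender"] != me and "?" in last["text"]


def triage(threads, me, sources, draft):
    """Return drafts keyed by thread id; nothing is sent automatically."""
    drafts = {}
    for thread in threads:
        if not needs_reply(thread, me):
            continue
        question = thread["messages"][-1]["text"]
        # Query every research source (calendar, docs, and so on) for context.
        context = {name: search(question) for name, search in sources.items()}
        drafts[thread["id"]] = draft(question, context)
    return drafts


# Made-up threads and stub callbacks.
threads = [
    {"id": "a", "messages": [{"sender": "kim", "text": "Free Tuesday?"}]},
    {"id": "b", "messages": [{"sender": "lee", "text": "Ready?"},
                             {"sender": "steve", "text": "Yes"}]},
]
sources = {"calendar": lambda question: "Tuesday is open"}
result = triage(threads, "steve", sources, lambda question, context: context["calendar"])
print(result)  # {'a': 'Tuesday is open'}
```

Stopping at a draft keeps the final send with the person, which matches the workflow Klementowski describes.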
Klementowski: People are going wild doing their own data analytics. It's this pent-up need for the ability to do data analysis. It's really helped scale our analytics team: they focus less on doing the analytics and more on how we provide people the data and the context around the data. Everyone in the company is doing self-service analytics now.

Give Claude access to your local files and let it complete tasks autonomously. Agentic capabilities for non-technical knowledge work.
Klementowski: We have a very strong data engineering team that has created a beautiful semantic layer over our go-to-market and enterprise data in Snowflake, which we connected directly to Claude. The data consists of 30 or 40 tables, all very well defined and documented. We have one schema per department, so we can control which tables different departments are getting, and we've implemented role-level security so people can't see data outside of their region.
We also have shared context on how to interpret the data: when we say monthly active users or ARR, what do we mean? We serve that as a Claude skill in every team plugin, so before anyone queries Snowflake, the skill fires and loads the context. We haven't quite cracked context management in Cowork yet, but it seems to be working pretty well.
It does present other challenges, like a proliferation of dashboards, and even with a great semantic layer the interpretation of data can be off. But directionally, if you can do self-service analytics and get something that helps point you in the right direction, that's amazing. That's a very hidden velocity gain for the company.
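The setup Klementowski outlines has three layers: shared metric definitions loaded first, table access per department, and rows limited by region. The sketch below simulates them with SQLite in place of Snowflake and a dict in place of the Claude skill. The glossary text, department mapping, table, and sample rows are hypothetical.

```python
import sqlite3

# Hypothetical shared context; a skill would serve this in the real setup.
GLOSSARY = {"ARR": "annual recurring revenue"}
# Hypothetical stand-in for one schema per department.
DEPARTMENT_TABLES = {"sales": {"accounts"}, "marketing": {"events"}}


def query(conn, user, table):
    """Load definitions, check table access, then return in-region rows."""
    context = dict(GLOSSARY)  # definitions are loaded before any query runs
    if table not in DEPARTMENT_TABLES.get(user["department"], set()):
        raise PermissionError(f"{user['department']} cannot read {table}")
    # The table name is safe to interpolate only because it was allow-listed.
    rows = conn.execute(
        f"SELECT * FROM {table} WHERE region = ?", (user["region"],)
    ).fetchall()
    return context, rows


conn = sqlite3.connect(":memory:")
conn.execute("CREATE TABLE accounts (name TEXT, region TEXT, arr INTEGER)")
conn.executemany(
    "INSERT INTO accounts VALUES (?, ?, ?)",
    [("Acme", "east", 120), ("Globex", "west", 80)],  # made-up rows
)
rep = {"department": "sales", "region": "east"}
print(query(conn, rep, "accounts")[1])  # [('Acme', 'east', 120)]
```

The checks live in application code here only to keep the example short. Enforcing them in the warehouse itself, for example with Snowflake grants and row access policies, means a query the agent writes cannot skip them.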
Tustin: The whole spectrum. Some people were already Claude users or using some sort of AI, so once we enabled it, there was a huge spike in users. The other group has been very interesting: it's a new tool and they don't trust it. We hosted 18 hours of livestreaming where people could come in whenever, and we just sat there and worked through problems. People worked with Claude live, and once they had the aha moment, it was, oh wow, I'm now prepped for my next call, and this is a big call.
People are finding it's not that it was never part of their job, but that they never had time to do that part of their job. Once people get to that point where they're like, now I'm creating things because I'm having fun, I think people are enjoying it a lot more.
Klementowski: Joe did an amazing full-day session, and the first section was a lot of reps who had never been in an agentic AI tool. So we have that cohort within the company, and we also have AI engineers who know ten times more than I can ever hope to know. It's super hard: how do you let AI fluent employees run while also bringing along the earlier adopters? That's one of the biggest challenges I think we'll continue to face in the next few months.
Klementowski: Claude Cowork is great for being a personal agent.
Tustin: There's different functionality that's required for some more teamwork, like a team agent. One thing I'm seeing often is that for folks who support executives, their agents produce a lot of work. What happens when that person goes on vacation and their laptop isn't open any longer? Maybe there's a graduation process that needs to take place for agents: from an agent one person uses to something the whole business can use without their help. Graduation is an earned process that uses traditional software engineering gates to make sure agents last.
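Tustin doesn't list the gates, so the four below are assumptions, chosen as common software engineering checks that also address the closed-laptop problem. The sketch shows graduation as an all-gates-must-pass check; the agent fields are hypothetical.

```python
# Assumed gates, not Cyera's actual criteria. Each maps a name to a check.
GATES = {
    "tests pass": lambda agent: agent["tests_passing"],
    "peer reviewed": lambda agent: agent["reviewed"],
    "runs off-laptop": lambda agent: agent["host"] != "laptop",
    "has backup owner": lambda agent: len(agent["owners"]) >= 2,
}


def failed_gates(agent):
    """Return the names of the gates the agent has not yet cleared."""
    return [name for name, check in GATES.items() if not check(agent)]


def can_graduate(agent):
    """An agent graduates to team use only when every gate passes."""
    return not failed_gates(agent)


# A made-up personal agent that still depends on one person's machine.
agent = {"tests_passing": True, "reviewed": True, "host": "laptop", "owners": ["sam"]}
print(failed_gates(agent))  # ['runs off-laptop', 'has backup owner']
```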
Tustin: Really make sure that leaders understand that learning these tools requires time, and that time is either going to come from the work bucket or the personal bucket. We want people to be really proficient at using AI, so we have to invest in enablement.
If you're worried about shadow AI, create a sandbox environment to test in. I don't think shadow AI is a bad metric. It shows you have innovative employees who see the possibilities in front of them.