Case study | Claude Platform

Decagon delivers white-glove customer service at scale with Claude

Industry: Software
Company size: Small
Product: Claude Platform
Location: North America

70% reduction in over-inferencing rates

98% positive developer feedback on AI comments

Decagon, a software platform that powers customer support, uses Claude to create AI agents that deliver hyper-personalized, 24/7 customer service. By integrating with existing ticketing systems and customer databases, Decagon allows enterprises across diverse industries to provide white-glove support at scale, handling everything from simple inquiries to complex processes that previously required human agents.

With Claude, Decagon:

  • Reduced over-inferencing rates by 70%
  • Powers support for both B2B and B2C companies across multiple industries, from consumer platforms like Eventbrite to business software like Rippling
  • Sees higher customer satisfaction due to Claude’s ability to follow complex instructions and policies exactly
  • Decreased its own customer support volume, freeing up time and resources for growing the business

Delivering AI-powered support that doesn’t feel like AI

Decagon addresses a critical challenge for enterprises: providing affordable, high-quality, personalized customer support. Traditional automated systems frustrate customers with irrelevant help articles or generic responses. As Ashwin Sreenivas, CTO and co-founder of Decagon, explains, “Most automated solutions either point you to a generic help article or give you a list of steps to follow. Even recent AI-powered tools feel impersonal and put the burden on the customer to do all the work. We saw an opportunity to create something that truly acts like a skilled support agent - understanding your specific situation and taking care of everything for you.”

Proven excellence in navigating business logic and enterprise security

After evaluating various AI models, Decagon selected Claude for its ability to digest and act on complex instructions and for its enterprise-grade security. “Claude is uniquely skilled at understanding and following intricate, multi-step processes with high accuracy,” says Sreenivas. “It can navigate the nuanced business logic of each company’s support processes, while catching potential errors before they happen.”

Flexible, reliable AI that customers use a million different ways

Thanks to Claude, Decagon’s customers are deploying AI agents that closely follow their policies and practices and faithfully represent their brand voice in every interaction. Substack, a self-publishing platform, uses agents to assist writers with platform-specific questions, troubleshoot publishing issues, and explain monetization options. Rippling, a back-office platform for small businesses, replaced its automated decision-tree logic with a Claude-powered agent that guides clients through complex HR and payroll processes while ensuring compliance with local regulations.

With Claude, end users resolve their issues without human intervention in most cases. Sreenivas explains, “It’s not just about answering questions - our AI agents actually complete tasks for customers. Rather than giving instructions for a refund, the agent checks your eligibility, processes the refund through the payment system, and handles all the steps a human agent would have done. From the customer’s perspective, it’s as good as talking to a skilled support representative.”
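
The refund flow Sreenivas describes (check eligibility first, then act through the payment system) might look roughly like this minimal sketch of an action an agent could trigger. It is not Decagon’s implementation, and it leaves out the model call entirely. The names (Order, FakePaymentSystem, handle_refund), the 30-day window, the $200 limit, and the hand-off to a human agent are all assumptions made for illustration.

```python
from dataclasses import dataclass, field

# Assumption: hypothetical policy values, not taken from Decagon or its customers.
REFUND_WINDOW_DAYS = 30
AUTO_REFUND_LIMIT_CENTS = 20_000


@dataclass
class Order:
    """Hypothetical record, as if read from a customer database."""
    order_id: str
    amount_cents: int
    days_since_purchase: int
    refunded: bool = False


@dataclass
class FakePaymentSystem:
    """Hypothetical in-memory stand-in for a real payment system."""
    refunds: list = field(default_factory=list)

    def refund(self, order: Order) -> None:
        # Record the refund and mark the order so it cannot be refunded twice.
        self.refunds.append((order.order_id, order.amount_cents))
        order.refunded = True


def handle_refund(order: Order, payments: FakePaymentSystem) -> str:
    """Hypothetical action: check eligibility, then complete the refund."""
    if order.refunded:
        return "already_refunded"
    if order.days_since_purchase > REFUND_WINDOW_DAYS:
        return "ineligible"
    if order.amount_cents > AUTO_REFUND_LIMIT_CENTS:
        # Assumption: large amounts are handed off to a human agent.
        return "escalated"
    payments.refund(order)
    return "refunded"


payments = FakePaymentSystem()
order = Order("A-1", amount_cents=4_500, days_since_purchase=3)
print(handle_refund(order, payments))  # prints "refunded"
print(handle_refund(order, payments))  # prints "already_refunded"
```

In this sketch, every policy check runs before the payment call, so the customer gets a completed refund rather than a list of steps, and an ineligible request never reaches the payment system.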

The future of personalized support across the customer journey

Decagon sees AI-powered support as the start of a broader revolution in customer experience. Sreenivas says, “We’re in the business of understanding how organizations want to interface with their customers. Once we understand that core DNA, we can help scale it across every touchpoint.” Beyond basic support, Decagon envisions AI agents that proactively guide customers to success, educate prospects, seamlessly handle sales qualification, and accelerate onboarding. By automating routine interactions, these AI solutions enable employees to focus on building relationships and growing the business.

Looking ahead, Sreenivas envisions a future of universal personalized service, saying, “For consumers, the impact will be transformative. Everyone will have access to hyper-personalized, on-demand support - even at 2AM on Christmas morning. For businesses, it’s a game-changer because they can finally give all customers a white-glove experience without breaking the bank. And for support agents, it’s a positive shift. They can move away from repetitive questions and focus on what humans excel at - building relationships and solving complex problems that require empathy and nuanced understanding.”

With Claude’s help, Decagon is working to make this vision a reality for businesses of all sizes across diverse industries. By combining Claude’s advanced capabilities with its own deep understanding of customer interactions, Decagon is not just improving support but transforming how businesses and customers connect, one conversation at a time.