Case study | Claude

Deepgram ships 4–10x more durable code with Claude

Industry: Software
Company size: Startup
Location: North America

4–10x durable code output

from regular and power Claude users vs. non-users in an internal cohort study

Minutes to triage customer incidents

compared to multi-day back-and-forths, with agents that verify their own diagnoses

Deepgram builds the speech models that let software hear and talk: real-time speech-to-text, text-to-speech, and a Voice Agent API with Claude built in. It also rebuilt its own engineering on Claude, end to end.

With Claude, Deepgram:

  • Produces 4–10x more durable code output among regular and power Claude users than non-users, per an internal cohort analysis
  • Cut customer incident triage from multi-day back-and-forth to minutes
  • Runs roughly 95% Claude-written code on its most productive engineering team
  • Documented 3–5x gains on team projects, with individuals reporting more than 2x on routine work
  • Migrated the entire company to Claude Enterprise with SSO, centrally managed compliance, and organization-scoped MCP allowlists
  • Replaced roughly 80% of its legacy research stack with a new agent-native environment

The challenge

A product surface outgrowing human-speed workflows

Deepgram’s engineering surface is enormous: inference, APIs, SDKs, billing, integrations, infrastructure, and apps. Traditional workflows couldn’t cover it fast enough. “Our competitors and startups we haven’t even heard of yet are building AI-native now, and the cost of code generation is approaching zero,” said Kris Efland, Deepgram’s VP of Engineering. “If we don’t ship it, someone else does, and customers follow whoever ships.”

Incident triage showed the cost most plainly. When a customer reported a spike in text-to-speech errors, a Deepgram engineer pulled logs and metrics by hand, pieced them together, and wrote a response, often over a multi-day back-and-forth. The data lived in five places, and the engineer fielding the report wasn’t always the one who owned the affected service.

Claude adoption, meanwhile, was outrunning any official plan: engineers moved from personal API keys to out-of-pocket Claude Max subscriptions. “If your best people are paying out of pocket to get around your limits, you’ve already lost more than the license would’ve cost,” Efland said.

The solution

A bake-off, a cohort study, and a hard cutover to Enterprise

The conclusion was stark: rebuild as an agentic company or get out-shipped. Deepgram calls the rebuild DG2, and it started with data: a real-world bake-off of Claude Code against other coding agents. What mattered most was raw model quality on Deepgram’s Rust, Python, and infrastructure-as-code codebases, fit with existing internal tools, an agent’s ability to verify its own work, and zero-friction access for every engineer. “The model is just better, full stop,” said one of Deepgram’s power users after Claude Opus 4.6 arrived. “Everything else is moot.”

An internal analysis grouped developers by Claude usage and tracked how often code was later replaced; code that stayed in the codebase counted as durable. Regular and power Claude users produced durable code at roughly 4–10x the rate of non-users, while the heaviest use came with about 9x higher churn. Deepgram therefore set test-coverage standards for Claude-generated code higher, not lower.
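
Deepgram’s exact methodology isn’t spelled out, but one way to compute this kind of metric is sketched here. It assumes code is measured in lines and normalized per developer; the Change fields, the cohort_metrics helper, and the sample numbers are all hypothetical and do not reflect the study’s data.

```python
from collections import Counter
from dataclasses import dataclass


@dataclass(frozen=True)
class Change:
    """One merged change. Field names are hypothetical."""
    author: str
    lines_added: int
    lines_replaced: int  # added lines that were later rewritten or deleted


def cohort_metrics(changes, cohort_of):
    """Return {cohort: (durable lines, churned lines)}, each per developer.

    Assumption: lines per developer is the unit of comparison.
    """
    headcount = Counter(cohort_of.values())
    durable, churned = Counter(), Counter()
    for change in changes:
        cohort = cohort_of[change.author]
        # Lines that stayed in the codebase count as durable.
        durable[cohort] += change.lines_added - change.lines_replaced
        churned[cohort] += change.lines_replaced
    return {c: (durable[c] / n, churned[c] / n) for c, n in headcount.items()}


# Made-up sample data, for illustration only.
cohort_of = {"ana": "non-user", "ben": "power"}
changes = [Change("ana", 100, 10), Change("ben", 300, 60)]
print(cohort_metrics(changes, cohort_of))
# {'non-user': (90.0, 10.0), 'power': (240.0, 60.0)}
```

Tracking both numbers matters because they can rise together: a cohort that writes far more code can keep more of it and discard more of it at the same time.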

Formalizing engineer access meant a hard cutover to Claude Enterprise in mid-2026. Deepgram handles customer data under HIPAA, SOC 2, GDPR, PCI-DSS, and CCPA, so it requires Enterprise licenses where training is off by default and not changeable by users. Retention, tool permissions, and MCP allowlists are centrally managed; new-hire accounts are auto-issued before day one.

The commitment outlasts any single release. “Claude is the only frontier model where the surrounding system is good enough that we’ve reshaped our own infrastructure around it,” Efland said. Deepgram open-sourced a terminal API so agents could drive terminal I/O directly, changing its tooling to suit the agent rather than the reverse. Code review runs through Claude on rubrics that encode where each project sits in its lifecycle, with explicit instructions not to block on nits while staying alert to security issues. Claude also runs in Slack for ambient briefings and standup recall. “The differentiator is the ecosystem with Claude Code, Cowork, MCP, skills, and subagents,” Efland said. “These create so much more value than any single model’s ceiling. That’s a depth of integration we haven’t reached with any other provider.”
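
Deepgram gives its review rubrics to Claude as instructions; the policy behind a lifecycle-aware rubric can also be sketched as code. In this minimal version, the stage names, finding categories, and triage_review helper are hypothetical, and treating every security finding as blocking is an assumption.

```python
from dataclasses import dataclass

# Hypothetical stages and categories. "security" blocks at every stage
# (an assumption); "nit" appears in no set, so it never blocks.
BLOCKING_BY_STAGE = {
    "prototype": {"security"},
    "beta": {"security", "correctness"},
    "production": {"security", "correctness", "test-coverage"},
}


@dataclass(frozen=True)
class Finding:
    category: str
    message: str


def triage_review(findings, stage):
    """Split review findings into (blocking, advisory) for a lifecycle stage."""
    blocking_categories = BLOCKING_BY_STAGE[stage]
    blocking = [f for f in findings if f.category in blocking_categories]
    advisory = [f for f in findings if f.category not in blocking_categories]
    return blocking, advisory


findings = [
    Finding("nit", "rename variable"),
    Finding("security", "token written to logs"),
    Finding("test-coverage", "no test for retry path"),
]
blocking, advisory = triage_review(findings, "prototype")
print([f.category for f in blocking])  # ['security']
```

The same findings produce a stricter gate at the production stage, where the missing test would block as well.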

Solve a problem once, ship it as a skill

The default engineering loop runs through Claude Code: start in plan mode, iterate until it’s right, then let Claude execute and verify. Claude Code connects over the Model Context Protocol (MCP) to the systems engineers already live in, from Slack and Asana to GitHub and Grafana, and drives daily CLI work. All of it runs on a CLAUDE.md file and a few slash commands. “A tight setup beats elaborate configs all day long,” Efland explained.
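
The shape of that loop (plan, iterate, execute, verify) can be sketched as plain control flow. This is not Claude Code’s API: propose, review, execute, and verify are hypothetical callbacks standing in for the agent, the engineer, and the test suite, and the round limit is an assumption.

```python
def plan_execute_verify(task, propose, review, execute, verify, max_rounds=5):
    """All callbacks are hypothetical. review/verify return None on success,
    or a message describing what to fix."""
    # Phase 1: revise the plan until the reviewer has no more feedback.
    feedback = None
    for _ in range(max_rounds):
        plan = propose(task, feedback)
        feedback = review(plan)
        if feedback is None:
            break
    else:
        raise RuntimeError("no plan approved")

    # Phase 2: execute the approved plan, feeding failures into the next attempt.
    failure = None
    for _ in range(max_rounds):
        result = execute(plan, failure)
        failure = verify(result)
        if failure is None:
            return result
    raise RuntimeError("verification kept failing")


# Stub callbacks: the first plan is rejected for lacking tests.
outcome = plan_execute_verify(
    "fix retry bug",
    propose=lambda task, fb: task if fb is None else f"{task}, {fb}",
    review=lambda plan: None if "tests" in plan else "add tests",
    execute=lambda plan, failure: f"done: {plan}",
    verify=lambda result: None,
)
print(outcome)  # done: fix retry bug, add tests
```

Nothing is executed until the plan is approved, which keeps the cheapest corrections at the start of the loop.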

When a solution is reusable, it becomes a SKILL.md in the shared deepgram/agents repository for the whole company to use and improve. Non-coding work runs the same way: Slack messages become Asana tickets or incident investigations.
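
A SKILL.md file pairs YAML frontmatter (a name and a description) with Markdown instructions. A minimal sketch of scaffolding one follows; the write_skill helper, the skills/ directory layout, and the sample skill are hypothetical, not the contents of deepgram/agents.

```python
import json
import re
import tempfile
from pathlib import Path


def write_skill(repo_root, name, description, steps):
    """Hypothetical helper: write <repo_root>/skills/<name>/SKILL.md."""
    if not re.fullmatch(r"[a-z0-9]+(-[a-z0-9]+)*", name):
        raise ValueError("use lowercase words separated by hyphens")
    body = "\n".join(f"{i}. {step}" for i, step in enumerate(steps, start=1))
    # json.dumps quotes the description so colons don't break the YAML.
    text = (
        f"---\nname: {name}\ndescription: {json.dumps(description)}\n---\n\n"
        f"{body}\n"
    )
    path = Path(repo_root) / "skills" / name / "SKILL.md"  # assumed layout
    path.parent.mkdir(parents=True, exist_ok=True)
    path.write_text(text, encoding="utf-8")
    return path


with tempfile.TemporaryDirectory() as root:
    skill_path = write_skill(
        root,
        "slack-to-ticket",  # made-up example skill
        "Use when a Slack thread should become an Asana ticket.",
        ["Summarize the thread.", "Draft the ticket.", "Ask before filing."],
    )
    skill_text = skill_path.read_text(encoding="utf-8")
print(skill_text)
```

The description deserves the most care, since it tells the agent when the skill applies.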

Underneath, Opus, which is better at tool use, handles heavy coding and reasoning, while Haiku covers high-volume automation. Claude shows up on the product side too: the Voice Agent API pairs Deepgram’s own Nova, Flux, and Aura voice models with Claude as the reasoning step (Sonnet on the Advanced tier, Haiku on Standard), with end-to-end latency under about 700ms.
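
A single voice turn with tier-based model selection might look roughly like this. The sketch is not the Voice Agent API: transcribe, reason, and synthesize are hypothetical callbacks, the model labels are family names rather than real model IDs, and running the stages one after another is a simplifying assumption.

```python
import time

# Tier mapping from the case study; labels are family names, not model IDs.
REASONING_MODEL = {"advanced": "sonnet", "standard": "haiku"}
LATENCY_BUDGET_MS = 700  # approximate end-to-end figure


def voice_turn(audio, tier, transcribe, reason, synthesize):
    """Run one turn; return (speech, whether it finished within the budget).

    Assumption: stages run sequentially. All three callbacks are hypothetical.
    """
    start = time.perf_counter()
    text = transcribe(audio)                     # speech-to-text
    reply = reason(REASONING_MODEL[tier], text)  # Claude reasoning step
    speech = synthesize(reply)                   # text-to-speech
    elapsed_ms = (time.perf_counter() - start) * 1000
    return speech, elapsed_ms < LATENCY_BUDGET_MS


# Stubs that pass bytes and text through, tagging which model was chosen.
speech, in_budget = voice_turn(
    b"hello",
    "standard",
    transcribe=lambda audio: audio.decode(),
    reason=lambda model, text: f"{model}: {text}",
    synthesize=lambda reply: reply.encode(),
)
print(speech)  # b'haiku: hello'
```

All three stages share one latency budget, so time spent in the reasoning step leaves less for the speech models.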

Multi-agent support for customers

One engineer, Jake, built Deephive, an in-house multi-agent support system, using Claude Code. A central Opus-class agent reads a problem and spawns parallel, read-only Sonnet-class workers that pull context from Slack, DevRev, Notion, GitHub, and Asana, then synthesize a diagnosis and draft internal handoffs and customer replies. Anything sent or changed needs human approval. Deepgram supports its top accounts this way, Anthropic among them, moving from root cause to pull request in hours and to GPU-spec recommendations in minutes.
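
The pattern here is parallel fan-out with a human gate on side effects. A minimal sketch, not Deephive’s code: the worker is a stub in place of a model call, the function names are hypothetical, and merging the notes in one central step is an assumption.

```python
import asyncio

SOURCES = ["Slack", "DevRev", "Notion", "GitHub", "Asana"]


async def read_only_worker(source, problem):
    """Hypothetical worker: returns notes and is given no way to write."""
    await asyncio.sleep(0)  # stands in for a model call plus a lookup
    return f"{source}: context for {problem}"


async def draft_reply(problem):
    """Fan out to one worker per source, then merge their notes (assumed step)."""
    notes = await asyncio.gather(
        *(read_only_worker(source, problem) for source in SOURCES)
    )
    return "\n".join([f"Draft diagnosis: {problem}", *notes])


async def handle(problem, approve, send):
    """Send the draft only if the human approval callback accepts it."""
    draft = await draft_reply(problem)
    if not approve(draft):
        return False
    send(draft)  # the only side effect, reachable only after approval
    return True


outbox = []
sent = asyncio.run(handle("TTS errors", approve=lambda d: False, send=outbox.append))
print(sent, outbox)  # False []
```

Because the workers never receive the send callback, the approval check is the only path to a customer-visible action.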

The clearest moment came when a customer reported a sustained text-to-speech degradation. A Deepgram engineer pointed the incident-response skill (Claude Code with Loki and Prometheus access) at the problem. It came back with the correct diagnosis (a low-baseline server-side stream error, not an outage) and the exact client-side fix (reconnect-on-1011), correcting the engineer’s earlier guess. The reply went out signed “Sent using Claude.”
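
Assuming 1011 refers to the WebSocket close code a server sends when it hits an unexpected condition (RFC 6455), a reconnect-on-1011 fix could be sketched as follows. StreamClosed and run_session are hypothetical stand-ins for a real client library, and the retry limit and exponential backoff are assumptions rather than the fix Deepgram sent.

```python
import time

SERVER_ERROR = 1011  # assumed to be the WebSocket close code


class StreamClosed(Exception):
    """Hypothetical exception carrying the close code."""

    def __init__(self, code):
        super().__init__(f"stream closed with code {code}")
        self.code = code


def run_with_reconnect(run_session, max_retries=5, base_delay=0.5, sleep=time.sleep):
    """Call run_session(), reconnecting only when it closes with 1011."""
    for attempt in range(max_retries + 1):
        try:
            return run_session()  # opens a new connection on each call
        except StreamClosed as exc:
            # Re-raise other close codes, or 1011 once retries are used up.
            if exc.code != SERVER_ERROR or attempt == max_retries:
                raise
            sleep(base_delay * 2**attempt)  # assumed exponential backoff


# Simulated stream: fails twice with 1011, then succeeds.
close_codes = iter([1011, 1011, None])


def flaky_session():
    code = next(close_codes)
    if code is not None:
        raise StreamClosed(code)
    return "audio"


delays = []
result = run_with_reconnect(flaky_session, sleep=delays.append)
print(result, delays)  # audio [0.5, 1.0]
```

Retrying only on 1011 absorbs occasional server-side errors without hiding failures that a reconnect would not fix.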

“Getting ‘water through pipes’ is easy now,” Efland said. “Getting all the bugs out still requires reading the code.” Every production change carries human sign-off; every deliverable has one responsible human.


The outcome

Shifting from writing to validating code

With Claude built into daily engineering, regular and power Claude users now produce 4–10x the durable code of non-users, and incident triage that once took multiple days now returns verified root causes in minutes.

Deepgram’s restaurant and drive-thru team, its most productive group, runs roughly 95% Claude-written code; one new hire shipped 40+ substantial pull requests in six weeks. Company-wide, new hires onboard in hours and days, not weeks. The research team replaced roughly 80% of its legacy stack with an agent-native environment; porting models to new hardware is now routine. Non-engineers stand up tools too, from ops reconciliations to MVP apps in days, and recruiting uses Claude Code for its applicant surge. Together, these workflows run on the same skills and MCP infrastructure, expanding Deepgram’s capacity to build and support its voice AI products across engineering, research, and customer support.

Cheap code generation moved the constraint to validation, so Deepgram writes more tests, not fewer, and engineering shifts from writing code to defining behavior and reviewing results. “The future is agents driving not just code authoring but infrastructure, deployment, testing, and support triage,” Efland said, “with humans in the loop to defend product integrity as non-negotiable.”
