Case study | Claude Code

Inside Delight.ai’s AI/ML team: Building internal tools with Claude Code

Industry: Software
Company size: Startup
Product: Claude Code
Partner: AWS
Location: North America

1 week → 1–2 days: time to fix and redeploy a production AI agent issue

Every customer deployment regression-tested through Claude Code-built internal tooling

Delight.ai builds AI agents for customer support on top of Sendbird’s messaging, voice, and video infrastructure, which handles 7 billion monthly conversations for enterprise companies. With Claude as its primary model, Delight.ai’s AI concierge resolves complex, high-stakes interactions that previously needed human escalation, across retail, travel, B2B SaaS, and marketplaces.

We sat down with Clara Park, a software engineer on Sendbird’s AI/ML team. Using Claude Code, she builds the internal tooling that gets every customer’s agent ready for production.

Anthropic: For people who aren’t familiar with Delight AI, what does the product do, and where does Claude Code fit into your team’s work?

Clara Park, Sendbird: We deploy AI agents for companies like Mixpanel and on-demand services across retail and travel, handling high-volume conversations around subscription changes, order support, and the kinds of edge cases that used to get escalated to a human. Claude is one of the primary models powering those agents. On the AI/ML team, Claude Code is also what we use to build the internal tooling that gets every Delight AI deployment ready for production. We’ve essentially built our whole debugging and regression testing workflow on Claude Code. It lets us test agents at scale and catch issues before they reach customers, which we couldn’t really do before.

Anthropic: After Claude Code, the time to fix a production AI agent issue dropped from about a week to one or two days. Walk us through what changed.

Park: AI agent conversations are never perfect, and errors like wrong pricing or incorrect legal language would demand an immediate fix. After an agent goes into production, it used to take us about a week to fix issues, test, and deploy. Now it takes just one or two days max. The week was mostly manual work. Every AI engineer had their own Python notebook for generating test conversations and labeling them, which was inefficient. After we integrated everything into one tool all the engineers use, the time dropped. If we see a conversation in production with issues now, we can fix it directly.

Since adopting Claude Code in November, our weekly pull request creation and PR merge counts have roughly doubled. In early November, we had around 700 PRs created and 600 merged per week; by May, we were closer to 1.6K PRs created and 1.3K merged per week. This also aligns with our Claude Code token usage growth.
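
As a quick check on “roughly doubled,” the weekly figures Park cites can be turned into growth ratios. The inputs are her approximate counts, and the symbols g_created and g_merged are introduced here only for illustration.

```latex
% Inputs are the approximate weekly counts quoted above; g is an illustrative symbol.
\[
g_{\text{created}} = \frac{1600}{700} \approx 2.29,
\qquad
g_{\text{merged}} = \frac{1300}{600} \approx 2.17
\]
```

Both ratios land slightly above 2, though the inputs are rounded, so the decimals are only indicative.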

Anthropic: How has Delight.ai’s approach to AI evolved to get to where you are now?

Park: Early on, our agents were plain RAG chatbots. Then the industry moved into a deflection era, where the goal was keeping tickets away from human agents, with AI resolving the simple ones. As models got better at tool calling, longer context, and reasoning through multi-step problems, our agents evolved to covering the full lifecycle of a request. For example, a customer comes in to change their plan, realizes they were overcharged last month, and wants to update their payment method. The agent handles all three in one conversation.

Anthropic: You’re running a multi-model architecture. How do you decide which model handles what?

Park: Different tasks have different criteria. During support conversations, we run safeguards against prompt injection, like someone falsely claiming a paid membership is free, for example. After the conversation ends, we run a separate analytics pass: classifying topics, analyzing sentiment, and checking for hallucinations.
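
A minimal sketch of that two-phase split, with one check that runs on each message and one pass that runs after the conversation ends. The price table, function names, and keyword rules are hypothetical stand-ins for what would likely be model calls in production; none of this is Delight.ai’s code.

```python
import re
from typing import Optional

# Hypothetical source of truth for plan prices (illustrative values only).
PLAN_PRICES = {"basic": 0.0, "premium": 19.99}


def inline_guard(message: str) -> Optional[str]:
    """Runs during the conversation: flag claims that a paid plan is free."""
    text = message.lower()
    for plan, price in PLAN_PRICES.items():
        if price > 0 and re.search(rf"\b{re.escape(plan)}\b.*\bfree\b", text):
            return f"false_price_claim:{plan}"
    return None


def analyze(turns: list[tuple[str, str]]) -> dict:
    """Runs after the conversation: topic, sentiment, and a grounding check."""
    customer = " ".join(text.lower() for role, text in turns if role == "customer")
    agent = " ".join(text for role, text in turns if role == "agent")
    quoted = {float(p) for p in re.findall(r"\$(\d+(?:\.\d{2})?)", agent)}
    return {
        # Keyword rules are assumptions standing in for classifier models.
        "topic": "billing" if "charge" in customer else "other",
        "sentiment": "negative" if "upset" in customer else "neutral",
        # Any price the agent quoted that is not in the table is suspect.
        "ungrounded_prices": sorted(quoted - set(PLAN_PRICES.values())),
    }


turns = [
    ("customer", "I was told Premium is free, so why the charge?"),
    ("agent", "Premium costs $9.99 per month."),
]
flag = inline_guard(turns[0][1])
report = analyze(turns)
print(flag)  # false_price_claim:premium
print(report["ungrounded_prices"])  # [9.99]
```

The guard sits on the path of every reply, so it has to be cheap, while the analytics pass sees the whole transcript and can take its time.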

The tradeoffs shift depending on the task. Summary generation needs to be fast. Hallucination detection can afford to be slower, but accuracy matters more there. We maintain an internal test set built from real examples of the behaviors we care about: hallucinations, out-of-scope handling, and intent classification edge cases. Whichever model performs best on a given task is what we use.
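
One way to express that selection rule, as a sketch: give each task a latency budget, then take the most accurate model that fits it. The budget mechanism, model names, and every number below are assumptions for illustration, not Delight.ai’s results.

```python
from dataclasses import dataclass


@dataclass(frozen=True)
class EvalResult:
    """One model's score on one task from an internal test set (hypothetical)."""
    model: str
    task: str
    accuracy: float
    p95_latency_s: float


# Assumed budgets: summaries must be fast, hallucination checks may be slow.
LATENCY_BUDGET_S = {"summary": 2.0, "hallucination_check": 30.0}


def pick_model(task: str, results: list[EvalResult]) -> str:
    """Return the most accurate model within the task's latency budget."""
    eligible = [
        r for r in results
        if r.task == task and r.p95_latency_s <= LATENCY_BUDGET_S[task]
    ]
    if not eligible:
        raise ValueError(f"no model meets the latency budget for {task}")
    # Ties on accuracy go to the lower-latency model.
    return max(eligible, key=lambda r: (r.accuracy, -r.p95_latency_s)).model


# Placeholder numbers, not measurements.
results = [
    EvalResult("fast-model", "summary", 0.90, 1.2),
    EvalResult("large-model", "summary", 0.93, 6.0),
    EvalResult("fast-model", "hallucination_check", 0.81, 1.5),
    EvalResult("large-model", "hallucination_check", 0.94, 8.0),
]
print(pick_model("summary", results))  # fast-model
print(pick_model("hallucination_check", results))  # large-model
```

With a rule like this, “best” is defined per task, so the same test set can send different tasks to different models.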

Anthropic: You’ve built a system that clusters issues from production conversations and surfaces AI suggestions to customers about what to fix. Why Claude Opus for that work?

Park: Analyzing production conversations is genuinely complex work. As an engineering team, we cluster issues by topic across thousands of conversations, then generate suggested fixes. Not one-off patches, but general improvements the customer can act on. That output goes directly to the customer, so it has to be right. We tested lower-cost models first. They produced repetitive labels and kept surfacing minor issues while missing the critical ones. For a multi-step pipeline like that (cluster, synthesize, recommend) where the result is what the customer sees and acts on, we needed a model that could hold the whole thing together. That’s why we use Opus 4.8.
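
A rough outline of a cluster, synthesize, recommend pipeline. For simplicity it groups issues by a pre-assigned topic label instead of doing real clustering, and it assumes a 1 to 3 severity score; those choices, all names, and the write_fix callback (a stand-in for a model call) are hypothetical.

```python
from collections import defaultdict
from dataclasses import dataclass
from typing import Callable


@dataclass(frozen=True)
class Issue:
    conversation_id: str
    topic: str  # assumed to be labeled upstream
    severity: int  # assumed scale: 1 (minor) to 3 (critical)


@dataclass(frozen=True)
class Summary:
    topic: str
    count: int
    max_severity: int


def cluster(issues: list[Issue]) -> dict[str, list[Issue]]:
    """Group issues that share a topic label."""
    groups: dict[str, list[Issue]] = defaultdict(list)
    for issue in issues:
        groups[issue.topic].append(issue)
    return dict(groups)


def synthesize(groups: dict[str, list[Issue]]) -> list[Summary]:
    """Reduce each group to its size and worst severity."""
    return [
        Summary(topic, len(members), max(m.severity for m in members))
        for topic, members in groups.items()
    ]


def recommend(summaries: list[Summary], write_fix: Callable[[Summary], str]) -> list[str]:
    """Emit one general fix per topic, most severe first, then most frequent."""
    ranked = sorted(summaries, key=lambda s: (s.max_severity, s.count), reverse=True)
    return [write_fix(s) for s in ranked]


# Made-up issues for illustration.
issues = [
    Issue("c1", "greeting tone", 1),
    Issue("c2", "greeting tone", 1),
    Issue("c3", "greeting tone", 1),
    Issue("c4", "wrong pricing", 3),
]
# The lambda is a placeholder for the model that would draft the suggestion.
fixes = recommend(synthesize(cluster(issues)), lambda s: f"Review {s.topic} (seen {s.count}x)")
print(fixes[0])  # Review wrong pricing (seen 1x)
```

Ranking by severity before frequency keeps a rare critical issue from being buried under common minor ones, but only if the upstream labels and severities are right, which is where model quality matters.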

Anthropic: Walk us through the internal tooling your team has built with Claude Code.

Park: The first is a conversation debugger. When an agent has a problem in production, the tool fetches the conversation log, surfaces the system prompt, and shows us expected versus actual behavior side by side. We run that analysis through Opus to pinpoint where to fix it. The second is our regression testing tool. You give it a user persona and a scenario to test, and it automatically generates conversations and runs them at scale. We use it to validate every customer’s agent before it goes into production. After that, the customer’s own QA team runs through it and gives us the go-ahead to ship.
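
A minimal sketch of a persona-and-scenario regression harness, assuming a simulated user and the agent under test can both be treated as plain functions. The Case fields, the substring pass check, and the two stubs are hypothetical; a real tool would presumably call models for both roles and for grading.

```python
from concurrent.futures import ThreadPoolExecutor
from dataclasses import dataclass
from typing import Callable

History = list[tuple[str, str]]  # (role, text) pairs


@dataclass(frozen=True)
class Case:
    persona: str
    scenario: str
    expected: str  # assumed check: text the agent must mention


@dataclass(frozen=True)
class Result:
    case: Case
    passed: bool
    actual: str  # all agent replies, kept for expected-versus-actual review


Agent = Callable[[History], str]
User = Callable[[Case, History], str]


def run_case(case: Case, agent: Agent, user: User, turns: int = 2) -> Result:
    """Generate one conversation by alternating user and agent turns."""
    history: History = []
    for _ in range(turns):
        history.append(("user", user(case, history)))
        history.append(("agent", agent(history)))
    replies = " ".join(text for role, text in history if role == "agent")
    return Result(case, case.expected.lower() in replies.lower(), replies)


def run_suite(cases: list[Case], agent: Agent, user: User) -> list[Result]:
    """Run cases concurrently; results keep the input order."""
    with ThreadPoolExecutor(max_workers=8) as pool:
        return list(pool.map(lambda c: run_case(c, agent, user), cases))


def stub_user(case: Case, history: History) -> str:
    # Hypothetical stand-in for a model playing the persona.
    return "Thanks." if history else f"I am {case.persona}. {case.scenario}"


def stub_agent(history: History) -> str:
    # Hypothetical agent that only knows how to talk about refunds.
    if "refund" in history[-1][1].lower():
        return "I can start a refund for you."
    return "How else can I help?"


suite = run_suite(
    [
        Case("a frequent traveler", "I need a refund.", "refund"),
        Case("a new subscriber", "I want to change my plan.", "plan"),
    ],
    stub_agent,
    stub_user,
)
print([r.passed for r in suite])  # [True, False]
```

Threads suit this shape of work because each case would spend most of its time waiting on network calls.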

Anthropic: Beyond the tools, how has Claude Code changed your day-to-day as an engineer?

Park: Volume, mostly. Before, I could get through one or two tickets a day. Now I can hand something off to Claude Code, step away, and come back when it’s done. It’s also changed how I approach architectural decisions. I used to take those straight to my manager or a senior engineer. Now I work through them with Claude Code first and come to the conversation with options already on the table. That’s been genuinely useful.

Anthropic: What does Delight.ai’s infrastructure look like behind the scenes?

Park: We run Claude on Amazon Bedrock and the direct Anthropic API as peer routes. An internal proxy picks between them per request based on real-time latency, error rates, and capacity. Whichever path is responding faster and cleaner gets the request. Rate limit errors are critical for us: customers buy an AI agent specifically because they want 24/7 support, so any gap there is a product failure.
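
A single-threaded sketch of per-request routing with failover, assuming latency and error rate are tracked as exponentially weighted moving averages. The scoring formula, constants, RateLimited exception, and route stubs are hypothetical and do not reflect Delight.ai’s proxy or either provider’s SDK.

```python
import time
from dataclasses import dataclass
from typing import Callable

ALPHA = 0.2  # assumed smoothing factor for the moving averages
ERROR_PENALTY = 10.0  # assumed weight of errors relative to latency


class RateLimited(Exception):
    """Hypothetical error that a route raises when it is throttled."""


@dataclass
class Route:
    name: str
    call: Callable[[str], str]  # stand-in for a provider client
    capacity: int
    latency_s: float
    error_rate: float = 0.0
    in_flight: int = 0

    def score(self) -> float:
        """Lower is better: latency inflated by the recent error rate."""
        return self.latency_s * (1 + ERROR_PENALTY * self.error_rate)

    def record_success(self, elapsed_s: float) -> None:
        self.latency_s += ALPHA * (elapsed_s - self.latency_s)
        self.error_rate *= 1 - ALPHA

    def record_error(self) -> None:
        # Latency is left alone so fast failures do not look like fast service.
        self.error_rate += ALPHA * (1 - self.error_rate)


def send(prompt: str, routes: list[Route]) -> tuple[str, str]:
    """Try routes with spare capacity, best score first, until one succeeds."""
    available = [r for r in routes if r.in_flight < r.capacity]
    for route in sorted(available, key=Route.score):
        start = time.monotonic()
        route.in_flight += 1
        try:
            reply = route.call(prompt)
        except RateLimited:
            route.record_error()
            continue
        finally:
            route.in_flight -= 1
        route.record_success(time.monotonic() - start)
        return route.name, reply
    raise RuntimeError("no route could serve the request")


def throttled(prompt: str) -> str:
    raise RateLimited()


# Placeholder routes and starting latencies.
bedrock = Route("bedrock", throttled, capacity=10, latency_s=0.8)
direct = Route("anthropic_api", lambda p: f"echo: {p}", capacity=10, latency_s=1.0)
served_by, reply = send("hi", [bedrock, direct])
print(served_by)  # anthropic_api
```

Here the initially faster route is throttled, so the request falls through to the other one and the caller never sees the error. A production version would also need locking around the counters and periodic probes so that a penalized route can recover its score.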

Bedrock is valuable because it gives us additional enterprise-ready infrastructure, regional flexibility, compliance alignment for some customers, and another capacity path for reliability.

Running both paths improves reliability in two ways. It gives us provider-level redundancy, so a slowdown or throttling event on one route doesn’t automatically reach the customer. And it gives us more regional and infrastructure flexibility than running on a single path. On the integration side, once a model is set up, adding a new version is straightforward. We update the model name, set parameters for new features like extended thinking, and we’re running.
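
The redundancy argument can be sketched numerically. Let a_1 and a_2 be the probabilities that each route can serve a request, and assume their failures are independent; the symbols, the independence assumption, and the 0.99 values are all illustrative, not reported figures.

```latex
% Assumption: the two routes fail independently; 0.99 is a placeholder value.
\[
A = 1 - (1 - a_1)(1 - a_2)
\]
\[
a_1 = a_2 = 0.99 \;\Rightarrow\; A = 1 - (0.01)(0.01) = 0.9999
\]
```

A request fails only when both routes fail. If outages on the two routes tend to coincide, the real gain would be smaller than this figure suggests.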

Anthropic: Has the Claude Platform shipped any capabilities recently that impressed you?

Park: The advisor tool in Claude launched last month. A faster, cheaper model handles the work from start to finish. When it hits something too complex to figure out on its own, it pauses, consults Opus, gets a plan or a correction, and keeps going. Opus only steps in at the hard moments, not for every response.

That was exactly what we were trying to build ourselves. For lighter tasks, you don’t need Opus on every turn. But for genuinely complex queries, you need that reasoning power, and we wanted a system that could tell the difference automatically. It solves the exact problem we were going after.
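
A minimal sketch of the control flow Park describes, not the advisor tool’s actual API. It assumes the cheaper model can signal when it is stuck; the Step type, the executor and advisor callables, and the stub logic are all hypothetical.

```python
from dataclasses import dataclass
from typing import Callable, Optional


@dataclass(frozen=True)
class Step:
    output: str
    needs_help: bool  # assumed signal that the cheaper model is stuck


Executor = Callable[[str, Optional[str]], Step]  # (subtask, advice) -> Step
Advisor = Callable[[str, list[str]], str]  # (subtask, work so far) -> advice


def run_with_advisor(
    subtasks: list[str], executor: Executor, advisor: Advisor
) -> tuple[list[str], int]:
    """The executor does every subtask; the advisor only supplies guidance."""
    outputs: list[str] = []
    consults = 0
    for subtask in subtasks:
        step = executor(subtask, None)
        if step.needs_help:
            advice = advisor(subtask, outputs)
            consults += 1
            step = executor(subtask, advice)  # retry once with the plan
        outputs.append(step.output)
    return outputs, consults


def cheap_model(subtask: str, advice: Optional[str]) -> Step:
    # Stub: treats overcharge disputes as too hard without advice.
    if "overcharge" in subtask and advice is None:
        return Step("", needs_help=True)
    suffix = f" using plan: {advice}" if advice else ""
    return Step(f"done {subtask}{suffix}", needs_help=False)


def strong_model(subtask: str, work_so_far: list[str]) -> str:
    # Stub for the larger model, which returns a plan rather than the answer.
    return "compare invoice to plan price"


outputs, consults = run_with_advisor(
    ["change plan", "review overcharge", "update payment method"],
    cheap_model,
    strong_model,
)
print(consults)  # 1
```

Only one of the three subtasks triggers a consultation, so the cost of the stronger model scales with the number of hard moments rather than the number of turns.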

Anthropic: What’s next? Where is the team taking this?

Park: The biggest is what we call Zero-Touch Improvement, which is really AI improving AI: the agent learns continuously, customers can see what’s going wrong and why, and fixes happen without a human in the loop. Today they have to come to us to diagnose and deploy a fix. We want them to own that themselves.

Voice is the other push, where latency isn’t just a metric, it’s the product. A small delay breaks the feeling of a real conversation.

Finally, there’s memory. Most agents in the market still start every conversation from zero. When a customer comes back, the agent should already know their history and what’s been resolved. That’s the shift from a support interaction to a relationship with the brand.
