Case study | Claude Platform

How Delivery Hero’s agent merges 100+ pull requests a day with Claude

Industry: Software
Company size: Large
Partner: Google
Location: EMEA

>100 merged pull requests per day

From Herogen, Delivery Hero’s autonomous software delivery agent

85% success rate

Most tasks completed with at most one developer interaction

Delivery Hero operates in about 65 countries, connecting customers with restaurants, grocery stores, and shops through local brands. The company’s tech teams are spread across dozens of these regional operations. Many were independent startups before being acquired, and each has its own cloud providers, programming languages, and engineering culture. When Delivery Hero centralized its developer platform, it needed a way to give thousands of engineers access to the best AI models without months of procurement delays. Google Cloud provided that path, and Claude quickly became the model of choice.

With Claude, Delivery Hero achieved:

  • >100 merged pull requests per day from Herogen, Delivery Hero’s autonomous software delivery agent, about 9% of all PRs
  • 85% success rate on assigned tickets, with most requiring at most one developer interaction
  • 18x the original quarterly goal for merged pull requests in Q1 2026
  • Cross-repository changes across hundreds of codebases, previously a multi-day effort, completed in minutes
  • Roughly 95% of model requests from central engineering teams going to Claude
  • A 9-to-2 preference for Claude over the next closest option in a survey of the company’s CTO group

The challenge

Centralizing engineering across a global network of teams

Since its founding in 2011, Delivery Hero has brought local delivery leaders into a global group of brands that now processes over 11 million orders daily. For years, each of these local brands ran with near-total autonomy over technical decisions. That approach worked during hypergrowth, but it became a problem when the company began centralizing around 2021: every team had different build systems, different infrastructure setups, and deeply held preferences about all of it. Some teams still had traditional structures with strict distinctions between developers, testers, and system administrators. Others had reorganized into cross-functional teams that owned, tested, and operated everything they built.

“There’s always a certain history and attachment to whatever engineers have at the moment,” said Rodrigue Schäfer, Vice President of Platform at Delivery Hero. “Convincing everybody that a global developer platform might be a good idea took around a year and a half.”

The challenge extended to AI tooling. Starting in mid-2024, Delivery Hero entered an experimentation phase in which teams piloted their own choice of solutions. The results were promising across the board, but the decentralized approach made it hard to measure success consistently or drive adoption at scale. Many engineers within the platform organization remained skeptical that agentic engineering offered a competitive edge until late 2025, when a new generation of models changed what was possible.

The solution

Selecting Claude on Google Cloud

Delivery Hero centralized its approach using Google Cloud, which hosts Claude and other AI models as a managed service. The company needed a way to give engineers across the entire organization access to the same models without locking them into a single tool, and without months of procurement delays for each new integration. “The tooling itself wasn’t the main driver of the success of agentic engineering,” Schäfer said. “The main driver was the new models that were substantially better in terms of quality.”

Google Cloud solved the access problem. By placing a proxy called LiteLLM in front of the platform, Delivery Hero could route engineers to the best available models regardless of which coding tools they preferred. “Google Cloud allowed us to set up a proxy and give our engineers choice by offering all Google Cloud models, hooked up with whatever tools they use,” Schäfer said. “This combination lets us move forward with the newest models. Otherwise, we might need to wait several months.”
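To see why a proxy decouples tools from models, here is a minimal client-side sketch. It assumes the proxy exposes an OpenAI-style chat completions route; the address, model aliases, key, and the helper build_chat_request are hypothetical placeholders, not Delivery Hero’s configuration. The request is built but never sent.

```python
import json
import urllib.request

# Assumption: hypothetical proxy address and model aliases, for illustration only.
PROXY_URL = "https://llm-proxy.example.com"
MODEL_ALIASES = ("claude-coding", "gemini-review")


def build_chat_request(model: str, prompt: str, api_key: str) -> urllib.request.Request:
    """Hypothetical helper: build (but do not send) a chat request for the proxy."""
    if model not in MODEL_ALIASES:
        raise ValueError(f"unknown model alias: {model}")
    body = {"model": model, "messages": [{"role": "user", "content": prompt}]}
    return urllib.request.Request(
        f"{PROXY_URL}/chat/completions",  # assumed OpenAI-style route
        data=json.dumps(body).encode("utf-8"),
        headers={
            "Authorization": f"Bearer {api_key}",
            "Content-Type": "application/json",
        },
        method="POST",
    )


# The URL and credentials are the same for every model; only the alias changes.
for alias in MODEL_ALIASES:
    request = build_chat_request(alias, "Summarize this diff.", "placeholder-key")
    print(request.full_url, json.loads(request.data)["model"])
```

In a setup like this, a tool only needs one address and one key, so adopting a newer model can be a change to the proxy’s alias mapping rather than a new integration in every tool.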

Once the infrastructure was in place, the preference became clear. A survey of Delivery Hero’s CTO group showed nine votes for the Claude setup versus two for the next closest alternative. Usage data confirmed the pattern: across the company’s central engineering teams, Claude models account for roughly 95% of all LiteLLM requests.
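When requests pass through one proxy, a usage share like this can be derived from a single request log. The sketch below assumes the model name of each request is available as a string; the helper share_by_family and the four log entries are hypothetical toy values, not Delivery Hero’s data.

```python
from collections import Counter


def share_by_family(model_names, families=("claude", "gemini")):
    """Hypothetical helper: fraction of requests per model family."""
    counts = Counter()
    for name in model_names:
        # Match by substring; names that match no family are grouped as "other".
        family = next((f for f in families if f in name.lower()), "other")
        counts[family] += 1
    total = sum(counts.values())
    return {family: n / total for family, n in counts.items()}


# Assumption: invented model names, one entry per request.
toy_log = ["claude-a", "claude-b", "claude-a", "gemini-a"]
print(share_by_family(toy_log))  # {'claude': 0.75, 'gemini': 0.25}
```

Note that this counts requests; a share weighted by tokens or cost could come out differently.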

The outcome

Herogen: an autonomous agent for software delivery

The biggest product to emerge from this infrastructure is Herogen, an autonomous software delivery agent that uses Claude Opus 4.5 as its primary coding model. Its origin was scrappy, reflecting Delivery Hero’s approach to intrapreneurship. “We had a strong belief in this product and the technology,” Schäfer said. “We pulled in a principal engineer and two staff engineers and put them on this as a virtual team, self-funded within my organization.”

Herogen picks up tasks assigned through Jira, writes the code, runs and iterates on tests, and then submits the result as a pull request (a proposed code change for review). A “council of agents” that includes both Claude and Gemini reviews the code from different perspectives before a human does a final check. Using multiple models for review is intentional: it reduces the chance that a defect slips through because of blind spots in any single model’s training data.
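That control flow can be sketched in a few lines. This is an illustration under stated assumptions, not Herogen’s implementation: the function names, the retry limit, the ticket ID, and the convention that an empty test report means success are all hypothetical, and simple stubs stand in for the model, test, and review calls.

```python
from dataclasses import dataclass, field
from typing import Callable, Optional


@dataclass
class PullRequest:
    ticket: str
    patch: str
    review_notes: dict = field(default_factory=dict)  # reviewer name -> comments


def deliver(
    ticket: str,
    write_code: Callable[[str, str], str],
    run_tests: Callable[[str], str],
    council: dict,
    max_attempts: int = 3,  # assumption: hypothetical retry limit
) -> Optional[PullRequest]:
    """Hypothetical loop: write, test, iterate, then collect council reviews."""
    feedback = ""
    for _ in range(max_attempts):
        patch = write_code(ticket, feedback)
        feedback = run_tests(patch)  # assumption: empty string means tests passed
        if not feedback:
            pr = PullRequest(ticket, patch)
            for name, review in council.items():
                pr.review_notes[name] = review(patch)
            return pr  # ready for the human's final check
    return None  # tests never passed within the limit


# Stubs: the first draft fails, the draft written with feedback passes.
def stub_writer(ticket: str, feedback: str) -> str:
    return "draft-2" if feedback else "draft-1"


def stub_tests(patch: str) -> str:
    return "" if patch == "draft-2" else "1 test failed"


stub_council = {"claude": lambda p: [], "gemini": lambda p: ["missing null check"]}
result = deliver("DEMO-1", stub_writer, stub_tests, stub_council)
print(result)
```

In this sketch, keeping each reviewer’s comments separate means an issue raised by only one model still reaches the human.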

The team shipped an MVP with a single merged pull request in Q4 2025. From there, the trajectory was steep. “Our goal for Q1 was 100 merged pull requests,” Schäfer said. “We met that before we went GA in February. Then we set 500, met that, doubled to 1,000, met that. We ended the quarter at 18 times the original goal.”
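Taking the quoted figures at face value, and assuming the multiple is rounded, the quarter’s total works out to roughly:

$$
18 \times 100 = 1{,}800 \text{ merged pull requests}, \qquad \frac{1{,}800}{1{,}000} = 1.8 \times \text{ the last revised target}
$$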

Herogen now delivers more than 100 merged pull requests per day, a volume Schäfer noted matches what a typical engineer produces in an entire year. Only about 15% of the company’s engineers use it so far. The agent is particularly effective at tasks that span many code repositories, such as infrastructure configuration updates and refactoring work that would otherwise require an engineer to open each repo individually. Schäfer’s team has also seen pull requests that refactored over 50 files in a single repository.
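The shape of a cross-repository update is a fan-out: visit each repo, apply the change where it is needed, and report what was touched. In this minimal sketch a plain string replacement stands in for the model’s edit, and the helper update_repos, the repository names, the file name, and the image tags are all hypothetical.

```python
import tempfile
from pathlib import Path


def update_repos(root: Path, filename: str, old: str, new: str) -> list:
    """Hypothetical helper: apply one config edit across repos, return those changed."""
    changed = []
    for repo in sorted(p for p in root.iterdir() if p.is_dir()):
        config = repo / filename
        if not config.is_file():
            continue  # this repo does not have the file
        text = config.read_text(encoding="utf-8")
        if old in text:
            config.write_text(text.replace(old, new), encoding="utf-8")
            changed.append(repo.name)
    return changed


# Assumption: invented repositories, created in a temporary directory.
toy_repos = {"orders": "base:1.0", "payments": "base:1.0", "search": "base:2.0"}
with tempfile.TemporaryDirectory() as tmp:
    root = Path(tmp)
    for name, image in toy_repos.items():
        (root / name).mkdir()
        (root / name / "deploy.yaml").write_text(f"image: {image}\n", encoding="utf-8")
    first_run = update_repos(root, "deploy.yaml", "base:1.0", "base:2.0")
    second_run = update_repos(root, "deploy.yaml", "base:1.0", "base:2.0")

print(first_run)   # ['orders', 'payments']
print(second_run)  # []
```

Repos that are already up to date are skipped, so a second run changes nothing. An agent would plausibly add value where the edit differs from repo to repo and a fixed replacement would not be enough.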

“Agentic engineering replaces rigid programming syntax with the fluidity of natural language,” Schäfer explained. “By embedding this technology into the heart of our software delivery via Herogen, we have moved the primary interface to the change request itself. This allows our engineers to lead with intent rather than code, liberating them to focus on high-level innovation and complex problem-solving. It’s about achieving quality as high as possible and going toward zero interactions with developers.”

Claude Code fills a different role alongside Herogen. Where Herogen is designed to complete tasks autonomously on existing code, Claude Code supports engineers in more exploratory work: building new projects from scratch, experimenting with design approaches, and developing features that benefit from back-and-forth between the developer and the model. Schäfer described the relationship as one of “symbiosis between the engineer and the agent.” One team used Claude Code to overhaul a design system across 100 UI components. The task would have taken an engineer at least a week; Claude Code finished it in minutes.

Looking ahead

Schäfer is set to expand Delivery Hero’s Herogen team and raise its year-end targets significantly. The roadmap includes coordinated changes across multiple connected services, Slack integration for human handoffs, and the ability for engineers to call Herogen into existing pull requests. Beyond Herogen, Schäfer is building a dedicated team that will provide a Claude-based tool stack tailored to Delivery Hero’s internal systems, with built-in context for the company’s payment APIs, order APIs, and proprietary infrastructure definitions. The goal is to deploy Claude to approximately 50% of the company’s more than 4,000 engineers.

Schäfer is also candid about what comes next. As agentic engineering accelerates development, the constraint shifts downstream to running the software in production. “If you churn out five times more changes to your production environment, you will have five times more incidents if the change failure rate remains at the same level,” he noted. The team is therefore investing in agent-driven operations and safer rollouts while it expands what Herogen can build.
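Schäfer’s point can be written as a simple model. The symbols are introduced here for illustration: N is the number of production changes in a period, f is the change failure rate, and I is the expected number of incidents, assuming each failed change causes one incident.

$$
I = N f, \qquad I' = (5N) f = 5I, \qquad (5N) f' = N f \;\Rightarrow\; f' = \frac{f}{5}
$$

Under this assumption, holding incidents flat at five times the change volume requires cutting the change failure rate to one fifth of its current level.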

“Every fifth pull request that’s merged, we want that to be done by Herogen in 2026,” Schäfer said. “It’s a very ambitious target, but we’re betting on the improvement in LLMs, especially in Claude, to help us with that.”
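A rough estimate shows the size of that target. It treats the reported figures (more than 100 merged pull requests per day, about 9% of all PRs) as exactly 100 and 9%, so the results are approximations. The symbols are illustrative: H is Herogen’s daily merges, T is the daily total, and O is everyone else’s merges.

$$
T \approx \frac{100}{0.09} \approx 1{,}111, \qquad O = T - H \approx 1{,}011
$$

$$
\text{If } T \text{ stays fixed: } H' = 0.2\,T \approx 222
$$

$$
\text{If } O \text{ stays fixed: } \frac{H'}{H' + O} = 0.2 \;\Rightarrow\; H' = \frac{O}{4} \approx 253
$$

Under either assumption, one in five would mean roughly 2.2 to 2.5 times Herogen’s current daily volume.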
