Case study | Claude Code

Doctolib accelerates developer productivity with Claude Code

Industry: Healthcare
Company size: Large
Product: Claude Code
Location: Europe

47% more pull requests per engineer, handled on average between January and September 2026

25% shorter change lead time across Doctolib engineering over the same period

Since 2013, Doctolib has been transforming healthcare across Europe, serving 580,000 health professionals and 90 million patients. The platform provides practitioners with an operating system that organizes their workflows through electronic health records, diagnostic support, prescription management, and AI-powered clinical solutions. Patient management tools handle scheduling, teleconsultation, and practice operations. For patients, Doctolib simplifies access to care with secure, proactive health management.

With Claude, Doctolib:

  • Raised the average number of pull requests each engineer handles by 47% between January and September 2026
  • Cut change lead time by 25% over the same period
  • Has about 90% of its roughly 900 tech and product staff using Claude every day
  • Runs its own remote coding agents, built on Claude Code and powered by Claude Opus 5.5, which now open 10% of all pull requests
  • Found in A/B tests that Opus 5.5 produced better results at 2.5 times lower cost per pull request than its previous default model
  • Roughly halved the share of engineers’ time spent writing code over about a year, by internal estimates, shifting that time toward review and specifications
  • Lets product managers and designers ship changes by describing what they want, with the agents handling the code
  • Keeps technical documentation current automatically with every code change

The challenge

Keeping review up with the pace of code

Doctolib first brought in Claude Code to take repeatable work off engineers’ plates. Documentation, tests, pull request reviews, and technical debt kept pulling developers away from the problems that matter most on a healthcare platform. “Engineers were spending valuable time on repeatable tasks instead of solving complex healthcare challenges,” said Jean-Claude Kuo, Staff Product Manager at Doctolib.

That rollout worked, and it moved the bottleneck. Once writing code got faster, the hard part became everything around it: reviewing each change with the care healthcare software demands, checking it for privacy and security risk, and confirming it behaves as expected once it ships. Those checks protect 580,000 health professionals and their patients, so cutting corners was never an option. Running every check on every change by hand was not realistic either. “Our goal is to implement comprehensive checks that humans cannot consistently perform due to time constraints,” said Nicolas Klarman, Staff Engineer at Doctolib.

The solution

Opus 5.5 for the work where quality is not negotiable

The foundation was already in place. After a pilot with 30 engineers, Doctolib rolled Claude Code out to its whole development team, and engineers self-onboard in under five minutes from VS Code, JetBrains, or the command line. The platform team maintains a shared repository of prompts, custom commands, and subagents that every engineer pulls at setup. Today, about 90% of Doctolib’s roughly 900 tech and product staff use Claude every day, and Claude Code remains the most-used AI tool in Doctolib engineering.

The team revisits its default configuration as new models arrive. “The Opus plan mode currently brings the best setup possible between quality of results and cost optimization,” Klarman noted.

The bigger decision concerned Doctolib’s remote coding agents, which handle pull request reviews, risk analysis, security checks, post-merge checks, and implementation. “For these tasks, the quality of the final result is not negotiable,” Kuo said. “We want to push adoption of the remote agents as the new default for delivery.”

To pick the model behind them, the team ran A/B tests across a set of real tasks. Opus 5.5 produced clearly better results than Sonnet 5.0, the agents’ previous default, at 2.5 times lower cost per pull request. Doctolib made Opus 5.5 the default for its remote agents and now favors it for high-impact tasks.
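
A comparison like this might be scored roughly as in the minimal sketch here, which treats quality as the gate and cost as the tiebreaker. It is not Doctolib’s test harness: the TaskRun record, the 0 to 1 quality score, the switching rule, and all sample numbers are illustrative assumptions. It also assumes “2.5 times lower” means the old cost divided by the new cost equals 2.5.

```python
from dataclasses import dataclass
from statistics import mean


@dataclass(frozen=True)
class TaskRun:
    """One agent run on one task (hypothetical record format)."""
    quality: float  # assumed reviewer score from 0 to 1
    cost: float     # model spend for the resulting pull request


def compare(baseline: list[TaskRun], candidate: list[TaskRun]) -> dict[str, float]:
    """Summarize two arms that ran the same set of tasks."""
    return {
        # Positive when the candidate scores higher on average.
        "quality_gain": mean(r.quality for r in candidate)
        - mean(r.quality for r in baseline),
        # Assumed reading of "N times lower": baseline cost / candidate cost.
        "cost_ratio": mean(r.cost for r in baseline)
        / mean(r.cost for r in candidate),
    }


def should_switch(result: dict[str, float]) -> bool:
    """Assumed rule: never trade quality away; use cost only to break a tie."""
    if result["quality_gain"] != 0:
        return result["quality_gain"] > 0
    return result["cost_ratio"] > 1


# Placeholder values chosen only to illustrate the ratio, not measured data.
baseline_runs = [TaskRun(0.6, 6.0), TaskRun(0.8, 4.0)]
candidate_runs = [TaskRun(0.8, 2.5), TaskRun(0.9, 1.5)]
summary = compare(baseline_runs, candidate_runs)
print(summary["cost_ratio"], should_switch(summary))  # 2.5 True
```

Under that reading, a ratio of 2.5 means each pull request costs 40% of what it did before.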

Agents that carry a ticket from first change to production check

Doctolib’s own remote agents run on Claude Code in headless mode through GitHub Actions, and they work as a connected system rather than a set of single-purpose bots. Starting from one ticket, they generate a code change with the right context, update the pull request, work through feedback left in review comments, and run a full check once the code is in production. Their scope covers code review, risk assessment, documentation, and bug resolution. The agents now open 10% of all pull requests at Doctolib, and an agent proposes a fix for every bug identified. Half of those fixes are accepted and merged by the team that owns the affected product.
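
One way a CI step could drive such stages is sketched here, assuming the Claude Code CLI is installed on the runner and called in print mode (claude -p) with JSON output. The stage names, prompts, and run_stage helper are hypothetical, and reading the answer from a “result” field is an assumption to check against the CLI version in use. This is an illustration, not Doctolib’s workflow.

```python
import json
import subprocess

# Hypothetical prompts, one per stage of a ticket's life.
STAGE_PROMPTS = {
    "implement": "Implement ticket {ticket}.\n\nContext:\n{context}",
    "address_feedback": "Address review comments for {ticket}.\n\nContext:\n{context}",
    "production_check": "Verify {ticket} in production.\n\nContext:\n{context}",
}


def build_command(stage: str, ticket: str, context: str) -> list[str]:
    """Build a non-interactive Claude Code call for one stage."""
    prompt = STAGE_PROMPTS[stage].format(ticket=ticket, context=context)
    return ["claude", "-p", prompt, "--output-format", "json"]


def run_stage(stage: str, ticket: str, context: str, run=subprocess.run) -> str:
    """Run one stage and return the context extended with its output."""
    completed = run(
        build_command(stage, ticket, context),
        capture_output=True,
        text=True,
        check=True,  # raise, and so fail the CI job, on a nonzero exit code
    )
    # Assumption: the JSON output carries the final answer under "result".
    result = json.loads(completed.stdout)["result"]
    return f"{context}\n[{stage}] {result}"
```

In this sketch, the returned context is what connects the stages: each one can start from what the previous one produced. A real job would also need credentials, tool permissions, and somewhere to store that context between workflow runs.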

Review is changing shape too. Instead of one review agent, Doctolib is building a multi-agent risk assessment framework, with agents covering privacy, security, and other critical dimensions, to decide how much attention each change needs. “This approach allows us to collect concrete evidence of what works in practice, while progressively strengthening the security and reliability of our entire system,” Klarman explained.
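
The idea of combining several specialized assessments into one review decision can be sketched as follows. Simple path matching stands in for the model-based agents, and the reliability dimension, markers, scores, thresholds, and review levels are all assumptions made for illustration rather than details of Doctolib’s framework.

```python
from dataclasses import dataclass
from typing import Callable


@dataclass(frozen=True)
class Finding:
    dimension: str
    score: float   # assumed scale: 0 (no concern) to 1 (highest concern)
    evidence: str  # kept so reviewers can see why a score was given


def path_agent(
    dimension: str, markers: tuple[str, ...], score: float
) -> Callable[[list[str]], Finding]:
    """Build a stand-in agent that flags files whose path contains a marker."""
    def assess(paths: list[str]) -> Finding:
        hits = [p for p in paths if any(m in p for m in markers)]
        if hits:
            return Finding(dimension, score, "touches " + ", ".join(hits))
        return Finding(dimension, 0.0, "no sensitive paths")
    return assess


# Hypothetical agents, markers, and scores.
AGENTS = [
    path_agent("privacy", ("patient", "prescription"), 0.9),
    path_agent("security", ("auth", "session"), 0.8),
    path_agent("reliability", ("migration",), 0.5),
]


def review_level(paths: list[str]) -> tuple[str, list[Finding]]:
    """Pick a review level from the single highest-risk finding."""
    findings = [agent(paths) for agent in AGENTS]
    worst = max(f.score for f in findings)
    # Hypothetical thresholds.
    if worst >= 0.7:
        return "in-depth review", findings
    if worst >= 0.3:
        return "standard review", findings
    return "light review", findings


print(review_level(["src/patient/export.py"])[0])  # in-depth review
```

Taking the maximum rather than the average means a serious privacy concern cannot be diluted by clean scores on other dimensions.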

The agents build on workflows that have run for more than a year. A scheduled job keeps technical documentation in step with every code change, and automated Claude reviews run on Doctolib’s main infrastructure repository. Early on, the team used Claude Code to replace its entire legacy visual regression testing infrastructure. “We completed the migration in hours, not weeks,” Klarman said.
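
A documentation job of this kind first has to work out which pages a change may have made stale. A minimal sketch, assuming a hand-maintained map from pages to source patterns, might look like this. The file paths, the map, and the prompt wording are hypothetical.

```python
from fnmatch import fnmatchcase

# Hypothetical map: documentation page -> source patterns it describes.
DOC_MAP = {
    "docs/scheduling.md": ["src/scheduling/*"],
    "docs/teleconsultation.md": ["src/video/*", "src/calls/*"],
}


def stale_docs(changed_files: list[str]) -> dict[str, list[str]]:
    """Return each affected page with the changed files that match it."""
    affected = {}
    for page, patterns in DOC_MAP.items():
        # In fnmatch patterns, "*" also matches "/", so nested files count.
        hits = [f for f in changed_files if any(fnmatchcase(f, p) for p in patterns)]
        if hits:
            affected[page] = hits
    return affected


def update_prompt(page: str, files: list[str]) -> str:
    """Hypothetical instruction handed to the agent for one page."""
    return f"Update {page} to reflect changes in: {', '.join(files)}"


for page, files in stale_docs(["src/video/room.py", "README.md"]).items():
    print(update_prompt(page, files))
```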

The agents are also opening delivery to people outside engineering. Because a pull request no longer has to belong to the person who writes the code, product managers and designers can ship changes by stating clearly what they want. The agent breaks the work down and adjusts the requirements to fit the codebase, best practices, and guardrails. It opens the pull request, keeps it current, and folds in feedback from human reviewers and review agents. Once the change is approved, the agent merges it and runs checks to confirm the outcome.
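
That path from request to confirmed outcome can be pictured as a small state machine. The state and event names in this sketch are hypothetical.

```python
from enum import Enum, auto
from functools import reduce


class State(Enum):
    """Hypothetical stages of an agent-owned pull request."""
    REQUESTED = auto()
    PLANNED = auto()
    IN_REVIEW = auto()
    APPROVED = auto()
    MERGED = auto()
    VERIFIED = auto()


# (current state, event) -> next state. Anything not listed is disallowed.
TRANSITIONS = {
    (State.REQUESTED, "break_down"): State.PLANNED,
    (State.PLANNED, "open_pr"): State.IN_REVIEW,
    (State.IN_REVIEW, "fold_in_feedback"): State.IN_REVIEW,
    (State.IN_REVIEW, "approve"): State.APPROVED,
    (State.APPROVED, "merge"): State.MERGED,
    (State.MERGED, "checks_pass"): State.VERIFIED,
}


def advance(state: State, event: str) -> State:
    """Apply one event, rejecting steps such as merging without approval."""
    try:
        return TRANSITIONS[(state, event)]
    except KeyError:
        raise ValueError(f"{event!r} is not allowed in {state.name}") from None


def replay(events: list[str]) -> State:
    """Run a sequence of events starting from a new request."""
    return reduce(advance, events, State.REQUESTED)


events = ["break_down", "open_pr", "fold_in_feedback", "approve", "merge", "checks_pass"]
print(replay(events).name)  # VERIFIED
```

In this sketch, merge is reachable only from the approved state.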

The outcome

More changes, moving faster, with closer review

Between January and September 2026, the average Doctolib engineer handled 47% more pull requests, while change lead time fell by 25%. Teams are shipping more, and each change spends less time waiting.
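
For readers who track similar numbers, both metrics could be computed along these lines. The sketch assumes change lead time means the time from first commit to production deployment, summarized by the median, which may differ from Doctolib’s definition. The baseline of 100 is an index for illustration, not a reported figure.

```python
from datetime import datetime
from statistics import median


def lead_time_hours(changes: list[tuple[datetime, datetime]]) -> float:
    """Median hours from first commit to deployment (assumed definition)."""
    return median(
        (deployed - committed).total_seconds() / 3600
        for committed, deployed in changes
    )


def prs_per_engineer(pull_requests: int, engineers: int) -> float:
    """Average number of pull requests handled per engineer in a period."""
    return pull_requests / engineers


def percent_change(before: float, after: float) -> float:
    """Relative change between two periods, in percent."""
    return 100 * (after - before) / before


# Start of period indexed to 100 (placeholder), then the reported changes.
print(percent_change(100, 147))  # 47.0
print(percent_change(100, 75))   # -25.0
```

A median is a common choice here because a few long-running changes would otherwise dominate the result.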

The work itself looks different. By Doctolib’s own estimates, writing code took 40% to 45% of an engineer’s time before AI. About a year later, it takes roughly 20%, while the share spent on review and specifications has grown. “Overall, this shift illustrates how Claude is helping our teams move from execution-heavy workflows toward more thoughtful, review-driven, and cross-functional ways of working,” Kuo said.
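
As a rough check, and taking these internal estimates at face value, the new share can be compared with both ends of the earlier range:

$$
\frac{20\%}{40\%} = 0.50, \qquad \frac{20\%}{45\%} \approx 0.44
$$

On those figures, the share of time spent writing code fell by about half, or roughly 20 to 25 percentage points.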

Doctolib’s next priorities follow the bottleneck. The team is replacing line-by-line code review with a risk-based model, in which AI assesses how much scrutiny each change requires. It will then turn to the stages after review: deploying and validating code.

“Our vision is a software factory where engineers build and maintain the agentic loops,” said Mike Aidane, VP of Platform Engineering at Doctolib. “Agents write most of the code. Engineers decide when to step in, steer, or raise a concern. The next step is focusing human attention where it matters most.”
