Case study | Claude Platform

Dolly helps teachers reclaim their work-life balance with Claude in Amazon Bedrock

Industry: Education
Company size: Small
Product: Claude Platform
Partner: AWS
Location: Europe

60-70% reduction in marking time for digital assessments

8-10 hours saved per teacher per week

Dolly helps UK teachers save time by using Claude in Amazon Bedrock to instantly grade assignments, generate research-backed lesson content, and create detailed student progress reports.

Key results with Claude

  • 60-70% reduction in marking time for digital quizzes and assessments
  • 8-10 hours saved per teacher per week across multiple classes
  • Quiz marking for a class of 30 cut from 1.5-2 hours to instant feedback
  • 50% reduction in report writing time with AI-generated narrative summaries

The teaching profession faces a workload crisis

UK teachers face a mounting crisis. According to the National Foundation for Education Research, workload pressures have pushed teacher supply to a critical state. Educators routinely carry home stacks of papers to grade, sacrificing their evenings and weekends to administrative tasks.

But volume is only part of the problem. “We discovered that teachers lack the time and proper tools to maintain quality records of student performance,” said Owen Morgan, co-founder and CTO of Dolly. “Most rely on basic applications that pull generic comments from pre-written libraries, providing no real context or personalization.”

Without meaningful student data, teachers miss opportunities to intervene and support struggling learners, and the repetitive administrative burden drives talented educators out of the profession entirely. Dolly’s founders experienced this firsthand: they are former teachers who left the classroom for software engineering roles because of these same frustrations.

The team saw that AI could take on much of this work. Morgan explained, “With the right AI model, we could automate the time-consuming but necessary aspects of assessment. Teachers could get high-quality, personalized feedback for every student without grading on weekends. AI agents could research topics and generate engaging assignments. The technology existed to give teachers their lives back.”

Choosing Claude for accuracy and educational alignment

Dolly needed an AI model that could handle educational content accurately while following nuanced grading requirements. “Claude’s large context window was crucial,” explained Morgan. “It lets us include full essays, curriculum standards, and historical student performance in a single prompt without losing focus on the grading task.”
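To make the single-prompt idea concrete, here is a minimal sketch of how an essay, curriculum standards, and past results might be combined. The function name, tag names, and instruction wording are illustrative assumptions, not Dolly’s actual prompts.

```python
# Hypothetical prompt builder: tag names and wording are assumptions.
def build_grading_prompt(essay, standards, history):
    """Combine all grading context into one prompt, stating the task last."""
    standards_text = "\n".join(f"- {item}" for item in standards)
    # Fall back to an explicit note when a student has no earlier results.
    history_text = "\n".join(f"- {item}" for item in history) or "- None on record"
    return (
        f"<curriculum_standards>\n{standards_text}\n</curriculum_standards>\n\n"
        f"<student_history>\n{history_text}\n</student_history>\n\n"
        f"<essay>\n{essay}\n</essay>\n\n"
        "Grade the essay against the curriculum standards. Use the student "
        "history only to personalize the feedback, not to change the grade."
    )


prompt = build_grading_prompt(
    essay="The river shaped how the town grew.",
    standards=["Uses evidence to support claims", "Organizes ideas in paragraphs"],
    history=["Earlier essay: strong ideas, little evidence"],
)
```

Labeling each source and placing the instruction after the long material is one way to keep the grading task distinct from the supporting context.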

Technical capabilities were only part of the decision. Claude’s approach to feedback settled it. “Claude consistently delivers the kind of clear, constructive feedback that teachers would write themselves,” Morgan noted. “It’s encouraging, academically appropriate, and focused on helping students improve.”

Structured output was also central to Dolly’s use case. Morgan said, “Claude’s accuracy in generating structured outputs surpassed that of other models in our evaluations.” This reliability meant teachers could trust the system to format feedback consistently and to extract key information from student work accurately.
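One common way to get consistently formatted feedback is to ask the model to fill in a JSON schema through tool use and then validate the result. The sketch below assumes the request and response shapes of the Amazon Bedrock Converse API. The tool name, the fields, and the sample response are hypothetical, and the case study does not say which technique Dolly uses.

```python
from dataclasses import dataclass

# Hypothetical tool and fields; intended for the toolConfig argument of Converse.
TOOL_CONFIG = {
    "tools": [{
        "toolSpec": {
            "name": "record_feedback",
            "description": "Record the mark and feedback for one submission.",
            "inputSchema": {"json": {
                "type": "object",
                "properties": {
                    "score": {"type": "integer"},
                    "max_score": {"type": "integer"},
                    "next_steps": {"type": "array", "items": {"type": "string"}},
                },
                "required": ["score", "max_score", "next_steps"],
            }},
        }
    }],
    # Ask the model to answer through this tool rather than in free text.
    "toolChoice": {"tool": {"name": "record_feedback"}},
}


@dataclass(frozen=True)
class Feedback:
    score: int
    max_score: int
    next_steps: list


def parse_feedback(response):
    """Extract the tool call from a Converse-style response and range-check it."""
    for block in response["output"]["message"]["content"]:
        tool_use = block.get("toolUse")
        if tool_use and tool_use["name"] == "record_feedback":
            data = tool_use["input"]
            feedback = Feedback(data["score"], data["max_score"], data["next_steps"])
            if not 0 <= feedback.score <= feedback.max_score:
                raise ValueError("score is outside the allowed range")
            return feedback
    raise ValueError("no structured feedback in response")


# Hand-written stand-in for a model response.
sample = {"output": {"message": {"role": "assistant", "content": [{"toolUse": {
    "toolUseId": "example",
    "name": "record_feedback",
    "input": {"score": 7, "max_score": 10, "next_steps": ["Cite more evidence"]},
}}]}}}
feedback = parse_feedback(sample)
```

Validating after the call means an out-of-range mark is caught before it reaches a student record.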

The platform also needed to handle handwritten work, which is common in most classrooms, and Claude’s vision capabilities met that need. “We use Claude’s vision features to convert handwritten student work into digital text while preserving the original formatting, spelling errors, and grammar mistakes,” said Morgan. “Teachers get accurate digital copies of physical assignments.”
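A faithful transcription depends on telling the model not to correct what it reads. As a minimal sketch, assuming the message format of the Amazon Bedrock Converse API, a request might pair the scanned page with that instruction. The function name and prompt wording are hypothetical.

```python
# Hypothetical instruction: the wording is an assumption, not Dolly's prompt.
TRANSCRIBE_PROMPT = (
    "Transcribe this handwritten work exactly as written. Keep the line breaks "
    "and layout. Do not correct spelling or grammar. Write [illegible] for any "
    "word you cannot read."
)

SUPPORTED_FORMATS = {"png", "jpeg", "gif", "webp"}


def build_transcription_message(image_bytes, image_format):
    """Build one user message holding the scanned page and the instruction."""
    if image_format not in SUPPORTED_FORMATS:
        raise ValueError(f"unsupported image format: {image_format}")
    return {
        "role": "user",
        "content": [
            {"image": {"format": image_format, "source": {"bytes": image_bytes}}},
            {"text": TRANSCRIBE_PROMPT},
        ],
    }


# Placeholder bytes stand in for a real scan read from storage.
message = build_transcription_message(b"placeholder-scan", "png")
```

Preserving mistakes matters because any later grading step has to see the spelling and grammar the student actually wrote.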

Amazon Bedrock met Dolly’s deployment requirements. Morgan explained, “Using Amazon Bedrock ensures we maintain control of data sovereignty and it fits into our existing deployment and monitoring processes.” For schools handling sensitive student data, this level of control was non-negotiable.
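One building block for this kind of control is an AWS IAM policy that denies model invocation outside approved regions. The sketch below generates such a policy. The choice of the London region (eu-west-2), the statement name, and the function name are assumptions; the case study does not describe Dolly’s configuration.

```python
import json


def region_lock_policy(allowed_regions):
    """Return an IAM policy denying Bedrock inference outside the given regions."""
    return {
        "Version": "2012-10-17",
        "Statement": [{
            "Sid": "DenyBedrockOutsideApprovedRegions",  # hypothetical name
            "Effect": "Deny",
            "Action": [
                "bedrock:InvokeModel",
                "bedrock:InvokeModelWithResponseStream",
            ],
            "Resource": "*",
            # The deny applies when the request targets any region not listed.
            "Condition": {
                "StringNotEquals": {"aws:RequestedRegion": sorted(allowed_regions)}
            },
        }],
    }


# Assumption: London is the only approved region.
policy_json = json.dumps(region_lock_policy({"eu-west-2"}), indent=2)
```

A policy like this only restricts where inference requests can go. Storage, logging, and a separate statement that allows access would still need their own review.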

How Claude powers efficient teaching workflows

Dolly built a custom Amazon Web Services (AWS) Step Functions workflow to manage multi-stage prompting with Claude. Morgan explained, “We break complex tasks into focused steps, each handled by a separate Claude prompt. This improves output quality and makes our system easier to maintain.” The architecture uses Amazon Bedrock for model inference, which preserves the data sovereignty that educational institutions require.
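To show the shape of such a workflow, this minimal sketch generates a Step Functions definition that chains several prompt stages in order. It assumes each stage is an AWS Lambda function that sends one prompt to Claude. The stage names, function names, and retry settings are hypothetical, not Dolly’s actual state machine.

```python
import json


def build_workflow(stages):
    """Chain one Task state per stage in Amazon States Language."""
    states = {}
    for index, stage in enumerate(stages):
        state = {
            "Type": "Task",
            "Resource": "arn:aws:states:::lambda:invoke",
            # Each function receives the full state, including earlier results.
            "Parameters": {"FunctionName": f"prompt-{stage}", "Payload.$": "$"},
            # Keep only the function's return value, stored under the stage name.
            "ResultSelector": {"output.$": "$.Payload"},
            "ResultPath": f"$.{stage}",
            # Assumed retry settings: a failed stage is retried on its own.
            "Retry": [{
                "ErrorEquals": ["States.TaskFailed"],
                "IntervalSeconds": 2,
                "MaxAttempts": 3,
                "BackoffRate": 2.0,
            }],
        }
        if index + 1 < len(stages):
            state["Next"] = stages[index + 1]
        else:
            state["End"] = True
        states[stage] = state
    return {"StartAt": stages[0], "States": states}


# Hypothetical stages for marking one submission.
workflow = build_workflow(["extract", "grade", "feedback"])
definition = json.dumps(workflow, indent=2)
```

Because each stage writes to its own key, a single prompt can be revised, tested, or retried without touching the others.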

The platform supports teachers from planning through reporting. Claude-powered agents research topics before generating assignments and provide sources for verification. Digital quizzes are graded instantly, with detailed feedback for each student. Teachers can create differentiated materials for different ability levels in minutes instead of hours, and the system keeps student reports current using AI-analyzed performance data.
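The link between quiz grading and up-to-date reports could be sketched as follows: mark a class’s submissions concurrently, fold the scores into a running record, and flag weak topics. All names, the 0.5 threshold, and the sample data are assumptions, and a simple answer-key check stands in for the model call.

```python
from concurrent.futures import ThreadPoolExecutor
from statistics import mean


def mark_class(submissions, mark_one, max_workers=8):
    """Mark submissions in parallel and return {student: fraction correct}."""
    students = list(submissions)
    with ThreadPoolExecutor(max_workers=max_workers) as pool:
        # map() yields results in input order, so zip pairs them correctly.
        scores = pool.map(mark_one, (submissions[s] for s in students))
        return dict(zip(students, scores))


def update_records(records, topic, marks):
    """Append each new score to the student's history for this topic."""
    for student, score in marks.items():
        records.setdefault(student, {}).setdefault(topic, []).append(score)


def topics_needing_support(record, threshold=0.5):
    """List topics whose average score is below the (assumed) threshold."""
    return [topic for topic, scores in record.items() if mean(scores) < threshold]


# Hypothetical stand-in for a model call: compare answers with a key.
ANSWER_KEY = ["4", "9", "16"]


def mark_against_key(answers):
    correct = sum(given == expected for given, expected in zip(answers, ANSWER_KEY))
    return correct / len(ANSWER_KEY)


records = {}
marks = mark_class(
    {"student_a": ["4", "9", "16"], "student_b": ["4", "6", "8"]},
    mark_against_key,
)
update_records(records, "square numbers", marks)
```

Threads suit this job because a real marking call would spend most of its time waiting on the network.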

Morgan emphasized that teachers retain full control, saying, “Teachers always have the final say. They can edit any content or feedback before sharing it with students. Dolly acts as an assistant, not a replacement.”
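In code, that principle might look like a review gate that blocks sharing until a teacher signs off. This is a minimal sketch with hypothetical class and method names; the explicit approval step is an assumption about how teacher control could be enforced.

```python
from dataclasses import dataclass
from typing import Optional


# Hypothetical model of AI-drafted feedback awaiting teacher review.
@dataclass
class FeedbackDraft:
    student_id: str
    text: str
    approved_by: Optional[str] = None

    def edit(self, new_text):
        """Replace the text and clear any earlier approval."""
        self.text = new_text
        self.approved_by = None

    def approve(self, teacher_id):
        """Record which teacher signed off on the current text."""
        self.approved_by = teacher_id

    def share(self):
        """Return the text for the student only if a teacher approved it."""
        if self.approved_by is None:
            raise PermissionError("feedback needs teacher approval before sharing")
        return self.text


draft = FeedbackDraft("student_a", "Good structure. Add more evidence.")
draft.edit("Good structure. Next time, add a quote to back up each point.")
draft.approve("teacher_1")
shared = draft.share()
```

Clearing the approval on every edit ensures that the text a student sees is the text a teacher last reviewed.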

Teachers reclaim their time while students receive better support

The time savings are easiest to see in quiz marking. Grading quizzes for a class of 30 students used to take 1.5 to 2 hours, or 3 to 4 minutes per student. Now it happens instantly, with detailed feedback for each student. “What used to take hours now happens in seconds,” Morgan shared. “And since quizzes are fundamental to checking understanding and strengthening recall, this is saving time and transforming how teachers track and support student progress.”

Teachers describe a marked change in their working day. Morgan said, “It’s like having a teaching assistant who’s always available, never gets tired, and can instantly adapt materials to match their students’ needs.” One teacher reported leaving work without a stack of papers to grade for the first time in years.

Students benefit from personalized feedback on every assignment, receiving individual attention that’s often impossible in large classes. Parents appreciate the richer reports that go beyond simple grades to describe their child’s strengths and areas for development. “Teachers are amazed by the depth of detail Dolly provides for each student,” Morgan explained. “It lets them focus on actually teaching while still delivering better outcomes.”

Building the future of AI-enhanced education

Dolly’s ambitions extend beyond administrative efficiency. Morgan said, “Dolly is evolving into a trusted collaborator for teachers. Next, we’re focusing on personalized learning at scale.”

The team envisions Claude in Amazon Bedrock helping generate fully personalized assignments based on individual student ability, prior knowledge, and engagement patterns. They’re developing support for inquiry-based learning, with AI scaffolding open-ended questions and practical tasks aligned with proven educational frameworks.

“Our goal is to help teachers do what only humans can do,” Morgan explained. He sees teachers focusing on insight, creativity, and genuine care while Dolly handles repetitive tasks. “With Anthropic as our AI partner, we’re reimagining what’s possible in education, giving teachers the tools to achieve more with less stress.”