Q&A | DoorDash

Office Hours: Building the case for leaders who ship with DoorDash

Office Hours with Boris Cherny

The best engineering teams are rethinking how they work with AI. Boris Cherny talks with technical leaders to uncover what's changing for their teams, from how they’re building with Claude Code to organization design, and the shifting workflows that come with it.

At DoorDash, Claude Code runs across the entire company, all 4,000 employees have Cowork, and co-founder and CTO Andy Fang is shipping production code again for the first time since the dorm room. Boris Cherny sat down with Andy to talk about giving everyone tokens to experiment, landing projects in 3 to 5x less time, and why leaders have to play with the tools themselves.

Read the full transcript:

Boris Cherny, Creator of Claude Code, Anthropic: I want to get into it a little bit. But before we do, I want to, like, step back a bit. Sure. How did you get into coding?

Andy Fang, Co-founder and CTO, DoorDash: I grew up in the Bay Area. So very exposed to the tech industry as a kid. So the first exposure I actually had to coding was, when I was nine years old. And, my mom was trying to get my brother to be occupied for the summer, and so she sent him to this random coding camp, and then I had nothing to do. She just had me join this camp with him. It was intended for him, but I ended up being the one who picked it up. Since then, I just stayed with it. Rewinding back a bit, in terms of the journey I went on with coding at DoorDash: back in 2013, I was writing all the code directly myself in our dorm room at Stanford. And then after a while, as the company was scaling, I kind of stopped coding. It wasn’t until I was using Claude Code that I actually was shipping production code in our code base again. So I had a major comeback.

Boris: And then fast forward to today. Tell me a little bit about your setup. How do you use code? Do you like a terminal or desktop, or are you on a laptop or on screen?

Andy: For coding, I’ll just use the terminal usually, or I’ll experiment with using the desktop app. I set a goal for myself to, like, not write code manually. So, I try to have the agent Claude Code basically write everything.

Boris: Do you have like one session at a time? Do you have like a bunch of sessions? Oh, yeah.

Andy: So I have multiple repositories set up, and then I will basically, if I have a repository that I want to have multiple sessions on, I’ll use like a git work tree to basically allow myself to code in the repo without conflicts. And then, I try to have a couple of sessions going at a time.
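
The worktree setup Andy describes can be sketched in a few lines of Python. This is a minimal sketch, not his actual tooling: it gives each task its own branch and its own sibling directory via `git worktree add -b`. The helper names and the `agent/<task>` and `<repo>-<task>` naming conventions are hypothetical.

```python
import subprocess
from pathlib import Path


def worktree_command(repo: Path, task: str) -> list[str]:
    """Build the git command that checks out a new branch in a sibling directory."""
    repo = repo.resolve()  # absolute, so the target path is unaffected by -C
    # Assumption: both naming conventions below are hypothetical.
    branch = f"agent/{task}"
    target = repo.parent / f"{repo.name}-{task}"
    return ["git", "-C", str(repo), "worktree", "add", "-b", branch, str(target)]


def create_worktrees(repo: Path, tasks: list[str]) -> list[Path]:
    """Create one worktree per task and return the new directories."""
    created = []
    for task in tasks:
        command = worktree_command(repo, task)
        subprocess.run(command, check=True)  # raises if git reports an error
        created.append(Path(command[-1]))
    return created
```

Calling `create_worktrees(Path("app"), ["login-fix", "new-menu"])` would produce two directories, and a separate session can run in each. The worktrees share one Git history but have separate working files, so sessions don’t overwrite each other’s uncommitted edits; conflicts can still appear later, when the branches merge.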

Boris: What was the first experience using Claude Code? Do you remember?

Andy: I distinctly remember like, okay, I’m going to try to like code actual features in production. And I made it a goal for myself to not ask anyone for help and see how far I went. Unfortunately, at that point, I did not make it to shipping the code to production without help, because I wasn’t able to get the agent to understand how to configure my local environment correctly. Then fast forward to, like, I think it’s probably the beginning of this year, 2026, I did the same thing and it just worked. And I think, I mean, you’ve definitely seen this. I’ve heard you talk about this where like, there’s really been an inflection point with the latest models of being able to just figure things out. Yeah. And I’ve gotten to a point where, like, I was shipping in five different languages to production. And I think it’s just super powerful, and I think it’s very hard to believe it until you actually force yourself to play with it.

“It wasn’t until I was using Claude Code that I was shipping production code again. I had a major comeback.”
Andy Fang Co-founder and CEO, DoorDash

‍Boris: Funny. There’s this thing that happens where you try something and you use an old model, and the product doesn’t really work. Yeah, this doesn’t work. And then you just, like, try again in a couple of months. It might just work. And this used to be like the worst idea before LLMs because it’s sort of dysfunctional to take the same idea and then just, like, try it over and over again. It’s like you should be learning, but actually now trying just that same exact idea with the newer model. Sometimes it just works.

Andy: I think something that we’ve tried to get the teams to unlearn at DoorDash is like, it’s okay to throw away your idea. Like, because I think sometimes with engineers, you have a real strong affinity to something you’ve built that works. But I think as the models change to the capabilities, channels like, hey, look like whether it’s your setup or like maybe an agent that you’re building, it’s like you got to reimagine how you’re building this stuff with how the capabilities are changing so fast. And so I think it’s as a leader, if you can really lean in and play with this stuff yourself. I set a goal for our engineering managers like, hey, every engineering manager, you should try to set a goal to ship production code. Not like a prototype, because you can ship a prototype on your own local setup pretty easily. But try to go through all the hoops at DoorDash to get something merged in production and do it yourself. It’ll open your eyes both in terms of the capabilities of the models, but also like, hey, for the engineers on the team, what’s blocking them or what’s causing them to not move as fast as they ideally could?

Boris: How has this worked? Is it working well? Is every manager like, yeah, let’s go?

Andy: I think what’s really landed with people, DoorDash is we are here to invest in you all, to give you all the token budgets and the tools for you to play around, explore these coding agents and get them to work well for you. And I think that message is really stark. And I think for managers and particularly, as they’ve kind of played around with it, they start to understand it too. And so I think, you know, I wouldn’t say we’re perfect by any means, but I think we’re definitely getting people to, to go along the curve.

Boris: This is something that I hear over and over from leaders. And it’s something I feel myself too, that this is just the most fun I’ve ever had coding. Yeah. And just building in general to the part that I, you know, I enjoy the act of writing code, but also the thing that I always cared about the most is the result. And now I can just prototype really fast and iterate really fast and it’s so much fun. But then it has this other side of like, you just have all these agents running and you’re constantly context switching. Absolutely. And it’s hard. It’s a different way of working.

Andy: I think it’s very mentally taxing at times. And then there’s also things that new problems that come up, which I’m sure you guys are dealing with as well as like if there’s all this code that’s being shipped now, people start complaining about, oh my gosh, how long it takes for the code to get merged. And like, there’s so many processes on CI/CD that we need to reimagine or overhaul as well. And you know, we’ve invested in AI code review agents to make it easier for people to review the code. But now that there’s so much code, people are kind of just rubber stamping the code reviews, based on whatever the agent’s telling them. So it’s like a very interesting time where, for example, with security-related issues, a lot more security-related issues are cropping up, not just at DoorDash. Industry wide, now we need to figure out how to get AI to also help catch these security issues before we ship it to production as well. So it’s kind of like a cat and mouse game and a little bit it’s like, as the capabilities are increasing as the throughput’s increasing, making sure that people are catching up and we’re using AI to help streamline the automation.

Boris: When did you first introduce Claude Code to DoorDash and how did you think about it?

Andy: So sometime in 2025, we introduced Claude Code and then people started using it. We worked pretty closely with our IT security teams to make sure that, like, hey, for this type of stuff, like we’re going to have a special like procurement and review process for these AI tools because the industry and the landscape is moving so fast, we want to make sure people get access to the stuff pretty much right away. I would say the true inflection point was probably at the beginning of this year or late last year. And since then, with our coding velocity, we’ve seen a correlation with the adoption of Claude Code and basically like throughput for the teams. But I would say it all kind of stemmed back to, both executive leadership support, but also like partnership with IT, security and engineering to just make sure that like, hey, with the tools that are available, like try to get people access to it as quickly as possible and not be so stringent on budgets to start with. And just optimize for letting people explore the landscape.

Boris: Yeah. So it’s like ‘Give people the ability to explore,’ but then also set the right controls. Yes. Like security is not negotiable.

Andy: Exactly. Security was very much in the loop. And I think our security team has done a phenomenal job of moving quickly with the industry while partnering closely with us to make sure that they have their eyes on the types of tools that we’re getting access to.

Boris: So with all these all these different tools, with this totally new way of working, how do you like, make people feel safe experimenting with it?

Andy: Early on our mindset was like, give it, give the tools to the people and see who the early adopters are and just see what they feel like is working. What we’ve done since then is try to plug examples of success cases, whether it’s particular projects or people who have done a good job, and get them to be the advocates within their team. And I think one thing we’ve tried to emphasize is try to, as much as possible, get people to produce written artifacts. So because like, yes, you can maybe do like all hands or maybe you have some sort of team Slack channel where you’re talking about all the cool workflows you’ve done. But like when it comes to written artifacts and stuff, I can share with the entire company. And so that’s why we’ve seen some success there. But with an organization of our size, it’s kind of hard to uniformly enforce that. But that’s generally the mindset I’ve tried to encourage across the organization is like each team needs to have their own channels and forums for people to feel comfortable sharing. Both the wins and the like, the shortcomings, to be honest, it’s like it’s just as important to showcase, hey, here’s something I did that was cool is also important to show, hey, here’s this workflow that I tried that didn’t work, or here’s this integration that I did that like wasted a bunch of tokens. You know, I think we want people to feel comfortable sharing that type of stuff as well. And then return artifacts to that because that’s scalable for both for the agents to pick up and learn from. But also just for people to see more across the company.

Boris: Yeah. When I talk to, like, engineering leaders, this is something that I hear all the time, like people are trying to figure out, how do I just give everyone tokens and then, you know, like let them experiment? Or do I start with, like, a pilot with some subset of the org? Yeah. And the advice I usually give is actually really similar to this: give everyone tokens because you don’t know who the innovation’s going to come from.

Andy: Exactly. Yes. I think that’s actually really interesting. I 100% agree. It’s like it’s hard to predict who the early adopters are going to be, because when there’s something so disruptive to your workflow as coding agents, there are some people who are going to be initially resistant to it who might be very productive in their current setup. But there are people who might be really embracing it, who you would not have guessed. And so I think, yeah, it’s hard to predict sometimes who the who, the early adopters and the power users are going to be.

Boris: So you started, you know, using code and people started advocating for these tools. And then fast forward to today. How does DoorDash use Claude Code?

Andy: It’s pretty much widespread across the org. In terms of people either using Claude Code or using Claude models within like other harnesses. We’re investing a lot more in automation and basically able to tap into the increased throughput. How do you make sure that’s as frictionless as possible? So investments into CI/CD, using Claude to build AI code review agents for us, we actually have built an internal platform, that we call Flex. It’s an infrastructure investment where we have VMs that are in the DoorDash cloud, where you can spin up Claude sessions that are, blessed by security, that have access to the right type of tools. And that way you can actually fire off Claude sessions in the cloud. And that’s actually how our AI code review agent is powered as well, on top of that platform.

Boris: Super cool. That’s like the Claude Agent SDK.

Andy: Yeah. Using the Claude Agent SDK. And the Claude models are cool. And so that’s been super helpful for us to use those frameworks to basically build that.
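
For a sense of the shape of a code review agent, here is a minimal sketch. It is not Flex or DoorDash’s reviewer, and it swaps the Claude Agent SDK for Claude Code’s non-interactive mode (`claude -p`), piping in a branch diff. The prompt, the helper names, the `main` base branch, and the list of denied tools are all assumptions for illustration.

```python
import subprocess

# Assumption: hypothetical prompt, not DoorDash's.
REVIEW_PROMPT = (
    "Review the diff on stdin. List correctness bugs and security issues, "
    "each with a file name and a one-line reason."
)


def review_command(prompt: str = REVIEW_PROMPT) -> list[str]:
    """Build a non-interactive Claude Code call with edit and shell tools denied."""
    # Assumption: this deny list is one plausible policy for a reviewer.
    return ["claude", "-p", prompt, "--disallowedTools", "Edit,Write,Bash"]


def review_branch(repo: str, base: str = "main") -> str:
    """Return review text for changes on HEAD since it diverged from base."""
    diff = subprocess.run(
        ["git", "-C", repo, "diff", f"{base}...HEAD"],
        capture_output=True, text=True, check=True,
    ).stdout
    if not diff.strip():
        return "No changes to review."
    result = subprocess.run(
        review_command(), input=diff, cwd=repo,
        capture_output=True, text=True, check=True,
    )
    return result.stdout
```

Fixing the tool policy in code, rather than leaving it to each user, is one way a security team could sign off on sessions once instead of case by case.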

Boris: Yeah. Like the thing that you were saying before about how you start with the coding and then you kind of go like a bottleneck at a time and just break down the next wall, like over and over and over again. That’s that’s just like, so similar to what we’ve been going through too.

Andy: Actually, one thing that I forgot to mention in terms of how Claude’s being adopted in software engineering is, we’re actually encouraging adjacent functions to really adopt as well. So we actually set some goals for our designers to actually start shipping code to production. It didn’t go 100% smoothly, but I think directionally it was very good because it really forced designers to think about how to get directly embedded into the software development process. So I think that’s been really cool to see. And I think we’ve gone to a point now where I would say a lot of our best teams have designers and product managers embedded directly in the software development cycle. And they’re all using Claude to basically empower themselves. So now that we have a bunch of Claude adoption across the org, and we’re seeing, you know, massive increases in throughput, the challenge I’ve posed to the entire team is like, try to get projects done in 3 to 5x less time. So, like, if a project last year would have taken you 12 weeks, try to get it done in at max four weeks and using AI to do so. And I think when you set those kind of constraints, it it’s pretty eye opening in terms of the types of challenges people run into. And so a lot of it is around how they use coding agents and how people use standardized skills so that people can all get the learnings of the most prolific people. There is an engineer who did a massive code migration that would have historically taken four engineers over a quarter to do. One person did it in three weeks.

And I think, there’s other products where we shave the timelines by more than half of these massive products that we’re trying to launch. And we pulled the launch timelines in significantly. And so I think it’s like finding pockets where we’re seeing those and figuring out, okay, what did you do that was so successful getting them to publish written artifacts, as I mentioned earlier, so that people can, like, see what’s going on. Right now what we’re doing is we’re like, handpicking a couple of teams to really dive deep and, and give this kind of charter to, and just see what they come up with and like, kind of in a like, you know, in a blameless way in terms of like, you know, it’s okay. Like, this is a stretch goal. We’re going to see if we can hit it. And just we want to maximize obviously, the effort, but also the learnings in terms of what’s causing you friction or what are the hurdles that you’re facing.
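
A rough pass over Andy’s numbers shows that calendar speedup and effort savings are different ratios. The 12-week, four-engineer, and three-week figures are his; treating a quarter as about 13 weeks, and assuming everyone works on the migration full time, are simplifications for this sketch.

$$
\text{target range for a 12-week project: } \frac{12}{5} = 2.4 \ \text{to} \ \frac{12}{3} = 4 \ \text{weeks}
$$

$$
\text{migration, calendar time: } \frac{13}{3} \approx 4.3\times
\qquad
\text{migration, engineer-weeks: } \frac{4 \times 13}{1 \times 3} = \frac{52}{3} \approx 17\times
$$

Under those assumptions, the migration falls inside the 3 to 5x range on the calendar, while the drop in total effort is much larger because the team also shrank from four people to one.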

“The challenge I’ve posed to the entire team is like, try to get projects done in 3 to 5x less time.”
Andy Fang Co-founder and CEO, DoorDash

Boris: So what are some of the learnings from that from you know like experimenting and figuring out what are the pockets of adoption, what works to accelerate development, what doesn’t work like what’s like one surprising thing that works and one thing that doesn’t?

Andy: One thing for sure is smaller teams, is a great accelerant. Each person can kind of own a thing or a couple different domains, and you don’t have to, like, coordinate as much with each other or like, hey, I accidentally like stepping on your toes or whatever. Another good learning was actually like, it actually pays off to do some upfront investment to setting up your code base to be agent friendly. And one of our successful examples, the tech lead he jotted down on it like a couple dozen, maybe 50 plus like principles of architectural principles that he cared about for a particular code base. And he jotted it down in these markdown files within the GitHub repository and, basically so that when the agent was coding that he could reference these architectural principles. And it actually was super helpful. Another thing that was really helpful was standardizing skills across the team. So for example, for our mobile development, the team put together skills around basically making it really easy to spin up the simulator and test particular workflows, things that would be super manual and annoying for an engineer to instrument themselves is now just like a skill that you can call and kind of run in the background.

So I’d say those are some positive use cases that we saw in terms of AI adoption. The challenge that we ran into was particularly for more user facing features where you’re not just coding a platform change or code migration. It requires cross-functional buy-in. You need the designs to be aligned. You need to make sure that from a product perspective, you’re solving the right problems. And we have a lot of these processes that we’ve put in place for good reason, like product review or ship review or design review, things that historically were very important for us to get alignment with each other. But now, given how fast things are moving, it’s just like it’s a huge friction point. And so we’ve had to really build alignment with cross-functional leaders to make sure that if we want to really take advantage of AI velocity, it’s not just an engineering problem, it’s a whole company problem. Cross-functional leaders need to be brought in to change the way they work in order to unlock this type of velocity. Like we need to be okay with not necessarily having product review work in the same way. Or do we even need to have product review?

If we want designers to be coding directly, making changes. You know, historically, an engineer would have to spend a lot of time getting the design to be pixel perfect. But if the engineers can get it in a workable state, and then we can pass it off to the designer who can get to pixel perfect self sufficiently, that’s really powerful. I think something that we’ve generally found to be true is the more self-sufficient a team is or an individual is, the faster they can move. And so that’s kind of the philosophy that we’re trying to really push when we are encouraging people to be more AI forward.
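
The simulator skill Andy mentions could wrap a small script along these lines. This is a sketch assuming an iOS app and Xcode’s `xcrun simctl`, not the mobile team’s actual skill; the helper names, the arguments, and the fixed wait before the screenshot are hypothetical.

```python
import subprocess
import time


def smoke_test_steps(udid: str, app_path: str, bundle_id: str,
                     screenshot: str) -> list[list[str]]:
    """List the simctl commands: boot, install, launch, then screenshot."""
    simctl = ["xcrun", "simctl"]
    return [
        simctl + ["bootstatus", udid, "-b"],  # boot if needed and wait until ready
        simctl + ["install", udid, app_path],
        simctl + ["launch", udid, bundle_id],
        simctl + ["io", udid, "screenshot", screenshot],
    ]


def run_smoke_test(udid: str, app_path: str, bundle_id: str,
                   screenshot: str, settle_seconds: float = 3.0) -> None:
    """Run the steps in order, stopping at the first failing command."""
    *setup, capture = smoke_test_steps(udid, app_path, bundle_id, screenshot)
    for command in setup:
        subprocess.run(command, check=True)
    # Assumption: a fixed delay is long enough for the first screen to draw.
    time.sleep(settle_seconds)
    subprocess.run(capture, check=True)
```

Checking a script like this into the repository and describing it in a shared skill would let everyone’s agent run the same steps and inspect the resulting screenshot.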

Boris: So less process, less design docs, less reviews.

Andy: And just like working directly in prototypes, if you’re a designer, like working directly in the code. Yeah. Basically streamlining a lot of the process or reimagining it maybe because like some of this process is there for important reasons. Maybe there’s compliance related things that need to go on, but then it’s just asking the team like, hey, if we want to shrink the timeline by 3x, like, what’s a way we can leverage agents to automate a lot of it, or make it faster? And I think the mindset in terms of how teams should change is like, hey, you don’t necessarily need everybody to be a domain expert, and in fact, you should encourage people to be as fluid across the code base as possible.

A lot of our mobile engineers, we actually encourage them now to try to be more full stack, which is a lot more accessible now than it was even a year ago. We still need domain experts in, for example, iOS to make sure that there’s particular parts of the architecture or kind of how we manage memory or latency and performance. There’s certainly domain expertise is important, but you don’t need your whole team to be an iOS expert. You can have much fewer of them. Be gatekeepers and figure out how to build agents to basically check for the things or write in MD files. Their architectural principles are things they care about. And you have a lot more people who can be generalists and moving fluidly across the codebase. And I think that’s like a mindset change. Also that we need to get people more comfortable with.
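
One way to put experts’ MD files in front of an agent is to index them from the project’s `CLAUDE.md`, which supports `@path` imports. The interview doesn’t say how DoorDash wires this up, so this is a sketch under assumptions: the `docs/principles` folder, the section heading, and the helper name are hypothetical.

```python
from pathlib import Path


def principles_index(repo: Path, folder: str = "docs/principles") -> str:
    """Return a CLAUDE.md section importing each markdown file in the folder."""
    # Assumption: principles live as *.md files in one hypothetical folder.
    files = sorted((repo / folder).glob("*.md"))  # sorted for stable diffs
    lines = ["# Architectural principles", ""]
    # Paths are repo-relative, which suits a CLAUDE.md at the repository root.
    lines += [f"- @{path.relative_to(repo).as_posix()}" for path in files]
    return "\n".join(lines) + "\n"
```

Keeping one file per domain, such as memory or latency, would let each expert own and review their principles separately while generalists pick up all of them through the agent.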

Boris: Yes. So when you have one of these small teams working on something, but you want to give them the space to experiment and to kind of figure out the process, how do you think about staffing this team? What’s the ideal kind of profile for it?

Andy: We try to make sure that for these teams that we’re giving these remits to, we want to make sure that they feel safe and experimenting and pushing here. So I will actually directly lean in or I’ll ask, like executives from like the engineering or, various adjacent functions to actually lean in with these teams and basically have like executive VP level sponsorship on that particular workstream to figure out, hey, what do you whatever you need to do to get unblocked, like you have the sponsorship from high up leadership to do so? Because one thing that I’ve seen not necessarily work as well in the beginning is if you ask people to do this, but they’re working within the same confines of, kind of their normal job, where, okay, like I need to go through all these processes or all this stuff, then they’re going to give up pretty quickly. Unless you empower them to be like, hey, you actually, not only are you going to get a token budget to kind of reimagine the things of AI, but I want you to raise to us your cross-functional leadership team, what is hindering you outside of just generating code?

And so I think that’s worked really well to make people feel safer. We’re still trying to figure out how to scale that. But ideally what would happen is as we see these success examples crop up, we share those written artifacts with various leaders. So that people can kind of organically try to adopt these practices.

Boris: Like the limiting factor used to be the speed of coding and that limited kind of the speed of delivery that dictated the team set up, that dictated having to have process in these org reviews and kind of like the cadence of exact check ins and all this stuff. Absolutely. And now, because engineering is so fast, it kind of forces you to rethink all stuff.

Andy: There’s actually so much more that a team of 3 to 5 can do. It’s almost like you kind of want to invest in making that unit move as fast as possible. Because like if you can get that unit to work 3 to 5 times faster, then that’s totally game changing for the org.

Boris: Okay. I wanted to touch on maybe a few, a few final things. So, how were you thinking about ROI? So you talked a little bit before about the first when you’re kind of early in the journey, you just want to give people as many tokens as possible with the experiment. Now you’re thinking a little bit more about ROI. How do you think about it?

Andy: I think for engineering it’s a little bit more straightforward because you can actually, I know, like code throughput, it’s not a perfect metric and it’s a gameable metric, but it’s directionally kind of correct in a lot of ways. And also the fact that, like, you can get more, you can get the same project done faster with fewer people means that the people you have today, you want them using it as much as possible. I think in knowledge work, I think we’re so early and I think to a point you made, I think there’s a lot of things outside of just like the triaging my email type use cases that I think are really powerful with Cowork that we’re just scratching the surface on, like, I think for sales teams, having to do outreach with like tens of thousands of merchants. Right? Like that’s a lot of manual work. And if we can really streamline that and make it more accurate and vetted, like with consistency via AI, that’s super powerful.

There’s two ways that we are thinking about it right now. One is just in terms of raising the baseline, like how much time are we saving the average person in terms of tasks that everybody needs to do? And then there’s where I think actually might actually end up being more impactful is on a per department or domain basis. Can we identify particular workflows to automate that would make it significantly more efficient to run that department. So that’s kind of how we’re thinking about it right now, but in the knowledge workspace, to be honest, we’re so early that we’re in an exploration phase right now.

Boris: Yeah. So for coding, it’s about like the volume of code increases. So like the code throughput you can measure and then the speed of delivery, you can measure pretty easily. And just like freed up people to do stuff.

Andy: Yeah. And I think ultimately for engineering well it’s not just engineering because it involves like design involves cross-functional support. But at the end of the day, we want customer value to be delivered faster. So if we can actually prove that out, not just in terms of code getting merged, but also like customers seeing the product live faster, I think for us that’s like the ultimate success metric.

Boris: Yeah, yeah. And then yeah, and like for knowledge work, we’re still figuring it out. It’s still domain dependent.

Andy: I think there is a lot of value to be had if we can get everybody to be even 10% more productive with this stuff, that’s huge, at a company of our scale. And so I do think there is value in terms of raising the floor. But I do think with knowledge work, there’s still a lot of explorations to be had around domain specific workflows.
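
As a back-of-the-envelope illustration of raising the floor, take the 4,000 employees from the introduction and assume, as a simplification, that a gain of $g$ applies evenly to all $N$ people and that output adds up linearly:

$$
\Delta = N \cdot g = 4{,}000 \times 0.10 = 400
$$

Under those assumptions, a uniform 10% gain is comparable to the output of about 400 additional people.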

Boris: And I guess it’s like it’s just back to the way that innovation actually happens. Like if you’re a top down, like, hey, you go automate this workflow, you might actually just pick the wrong workflow or the wrong person to automate it. Totally. But if you give everyone the freedom to experiment, you’re going to be surprised by, you know, some person over here automates this thing. Some person over here automates this thing, and you might not even have known it’s a bottleneck.

Andy: Totally. And that’s why, like, we’re trying to call them AI champions internally right now. It’s like we’re trying to identify champions within each domain, like sales or marketing or operations or, you know, support. And so we’re trying to identify who organically is cropping up, who’s doing this in their spare time. We’re just naturally gravitating and being prolific with these tools to really help figure out, okay, like if you’re the champion for this thing, one, I’m going to call you the champion for your domain. And then two is like, what can you what’s what are the big pain points within your domain? Because I don’t know. And then, can you figure out a way to either make that workflow a lot more streamlined using agents, or can you figure out a way to make it much easier for your coworkers to be streamlined using a shared set of skills

Boris: So like famously you started using AI in coding interviews pretty early, I think, before even we did. How do you think about it? Like, how do you find these people that succeed in this kind of environment that are happy, you know, experimenting and that enjoy this kind of work?

Andy: I think our mindset is give people the tools and just see who ends up naturally picking it up. One thing I’ve also found to be true is the people who are the most AI-pilled, they tend to find it fun. You know, you want people who are having fun with it, and those people will naturally, you will naturally find out about those people, whether it’s through Slack channels, or…

Boris: They’re going to tell.

Andy: They’re going to tell you. Yeah. Because they’re having so much fun and enthusiasm around that they can’t help but share the enthusiasm with their peers. So I think it hasn’t been that hard for us to find a champion, especially on the non-technical side. And then on the technical side, I think we’ve just found people who’ve naturally become power users and taken off of that.

Boris: Okay, I want to close with one last question. What is your advice for engineering leaders? So like other CTOs and leaders at other companies? And then on the flip side, what’s your advice for new grads? Sure. In college, right now you’re graduating. What would you tell each of them?

Andy: So I would say for the engineering leaders, make sure you use the AI so that, like, you can encourage your teams to use AI. But I also think it also gives you a sense of empathy in terms of the types of anxiety or stress that engineers might go through to change how they work. And it’s kind of an identity crisis in some ways for engineers who are so historically, a lot of people are tied to the craft of the code that they’re writing. But you kind of gotta let go of that a little bit. And I think as a leader, I think you really need to understand that. And the best way to understand this is play around with it yourself and understand how powerful these tools are, but also how drastically your workflow needs to change.

And then also encouraging people to share written artifacts. I’ll say it again. It’s like that’s, in my opinion, the most scalable way to distribute learnings at scale. It’s also a byproduct of it if you actually end up having artifacts that agents can read. So that’s what I would say to engineering leaders. New grads are picking this up so quickly in a lot of ways. My encouragement is like, like stay curious, play around with the tools. I think a lot of companies like DoorDash, what we are really excited about with the new grad talent is people who’ve grown up with this paradigm of working, who can surprise us in terms of ways that we can leverage technology that we didn’t think was previously possible.

Boris: Andy, thank you so much.

Andy: Yeah. Boris, it’s a pleasure to be on here. Thanks for having me.
