Case Study

How Doppel is building phishing defenses that repair themselves with Claude

Industry: Software
Company size: Small
Product: Claude Agent SDK
Location: North America

Within hours

to create and test a detection fix, down from days, weeks or months

About 68% fewer

legitimate emails flagged as malicious, with no dip in malicious recall

Doppel is a unified platform that stops phishing and other social engineering attacks aimed at people and, increasingly, the AI agents acting on their behalf. More than 300 customers, including dozens of the Fortune 500, rely on it. These are enterprise security teams led by CISOs in financial services, healthcare, defense, tech, retail and more, and they count on Doppel to catch fake login pages, cloned executive voices and convincing emails from “IT” across every channel an attacker might use. Because attackers now use AI to launch new campaigns in minutes, Doppel needs its defenses to improve just as quickly without letting accuracy slip. Doppel’s harness uses Claude models for the most demanding part of that work: diagnosing detection failures and proposing fixes. Doppel’s engineers also build with Claude every day.

With Claude, Doppel:

  • Creates and tests detection fixes within hours of a miss, down from days, weeks or months
  • Raised accuracy on its sealed holdout set from about 90% to 97%, as of December 2026
  • Cut legitimate emails flagged as malicious by about 68%, with no dip in malicious recall
  • Mapped a dozen targeted phishing lures from a single URL that no scanner had flagged
  • Found about three times as many distinct domains with Opus as with Sonnet in a deep-pivoting test, at about 30% lower cost per domain
  • Re-tests its model choices against its evals within a day of each new release

The challenge

Detection has to change as fast as attackers do

Before Doppel, security teams fought social engineering with tools that didn’t talk to each other. Email filters caught some messages, analysts investigated what got through, and impersonation campaigns spanning domains and social accounts were taken down one at a time, sometimes over weeks. Teams could see individual threats but rarely the campaign behind them.

AI has raised the pace. Attackers can now create phishing pages, lookalike domains and voice clones in minutes and run them across email, SMS, phone and social media at once. “A defense that depends on someone investigating each miss and patching detection weeks later can’t keep up with that,” says Rahul Madduluri, Co-founder and CTO, Doppel. “Our systems need to evolve at the rate attackers do.”

To keep pace, Doppel built a self-healing system that learns from real-world email threats. Claude helps identify the pattern behind an attack and suggests changes so that Doppel can detect similar threats in the future.

The solution

Claude assists with the step where judgment matters most

Doppel picks models by testing them. For each main workload, its Applied Cyber team of red-team and blue-team specialists keeps a golden dataset of labeled examples, plus a sealed holdout set that models are never tuned against. For high-volume work such as alert triage, the team sets an accuracy bar first, then picks the model with the best cost-performance tradeoff. The most capable models go to the hardest problems. When a new model ships, an automated suite runs it against the golden datasets and holdout set and compares its accuracy and cost with the current model, usually within a day. The machine learning engineer who owns that problem area makes the call on whether to switch.
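
The rule for high-volume work can be sketched in a few lines. This is a minimal illustration, not Doppel’s suite: it assumes “best cost-performance tradeoff” means the cheapest model that clears the accuracy bar, and the names `EvalResult` and `pick_model`, the model labels and all numbers are hypothetical.

```python
from dataclasses import dataclass


@dataclass(frozen=True)
class EvalResult:
    """Hypothetical summary of one model's run on an eval suite."""
    model: str
    accuracy: float        # fraction of labeled examples classified correctly
    cost_per_alert: float  # illustrative cost units


def pick_model(results, accuracy_bar):
    """Return the cheapest result that meets the bar, or None if none do."""
    # Assumption: accuracy is a hard gate, and cost only ranks the survivors.
    eligible = [r for r in results if r.accuracy >= accuracy_bar]
    return min(eligible, key=lambda r: r.cost_per_alert, default=None)


# Made-up numbers for illustration only.
results = [
    EvalResult("small", 0.91, 1.0),
    EvalResult("medium", 0.96, 3.0),
    EvalResult("large", 0.98, 9.0),
]
print(pick_model(results, accuracy_bar=0.95).model)  # medium
```

Setting the bar first means a cheap model can never win by trading away accuracy. The output is only a recommendation, since the owning engineer makes the final call.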

In a self-healing system, diagnosis carries the highest bar for accuracy. The same request to share a document could be routine collaboration or an impersonation attempt, and whatever the model decides gets distilled into the rest of the pipeline, so a wrong call here costs the most. The model has to read a miss and the classifier’s reasoning, then work out the general principle behind the failure instead of writing a rule around that one email.

An early test showed the kind of reasoning Doppel needed. In June, the team ran its investigation agent, then on Claude Sonnet, against a suspicious subdomain that every scanner read as an error page and that had zero detections. The agent tried a fabricated subdomain, saw that it resolved to the same IP address and identified that the attacker was using wildcard DNS to create a separate lure for each victim. It also flagged that the “410 Gone” error page was still loading content, which made it a decoy. From that one URL, the agent mapped a dozen lures aimed at employees of specific companies and identified the single abuse report that would take them all down.
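
The wildcard DNS probe is simple to express. The following is a minimal sketch of the idea rather than the agent’s actual tooling: the function names, the stub resolver, the `.example` domains and the documentation IP addresses are all hypothetical.

```python
import secrets
import socket


def system_resolve(host):
    """Return the set of IP addresses for host (empty if it does not resolve)."""
    try:
        return {info[4][0] for info in socket.getaddrinfo(host, None)}
    except socket.gaierror:
        return set()


def looks_like_wildcard(host, resolve=system_resolve):
    """True if a made-up sibling subdomain shares an IP address with host."""
    parent = host.split(".", 1)[1]
    # A random 24-character label is very unlikely to have its own DNS record.
    probe = f"{secrets.token_hex(12)}.{parent}"
    return bool(resolve(host) & resolve(probe))


def fake_resolve(host):
    """Hypothetical offline resolver: only lures.example has a wildcard record."""
    if host.endswith(".lures.example"):
        return {"203.0.113.7"}
    return {"198.51.100.4"} if host == "www.plain.example" else set()


print(looks_like_wildcard("victim.lures.example", fake_resolve))  # True
print(looks_like_wildcard("www.plain.example", fake_resolve))     # False
```

Wildcard records also have legitimate uses, so a match is a lead to combine with other evidence, not a verdict.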

Doppel ran its self-healing loop on Claude Opus and moved it to Claude Fable in November. “Claude is a strong fit for the work that requires deep reasoning and cybersecurity judgment,” says Victor Luo, Machine Learning Engineer, Doppel. “In the self-healing loop, that means understanding why a detection failed and turning that insight into an improvement that works.”

Claude at work across Doppel

A detection pipeline that improves itself

Every email passes through a funnel. Fast machine learning models screen it first, and suspicious messages get deeper analysis from a small LLM that looks at the content, the sender’s behavior and authentication, links and attachments, and attacker infrastructure mapped in Doppel’s Threat Graph. Each email gets a verdict of malicious, spam, graymail or benign, with a plain-language explanation. When an email is malicious, Doppel traces the sender domains and links to their source. Where authorized, Doppel can request takedowns of related infrastructure.
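
A two-stage funnel of this kind might look like the sketch below. Only the four verdict labels come from the description above. The `classify` function, the threshold, the stub models and the choice to mark low-scoring mail as benign are assumptions.

```python
VERDICTS = {"malicious", "spam", "graymail", "benign"}


def classify(email, fast_score, deep_analyze, threshold=0.2):
    """Return (verdict, explanation), escalating only suspicious mail."""
    # Stage 1 (assumption): a low suspicion score is cleared as benign.
    if fast_score(email) < threshold:
        return "benign", "Cleared by the fast screen."
    # Stage 2: the slower analyzer runs only on mail that scored as suspicious.
    verdict, explanation = deep_analyze(email)
    if verdict not in VERDICTS:
        raise ValueError(f"unexpected verdict: {verdict}")
    return verdict, explanation


def stub_score(email):
    """Hypothetical stand-in for the fast machine learning models."""
    return 0.9 if "password" in email["body"].lower() else 0.05


def stub_analyze(email):
    """Hypothetical stand-in for the small LLM stage."""
    if not email["authenticated"]:
        return "malicious", "Credential request from an unauthenticated sender."
    return "benign", "Credential notice from an authenticated sender."


lure = {"body": "Reset your password now", "authenticated": False}
print(classify(lure, stub_score, stub_analyze)[0])  # malicious
```

The design keeps the expensive stage off the mail that the fast screen clears.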

The self-healing loop starts from outside signals, such as a customer correcting a verdict, an analyst reclassifying an alert or a new threat vector. Claude triages each signal to decide whether the gap is in how Doppel understands email threats or in the pipeline itself. For gaps in understanding, Claude diagnoses the miss and proposes a detection change, and a separate Claude validator checks that the change generalizes beyond the example. Changes that hold up against the evals go to a person for final sign-off, and the improvement carries through to Doppel’s faster models.
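
The control flow of one run can be sketched as follows. It is a simplified outline under stated assumptions: `healing_run` and its callbacks are hypothetical, the evals are reduced to a single score, and the candidate names and scores are made up.

```python
def healing_run(signal, triage, propose, validate, score, baseline):
    """Return the best candidate for human sign-off, or None."""
    # Gaps in the pipeline itself are out of scope for this sketch.
    if triage(signal) != "understanding":
        return None
    # The proposer and the validator are separate callables.
    generalizing = [c for c in propose(signal) if validate(signal, c)]
    # Assumption: "holds up against the evals" means beating a baseline score.
    scored = [(score(c), c) for c in generalizing]
    passing = [pair for pair in scored if pair[0] > baseline]
    if not passing:
        return None
    return max(passing, key=lambda pair: pair[0])[1]


# Made-up candidates and eval scores for illustration only.
scores = {"narrow rule": 0.99, "general rubric fix": 0.96, "weak fix": 0.89}
best = healing_run(
    signal="customer corrected a verdict",
    triage=lambda signal: "understanding",
    propose=lambda signal: list(scores),
    validate=lambda signal, change: change != "narrow rule",
    score=scores.get,
    baseline=0.90,
)
print(best)  # general rubric fix
```

The narrow rule has the top score but fails validation, so it never reaches a reviewer. The function returns a candidate and deploys nothing.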

The loop runs under strict guardrails. It can change detection logic but not the evals it is graded against, and the model that proposes a change is never the one that approves it. A change that only fits the examples it was shown appears as a regression on the sealed holdout, which the loop never sees. Doppel also built a system that identifies noisy evaluation cases, gives them extra scrutiny and caches judgments at the case level, which delivers the statistical confidence of multiple evaluation runs at a fraction of the cost.
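
One plausible way to combine extra scrutiny with case-level caching is shown below. Doppel’s method is not spelled out here, so the sketch swaps in a simple technique of its own: probe each case twice, add votes only on disagreement, then cache the majority. `CachedJudge`, the vote counts and the scripted answers are assumptions.

```python
from collections import Counter


class CachedJudge:
    """Hypothetical wrapper around a noisy pass/fail judge."""

    def __init__(self, judge, probes=2, extra=5):
        self.judge, self.probes, self.extra = judge, probes, extra
        self.cache, self.calls = {}, 0

    def _ask(self, case_id, output, times):
        self.calls += times
        return [self.judge(case_id, output) for _ in range(times)]

    def verdict(self, case_id, output):
        # Keyed on the output too, so a changed output is judged afresh.
        key = (case_id, output)
        if key not in self.cache:
            votes = self._ask(case_id, output, self.probes)
            if len(set(votes)) > 1:  # assumption: disagreement marks a noisy case
                votes += self._ask(case_id, output, self.extra)
            self.cache[key] = Counter(votes).most_common(1)[0][0]
        return self.cache[key]


# Scripted judge answers keep the example deterministic.
scripted = {
    "stable": iter([True, True]),
    "noisy": iter([True, False, True, True, False, True, True]),
}
cached = CachedJudge(lambda case_id, output: next(scripted[case_id]))
for _ in range(3):  # the second and third passes are served from the cache
    run = {case: cached.verdict(case, "malicious") for case in scripted}
print(run, cached.calls)  # {'stable': True, 'noisy': True} 9
```

Repeated sampling is spent only where the judge wavers, and unchanged cases cost nothing on later runs.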

In one case, routine Google Workspace notifications were being flagged as malicious across customer mailboxes because the classifier leaned too heavily on a mismatch between the sender and the name in the signature. The loop proposed a change to the rubric, checked that it generalized and scored it against the evals. Within hours of the initial miss, the patch was ready, with no action required from the customer.

Investigations that build on each other

Doppel’s investigation agent goes deeper than a standard scan to see what a suspicious site is really doing, then pivots on anything unique to the threat actor, such as a phone number, a phishing kit or a dedicated server, to find related sites and infrastructure. What it confirms goes back to the Doppel Threat Graph, so the next investigation starts with more of the actor’s infrastructure already mapped.
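
Pivoting can be pictured as a breadth-first search over shared indicators, with results stored for reuse. This is a rough sketch, not the Threat Graph’s real interface: `pivot`, its callbacks, the dictionary standing in for the graph and the sample sites are hypothetical, and every lookup result is treated as confirmed.

```python
from collections import deque


def pivot(seed, extract, lookup, graph):
    """Return all sites reachable from seed through shared indicators."""
    seen, queue = {seed}, deque([seed])
    while queue:
        site = queue.popleft()
        # Assumption: extract() yields only indicators unique to the actor.
        for indicator in extract(site):
            if indicator not in graph:
                graph[indicator] = set(lookup(indicator))  # stored for reuse
            graph[indicator].add(site)
            for related in graph[indicator] - seen:
                seen.add(related)
                queue.append(related)
    return seen


# Made-up sites and indicators for illustration only.
indicators = {
    "a.example": ["phone:1"],
    "b.example": ["phone:1", "kit:x"],
    "c.example": ["kit:x"],
    "d.example": ["kit:y"],
}


def find_sites(indicator):
    """Hypothetical stand-in for an expensive infrastructure search."""
    return [site for site, found in indicators.items() if indicator in found]


graph = {}
print(sorted(pivot("a.example", indicators.get, find_sites, graph)))
# ['a.example', 'b.example', 'c.example']
```

Because `graph` persists, a later investigation that meets a known indicator skips the lookup. A production version would also need to refresh stale entries.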

Doppel weighs model cost by results. In a deep-pivoting test from October 5 to 14, 2026, the team ran Claude Opus and Claude Sonnet on the same stream of alerts. Each Opus run cost about twice as much but found about three times as many distinct domains, so each domain it found cost about 30% less. The more capable model was the cheaper one per result, which is why Doppel looks at cost per task completed, not cost per token.
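
A rough check with the rounded figures shows why. Here c and d are placeholder symbols, introduced only for this estimate, for the cost of a Sonnet run and the distinct domains it finds, and the factors of two and three are taken as exact.

$$
\frac{\text{Opus cost per domain}}{\text{Sonnet cost per domain}} \approx \frac{2c / 3d}{c / d} = \frac{2}{3} \approx 0.67
$$

That is roughly a third lower, in line with the reported figure of about 30% once rounding in the inputs is allowed for.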

Building with Claude every day

Doppel’s engineers code with agents daily, many using Claude Fable for planning and Claude Opus for execution, and they use Claude for code review and code security. Some of Doppel’s agents are built on the Claude Agent SDK. Beyond engineering, everyone at Doppel has access to Claude, and every team uses it in some way. Sales uses it to turn a narrative into a technical document and to red-team an argument before it reaches a customer, and marketing uses it to find keyword and content gaps in SEO data. Claude also answers product support questions in Slack.

Customer data stays protected

Before a real case goes into an eval or training set, a redaction step strips the recipient and other personal details, and emails that touch sensitive categories such as health information or anything about children are dropped. Doppel’s customer agreement bars any third-party AI provider from training on customer data, and Doppel’s agreements with those providers also prohibit this use. Doppel holds SOC 2 Type II and ISO 27001, 27701 and 42001 certifications.
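
The redact-or-drop step could be sketched like this. It is a deliberately minimal illustration: the field names, the placeholder tokens, the phone pattern and the `categorize` callback are assumptions, and real redaction would need far broader coverage than string replacement and one regular expression.

```python
import re

SENSITIVE = {"health", "children"}  # example categories, not a full list
PHONE = re.compile(r"\b\d{3}[-. ]\d{3}[-. ]\d{4}\b")  # assumption: 3-3-4 format only


def prepare_case(case, categorize):
    """Return a redacted copy of case, or None if it must be dropped."""
    if SENSITIVE & categorize(case["body"]):
        return None
    body = case["body"].replace(case["recipient"], "[RECIPIENT]")
    body = body.replace(case["recipient_name"], "[NAME]")
    body = PHONE.sub("[PHONE]", body)
    # Copy only the fields the eval needs; recipient fields are left out.
    return {"sender": case["sender"], "body": body}


def stub_categorize(text):
    """Hypothetical stand-in for a sensitive-content classifier."""
    return {"health"} if "diagnosis" in text.lower() else set()


case = {
    "sender": "it@lure.example",
    "recipient": "ana@corp.example",
    "recipient_name": "Ana",
    "body": "Hi Ana, confirm ana@corp.example or call 555-010-0199.",
}
print(prepare_case(case, stub_categorize)["body"])
# Hi [NAME], confirm [RECIPIENT] or call [PHONE].
```

Building the output from an allowlist of fields means a newly added field stays out of the dataset by default.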

“Claude is a strong fit for the work that requires deep reasoning and cybersecurity judgment.”
Victor Luo, Machine Learning Engineer, Doppel

The outcome

Fixes in hours, and more time for judgment

A detection fix can now be created and tested within hours, where it once took days, weeks or months, and fixes reach production in daily releases. As of December 2026, accuracy on Doppel’s sealed holdout had risen from about 90% to 97% over the previous month, and benign email flagged as malicious had fallen by about 68%, with no dip in malicious recall. Most proposals never reach a person, because the validator and the evals filter them first, and a human reviews only the best candidate from each run.
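
The sketch below uses the standard definitions of these three measures, since Doppel’s exact formulas are not given, and uses a hypothetical `metrics` helper on a made-up eight-email set unrelated to the results above.

```python
def metrics(labels, predictions):
    """Accuracy, benign-flagged-as-malicious count and malicious recall."""
    pairs = list(zip(labels, predictions))
    malicious = [p for y, p in pairs if y == "malicious"]
    return {
        "accuracy": sum(y == p for y, p in pairs) / len(pairs),
        "false_positives": sum(y == "benign" and p == "malicious" for y, p in pairs),
        # Assumption: the set contains at least one malicious email.
        "malicious_recall": malicious.count("malicious") / len(malicious),
    }


# Made-up toy data: two malicious emails followed by six benign ones.
labels = ["malicious"] * 2 + ["benign"] * 6
before = metrics(labels, ["malicious"] * 6 + ["benign"] * 2)
after = metrics(labels, ["malicious"] * 3 + ["benign"] * 5)

reduction = 1 - after["false_positives"] / before["false_positives"]
print(reduction, after["malicious_recall"])  # 0.75 1.0
```

A classifier could cut false positives just by flagging less mail, so checking recall confirms the gain did not come from missing real threats.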

Across the platform, alerts are triaged without an analyst. As of mid-November 2026, false-positive takedowns remained under 0.1% of the alerts Doppel acts on, and among confirmed mitigations, the median time from request to mitigation was under 30 minutes. Nearly all paid-ad takedown requests and a little over half of domain and social media requests are filed automatically.

That efficiency frees Doppel’s analysts for work that needs human judgment. Instead of moving alerts through queues, they label the hard cases that become evals, run investigations and red-team exercises, and write threat intelligence reports for customers. A report that took two to four days by hand now takes hours, because AI agents, including ones built on Claude, handle the evidence gathering and synthesis. Engineers spend less time firefighting and more time on new products. “Instead of patching one miss at a time, they’re building the systems that patch themselves,” says Natasha Mohanty, SVP of Engineering, Doppel.

For now, a person still reviews, validates and deploys each fix. Doppel is exploring related uses for this workflow and building the same self-healing approach into the rest of its products as it expands its platform to protect agents and people.

“We’ve learned it’s important to invest in how much we measure performance as much as the agent itself. Building evaluations early, making sure they reflect real customer value, and making sure there is a feedback loop from the real world is important. This foundation provides the confidence to move faster as the models get better,” says Davis Craig, Head of Applied Cyber, Doppel.

“We’ve learned it’s important to invest in how much we measure performance as much as the agent itself. Building evaluations early, making sure they reflect real customer value, and making sure there is a feedback loop from the real world is important. This foundation provides the confidence to move faster as the models get better.”
David Craig Head of Applied Cyber, Doppel