Case study | Claude Platform

Dust enables agents to go deeper at lower cost with Claude

Industry: Software
Company size: Startup
Location: Europe

$10K/day saved on model spend after optimizing prompt caching

8+ tool-calling steps per agent run, up from 4–5, with no engineering changes needed

Dust is a multiplayer AI platform for human-agent collaboration. It gives companies a shared workspace where teams can build, deploy, and manage model-agnostic AI agents connected to their company knowledge, tools, and workflows, without writing code. The agents read from a company’s stack and write back to it: updating the CRM, drafting a report, or kicking off a workflow. Teams at companies like Datadog, Vanta, and 1Password use Dust, and together they have deployed more than 300,000 agents.

With Claude, Dust achieved:

  • An 18% reduction in overall model spend, roughly $10K per day, after optimizing prompt caching
  • An increase in cache reads from 30% to 65% of input tokens, cutting input spend by 22%
  • An increase in autonomous tool-calling depth from 4–5 to 8+ steps per agent run, with no engineering changes
  • A redesigned execution loop supporting up to 24 tool calls per run
  • Deep Research workflows, orchestrated by Claude, that run for 10+ minutes across data warehouses, the web, and internal sources
  • A standard integration layer built on Model Context Protocol (MCP), with Dust operating as both client and server

The challenge

Agents enterprise teams trust with real work

Dust’s premise is that the people who build the most useful AI agents are the ones closest to the work. That includes the RevOps lead automating deal prep, the chief of staff rebuilding onboarding, and the support manager turning ticket routing into a system. Dust calls them AI operators. “They’re not always engineers,” said Stanislas Polu, co-founder and CTO of Dust. “They’re the people who understand the work deeply enough to build the systems that automate it.”

For that premise to hold, the agents those operators build must be able to act reliably across a company’s systems. What makes this possible is the model behind them. As Polu put it: “You can’t save time with AI you don’t trust. Our goal was to make AI agents accurate and capable enough that enterprise teams trust them to do real work, not just answer questions.”

The solution

Choosing the model agents could trust

Dust allows customers to pick the model behind any Dust agent from a dropdown menu, with no code changes required. In those comparisons, one pattern held, Paul said: “Claude consistently stood out on the criteria that matter most: instruction-following, nuanced writing, and reliable tool use.”
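
One way to make the model a dropdown choice is to store it as a plain setting on the agent and resolve it at run time. The following is a minimal sketch of that idea, not Dust’s code: the Agent type, the adapter registry, and the model names are all hypothetical, and the adapters are stubs that echo their input instead of calling a provider.

```python
from dataclasses import dataclass, replace
from typing import Callable

# Hypothetical interface: (instructions, message) -> reply text.
Adapter = Callable[[str, str], str]


@dataclass(frozen=True)
class Agent:
    """Hypothetical agent definition; the model is just a setting."""
    name: str
    instructions: str
    model: str


def stub_adapter(label: str) -> Adapter:
    """Build a stand-in adapter that echoes its input instead of calling an API."""
    def call(instructions: str, message: str) -> str:
        return f"[{label}] {instructions} | {message}"
    return call


# Hypothetical registry: one entry per option in the dropdown.
ADAPTERS: dict[str, Adapter] = {
    "model-a": stub_adapter("model-a"),
    "model-b": stub_adapter("model-b"),
}


def run(agent: Agent, message: str) -> str:
    """Look up the adapter named by the agent's model setting and call it."""
    return ADAPTERS[agent.model](agent.instructions, message)


def compare(agent: Agent, message: str) -> dict[str, str]:
    """Run the same agent on every registered model, changing only the model."""
    return {name: run(replace(agent, model=name), message) for name in ADAPTERS}


deal_prep = Agent("deal-prep", "Summarize the account.", "model-a")
results = compare(deal_prep, "Prepare for the renewal call.")
print(results)
```

Because the instructions and the task stay fixed, any difference in the output can be attributed to the model.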

The difference showed up most clearly in autonomous research. As Claude’s agentic capabilities improved, the number of sources it consulted for a single research task grew from five to fourteen. “The new Claude models didn’t just answer the question; it proactively explored adjacent information and synthesized across sources,” Polu noted. “That behavior is exactly what enterprise agents need.”

Complex workflows with optimized prompt caching

Dust provides the orchestration, trust, and enterprise infrastructure around models like Claude. This includes an LLM picker (with an automatic router coming soon), a retrieval pipeline connecting more than 100 data sources, a framework for delegating work across sub-agents, and the no-code agent builder itself. It also includes governance over how agents operate across a company’s systems: permission-aware retrieval, role-based access, and audit logs keep each agent within the data and tools its user is cleared for. Beneath the interface, each model, including Claude, gets its own prompting and context strategy, so a more capable model never adds complexity for users.
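
The three governance controls can work together in a single retrieval step. Here is a minimal sketch, assuming each document carries a set of allowed roles; the types, roles, and sample documents are hypothetical, and a substring match stands in for real search ranking.

```python
from dataclasses import dataclass, field


@dataclass(frozen=True)
class Document:
    """Hypothetical record: text plus the roles allowed to read it."""
    doc_id: str
    text: str
    allowed_roles: frozenset[str]


@dataclass(frozen=True)
class User:
    """Hypothetical user on whose behalf the agent acts."""
    name: str
    roles: frozenset[str]


@dataclass
class Retriever:
    documents: list[Document]
    audit_log: list[dict] = field(default_factory=list)

    def search(self, user: User, query: str) -> list[Document]:
        # Role-based filter first: drop anything the user is not cleared for.
        visible = [d for d in self.documents if d.allowed_roles & user.roles]
        # Assumption: substring matching stands in for real retrieval.
        hits = [d for d in visible if query.lower() in d.text.lower()]
        # Record who searched for what and which documents were returned.
        self.audit_log.append(
            {"user": user.name, "query": query, "returned": [d.doc_id for d in hits]}
        )
        return hits


retriever = Retriever([
    Document("crm-1", "Pipeline review notes", frozenset({"sales"})),
    Document("hr-1", "Compensation review", frozenset({"hr"})),
])
seller = User("sam", frozenset({"sales"}))
found = [d.doc_id for d in retriever.search(seller, "review")]
print(found)  # ['crm-1']
```

Filtering before matching means restricted text never enters the model’s context, so the model is never asked to withhold something it has already seen.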

Earlier models produced truncated or unreliable results past a handful of tool calls; once Claude could chain many steps accurately, Dust raised the limit. “Our existing defaults, three tools per run with a maximum of eight, were too restrictive,” Polu said. “The model would hit the tool limit and produce truncated results.” Dust redesigned its execution loop to support up to 24 tool calls per run.
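
A small loop shows why the cap matters. This is a minimal sketch rather than Dust’s execution loop: the limits of 8 and 24 come from the account above, while the action format, the search tool, and the scripted model (which wants fourteen lookups before it answers) are hypothetical stand-ins.

```python
from dataclasses import dataclass
from typing import Callable, Optional


@dataclass
class RunResult:
    text: Optional[str]
    tool_calls: int
    truncated: bool


def run_agent(model: Callable, tools: dict, task: str, max_tool_calls: int) -> RunResult:
    """Alternate model turns and tool calls until an answer or the cap."""
    history = [("user", task)]
    calls = 0
    while True:
        # Hypothetical action format: {"type": "final"} or {"type": "tool"}.
        action = model(history)
        if action["type"] == "final":
            return RunResult(action["text"], calls, truncated=False)
        if calls == max_tool_calls:
            # The model wants another tool call but the budget is spent.
            return RunResult(None, calls, truncated=True)
        history.append(("tool", tools[action["tool"]](action["arg"])))
        calls += 1


def scripted_model(history: list) -> dict:
    """Hypothetical stand-in that asks for 14 lookups before answering."""
    seen = sum(1 for role, _ in history if role == "tool")
    if seen < 14:
        return {"type": "tool", "tool": "search", "arg": f"source-{seen + 1}"}
    return {"type": "final", "text": f"report from {seen} sources"}


tools = {"search": lambda name: f"contents of {name}"}
old = run_agent(scripted_model, tools, "research the account", max_tool_calls=8)
new = run_agent(scripted_model, tools, "research the account", max_tool_calls=24)
print(old.truncated, new.text)  # True report from 14 sources
```

The same model is cut off at a cap of 8 and finishes under a cap of 24, using only the 14 calls it needs.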

That autonomy opened up complex workflows that weren’t practical before. Dust’s Deep Research agents now orchestrate sub-agents across data warehouses, the web, and internal sources, running for ten minutes or more to produce a single synthesized report. The trade-off for longer runs was higher token consumption. To offset it, Dust worked with Anthropic’s Applied AI team to optimize prompt caching, landing on a three-tier structure: globally shared instructions cached for an hour, with workspace context and per-user context cached for shorter windows.
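
The tiers can be pictured as three cache breakpoints in one system prompt. Below is a minimal sketch that builds, but does not send, a request body using the cache_control field of Anthropic’s Messages API. The one-hour tier follows the description above; the five-minute lifetime for the other two tiers, the helper name, the model placeholder, and the sample text are assumptions, not Dust’s configuration.

```python
import json


def build_request(global_text: str, workspace_text: str, user_text: str,
                  question: str) -> dict:
    """Hypothetical helper: order system context from most to least shared."""
    tiers = [
        (global_text, "1h"),     # shared by every workspace, cached for an hour
        (workspace_text, "5m"),  # assumption: five-minute window
        (user_text, "5m"),       # assumption: five-minute window
    ]
    return {
        "model": "MODEL_ID",  # placeholder, not a real model name
        "max_tokens": 1024,   # arbitrary illustrative value
        # Each cache_control marks a breakpoint covering the prefix up to it.
        "system": [
            {
                "type": "text",
                "text": text,
                "cache_control": {"type": "ephemeral", "ttl": ttl},
            }
            for text, ttl in tiers
        ],
        # The question changes on every call, so it has no breakpoint.
        "messages": [{"role": "user", "content": question}],
    }


request = build_request(
    "Platform-wide agent instructions.",
    "Context for one workspace.",
    "Context for one user.",
    "Summarize this week's pipeline.",
)
print(json.dumps(request, indent=2))
```

Order matters because caching matches on the prompt prefix: with the most widely shared text first, a change in per-user context leaves the earlier tiers reusable. In practice, a prefix also has to reach a model-specific minimum length before it is cached, which these short sample strings would not.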

Dust also adopted Model Context Protocol (MCP), the open standard Anthropic created for connecting models to tools. As an MCP client, Dust lets its agents reach any compatible tool through one standard interface, so they can create an issue, update a CRM record, or query a database without a custom integration for each. As an MCP server, Dust exposes its own agents and context to other MCP-aware systems. Together, the two roles make Dust the orchestration layer between Claude and a company’s tools.
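
The standard interface is a small set of JSON-RPC 2.0 methods. This minimal sketch shows both roles in one process using MCP’s tools/list and tools/call methods; it leaves out the initialization handshake and the transport, and the create_issue tool and helper functions are hypothetical.

```python
import json

# Hypothetical tool; its handler returns a string instead of calling a tracker.
TOOLS = {
    "create_issue": {
        "description": "Create an issue in a tracker.",
        "inputSchema": {
            "type": "object",
            "properties": {"title": {"type": "string"}},
            "required": ["title"],
        },
        "handler": lambda args: f"Created issue: {args['title']}",
    }
}


def serve(raw: str) -> str:
    """Server role: answer one JSON-RPC request."""
    request = json.loads(raw)
    reply = {"jsonrpc": "2.0", "id": request["id"]}
    params = request.get("params", {})
    if request["method"] == "tools/list":
        # Advertise each tool's name, description, and input schema.
        reply["result"] = {"tools": [
            {"name": name, "description": t["description"],
             "inputSchema": t["inputSchema"]}
            for name, t in TOOLS.items()
        ]}
    elif request["method"] == "tools/call":
        tool = TOOLS.get(params["name"])
        if tool is None:
            reply["error"] = {"code": -32602, "message": "Unknown tool"}
        else:
            text = tool["handler"](params.get("arguments", {}))
            reply["result"] = {"content": [{"type": "text", "text": text}]}
    else:
        reply["error"] = {"code": -32601, "message": "Method not found"}
    return json.dumps(reply)


def send(request_id: int, method: str, params: dict) -> dict:
    """Client role: a direct function call stands in for the transport."""
    message = {"jsonrpc": "2.0", "id": request_id, "method": method, "params": params}
    return json.loads(serve(json.dumps(message)))


listed = send(1, "tools/list", {})
called = send(2, "tools/call",
              {"name": "create_issue", "arguments": {"title": "Fix login"}})
print(called["result"]["content"][0]["text"])  # Created issue: Fix login
```

The client has no tool-specific integration code: it discovers tools from their schemas and invokes each one through the same method.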

The outcome

$10K a day saved, and agents that run deeper

The caching work paid off first on the bill. Cache reads more than doubled, from about 30% to 65% of input tokens. Input spend fell 22%, and overall model spend fell 18–19%, roughly $10K saved per day. That efficiency lets Dust spend its budget on running agents deeper and longer instead of on reprocessing repeated context.
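
A back-of-the-envelope calculation shows how these figures relate. The sketch below is illustrative, not Dust’s accounting: it assumes that all savings came from input tokens and that a cache read costs 10% of the base input price, and its best-case estimate ignores the premium charged for cache writes.

```python
def blended_input_cost(read_share: float, read_price: float = 0.10) -> float:
    """Cost per input token relative to the base price of 1.0.

    Assumption: a cache read costs 10% of the base price, and every other
    token is billed at the base price (cache-write premiums are ignored).
    """
    return read_share * read_price + (1.0 - read_share)


# Reported figures: $10K/day saved, 18-19% overall drop, 22% input drop.
saved_per_day = 10_000
overall_drops = (0.18, 0.19)
input_drop = 0.22

# Daily spend before the change, implied by savings / overall drop.
implied_baseline = [saved_per_day / drop for drop in overall_drops]

# Assumption: all savings came from input, so overall = share * input drop.
implied_input_share = [drop / input_drop for drop in overall_drops]

# Best-case input savings when cache reads rise from 30% to 65% of tokens.
best_case_drop = 1.0 - blended_input_cost(0.65) / blended_input_cost(0.30)

print([round(x) for x in implied_baseline])        # [55556, 52632]
print([round(x, 2) for x in implied_input_share])  # [0.82, 0.86]
print(round(best_case_drop, 2))                    # 0.43
```

Under these assumptions, input tokens made up more than 80% of spend. The best-case estimate of about 43% sits well above the reported 22%.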

Use cases like deep research and workflow orchestration have helped Dust spread across teams, driving an average of 70% weekly active usage across customer organizations. The same pattern is visible inside Dust, where engineers use their day-to-day work as a testing ground for what the platform can bring to customers. “The role of an engineer at Dust is evolving from writing code to directing, reviewing, and orchestrating AI-generated output,” Polu said. More attention now goes to architecture, product judgment, and quality.

Claude Code is one of the tools driving that shift: it serves as a day-to-day coding partner, a GitHub Action that reviews pull requests, and a way to turn well-scoped tasks into ready-for-review PRs. One engineer built a skill that pulls company context from Dust mid-session. This adoption is part of a broader move that took the share of AI-written code at Dust from roughly 30% in early 2025 to between 60% and 90% today, depending on the engineer. The transition happened in weeks rather than months. “We’re still figuring out what it means to be a great engineer in this paradigm,” Polu said. “But we’re pushing the envelope of what a small, focused team can ship when AI handles more of the mechanical work and humans focus on the decisions that actually matter.”
