Case study | Claude Agent SDK

Duvo automates enterprise operations across legacy systems with Claude

Industry: Software
Company size: Startup
Product: Claude Platform
Location: EMEA

€2.8M+ in annualized savings captured in three months for one multi-billion-euro retailer

Eight weeks on average from first conversation to production deployment with measured savings

Duvo builds AI agents that run procurement, supply chain, and category management processes for multi-billion-euro retail and CPG companies. The agents work across every system involved: ERPs, supplier portals, spreadsheets, email, even phone calls. Duvo is built entirely on Claude, using the Agent SDK to orchestrate across workflows, with every API call running under Anthropic’s Zero Data Retention mode.

With Claude, Duvo achieved:

  • €2.8M+ in annualized savings within three months for its customer Rohlik Group, across processes that had never been systematically run
  • Annual supplier negotiations shortened by one month at Rohlik Group, with approximately 80% automated from preparation through contract generation to ERP write-back
  • 40%+ of team capacity freed up on average across enterprise procurement, supply chain, and retail operations by reducing manual work
  • Eight weeks on average from first conversation to production deployment with measured savings
  • Production deployment within days of adopting the Claude Agent SDK

The challenge: The cost of “abandoned work” in enterprise operations

Duvo’s customers have operations teams that know exactly what needs to happen but can’t get to all of it. Buyers manage ordering across SAP, supplier portals, and email. Category managers track commodity prices in spreadsheets they built themselves. Procurement coordinators chase confirmations by copying status between systems. These teams cover the top 20 suppliers and the most urgent issues. But the long tail, hundreds of smaller actions worth millions in aggregate, never gets touched.

“The real process lives in people’s heads: which supplier needs chasing, which portal field actually matters, which exception to escalate and which to just fix,” said Marek Paris, co-founder and CPTO at Duvo. “The reason no one has automated these processes before is that the work crosses too many systems.”

The blocker isn’t a missing dashboard. The work spans systems that don’t connect, and no two companies use the same stack. Traditional automation stalls because there are no clean APIs, the IT backlog is years long, and every exception requires judgment. Duvo calls this “abandoned work”: processes worth millions that nobody runs because there aren’t enough hours in the day.

The solution: Selecting Claude for messy, multi-step work

After evaluating multiple model providers, Duvo committed to a single-provider architecture on Claude. The product defaults to Sonnet 4.6, with browser-use agents often using Opus 4.6.

“What set Claude apart was its performance on messy, ambiguous tasks,” explained Tomas Čupr, co-founder and CEO. “Parsing a supplier email that half-confirms a delivery while raising a pricing dispute. Navigating a SAP GUI screen with dozens of fields. Making judgment calls on exceptions without hallucinating business rules.”

Two factors cemented the decision. First, the model’s reasoning depth was especially strong for multi-step work. Second, the developer tooling closed the remaining gap: the Model Context Protocol (MCP), the Agent SDK, and computer use gave Duvo a complete foundation for running agents in production, with structured human-in-the-loop workflows and Zero Data Retention on every API call. Building on a single provider’s stack meant fewer integration seams and a consistent security model across every agent run.

“Other providers offer a model. Anthropic offers the infrastructure to run agents in production with the governance enterprises require,” Paris said. “When we saw all of these working together, with Claude’s model quality as the foundation, going all-in was straightforward.”

Agents that cross every system boundary

Duvo’s agents operate enterprise systems through their actual interfaces, not through APIs that may not exist. “Claude’s computer use and MCP integrations are what made this technically possible,” said Ondrej Romancov, Head of Product Engineering. “Before that, the heterogeneity of enterprise stacks was an unsolvable problem for automation.”

In one session, a single agent run might log into a supplier portal, extract delivery status for 50 purchase orders, cross-reference it against SAP, identify discrepancies, check contract terms, decide whether to escalate or auto-correct, send follow-up emails, and log the outcome.
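The cross-reference and decision steps in such a run can be pictured with a minimal sketch. It is not Duvo’s implementation: it uses fixed rules in place of the model’s judgment, and the record fields, the two-day grace period, the action names, and the sample orders are all assumptions made for illustration.

```python
from dataclasses import dataclass
from datetime import date

# Assumption: a contract term tolerating date shifts of up to two days.
GRACE_DAYS = 2


@dataclass(frozen=True)
class Order:
    """One purchase order as reported by one system (hypothetical fields)."""
    po_id: str
    quantity: int
    delivery_date: date


def reconcile(portal: list[Order], erp: list[Order], grace_days: int = GRACE_DAYS):
    """Return one (po_id, action, reason) entry per order found in either system."""
    erp_by_id = {order.po_id: order for order in erp}
    outcomes = []
    for seen in portal:
        expected = erp_by_id.pop(seen.po_id, None)
        if expected is None:
            outcomes.append((seen.po_id, "escalate", "not found in ERP"))
            continue
        shift = (seen.delivery_date - expected.delivery_date).days
        if seen.quantity != expected.quantity:
            # Assumption: any quantity mismatch goes to a person.
            outcomes.append((seen.po_id, "escalate", "quantity mismatch"))
        elif shift == 0:
            outcomes.append((seen.po_id, "ok", "systems agree"))
        elif abs(shift) <= grace_days:
            outcomes.append((seen.po_id, "auto_correct", f"date moved {shift:+d} day(s)"))
        else:
            outcomes.append((seen.po_id, "escalate", "date outside grace period"))
    # Orders left over exist in the ERP but have no status in the portal.
    for po_id in erp_by_id:
        outcomes.append((po_id, "follow_up", "no status in supplier portal"))
    return outcomes


# Hypothetical sample data.
portal_orders = [
    Order("PO-1", 100, date(2025, 3, 2)),
    Order("PO-2", 80, date(2025, 3, 4)),
    Order("PO-3", 40, date(2025, 3, 3)),
]
erp_orders = [
    Order("PO-1", 100, date(2025, 3, 2)),
    Order("PO-2", 80, date(2025, 3, 3)),
    Order("PO-3", 50, date(2025, 3, 3)),
    Order("PO-4", 10, date(2025, 3, 5)),
]
outcomes = reconcile(portal_orders, erp_orders)
for po_id, action, reason in outcomes:
    print(po_id, action, reason)
```

Every order ends up with a logged outcome, including the one the supplier never reported on. That last case is typical of the long-tail work that manual chasing misses.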

“Before the SDK, critical context disappeared between agent handovers,” Romancov said. “Now we run one capable agent per job with access to all the tools it needs. Context stays intact across the entire operation.”

High-risk actions require human approval. When a human responds, the agent persists that decision for future runs. Over time, the system accumulates the operational judgment that used to exist only in people’s heads.
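One simple way to combine an approval gate with remembered decisions is sketched here. The class name, the set of high-risk actions, the JSON file store, and the choice to key decisions by action and supplier are all assumptions; the case study does not say how Duvo stores or scopes these decisions.

```python
import json
import tempfile
from pathlib import Path
from typing import Callable

# Assumption: these hypothetical action names count as high risk.
HIGH_RISK = {"cancel_order", "change_price"}


class ApprovalGate:
    """Hypothetical gate that asks a human once and remembers the answer."""

    def __init__(self, path: Path, ask_human: Callable[[str, str], bool]):
        self.path = path
        self.ask_human = ask_human
        # Load decisions recorded by earlier runs, if any.
        self.decisions = json.loads(path.read_text()) if path.exists() else {}

    def allowed(self, action: str, supplier: str) -> bool:
        if action not in HIGH_RISK:
            return True  # Low-risk actions proceed without approval.
        key = f"{action}:{supplier}"  # Assumption: decisions are scoped per supplier.
        if key not in self.decisions:
            self.decisions[key] = self.ask_human(action, supplier)
            self.path.write_text(json.dumps(self.decisions))
        return self.decisions[key]


prompts = []


def reviewer(action: str, supplier: str) -> bool:
    """Stand-in for a real approval request; records the prompt and declines."""
    prompts.append((action, supplier))
    return False


with tempfile.TemporaryDirectory() as tmp:
    store = Path(tmp) / "decisions.json"
    first_run = ApprovalGate(store, reviewer).allowed("cancel_order", "supplier-a")
    # A fresh gate simulates a later run reading the persisted decision.
    second_run = ApprovalGate(store, reviewer).allowed("cancel_order", "supplier-a")
```

The reviewer is asked only once, and the second run reuses the stored answer. The key determines how far a past decision carries, so a production system would likely scope it more narrowly (by amount or contract, for example) and let decisions expire.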

The outcome: Recovering millions in abandoned work

The results from Rohlik Group, Europe’s leading online grocer with more than €1.5 billion in revenue, illustrate what becomes possible. The retailer tracks thousands of commodity-linked SKUs across five markets. Before Duvo, that tracking happened quarterly at best, and often not at all. Duvo now monitors prices continuously, builds negotiation cases, and initiates supplier outreach. The result: €1.45M in annualized savings in the first week, across 120+ SKUs and 15+ suppliers. Those savings came not from speeding up a slow process, but from a process the company had never been able to run. “This is the clearest example of ‘abandoned work’ becoming real value,” Paris said.

“That was one process,” said Olin Novák, CRO at Rohlik Group. “We’re now running dozens.” Within three months, annualized savings grew to €2.8M+.
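To show how monitoring a commodity-linked SKU can turn into a negotiation case with an annualized figure, here is a minimal sketch. The linear pass-through formula, the 3% threshold, the field names, and every number below are assumptions for illustration, not Duvo’s method or Rohlik’s data.

```python
from dataclasses import dataclass

# Assumption: only open a case when the gap exceeds 3% of the contract price.
MIN_GAP = 0.03


@dataclass(frozen=True)
class Sku:
    """A commodity-linked SKU (hypothetical fields)."""
    name: str
    contract_price: float   # EUR per unit
    commodity_share: float  # fraction of the price driven by the commodity
    index_at_signing: float
    index_now: float
    annual_units: int


def negotiation_cases(skus: list[Sku], min_gap: float = MIN_GAP) -> list[dict]:
    """Return cases worth raising with suppliers, largest savings first."""
    cases = []
    for sku in skus:
        index_change = sku.index_now / sku.index_at_signing - 1
        # Assumption: only the commodity share of the price follows the index.
        target = sku.contract_price * (1 + sku.commodity_share * index_change)
        gap = sku.contract_price - target
        if gap / sku.contract_price > min_gap:
            cases.append({
                "sku": sku.name,
                "target_price": round(target, 2),
                "annualized_savings": round(gap * sku.annual_units),
            })
    return sorted(cases, key=lambda c: c["annualized_savings"], reverse=True)


# Hypothetical sample data.
cases = negotiation_cases([
    Sku("butter-250g", 2.00, 0.6, 100.0, 80.0, 500_000),
    Sku("flour-1kg", 1.50, 0.5, 100.0, 99.0, 900_000),
])
print(cases)
```

In this sample, a 20% drop in the index on a 60% commodity share implies a target price of €1.76, and the €0.24 gap over 500,000 units annualizes to €120,000. The second SKU moves only 0.5%, so no case is opened.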

Across other Rohlik workflows, promotional setup work dropped 65-70%, chasing during supplier onboarding fell 50-70%, and supply chain planning raised product availability from 78% to 93% in two weeks. “Not because someone built an integration,” Paris said. “Duvo works through the same screens the team was using. It just doesn’t forget, doesn’t deprioritize, and doesn’t stop at the top 20 suppliers.” Annual supplier negotiations were shortened by one month, with approximately 80% of the process automated. Inbound delivery confirmations jumped from 52% to 90%, covering every supplier daily.

With routine execution handled, operations teams can focus on the work their expertise was built for: supplier negotiations, exception strategy, cost optimization, and the judgment calls that require institutional knowledge.

Expansion within accounts happens naturally. Automated ordering surfaces supplier lead-time issues that the returns team can act on. Cost monitoring reveals pricing discrepancies that ordering can prevent upstream. On average, Duvo moves from first conversation to production deployment with measured savings in eight weeks. The team also estimates that 40% of team capacity is freed up on average across enterprise procurement, supply chain, and retail operations by reducing manual work.

Duvo is doubling down on retail and CPG, with manufacturing and logistics next. “There are dozens of high-value operational processes in this industry that have never had a proper system of action,” Paris said. “We wanted to close that gap between knowing what should happen and actually making it happen. Across every transaction, every supplier, every system.”
