Case study | Claude Platform

DXC brings Claude to the insurance backbone running billions of policies

Industry: Insurance
Company size: Large
Location: North America
Days to minutes for claims document backlogs, classified in under a second
8 hours to stand up a regulated benefits calculation, 80% right on the first pass

DXC Technology runs the core systems behind the global insurance industry: 1,100 customers, from carriers to brokers and third-party administrators, run billions of policies on its platforms, which touch between five and seven trillion dollars in annual premiums. Assure is the orchestration platform that ties that portfolio together, and Claude now runs inside every layer of it, from reading claims documents to logging every action an agent takes for regulators.

With Claude, DXC:

  • Cut claims document backlogs from days to minutes, with documents classified in under a second
  • Embeds new regulatory rules in days, work that historically took 12 to 18 months
  • Stood up a working version of a complex, regulated benefits calculation in eight hours, 80% right on the first pass
  • Runs governance by default across Assure: every action logged, traceable, and replayable end to end for regulators
  • Scaled Claude-powered capabilities to thousands of employees across its 14,000-person insurance business
  • Routes work across model tiers, reserving frontier models for hundred-page claims files

The challenge

An industry that runs on judgment and paper

Insurance runs on two decisions: underwriting (whether to take a risk, and at what price) and claims (what to pay, and when). Together, they are "two decision points which drive 100% of the value this industry creates for its shareholders, its policyholders, and society as a whole," said Bill Pieroni, DXC’s Global AI, Strategy & Growth Executive. Today, Pieroni estimates, 70% of those decisions rest on human judgment rather than structured rules. That judgment has to happen at industrial scale: "For an average carrier, millions of these decisions are made in less than an hour," he said.

That judgment runs on documents. Submissions and claims arrive by email, fax, paper, and phone, requiring manual rekeying or optical character recognition (OCR). The industry sits on four exabytes of data, and Pieroni estimates that less than 15% of it is usable. Before Claude, making sense of those documents took at least 40 to 50% of expert time in claims operations. "Backlogs for claims ran days, exceptions waited, errors compounded," Pieroni said. 

Those backlogs carried real cost. Time is one of the key drivers of claim severity: claims that take longer to settle cost more, even after adjusting for claim type. And a mishandled claim is one of only two reasons customers leave a carrier at all, the other being a price increase of more than 10% in a year. Property and casualty carriers, which run 1% margins over the long term, can afford neither. That workload runs through DXC: carriers worldwide underwrite, service their books, and settle claims on the company's platforms.
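
A rough back-of-the-envelope calculation shows how little room a 1% margin leaves. It is a simplification under stated assumptions: the margin is measured against premium P, investment income is ignored, and the 75% share of cost that DXC attributes to claims applies directly. The symbols P, C (claims cost), and δ (the rise in claims cost that erases the margin) are introduced here for illustration.

$$
C = 0.75 \times 0.99P = 0.7425P, \qquad \delta \cdot C = 0.01P \;\Rightarrow\; \delta = \frac{0.01}{0.7425} \approx 1.35\%
$$

Under those assumptions, a rise in claims cost of a little over 1% would be enough to wipe out the margin.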

The solution

Reasoning that holds up in an audit

DXC set its bar before picking a model: governance by default, with every action traceable; production over pilots; a focus on the core, since 25% of an insurer's cost sits in underwriting and 75% in claims; returns measurable decision by decision; and speed to value. Claude cleared that bar in the evaluations and benchmarks DXC ran to make the call. Commercial claims files can run hundreds of pages, and in testing Claude held context where other models, as Pieroni put it, "just lost the thread." First-pass correctness on complex logic was "far better from the onset," without the retry loops other models needed, and instruction adherence held across DXC's ten-case demo. Explanations came out ready for a compliance officer to sign off on without a translator, which Pieroni said the team found "truly differentiating and a unique moat."
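
First-pass correctness and retry loops are separate measurements, and a small harness can keep them apart. The sketch below is not DXC's benchmark: `Case`, `evaluate`, the `ask` callable, exact-match scoring, and the three-attempt cap are all hypothetical choices made for illustration.

```python
from dataclasses import dataclass
from typing import Callable


@dataclass
class Case:
    """Hypothetical test case: an input and the answer an expert expects."""
    prompt: str
    expected: str


def evaluate(
    cases: list[Case],
    ask: Callable[[str, int], str],  # hypothetical: (prompt, attempt number) -> answer
    max_attempts: int = 3,           # assumption: retry cap
) -> dict[str, float]:
    """Report first-pass accuracy separately from accuracy after retries."""
    first_pass = solved = attempts = 0
    for case in cases:
        for attempt in range(1, max_attempts + 1):
            attempts += 1
            # Assumption: exact match is good enough to score an answer.
            if ask(case.prompt, attempt).strip() == case.expected:
                solved += 1
                if attempt == 1:
                    first_pass += 1
                break
    n = len(cases)
    return {
        "first_pass_rate": first_pass / n,
        "solved_rate": solved / n,
        "mean_attempts": attempts / n,
    }
```

Two models can reach the same solved rate while differing sharply on first-pass rate and mean attempts, which is where the cost of retries shows up.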

"Claude reasons in language a client can read, defend, and audit," Pieroni explained. "It's a unique differentiator. Claude honors the policies, constraints, and guardrails. Here, the policy is the contract. It's the document. Claude honors that more so than anyone else."

Behavior mattered as much as capability. "Claude does a better job at flagging uncertainty and asks when there's uncertainty rather than guessing," he said. "That type of behavior is what regulated work like insurance demands." On safety, he added: "Anthropic is truly unique in that it engineers safety into the model versus bolting it on as some kind of afterthought." That evaluation settled it: DXC has spent about a year building Assure, its orchestration platform, on the Claude Platform. Because Assure is API-driven and tied to DXC's existing solution portfolio, clients connect without custom setups.

Claude in every layer of DXC’s Assure platform

Assure gives that reasoning somewhere to run, across four layers. Document intelligence reads and structures what comes in: a document lands, and Claude classifies its type in under a second. It extracts what matters (the policy, the party, the amount, the date) and flags what a human needs to do. On the underwriting side, the same layer reads the submission, structures the risk, and frames it for the underwriter on an exception basis. Workflow orchestration moves decisions to the right people. Smart Apps are purpose-built agents for single jobs, like first notice of loss when an accident is reported or reserving (setting money aside for a claim), so clients can start small, prove value, and scale. The fourth layer is compliance, built for an industry spanning more than 200 countries and territories.
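
The classify, extract, and flag steps of document intelligence can be sketched in a few lines. This is a minimal illustration, not Assure's implementation: the four fields come from the description of the layer, while the document types, the prompt wording, the JSON reply format, and the `call_model` function (a stand-in for whatever sends text to a model and returns its reply) are assumptions.

```python
import json
from typing import Callable

# Assumption: an illustrative set of document types.
DOC_TYPES = ("claim_form", "medical_report", "invoice", "submission")
REQUIRED_FIELDS = ("policy", "party", "amount", "date")

# Assumption: prompt wording and JSON reply format are hypothetical.
PROMPT = (
    f"Classify this insurance document as one of {', '.join(DOC_TYPES)}. "
    "Reply with JSON only, using the keys doc_type, policy, party, amount, date. "
    "Use null for anything the document does not state; do not guess.\n\n"
)


def intake(text: str, call_model: Callable[[str], str]) -> dict:
    """Classify a document, extract key fields, and list what a human must check."""
    try:
        data = json.loads(call_model(PROMPT + text))
    except json.JSONDecodeError:
        data = None
    if not isinstance(data, dict):
        # An unusable reply goes straight to a person instead of being retried silently.
        return {"doc_type": None, "fields": {}, "needs_human": ["unreadable reply"]}

    flags = []
    doc_type = data.get("doc_type")
    if doc_type not in DOC_TYPES:
        flags.append("confirm document type")

    fields = {name: data.get(name) for name in REQUIRED_FIELDS}
    # Any field the model left empty becomes a task for a human.
    flags += [f"supply {name}" for name, value in fields.items() if value is None]
    return {"doc_type": doc_type, "fields": fields, "needs_human": flags}
```

Asking for null instead of a best guess turns uncertainty into an explicit work item, so reviewers see only the exceptions.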

"Every action is recorded: who decided, what basis, what moment, whether it's a person or the agent," Pieroni said. The Claude-powered agents operate inside set authority levels, and humans own the checkpoints on calls with material, legal, or financial weight. A regulator can reconstruct any decision end to end: "I need to see every step it took, why it said that." Not every decision needs the same model, either: simple triage runs on lighter tiers, while a hundred-page claim gets routed to a frontier model.

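One way those pieces could fit together is sketched here: pick a model tier, check the agent's authority, and record who did what, on what basis, and when. It is an in-memory illustration rather than Assure's design. The tier names, the $5,000 authority limit, the treatment of 100 pages as a hard cutoff, and every class and function name are assumptions.

```python
from dataclasses import dataclass
from datetime import datetime, timezone

AGENT_LIMIT_CENTS = 500_000  # assumption: agent may approve up to $5,000
FRONTIER_PAGES = 100         # assumption: hard cutoff for "hundred-page" files


def choose_tier(task: str, pages: int) -> str:
    """Send long files to a frontier model and simple triage to a light one."""
    if pages >= FRONTIER_PAGES:
        return "frontier"
    return "light" if task == "triage" else "standard"


@dataclass(frozen=True)
class AuditEntry:
    claim_id: str
    actor: str     # who decided: a person or an agent
    action: str
    basis: str     # on what basis
    at: datetime   # at what moment


class Ledger:
    """Hypothetical audit log that exposes only appending and replaying."""

    def __init__(self) -> None:
        self._entries: list[AuditEntry] = []

    def record(self, claim_id: str, actor: str, action: str, basis: str) -> None:
        now = datetime.now(timezone.utc)
        self._entries.append(AuditEntry(claim_id, actor, action, basis, now))

    def replay(self, claim_id: str) -> list[AuditEntry]:
        """Return every step taken on one claim, in the order recorded."""
        return [e for e in self._entries if e.claim_id == claim_id]


def propose_payment(ledger: Ledger, claim_id: str, pages: int,
                    amount_cents: int, legal_issue: bool, basis: str) -> str:
    """Approve within the agent's authority, otherwise escalate to a human."""
    actor = f"agent:{choose_tier('payment', pages)}"
    ledger.record(claim_id, actor, "proposed", basis)
    if legal_issue or amount_cents > AGENT_LIMIT_CENTS:
        reason = "legal issue" if legal_issue else "amount exceeds agent authority"
        ledger.record(claim_id, actor, "escalated", reason)
        return "escalated"
    ledger.record(claim_id, actor, "approved", "within agent authority")
    return "approved"
```

Writing the log entry in the same function that makes the decision is what makes governance the default: there is no path through `propose_payment` that acts without leaving a record.
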
"Claude does a better job at flagging uncertainty and asks when there's uncertainty rather than guessing. That type of behavior is what regulated work like insurance demands."
Bill Pieroni
Global AI, Strategy & Growth Executive, DXC

The outcome

Intake backlogs reduced from days to minutes

For the carriers running claims through DXC's platforms, intake backlogs that ran days now clear in minutes or less. That speed compounds: faster settlement means lower severity, and adjusters focus their judgment where it matters rather than spreading it across everything. Thousands of the 14,000 employees in DXC's insurance business use these capabilities today, and its field development engineers build them with Claude Code.

DXC’s clearest example came from a workers' compensation use case centered on a single number: pre-injury average weekly earnings, an average of 52 weeks of gross earnings that determines what an injured worker receives while recovering. It is "the number the whole claim rides on," Pieroni said. "It drives every weekly payment that follows. It's highly regulated and it's unforgiving." Projects tend to fall months behind trying to get the calculation right. "We fed Claude the regulations, the legislation, documented rules, our system algorithms, and our own DXC calculators," Pieroni recalled. "We stood a working SmartApp up in eight hours." At DXC, Smart Apps are purpose-built agents for single jobs, like first notice of loss when an accident is reported.
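
At its core, the number is an average over 52 weeks. The sketch below shows only that base case and is not DXC's calculator or any jurisdiction's statutory formula. The function name, rounding half-up to the cent, rejecting anything other than a full 52-week history, and the sample wages are all assumptions.

```python
from decimal import Decimal, ROUND_HALF_UP

WEEKS = 52


def average_weekly_earnings(weekly_gross: list[Decimal]) -> Decimal:
    """Average 52 weeks of gross earnings (base case only)."""
    # Assumption: incomplete histories are rejected so a person handles them.
    if len(weekly_gross) != WEEKS:
        raise ValueError(f"expected {WEEKS} weeks, got {len(weekly_gross)}")
    if any(week < 0 for week in weekly_gross):
        raise ValueError("gross earnings cannot be negative")
    # Assumption: round half-up to the cent; the governing rules may differ.
    average = sum(weekly_gross) / WEEKS
    return average.quantize(Decimal("0.01"), rounding=ROUND_HALF_UP)


# Made-up wages: 48 weeks at 1,200 and 4 weeks at 1,500.
history = [Decimal("1200")] * 48 + [Decimal("1500")] * 4
print(average_weekly_earnings(history))  # prints 1223.08
```

The arithmetic is the easy part. The difficulty presumably lies in the rules layered on top, such as what counts as gross earnings and how to treat histories that don't fit the standard window. Using `Decimal` instead of floats avoids binary rounding error in a figure that every later payment depends on.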

The workers’ comp Smart App running on Claude was 80% right on the first pass. The remaining 20% of decision-making went to claims experts, whose review further trained the model. The share of the calculation requiring human judgment has already dropped from 70% to 20% and, in Pieroni's words, eventually "gets whittled to nothing." That loop, to Pieroni, is the point: "Every decision and outcome becomes the signal for the next one."
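
A loop like this can be sketched as a split between automated and expert-reviewed decisions, with each review kept as feedback. The case study does not say how DXC selects decisions for review, so the confidence score, the 0.9 threshold, and the names `Decision`, `review_loop`, and `expert` are assumptions for illustration.

```python
from dataclasses import dataclass
from typing import Callable


@dataclass
class Decision:
    """Hypothetical model output for one case."""
    case_id: str
    answer: str
    confidence: float  # assumption: a score between 0 and 1 is available


def review_loop(
    decisions: list[Decision],
    expert: Callable[[Decision], str],  # hypothetical: returns the reviewed answer
    threshold: float = 0.9,             # assumption: illustrative cutoff
) -> tuple[dict[str, str], list[tuple[str, str, str]], float]:
    """Finalize decisions, collect expert feedback, and report the human share."""
    final: dict[str, str] = {}
    feedback: list[tuple[str, str, str]] = []
    for d in decisions:
        if d.confidence >= threshold:
            final[d.case_id] = d.answer
        else:
            reviewed = expert(d)
            final[d.case_id] = reviewed
            # Keep (case, model answer, expert answer) as signal for later rounds.
            feedback.append((d.case_id, d.answer, reviewed))
    human_share = len(feedback) / len(decisions) if decisions else 0.0
    return final, feedback, human_share
```

Tracking the human share from one round to the next gives a direct measure of whether the feedback is reducing the need for expert judgment.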

The hours matter because of who's waiting on them. "These are injured people," Pieroni added. "This is making a real difference. These people need this money. They can't wait for it. It's not about compliance. It's about doing the right thing for the insured."

Regulatory change is getting the same treatment. Across the industry, embedding a new rule has historically taken 12 to 18 months. Claude ingests complex legislation in seconds to minutes, and "stuff that took months now is days," Pieroni said. Speed like that is capacity, and in an industry facing a talent crisis, Pieroni argues carriers "should be clamoring to increase capacity and competency of their workers." His yardstick for where this goes is autonomy. "Right now in the insurance industry, about 1% of decisions are autonomous," he said. "I'm talking no one touches, no one thinks about it. My vision is that it goes to 50%." That would be a fifty-fold jump in a business that makes millions of judgment calls per carrier. And in Pieroni's vision, the friction goes away at the source: regulation itself becomes "living code" that updates itself as the rules change.
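
One possible reading of "living code" is effective-dated rules: each change in regulation becomes a new version with its own start date and citation, and calculations look up the version in force. The sketch below assumes that reading and does not describe Assure. The class and function names, the replacement-rate rule, the rates, the dates, and the citations are all invented for illustration.

```python
from dataclasses import dataclass
from datetime import date
from decimal import Decimal, ROUND_HALF_UP


@dataclass(frozen=True)
class RuleVersion:
    """Hypothetical rule: the share of earnings paid as a weekly benefit."""
    effective: date
    rate: Decimal
    citation: str


def rule_in_force(versions: list[RuleVersion], on: date) -> RuleVersion:
    """Return the most recent version that took effect on or before `on`."""
    applicable = [v for v in versions if v.effective <= on]
    if not applicable:
        raise LookupError(f"no rule in force on {on}")
    return max(applicable, key=lambda v: v.effective)


def weekly_benefit(earnings: Decimal, on: date,
                   versions: list[RuleVersion]) -> tuple[Decimal, str]:
    """Compute the benefit and return the citation that justifies it."""
    rule = rule_in_force(versions, on)
    amount = (earnings * rule.rate).quantize(Decimal("0.01"), rounding=ROUND_HALF_UP)
    return amount, rule.citation


# Invented values: not real legislation.
RULES = [
    RuleVersion(date(2023, 1, 1), Decimal("0.80"), "example rule v1"),
    RuleVersion(date(2024, 7, 1), Decimal("0.85"), "example rule v2"),
]
```

Adding a rule means appending a version instead of overwriting the old one, so a decision made under earlier rules can still be reproduced for a regulator.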

"This is making a real difference. These people need this money. They can't wait for it. It's not about compliance. It's about doing the right thing for the insured."
Bill Pieroni
Global AI, Strategy & Growth Executive, DXC