
Elation Health is a clinical electronic health record (EHR) and billing platform for primary care, with more than 46,000 clinical users caring for 24 million patients across 50 states. The company delivers AI-native solutions built for independent practices, direct primary care and concierge clinics, and primary-care-led enterprises.
With Claude, Elation Health:
- Reduced median time to first insight by 61% for chart review
- Doubled usage of the product’s Clinical Insights feature after migrating to Claude
- Simplified prompt engineering by removing workarounds needed for other model providers
The problem
Primary care physicians face an administrative burden that cuts into patient time. Before each visit, clinicians must review dense, longitudinal patient charts, stitching together notes, labs, vitals, medications, and problem lists to reconstruct a patient’s health story. For complex patients with multiple conditions managed over years, this chart prep consumes time that could otherwise be spent on patient care.
Elation’s Clinical Insights feature launched in September 2025 on another provider’s model. It already helped clinicians search and summarize chart data, but three challenges limited its effectiveness. The first was speed: the median time to first results was 26 seconds, too slow for tightly scheduled primary care visits. The second was trust: clinicians needed summaries with clear citations back to source chart data so they could verify every statement at a glance. The third was fit for regulated healthcare workflows, where models must operate within HIPAA-compliant environments and strict governance frameworks.
“Clinical Insights was built to tackle the hardest part of chart review in primary care, pre-visit prep and in-visit review, when clinicians need instant clarity on what’s changed and why it matters,” said Kyna Fong, CEO & Co-Founder of Elation Health.
Choosing Claude through rigorous evaluation
Elation selected Claude after evaluating it against real primary care workflows and concrete performance targets for chart intelligence inside the EHR. The decision came down to latency, reasoning quality, and safety.
“We chose Claude by Anthropic for the strength of its model and its reputation for responsible AI,” said Fong. “That balance of performance plus trust was a decisive factor.”
Claude also followed complex instructions well, a capability essential for supporting physician decision-making when analyzing large amounts of clinical data.
“Claude delivers higher accuracy on chart-based evaluation tasks while operating at a fraction of the latency,” Fong shared. “Claude’s long‑context and instruction‑following performance was strong enough that we didn’t need to re‑engineer our pipeline or extensively rewrite prompts.”
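Comparing models on chart-based accuracy and latency together can be sketched roughly as follows. Everything here is an assumption for illustration: the names (ChartTask, evaluate, meets_targets, echo_model), the keyword-match scoring rule, the target thresholds, and the invented chart snippets.

```python
import statistics
import time
from dataclasses import dataclass
from typing import Callable


@dataclass(frozen=True)
class ChartTask:
    """Hypothetical evaluation item: a chart, a question, and facts the answer must contain."""
    chart: str
    question: str
    required_facts: tuple[str, ...]


def evaluate(model: Callable[[str, str], str], tasks: list[ChartTask]) -> dict[str, float]:
    """Run every task once; report the pass rate and the median wall-clock latency."""
    latencies = []
    passed = 0
    for task in tasks:
        start = time.perf_counter()
        answer = model(task.chart, task.question)
        latencies.append(time.perf_counter() - start)
        # Assumed scoring rule: pass only if every required fact appears (case-insensitive).
        if all(fact.lower() in answer.lower() for fact in task.required_facts):
            passed += 1
    return {
        "accuracy": passed / len(tasks),
        "median_latency_s": statistics.median(latencies),
    }


def meets_targets(result: dict[str, float], min_accuracy: float, max_latency_s: float) -> bool:
    """A candidate qualifies only if it clears both the accuracy and the latency bar."""
    return result["accuracy"] >= min_accuracy and result["median_latency_s"] <= max_latency_s


def echo_model(chart: str, question: str) -> str:
    """Hypothetical stand-in for a real model call: it just returns the chart text."""
    return chart


# Invented, non-patient data.
tasks = [
    ChartTask("A1c 7.9. Metformin started.", "Current diabetes therapy?", ("metformin",)),
    ChartTask("BP 150/92 at last visit.", "Is the BP at goal?", ("not at goal",)),
]
result = evaluate(echo_model, tasks)
print(result["accuracy"])  # 0.5
# Thresholds are illustrative only.
print(meets_targets(result, min_accuracy=0.9, max_latency_s=15.0))  # False
```

Gating on both numbers keeps a fast but inaccurate model from passing. Keyword matching is a crude proxy, and a clinical evaluation would more likely rely on clinician review or graded rubrics.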
Implementation moved quickly. A small engineering group wired Claude into internal builds in three days, reusing the existing chart-search and Clinical Insights infrastructure. In several places, Claude’s performance let the team simplify prompts and remove workaround logic they had introduced for other model providers. Elation then rolled the Claude-backed version out to 100% of users over roughly two weeks without disrupting clinician workflows.
“Implementing Claude was a positive, high-leverage experience,” the team noted. “In just 3 days of focused work, we significantly improved the speed and usability of an existing feature, then safely rolled the new experience out while staying true to our clinical-first, safety-conscious approach to AI in primary care.”
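The story does not say how the two-week rollout was staged. One common way to move users gradually onto a new model backend is deterministic hash bucketing, sketched below; the function names, backend labels, salt, and percentages are all hypothetical.

```python
import hashlib

SALT = "clinical-insights-migration"  # Hypothetical: any fixed string unique to this rollout.


def bucket(user_id: str) -> int:
    """Map a user to a stable bucket in 0..99 using a salted SHA-256 hash."""
    digest = hashlib.sha256(f"{SALT}:{user_id}".encode("utf-8")).digest()
    return int.from_bytes(digest[:8], "big") % 100


def pick_backend(user_id: str, rollout_percent: int) -> str:
    """Route the user to the new backend once the rollout covers their bucket."""
    return "claude" if bucket(user_id) < rollout_percent else "previous-provider"


# Invented user IDs and an illustrative ramp schedule.
users = [f"clinician-{n}" for n in range(1000)]
for percent in (0, 10, 50, 100):
    migrated = sum(pick_backend(u, percent) == "claude" for u in users)
    print(f"{percent:>3}% rollout: {migrated} of {len(users)} users migrated")
```

Because a user’s bucket never changes, raising the percentage only adds users, so no clinician flips back and forth between backends. Lowering it serves as a rollback.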
The outcome: Claude powers chart-aware clinical intelligence
Clinical Insights now runs exclusively on Claude Haiku 4.5, delivering cited, clinician-controlled summaries of a patient’s health story directly within Elation’s EHR. Before a visit, clinicians can click customizable buttons like “Summarize last three visits” or “Search for a condition.” Claude synthesizes the most relevant information (recent assessments, treatment changes, lab trends, vitals, and follow-ups) into a concise summary with citations back to the underlying notes, labs, and problem list entries.
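One way citations of this kind could be wired up is to label each chart entry with an ID in the prompt, ask for one statement per line with bracketed IDs, and check the result before display. This is a minimal sketch, not Elation’s implementation: the ID format, the prompt wording, the helper names, and the chart entries are all assumptions.

```python
import re

# Assumed citation format: a lowercase type and a number in brackets, e.g. [lab-1].
CITATION = re.compile(r"\[([a-z]+-\d+)\]")


def build_prompt(request: str, chart: dict[str, str]) -> str:
    """Hypothetical prompt builder: list each entry with its ID, then state the request."""
    entries = "\n".join(f"[{entry_id}] {text}" for entry_id, text in chart.items())
    return (
        f"Chart entries:\n{entries}\n\n"
        f"Request: {request}\n"
        "Write one statement per line and end each with the bracketed IDs it relies on."
    )


def find_citation_problems(summary: str, chart: dict[str, str]) -> list[str]:
    """Flag lines that cite nothing, and citations to IDs missing from the chart."""
    problems = []
    for line in summary.splitlines():
        if not line.strip():
            continue  # Blank lines carry no claim.
        cited = CITATION.findall(line)
        if not cited:
            problems.append(f"uncited: {line}")
        problems.extend(f"unknown source {c}: {line}" for c in cited if c not in chart)
    return problems


# Invented, non-patient data.
chart = {
    "note-1": "Follow-up for hypertension; lisinopril dose increased.",
    "lab-1": "Potassium within reference range.",
}
prompt = build_prompt("Summarize last three visits", chart)

# A hand-written stand-in for a model response.
summary = (
    "Lisinopril dose was increased. [note-1]\n"
    "Potassium was in range. [lab-9]\n"
    "Patient feels well."
)
problems = find_citation_problems(summary, chart)
for problem in problems:
    print(problem)
```

The check confirms only that each statement points to an entry that exists. Whether the entry actually supports the statement is still for the clinician to judge, which is why the link back to the source matters.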
When Elation migrated Clinical Insights to Claude, the median time to start seeing insights dropped by 61%. Because responses also stream in the UI, clinicians can begin reading an answer while it is still being generated, which fits the feature more naturally into a live visit.
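Assuming the 61% drop is measured against the earlier 26-second median, it implies a new median of about 26 × (1 − 0.61) ≈ 10 seconds. With streaming, the wait a clinician feels is the time to the first chunk rather than the time to the full answer. The sketch below shows how the two could be measured separately; the simulated stream, its delays, and the function names are hypothetical stand-ins for a real streaming model call.

```python
import statistics
import time
from collections.abc import Callable, Iterable, Iterator


def fake_stream(chunks: list[str], first_delay: float, gap: float) -> Iterator[str]:
    """Hypothetical stand-in for a streaming response; the delays are invented."""
    time.sleep(first_delay)  # Runs lazily, when the first chunk is requested.
    for index, chunk in enumerate(chunks):
        if index > 0:
            time.sleep(gap)
        yield chunk


def consume(stream: Iterable[str], render: Callable[[str], object]) -> tuple[float, float]:
    """Render chunks as they arrive; return (seconds to first chunk, total seconds)."""
    start = time.perf_counter()
    first = None
    for chunk in stream:
        if first is None:
            first = time.perf_counter() - start
        render(chunk)
    if first is None:
        raise ValueError("stream produced no output")
    return first, time.perf_counter() - start


# Assumption: the 61% reduction applies to the 26-second baseline.
implied_median_s = 26 * (1 - 0.61)
print(f"implied median: {implied_median_s:.1f} s")  # implied median: 10.1 s

shown: list[str] = []
timings = [
    consume(fake_stream(["BP ", "trending ", "down."], 0.02, 0.02), shown.append)
    for _ in range(3)
]
median_first = statistics.median(first for first, _ in timings)
median_total = statistics.median(total for _, total in timings)
print(f"first chunk: {median_first:.3f} s, full answer: {median_total:.3f} s")
```

Using the median rather than the mean keeps a few unusually long charts from dominating the figure.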
The results show up in adoption and clinical workflow. Since Elation launched its clinical AI platform in August 2025, overall adoption of AI tools across the platform has more than tripled among active clinicians. Within that portfolio, Claude-powered Clinical Insights has emerged as the fastest-adopted AI feature, with usage doubling since the Claude migration and weekly prescriber usage steadily trending upwards.
Clinicians report that Clinical Insights helps “cut through the overload of EHR data” by quickly summarizing focused condition management, recent visits, abnormal results, and even suspected but undocumented conditions. Many use custom prompts to pull together clinical events, messages, new results, incomplete care plan items, open care gaps, and outside records into a single, explainable view.
Beyond Clinical Insights, Claude Opus 4.5 is improving how Elation builds and ships products. The company’s engineers use Claude Code as a supported day-to-day coding assistant for refactors, test generation, and cross-repo changes, which helps teams iterate faster while keeping existing review and safety practices in place.
Looking ahead, Elation is exploring how Claude can help reconcile external documents and historical data to keep charts complete with less manual effort. The team is also investigating how Claude can help triage and route inbox messages more efficiently, and is working to surface proactive insights across more parts of the EHR so clinicians can see relevant context without initiating a search each time.
“We see our relationship with Anthropic as a long-term, strategic partnership centered on bringing clinician-focused AI to primary care,” said Fong. “Looking ahead, we expect to deepen collaboration around evaluation frameworks, domain-specific prompting patterns, and emerging model capabilities that can further reduce primary care burden.”

