Case study | Claude Platform

Emergent builds autonomous coding agents with Claude

Industry: Software
Company size: Small
Product: Claude Platform
Location: North America

$25M ARR

Achieved within 4.5 months of commercial launch

2 million

Users enabled to build applications without coding knowledge

Emergent is an AI platform that makes building software as simple as having a conversation. The company has created autonomous coding agents that run in cloud-based development environments, where they write code, manage databases, handle deployment, and debug issues without human intervention.

With Claude, Emergent has:

  • Achieved $25M ARR within 4.5 months of commercial launch
  • Enabled more than 2 million users to build applications without coding knowledge
  • Generated complete full-stack applications averaging 5,000+ lines of code
  • Built multi-agent systems where specialized Claude instances handle frontend, backend, testing, and deployment

The problem

Emergent set out to democratize software creation by removing coding as a barrier. Its customers include founders building MVPs, product managers creating internal tools, domain experts developing industry solutions, and small businesses automating operations. They typically pay $25-50 per month to build applications that would traditionally cost $50,000+ in development fees.

“We’ve had three lives,” said Mukund Jha, CEO and co-founder at Emergent. The company initially built an AI-powered QA testing product, with agents that could navigate web applications, understand interfaces, and verify functionality. Then on day one of Y Combinator, they had a revelation: if their AI could understand applications well enough to test them, why not build them?

They pivoted immediately. Version two was an enterprise coding agent that topped SWE benchmarks, but enterprise sales cycles meant waiting months for customer feedback. In January, they pivoted again, this time to consumers, packaging their agent into a web platform where anyone could start building right away.

However, they faced three critical technical challenges. Models would forget instructions within the same session, ignoring formatting requirements minutes after they were specified. They would write partial code with comments like “rest remains the same,” making the output unusable for actual development. Most problematically, agents needed to execute hundreds of terminal commands, but models consistently failed to maintain correct syntax and parameter ordering.
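
The partial-code problem is easy to picture with a small check. This is a minimal sketch, not Emergent’s tooling: it assumes the generated file is Python and flags placeholder comments and output that was cut off mid-statement. The function name is hypothetical, and only the phrase “rest remains the same” comes from the story; the other phrases are assumptions.

```python
import ast
import re

# Only "rest remains the same" is from the case study; the others are assumed.
PLACEHOLDER_COMMENT = re.compile(
    r"#.*\b(rest remains the same|existing code|remaining code unchanged)\b",
    re.IGNORECASE,
)


def find_incomplete_output(source: str) -> list[str]:
    """Hypothetical helper: list reasons a generated file looks incomplete."""
    problems = []
    for number, line in enumerate(source.splitlines(), start=1):
        if PLACEHOLDER_COMMENT.search(line):
            problems.append(f"line {number}: placeholder comment")
    try:
        ast.parse(source)  # Output cut off mid-statement usually fails to parse.
    except SyntaxError as error:
        problems.append(f"syntax error: {error.msg}")
    return problems


partial = "def total(items):\n    # rest remains the same\n    pass\n"
print(find_incomplete_output(partial))  # ['line 2: placeholder comment']
```

The sample file parses cleanly even though its logic is missing, which is why a syntax check alone would not catch this failure.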

Claude enables complete autonomous development workflows

Emergent tested a wide range of options, from leading proprietary models to open source alternatives. Claude proved substantially better across the dimensions that mattered most.

Claude followed instructions given once consistently throughout entire projects. It executed commands with high accuracy, both in tool-calling syntax and across multi-step workflows. And it reliably generated full code files spanning 500+ lines without truncation.
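
To make “tool-calling syntax” concrete, here is a rough sketch of what a well-formed call might have to satisfy: a known tool name and exactly the expected arguments. The tool names, templates, and helper are hypothetical, and the story does not describe how Emergent defines or evaluates its tools.

```python
import shlex

# Hypothetical tools: each template fixes the order of the command's arguments.
TOOLS = {
    "copy_file": ["cp", "--", "{source}", "{destination}"],
    "git_commit": ["git", "commit", "-m", "{message}"],
}


def build_argv(tool: str, arguments: dict[str, str]) -> list[str]:
    """Hypothetical helper: validate a tool call and return its argument list."""
    if tool not in TOOLS:
        raise ValueError(f"unknown tool: {tool}")
    template = TOOLS[tool]
    expected = {part[1:-1] for part in template if part.startswith("{")}
    if set(arguments) != expected:
        raise ValueError(f"{tool} expects {sorted(expected)}")
    # Substitute each named argument into its fixed position.
    return [
        arguments[part[1:-1]] if part.startswith("{") else part
        for part in template
    ]


# The keys arrive in a different order than cp needs; the template restores it.
argv = build_argv("copy_file", {"destination": "backup dir/app.py", "source": "app.py"})
print(shlex.join(argv))  # cp -- app.py 'backup dir/app.py'
```

Counting how many of a model’s calls pass a check like this is one simple way to compare models on command accuracy.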

“The API integration was straightforward; we had it running in production within two days,” said Jha.

Emergent deploys Claude across the development lifecycle

Claude powers five core functions in Emergent’s platform: code generation, multi-agent orchestration, autonomous debugging, visual testing, and architecture decisions. For code generation, it produces complete applications averaging 5,000+ lines across Python backends, JavaScript frontends, and database schemas. In multi-agent orchestration, different Claude instances handle specialized tasks: one manages frontend work, another handles backend logic, a third focuses on testing, and a fourth manages deployment.
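
One simple way to picture this division of labor is a sequential pipeline in which each role gets its own system prompt and sees the work of earlier roles. The four roles come from the story; the ordering, prompts, and the `call_model` interface are assumptions for illustration, and a stub stands in for the real model call.

```python
from typing import Callable

# Roles are from the case study; the order and prompt wording are assumed.
ROLES = {
    "backend": "You write the backend logic.",
    "frontend": "You write the frontend.",
    "testing": "You write and review tests.",
    "deployment": "You prepare the deployment configuration.",
}

# Hypothetical interface: (system prompt, user prompt) -> model output.
ModelCall = Callable[[str, str], str]


def orchestrate(request: str, call_model: ModelCall) -> dict[str, str]:
    """Run each role once, passing along everything produced so far."""
    artifacts: dict[str, str] = {}
    for role, system_prompt in ROLES.items():
        context = "\n\n".join(f"[{name}]\n{text}" for name, text in artifacts.items())
        artifacts[role] = call_model(system_prompt, f"{request}\n\n{context}".strip())
    return artifacts


def stub_model(system_prompt: str, user_prompt: str) -> str:
    """Placeholder for a real model call; echoes the role's system prompt."""
    return f"output for: {system_prompt}"


result = orchestrate("Build a to-do app", stub_model)
print(list(result))  # ['backend', 'frontend', 'testing', 'deployment']
```

A production system would likely run some roles in parallel and loop back when tests fail; the sequential form just keeps the handoffs visible.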

For autonomous debugging, Claude analyzes stack traces, identifies root causes, and implements fixes without human intervention. For visual testing, it uses its vision capabilities to verify UI functionality. Claude also makes architecture decisions, selecting appropriate tech stacks and implementing design patterns.
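
The debugging behavior can be sketched as a run, read the stack trace, patch, and retry loop. This is an illustration under stated assumptions, not Emergent’s implementation: the function names, the 10-second timeout, and the retry limit are hypothetical, and `stub_fix` stands in for a model that would receive the code and the error text.

```python
import subprocess
import sys
from typing import Callable, Optional


def run_program(source: str) -> Optional[str]:
    """Run source in a child interpreter; return error text, or None on success."""
    try:
        result = subprocess.run(
            [sys.executable, "-c", source],
            capture_output=True, text=True, timeout=10,  # assumed time limit
        )
    except subprocess.TimeoutExpired:
        return "timed out after 10 seconds"
    return None if result.returncode == 0 else result.stderr


def debug_loop(source: str, propose_fix: Callable[[str, str], str],
               max_fixes: int = 3) -> str:
    """Hypothetical loop: apply fixes until the program runs or the budget is spent."""
    error = run_program(source)
    for _ in range(max_fixes):
        if error is None:
            break
        source = propose_fix(source, error)
        error = run_program(source)  # Every proposed fix is re-run.
    if error is not None:
        raise RuntimeError(f"still failing:\n{error}")
    return source


def stub_fix(source: str, error: str) -> str:
    """Placeholder for the model: handles only one missing import."""
    return "import math\n" + source if "NameError" in error else source


fixed = debug_loop("print(math.sqrt(16))", stub_fix)
print(fixed)
```

A child process is not a security boundary, so model-written code belongs in an isolated environment such as a virtual machine.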

“The bigger challenge was learning to trust it,” Jha explained. “We kept wanting to constrain Claude, add guardrails, limit its capabilities. Then we realized: Claude performs better with more freedom, not less. So we gave it full access to virtual machines. That’s when the magic happened.”

The approach unlocked capabilities that weren’t possible before. Agents now complete workflows of 100+ steps, compared with 10-15 steps previously. They generate 5,000+ line codebases without human intervention and build full-stack applications with separate frontend and backend architectures. They handle complex features like WebSockets, real-time updates, and payment processing, and they recover from errors by fixing their own mistakes.
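
A back-of-the-envelope model suggests why error recovery matters so much for long workflows. It assumes that steps and retries fail independently and that every step has the same success rate; the 99% figure is hypothetical and is not a number reported by Emergent.

```python
def workflow_success(step_success: float, steps: int, retries: int = 0) -> float:
    """Probability that all steps succeed, assuming independent failures."""
    # A step fails for good only if the first attempt and every retry fail.
    effective = 1 - (1 - step_success) ** (retries + 1)
    return effective ** steps


P = 0.99  # Hypothetical per-step success rate.
print(round(workflow_success(P, 15), 2))              # 0.86
print(round(workflow_success(P, 100), 2))             # 0.37
print(round(workflow_success(P, 100, retries=1), 2))  # 0.99
```

Under these assumptions, a rate that is adequate for 15 steps fails most 100-step runs, while a single retry per step recovers nearly all of them. Real failures are often correlated, so the actual gain would likely be smaller.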

The outcome

The final pivot to consumers, powered by Claude’s capabilities, changed everything. Emergent went commercial at the start of June. Four months later, the company reached $25M ARR with 2 million+ users and thousands of real businesses launched through the platform.

Projects that would traditionally take a freelancer two weeks get built in two hours. The technical integration took two days for initial setup, one week to fully optimize prompts, and two weeks to restructure the entire agent architecture around Claude’s capabilities.

In the near term, Emergent is developing mobile and desktop application capabilities. Medium-term projects include voice coding, where users describe applications verbally while Emergent builds them in real time, and screen sharing that lets users point at problems for the agent to fix.

The company is collaborating with Anthropic on production performance benchmarking, multi-agent orchestration patterns, long-context optimization, and real-world reliability metrics. Emergent’s testing and evaluation data helps Anthropic understand production applications, while model improvements directly enhance the platform’s capabilities.

“Our shared goal is making software development accessible to anyone who can describe what they need, regardless of technical background,” said Jha.

“We kept wanting to constrain Claude. Then we realized: Claude performs better with more freedom, not less.”
Mukund Jha, CEO and co-founder, Emergent