Q&A | Claude Code

A conversation with Seth Hain about Epic’s internal AI adoption

Industry: Healthcare
Company size: Large
Product: Claude Code
Location: North America

195 million patients globally use MyChart

Over half of Claude Code usage is from non-developers

At Anthropic’s event “The Briefing: Enterprise Agents,” leaders from some of the world’s largest organizations shared how they’re scaling AI adoption. One of those leaders was Seth Hain, SVP of R&D at Epic, the healthcare technology company behind MyChart. Over 195 million patients around the world use MyChart to access lab results, schedule appointments, communicate with their doctors, and more.

Seth sat down with Jonathan Dahlberg, head of Anthropic’s applied AI team, to discuss how Epic is deploying AI, what’s surprised them along the way, and what’s ahead for healthcare in 2026. The following conversation has been edited for length and clarity.

Jonathan Dahlberg, Anthropic: How did AI adoption spread across Epic, internally?

Seth Hain, Epic: It was a very natural progression, because we gave everyone at Epic the ability to explore AI. Pockets of learning would develop. It would often start with an individual, and then their teammates and neighbors. We’re famously an in-person company, and a key part of that is the natural interactions in the break room or hallway—quick ideas traded back and forth. The excitement of something you build over the weekend and show to a colleague generates momentum. We ended up creating internal tools to help people see who was using AI and what they were doing with it, so others could adopt it quickly and try more.

And the pace kept picking up. When you’re using AI personally, you end up having moments of surprise—when you realize what the AI is now capable of. Over the last five or six years, those moments started coming faster and faster, building on each other. Both the core models and the agentic tooling—the layer above the models—are improving. Because we gave everyone the ability to explore AI, everyone saw this happen.

Dahlberg: Over half of your Claude Code usage is from non-developers. What surprised you about that?

Hain: The folks on the ground have the best ideas, so it’s really important for them to have the opportunity to openly explore how AI works. Some of the most exciting things I’ve seen are non-developers taking tools like Claude Code and applying them to their own workflows.

Here’s a great example. One of my friends is a pharmacist at Epic, and he came back with a full prototype of some new pieces of functionality he wanted in MyChart. With AI, he was able to show everyone what he wanted in a whole new, interactive way—going beyond slides or written documentation. And now it’s a quick link that folks are exploring and then iterating on together.

Dahlberg: How do you get people across the company to find the time for exploration?

Hain: It starts with leaders spending time with these tools every day. They need to have that familiarity and sense of where things are developing and then use that to extend time to their employees to explore. We have a Friday afternoon meeting with many of our development leads across the company. We took an entire one of those meetings and said, you need to sit down and experience this for yourself. You need to have that aha moment. And it wasn’t just about those four hours, it was about establishing a foundation for our leadership to continue to iterate.

Dahlberg: How do you build trust in AI in a clinical setting?

Hain: There are multiple layers here. First, clinicians and health systems need to trust that you truly understand their needs. We’ve long required our developers to do immersion—they get on-site, in person. They spend time at the elbow with clinicians and staff to develop an understanding of workflows step by step, where the software fits, where human interactions take place.

And because we work in healthcare, we take “do no harm” seriously. That starts with our own development pipelines. Understanding how we can improve the level of quality of the code as it goes out the door, and how to use new capabilities—like skills and MCP servers—to carry out additional checks we could not do before.

Next, organizations need to be able to evaluate AI before taking it into production, and they need to be able to monitor it on an ongoing basis. Some examples:

  • An early capability we released was a summarization of the medical record, and it included links to the parts of the record where clinicians could go verify. That provided a foundation so that as you move to more agentic capabilities, the organization and the users already have confidence.
  • We have a capability for physicians and nurses to quickly respond to messages from patients. If you have an individual that is a hundred percent of the time using those drafts without any edit, that’s incorrect. And if you have an individual that zero percent of the time is using any of them, that’s also incorrect. So you have to be able to monitor that.
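
The draft-monitoring rule above can be sketched in a few lines of Python. This is a minimal illustration, not Epic’s implementation: the DraftEvent record, the three outcome labels, the flag_outliers function, and the minimum sample of 20 drafts are all hypothetical. It flags the two extremes Hain describes, a clinician who sends every draft unedited and a clinician who never uses one.

```python
from collections import Counter, defaultdict
from dataclasses import dataclass


@dataclass(frozen=True)
class DraftEvent:
    """Hypothetical log record: what one clinician did with one AI draft."""
    clinician_id: str
    outcome: str  # assumed labels: "sent_unedited", "sent_edited", "discarded"


def flag_outliers(events, min_drafts=20):
    """Return {clinician_id: reason} for clinicians at either extreme."""
    # Tally outcomes per clinician.
    counts = defaultdict(Counter)
    for event in events:
        counts[event.clinician_id][event.outcome] += 1

    flags = {}
    for clinician_id, tally in counts.items():
        total = sum(tally.values())
        # Assumed threshold: skip clinicians with too few drafts to judge.
        if total < min_drafts:
            continue
        if tally["sent_unedited"] == total:
            flags[clinician_id] = "always unedited"  # the 100% case
        elif tally["discarded"] == total:
            flags[clinician_id] = "never used"  # the 0% case
    return flags


# Made-up data for illustration only.
events = (
    [DraftEvent("a", "sent_unedited")] * 25
    + [DraftEvent("b", "discarded")] * 25
    + [DraftEvent("c", "sent_unedited")] * 10
    + [DraftEvent("c", "sent_edited")] * 15
    + [DraftEvent("d", "sent_unedited")] * 3
)
print(flag_outliers(events))  # {'a': 'always unedited', 'b': 'never used'}
```

Clinician “c” mixes edited and unedited drafts, and “d” has too few drafts to judge, so neither is flagged. A real monitor would probably use tolerance bands near 0% and 100% rather than exact matches, and treat a flag as a prompt for follow-up rather than a verdict.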

And the user experience needs to continue to adapt. The AI we use today needs to help acclimate folks across healthcare to what is continuing to come. And that’s where a number of us spend a lot of time at the company—helping think about how product design evolves through these different stages, as both the models and the agentic capabilities continue to improve, and helping users be able to activate these tools effectively.

Dahlberg: What skills matter most as this technology evolves?

Hain: Openness to adapting. The people who are moving ahead in leaps and bounds are the ones who are exploring and quickly adapting to what the technology makes possible. When you’re thinking about a medical record moving from the ED up to the back office and then to the patient taking care of themselves as they go home with follow-ups, there’s over a hundred handoffs between individuals just in that type of care. The individual that understands that and has spent time immersed in it is going to be able to guide these tools to create the next generation of software and capabilities.

Dahlberg: Something feels like it’s shifted recently. What’s changed?

Hain: One of the things I’ve noticed both internally as well as with health systems, if you go back 12, 24 months, was that AI was productively helping in segments of a person’s day or segments of a person’s workflow. It would save them time—for example, it would save a physician time in regards to completing their notes based on the conversation in the exam room. Or it would save time for folks at Epic in regards to finding information from some knowledge base. But it was narrow. The result of that was that folks still sort of spent the same total amount of time. They couldn’t insert truly new work into that day.

I think in the last eight to 12 weeks, that has started to shift. Those moments where the human had to jump into the middle have become fewer and fewer. And so now you have this contiguous block where the agents are able to do work and produce a result that somebody can engage with and spend time on. And so I think that’s why it feels qualitatively different now.

One example: we have a team working with customers on operationalizing access to care—making sure patients get scheduled with the right specialist right out of the gate. They built a shared Claude project to have conversations about what was happening across each of their customers. Now, whenever I ask for a status update, I get a link to a Claude conversation that answers the question. It’s functioning as part of the team, not just as an assistant.

Dahlberg: What advice would you give enterprise leaders who are just getting started?

Hain: Leaders need to be spending time in it. If they’re not, that needs to change right now, and not just at work but also personally. The second thing is to really look at your governance processes and make sure you don’t have unnecessary roadblocks.

Imagine an organization saying, “We don’t really give Excel out to our employees—we don’t trust that they have enough understanding of math and stats to be able to use it to analyze data, so we don’t provide it to them.” I think everybody would agree that that’s not going to be a recipe for success long-term. The same goes for AI. Start with leadership, and open the door to exploration.

Dahlberg: What’s ahead for healthcare and AI?

Hain: There is an immediate opportunity for agentic AI to help every patient, clinician, and health system operator. From patients getting their medical questions answered in MyChart, to insights for clinicians at the point of care based on the conversation in the exam room, to increased automation in the back office—all on the same integrated platform. This is moving quickly, with 85% of organizations we work with already using AI in production.

Beyond that, we’re building medical event models internally at Epic—AI trained specifically on real-world health records rather than general web text. And we’re seeing scaling laws apply to these models in the same way they apply to natural language models. There’s so much potential here.
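
For natural language models, a scaling law is commonly written as a power law relating held-out loss to model size. The form below is a general sketch of that idea, not a result reported by Epic; the symbols are assumptions, with L as loss, N as parameter count, and N_c and α as constants fitted to experiments.

$$
L(N) \approx \left(\frac{N_c}{N}\right)^{\alpha}
\quad\Longrightarrow\quad
\frac{L(2N)}{L(N)} \approx 2^{-\alpha}
$$

Under this form, each doubling of model size multiplies the loss by the same factor, which is what makes the gains from a larger model roughly predictable in advance.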

“There is an immediate opportunity for agentic AI to help every patient, clinician, and health system operator.”
Seth Hain, SVP of R&D, Epic