Q&A | Claude

How the Epilepsy Foundation uses Claude across the organization

Industry: Beneficial Deployments
Company size: Medium
Partner: AWS
Location: North America

AWS Imagine grant drafted in a day
Weekly analysis of Sage conversations, at scale, with Claude

Case Study: The Epilepsy Foundation

The Epilepsy Foundation turns years of expert content into a personal epilepsy assistant with Claude

The Epilepsy Foundation is a nonprofit serving people with epilepsy across the United States, with a mission to ensure that no one faces epilepsy alone. Its public-facing AI epilepsy assistant, Sage, is powered by Claude and answers only from the Foundation's medically reviewed content. Beyond Sage, the Foundation has built Claude into how its own teams work. David-Alexandre Jost, its Chief Technology and Innovations Officer, spoke with Anthropic about writing grants, understanding the community's needs at scale, and what he thinks AI should and shouldn't do at a mission-driven nonprofit.

Anthropic: Sage only answers from content your editorial board has vetted, and it tells someone when it doesn't have an answer rather than guessing. That's a deliberate stance on what AI should do. Where does it come from?

David-Alexandre Jost, Epilepsy Foundation: We made a decision early on to have authoritative content from the start. There is a lot of unreliable information out there. People who are scared go looking for a cure or a treatment and end up on forums and sites no one has checked. So on epilepsy.com, nothing gets published until our editorial board and our marketing team have approved it, and that is exactly why we could ground Sage in that knowledge base. That grounding is the difference between Sage and someone just opening any AI chatbot and prompting it.

What surprised us is how far that grounding goes. Sage started showing behaviors we never programmed, and when we dug deeper, we noticed they were baked into the content we had ingested. Our lifestyle articles offer real recommendations, such as how to handle a situation at school or how to make the most of a few minutes with your neurologist. Sage learned to offer that kind of guidance on its own. We do not have to prompt everything into the agent. A lot of it is already in the knowledge base we built.
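
The interview does not describe how Sage retrieves content, but the stance Jost describes (use only approved articles, and say so when none apply) can be illustrated with a minimal sketch. Every name, the sample articles, and the fallback wording below are hypothetical, and simple keyword overlap stands in for whatever search Sage actually uses.

```python
import re
from dataclasses import dataclass
from typing import Callable

# Hypothetical fallback wording and stopword list.
NO_ANSWER = "I don't have vetted information on that."
STOPWORDS = {"a", "an", "at", "for", "how", "i", "is", "of", "the", "to"}


@dataclass(frozen=True)
class Article:
    text: str
    editorial_ok: bool  # approved by the editorial board
    marketing_ok: bool  # approved by the marketing team


def terms(text: str) -> set[str]:
    """Lowercase words, minus stopwords."""
    return set(re.findall(r"[a-z]+", text.lower())) - STOPWORDS


def retrieve(question: str, kb: list[Article], min_overlap: int = 2) -> list[Article]:
    """Return fully approved articles that share enough terms, best match first."""
    query = terms(question)
    scored = [
        (len(query & terms(a.text)), a)
        for a in kb
        if a.editorial_ok and a.marketing_ok
    ]
    hits = [pair for pair in scored if pair[0] >= min_overlap]
    hits.sort(key=lambda pair: pair[0], reverse=True)
    return [article for _, article in hits]


def answer(question: str, kb: list[Article],
           generate: Callable[[str, list[str]], str]) -> str:
    """Call the model only when there is approved content to ground it in."""
    sources = retrieve(question, kb)
    if not sources:
        return NO_ANSWER
    return generate(question, [a.text for a in sources])


def echo_top(question: str, sources: list[str]) -> str:
    """Stand-in for a model call: returns the best-matching source verbatim."""
    return sources[0]


# Placeholder articles, not real epilepsy.com content.
KB = [
    Article("Tips for handling a situation at school", True, True),
    Article("Unreviewed draft about a miracle cure", True, False),
]
```

In this sketch the decision to decline happens before the model is called, so an unapproved draft never reaches the prompt even when it matches the question well.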

Anthropic: You also use Sage to understand what your community needs. How does that work since every session is anonymous?

Jost: Because sessions are anonymous, we do not follow people from one visit to the next, which means a lot of the usual analytics simply are not available to us. So I use Claude Opus to write a weekly report on the behaviors we are seeing inside Sage. It has been a real eye-opener, because we can finally do this at scale. I have been running it for about six weeks, and the report gets better each time. The system has learned the kind of data I am looking for, partly because I give it feedback every week on which conversations to focus on. Now I get genuinely useful insights: which conversations to share with the team because they are a great story, and which ones point to a problem on the prompt side where we need to tighten a guardrail.

"Without Claude, I would have likely had to spend 4x as much time on this grant."
David-Alexandre Jost,
Chief Technology and Innovations Officer, The Epilepsy Foundation

Anthropic: What has that weekly read shown you about how people actually use Sage?

Jost: What stood out is how many of our power users treat Sage as a diary. They want it to remember. A lot of people in our community live with cognitive challenges, so a conversation from a few days ago can be genuinely hard to recall, and if Sage can hold onto those details, that matters to them. Right now it can't, because every session starts fresh. That one insight is driving the next version. Our next iteration of this product is Sage Next, which adds authentication and long-term memory, so it can carry something a person shared weeks ago into a later conversation, and even flag a medication risk they might have forgotten to raise with their neurologist.
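
A minimal sketch of why authentication and long-term memory go together: memory needs a stable identity to attach to. The class and method names are hypothetical, the in-memory dictionary stands in for secure storage, and none of this reflects the actual design of Sage Next.

```python
from typing import Optional


class MemoryStore:
    """Hypothetical per-user notes that outlive a single session."""

    def __init__(self) -> None:
        # Assumption: a real system would use protected, persistent storage.
        self._notes: dict[str, list[str]] = {}

    def remember(self, user_id: Optional[str], note: str) -> None:
        # Anonymous sessions have no user_id, so nothing is kept.
        if user_id is not None:
            self._notes.setdefault(user_id, []).append(note)

    def recall(self, user_id: Optional[str]) -> list[str]:
        # Returns a copy of the notes to seed a new conversation.
        if user_id is None:
            return []
        return list(self._notes.get(user_id, []))


store = MemoryStore()
store.remember(None, "note from an anonymous visit")
store.remember("user-1", "wants to ask the neurologist about a new medication")
```

An anonymous visitor always starts fresh, while a signed-in user's earlier notes are available to a later session and to no one else's.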

Anthropic: You bring that same grounding instinct to your own work. The clearest example is the grant you wrote for AWS Imagine. Walk us through it.

Jost: I have been using Claude on a daily basis for about six months, so by the time I sat down to write that grant, it already had all the context of how I work around Sage: how I talk about the technical pieces, how I think about the strategy. Drawing on all of that, I put together a compelling submission in a single day. I could not have done that in a day on my own. Without Claude, I would have likely had to spend 4x as much time on this grant. The value was not only speed. It meant the day went into shaping a strong story about Sage rather than staring at a blank page. There were a lot of lessons in it, and I am taking them back to our core and development teams so more of us can work this way.

Anthropic: What else are you trying to build while piloting Claude across the Foundation?

Jost: The internal rollout of Claude is a trial to see how it fits for adoption across the organization. On the IT side we already have the governance to support it. Where I want to take it next is broader AI fluency. We are planning to use the courses available for nonprofits and teach our core and development teams how to build context in Projects, share that context, and work more collaboratively rather than everyone starting from scratch. The goal is a way of working where you can be confident that what you create with AI is accurate and good enough to share with the community. That is the future I see for the organization: everyone building on the same shared context, whether that is a grant, a piece of content, or the next version of Sage.

Anthropic: You're also making this case beyond the Foundation, at conferences. What are you arguing for?

Jost: We just submitted an abstract to the American Epilepsy Society. If it's accepted, we'll be on a panel in December on how empathy is required when you have a conversational chatbot like Sage, and how important it is to ground it in content you own, with a team behind it that can do the editorial process. I'm also hoping to be on a panel at another conference on the technical side: how you audit the iterative process to get a better chatbot out there, with observability.

"AI helps us do more of the work that matters."
David-Alexandre Jost,
Chief Technology and Innovations Officer, The Epilepsy Foundation

Anthropic: All of this runs on sensitive health information. What lets you keep expanding what AI touches?

Jost: It goes back to why we built our foundation on AWS in the first place. We created an environment that can comply with HIPAA and other requirements, where we decide what personal or health information gets shared and what does not, how it is stored, and whether developers or researchers can access it. That is already baked into the system. For us, it comes down to governance: we know how to store this information, and we know how to share it based on the policies we have set.
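
The kind of policy-based sharing Jost describes can be sketched as a deny-by-default table that maps each role to the categories of data it may see. The roles come from his answer; the field names, categories, and grants are hypothetical. This illustrates the idea only and is neither the Foundation's AWS setup nor, by itself, HIPAA compliance.

```python
# Hypothetical classification of each stored field.
FIELD_CATEGORY = {
    "email": "personal",
    "medication": "health",
    "topic": "usage",
}

# Hypothetical policy: the categories each role is allowed to read.
POLICY = {
    "developer": {"usage"},
    "researcher": {"usage", "health"},
}


def share(record: dict[str, str], role: str) -> dict[str, str]:
    """Return only the fields the role's policy allows.

    Unknown roles and unclassified fields are denied by default.
    """
    allowed = POLICY.get(role, set())
    return {
        name: value
        for name, value in record.items()
        if FIELD_CATEGORY.get(name) in allowed
    }


# Placeholder record; "free_text" is deliberately left unclassified.
RECORD = {
    "email": "person@example.org",
    "medication": "placeholder",
    "topic": "school",
    "free_text": "placeholder",
}
```

Denying by default means a newly added field stays private until someone classifies it and a policy explicitly grants access.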

Anthropic: Across grants, analysis, and everything you're rolling out, what's the principle you keep coming back to?

Jost: Ground it in what you can stand behind, and keep humans in the loop. Everything we have built with Claude, from Sage to the way I write a grant, starts from content and context we trust. Get that right, and the tools compound. The same context that helped me write one grant in a day can help across the organization once people know how to use it. That is what I want for us: an organization where AI helps us do more of the work that matters, and where we stay confident that what we put in front of our community is valuable and accurate.
