Case study | Claude Platform

How eSentire runs expert-level threat investigations at scale with Claude

Industry: Cybersecurity
Company size: Medium
Product: Claude Platform
Partner: AWS
Location: North America

99.96% ransomware containment before encryption, more than double the industry average of 44%

120,000+ autonomous investigations in 12 months, each averaging 44 tool calls across endpoint, identity, network, and cloud telemetry

eSentire is a managed detection and response (MDR) provider that protects millions of endpoints across thousands of customers worldwide. Its Atlas platform uses Claude to run autonomous threat investigations, analyzing signals across endpoint, identity, network, and cloud telemetry to catch and contain attacks in minutes.

With Claude, eSentire achieved:

  • 99.96% ransomware containment before any file encryption, more than double the industry average of 44%
  • Over 120,000 autonomous investigations across its full customer base in 12 months, each averaging 44 tool calls across endpoint, identity, network, and cloud telemetry
  • Above 90% alignment with top security operations center (SOC) experts in continuous production evaluation, matching or exceeding human analyst performance
  • 6-minute average agentic investigation, compared with an industry median attacker dwell time of 11 days
  • 41% more confirmed attacks detected per customer after deploying agentic investigations, with overall alert volume down 11%

The challenge: Matching attacker speed without sacrificing depth

AI-powered attacks now run at thousands of requests per second, a pace no human SOC team can match. eSentire needed to investigate live threats across thousands of heterogeneous customer environments, correlating signals across endpoint, identity, network, and cloud layers and reasoning about attacker intent from incomplete information. The challenge was bringing a senior analyst’s depth to every signal, not just the ones flagged as critical.

“When attackers can run AI agents that move faster than any human SOC, the only viable response is AI that defends at the same speed and depth,” said Dustin Hillard, CPTO of eSentire. “That’s what we built on Claude.”

The solution: Why eSentire chose Claude for security reasoning

Standard cybersecurity benchmarks had become saturated, with leading models posting near-perfect scores. But those benchmarks pose well-defined problems with verifiable answers. eSentire’s production work is fundamentally different: the agent receives a detection event and access to telemetry sources, but no predefined answer. It has to decide which tools to call, how to interpret contradictory evidence, and what verdict to reach.
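
The shape of that open-ended task can be sketched as a loop: pick a tool based on the evidence so far, record the result, and stop when nothing more is needed. This is a minimal illustration, not eSentire’s implementation. The tool names, the call budget, and the verdict labels are assumptions, and a hand-written rule (next_tool) stands in for the model’s decision.

```python
from dataclasses import dataclass, field
from typing import Callable, Optional

# Hypothetical names throughout; not eSentire's or Anthropic's API.
Tool = Callable[[dict], str]


@dataclass
class Investigation:
    event: dict
    evidence: dict = field(default_factory=dict)  # tool name -> finding


def next_tool(case: Investigation) -> Optional[str]:
    """Rule-based stand-in for the model's choice of the next tool."""
    if "endpoint" not in case.evidence:
        return "endpoint"
    # Only consult threat intel when the endpoint finding warrants it.
    if case.evidence["endpoint"] == "suspicious" and "threat_intel" not in case.evidence:
        return "threat_intel"
    return None  # enough evidence gathered


def verdict(evidence: dict) -> str:
    findings = set(evidence.values())
    if findings == {"suspicious"}:
        return "malicious"
    if findings == {"clean"}:
        return "benign"
    return "escalate"  # contradictory or missing evidence


def investigate(event: dict, tools: dict[str, Tool], budget: int = 10) -> str:
    case = Investigation(event)
    for _ in range(budget):  # assumed cap on the number of tool calls
        name = next_tool(case)
        if name is None:
            break
        case.evidence[name] = tools[name](case.event)
    return verdict(case.evidence)


tools = {"endpoint": lambda e: "suspicious", "threat_intel": lambda e: "clean"}
print(investigate({"host": "host-a"}, tools))  # escalate
```

The sequence of calls is not fixed in advance: it depends on what earlier calls returned, and conflicting findings produce an escalation instead of a forced answer.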

When eSentire evaluated multiple models across real-world security scenarios, Claude performed best on complex security reasoning. It excelled at orchestrating multi-tool workflows while keeping an investigation coherent from start to finish, which is essential for MDR work, and each successive model generation has improved on that ability.

“Benchmarks measure whether a model can solve a known problem in a controlled environment,” said Hillard. “We needed Claude to solve unknown problems in live customer environments, thousands of times a day, with expert-level depth on every single one. That’s a fundamentally different challenge, and Opus 4.6 is meeting it.”

How eSentire runs agentic investigations with Claude

eSentire’s Atlas platform runs Claude Opus 4.6 on Amazon Bedrock through the Claude Agent SDK, in a multi-agent architecture that mirrors the workflow of a senior SOC analyst. Each investigation averages 44 autonomous tool calls: querying threat intelligence, correlating signals across security information and event management (SIEM) and endpoint telemetry, analyzing identity activity, reconstructing attacker behavior from process and network data, and connecting findings across workflows. Over 12 months, the platform executed more than 5 million tool calls. At roughly 5 minutes of analyst work per call, that represents 468,000 hours of equivalent expert effort.
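
These figures can be cross-checked with simple arithmetic. The sketch below assumes exactly 120,000 investigations, although the reported count is a lower bound, so the per-call and per-case times it implies are slight overestimates.

```python
INVESTIGATIONS = 120_000   # assumption: the reported figure is "over 120,000"
CALLS_PER_CASE = 44        # reported average
EXPERT_HOURS = 468_000     # reported equivalent effort

total_calls = INVESTIGATIONS * CALLS_PER_CASE
minutes_per_call = EXPERT_HOURS * 60 / total_calls
hours_per_case = EXPERT_HOURS / INVESTIGATIONS

print(f"{total_calls:,} tool calls")           # 5,280,000 tool calls
print(f"{minutes_per_call:.1f} min per call")  # 5.3 min per call
print(f"{hours_per_case:.1f} h per case")      # 3.9 h per case
```

The result agrees with "more than 5 million" calls at "roughly 5 minutes" each, and implies close to four analyst hours per investigation.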

Multiple sub-agents collaborate on each case, following a structured analytical workflow that would take a senior analyst hours to replicate manually.
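
One common way to organize such collaboration is fan-out and merge: a coordinator runs one sub-agent per telemetry layer concurrently, then correlates their findings. The case study does not describe Atlas at this level, so the one-agent-per-layer split, the function names, and the sample data below are all assumptions. Plain asyncio is used in place of the Claude Agent SDK.

```python
import asyncio
from collections import defaultdict

LAYERS = ("endpoint", "identity", "network", "cloud")


async def sub_agent(layer: str, telemetry: dict) -> tuple[str, list[str]]:
    """Hypothetical sub-agent: returns the entities flagged in one layer."""
    await asyncio.sleep(0)  # placeholder for real tool and model calls
    return layer, telemetry.get(layer, [])


async def run_case(telemetry: dict) -> dict[str, list[str]]:
    # Fan out: all sub-agents run concurrently.
    results = await asyncio.gather(*(sub_agent(l, telemetry) for l in LAYERS))
    # Merge: record which layers flagged each entity.
    seen = defaultdict(set)
    for layer, entities in results:
        for entity in entities:
            seen[entity].add(layer)
    # Keep entities corroborated by at least two layers (assumed rule).
    return {e: sorted(ls) for e, ls in seen.items() if len(ls) >= 2}


sample = {  # made-up data for illustration
    "endpoint": ["host-a", "user-1"],
    "identity": ["user-1"],
    "network": ["host-a", "host-b"],
}
print(asyncio.run(run_case(sample)))
# {'host-a': ['endpoint', 'network'], 'user-1': ['endpoint', 'identity']}
```

Here host-b drops out because only one layer flagged it, while the entities seen in two layers survive the merge.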

This depth shows most clearly in ambiguous cases. When an attacker’s activity on a compromised identity overlaps with the legitimate user’s normal behavior, the agent has to weigh timing, geography, user agent strings, and email forwarding rules before making a judgment call. Opus 4.6 consistently handles these cases at a level that matches eSentire’s best human investigators, and it must do so across 3,600+ distinct investigation workflows spanning every major endpoint detection and response (EDR), SIEM, and identity platform.
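
A toy weighted score shows why these four signals have to be read together. It is a deliberate simplification: the agent described here reasons over the evidence, and a fixed score is swapped in only to make the tradeoff visible. The weights, thresholds, field names, and sample values are invented for illustration.

```python
from dataclasses import dataclass


@dataclass(frozen=True)
class Baseline:  # hypothetical profile of a user's normal behavior
    hours: range
    countries: frozenset
    user_agents: frozenset


@dataclass(frozen=True)
class Session:
    hour: int
    country: str
    user_agent: str
    new_forwarding_rule: bool


def assess(s: Session, b: Baseline) -> tuple[int, str]:
    # Assumed weights: each deviation from the baseline adds to the score.
    score = (
        1 * (s.hour not in b.hours)
        + 2 * (s.country not in b.countries)
        + 1 * (s.user_agent not in b.user_agents)
        + 3 * s.new_forwarding_rule
    )
    # Assumed thresholds.
    if score >= 5:
        return score, "likely compromise"
    if score >= 2:
        return score, "ambiguous"
    return score, "likely benign"


baseline = Baseline(range(8, 19), frozenset({"CA"}), frozenset({"agent-a"}))
# Normal hour and country, but a new user agent and a new forwarding rule.
print(assess(Session(14, "CA", "agent-x", True), baseline))  # (4, 'ambiguous')
```

The sample session looks normal on timing and geography and abnormal on the other two signals, so it lands in the middle band, where a static rule runs out and judgment is needed.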

After deploying agentic analysis, eSentire detected 41% more confirmed attacks per customer while reducing overall alert volume by 11%: more real threats caught, with less noise. Senior analysts review and act on every critical finding, adding a layer of trust that automation alone can’t provide. The AI analyzes every signal in depth, freeing the human team to focus on the judgment calls that matter most: customer engagement, containment decisions, and remediation strategy.
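
The two percentages compound. A rough sketch of the combined effect on confirmed attacks per alert follows, assuming both changes apply to the same customers and period. The case study does not confirm this: the 41% is per customer and the 11% is overall.

```python
def yield_change(attack_change: float, alert_change: float) -> float:
    """Relative change in confirmed attacks per alert.

    Assumption: both inputs are fractional changes over the same baseline.
    """
    return (1 + attack_change) / (1 + alert_change) - 1


gain = yield_change(0.41, -0.11)  # 1.41 / 0.89 - 1
print(f"{gain:.0%}")  # 58%
```

Under that assumption, each alert would be about 58% more likely to correspond to a confirmed attack.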

“Before agentic investigations, we had to choose between depth and speed,” said Hillard. “Now every investigation gets the deep analytical rigor our best experts would apply. That’s what changes outcomes.”

The outcome: Measurable containment at production scale

eSentire measures this rigor through continuous production evaluation: senior SOC experts independently review a sample of the cases the agent has investigated, and alignment is scored on dimensions such as whether a compromise occurred, severity classification, and recommended response. Across more than 500 adjudicated outcomes, Claude consistently achieves above 90% alignment with senior experts on the final verdict. Junior analysts evaluated with the same methodology score lower than the agent.
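
A minimal sketch of this kind of evaluation, assuming alignment means exact agreement between the agent’s label and the expert’s label on each dimension. eSentire’s scoring rules are not published in this case study, so the field names and sample cases are hypothetical. The Wilson score interval is added here as one standard way to gauge sampling error on a proportion.

```python
from math import sqrt

DIMENSIONS = ("compromised", "severity", "response")  # hypothetical field names


def alignment(agent: list[dict], expert: list[dict]) -> dict[str, float]:
    """Share of paired cases where agent and expert labels match exactly."""
    pairs = list(zip(agent, expert))
    return {d: sum(a[d] == e[d] for a, e in pairs) / len(pairs) for d in DIMENSIONS}


def wilson(successes: int, n: int, z: float = 1.96) -> tuple[float, float]:
    """Wilson score interval for a proportion (z = 1.96 gives about 95%)."""
    p = successes / n
    denom = 1 + z * z / n
    center = (p + z * z / (2 * n)) / denom
    half = z * sqrt(p * (1 - p) / n + z * z / (4 * n * n)) / denom
    return center - half, center + half


agent = [  # made-up cases
    {"compromised": True, "severity": "high", "response": "isolate"},
    {"compromised": False, "severity": "low", "response": "close"},
]
expert = [
    {"compromised": True, "severity": "critical", "response": "isolate"},
    {"compromised": False, "severity": "low", "response": "close"},
]
print(alignment(agent, expert))
# {'compromised': 1.0, 'severity': 0.5, 'response': 1.0}

# Assumption: exactly 450 agreements in 500 randomly sampled cases.
low, high = wilson(450, 500)
print(f"{low:.0%} to {high:.0%}")  # 87% to 92%
```

At a sample size near 500, an observed 90% agreement rate would carry a margin of roughly three percentage points.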

Across 12 months of production, the results are concrete. Of nearly 10,000 escalated incidents across more than 1,400 customers:

  • 31% were blocked before execution,
  • 18% were attempted attacks that failed,
  • 36% were identity compromises detected and remediated before attackers accessed business data, and
  • 14% were device compromises where the SOC detected activity, isolated the host, and drove remediation.
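
To put those shares in absolute terms, the sketch below assumes a round 10,000 incidents (the reported total is "nearly 10,000"), so the counts are approximations. The grouping into stopped versus remediated incidents is an interpretation of the list, not a reported figure.

```python
INCIDENTS = 10_000  # assumption: rounded up from "nearly 10,000"
SHARES = {"blocked": 31, "failed": 18, "identity": 36, "device": 14}  # percent

counts = {name: INCIDENTS * pct // 100 for name, pct in SHARES.items()}
total_pct = sum(SHARES.values())
stopped = SHARES["blocked"] + SHARES["failed"]      # no compromise occurred
remediated = SHARES["identity"] + SHARES["device"]  # compromise, then response

print(counts)  # {'blocked': 3100, 'failed': 1800, 'identity': 3600, 'device': 1400}
print(total_pct, stopped, remediated)  # 99 49 50
```

The shares sum to 99%, a gap small enough to be explained by rounding each category to a whole percent.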

Across nearly two million protected endpoints, attackers moved laterally to a second device in fewer than 0.5% of incidents, and ransomware encrypted files in fewer than 0.04%. Every one of those cases was detected; the question was never whether the attack would be found, but how fast it could be stopped. For context, the global median attacker dwell time is 11 days, and only 44% of ransomware attacks industry-wide are stopped before encryption.
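
A short check connects these rates to the headline containment figure. It assumes the 99.96% is the complement of the 0.04% encryption rate and that both rates are shares of roughly 10,000 escalated incidents. The industry figure is a share of ransomware attacks, so the two denominators may differ and the ratio is only indicative.

```python
INCIDENTS = 10_000    # assumption: rounded up from "nearly 10,000"
ENCRYPTED_PCT = 0.04  # reported upper bound
LATERAL_PCT = 0.5     # reported upper bound
INDUSTRY_PCT = 44     # ransomware attacks stopped before encryption

contained_pct = 100 - ENCRYPTED_PCT
ratio = contained_pct / INDUSTRY_PCT
max_encrypted = INCIDENTS * ENCRYPTED_PCT / 100
max_lateral = INCIDENTS * LATERAL_PCT / 100

print(f"{contained_pct:.2f}% contained, {ratio:.2f}x industry")
# 99.96% contained, 2.27x industry
print(f"under {max_encrypted:.0f} encrypted, under {max_lateral:.0f} lateral")
# under 4 encrypted, under 50 lateral
```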

Looking ahead

The platform is expanding to ingest signals from, and respond through, any security technology a customer runs, regardless of vendor stack. Each new integration adds both investigative context and response capabilities to every investigation.
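
One plausible way to stay vendor-neutral on the ingest side is an adapter per product that maps raw events into a shared schema, so investigation logic is written once. This is a sketch of that general pattern, not Atlas’s design; the vendor names, field names, and severity scale are hypothetical.

```python
from dataclasses import dataclass
from typing import Callable


@dataclass(frozen=True)
class Signal:  # hypothetical shared schema
    source: str
    host: str
    severity: int  # assumed scale: 1 (low) to 3 (high)


ADAPTERS: dict[str, Callable[[dict], Signal]] = {}


def adapter(vendor: str):
    """Register a function that converts one vendor's events to Signal."""
    def register(fn: Callable[[dict], Signal]):
        ADAPTERS[vendor] = fn
        return fn
    return register


@adapter("vendor_a")  # made-up vendor with numeric severities
def from_vendor_a(raw: dict) -> Signal:
    return Signal("vendor_a", raw["device"], raw["sev"])


@adapter("vendor_b")  # made-up vendor with text severities
def from_vendor_b(raw: dict) -> Signal:
    levels = {"low": 1, "medium": 2, "high": 3}
    return Signal("vendor_b", raw["hostname"], levels[raw["level"]])


def normalize(vendor: str, raw: dict) -> Signal:
    return ADAPTERS[vendor](raw)  # raises KeyError for an unknown vendor


print(normalize("vendor_b", {"hostname": "host-a", "level": "high"}))
# Signal(source='vendor_b', host='host-a', severity=3)
```

With this layout, adding an integration means registering one more adapter, and the code that consumes Signal objects does not change.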

“We’re building a platform where every security signal, regardless of vendor, gets the same depth of analysis and quality of outcome,” Hillard said. As attacks get faster, eSentire’s bet is that depth and speed no longer have to be traded against each other.

“We needed Claude to solve unknown problems in live customer environments, thousands of times a day. That’s a fundamentally different challenge, and Opus 4.6 is meeting it.”
Dustin Hillard, CPTO, eSentire