Case Study

etoro rebuilds its apps, agents, and brand with Claude

Industry: Financial services
Company size: Large
Product: Claude Code
Location: EMEA

Months, not years, for a full rebuild of the etoro mobile app

100% of etoro Edge’s code written by AI, overseen by engineers

Millions of people across 75 countries use etoro, a multi-asset social trading and investing platform built to open up the global markets. Using one etoro account, customers get access to trading, investing, wealth management, and neo-banking. In 2026, etoro rebuilt its mobile app and built a new desktop platform for active traders largely with Claude, then carried the same way of working into its internal agents and its brand.

With Claude, etoro:

  • Rebuilt its entire mobile app on a modern React Native stack in months instead of years, with most of the new code written with Claude Opus 4.8
  • Launched etoro Edge, a pro-grade desktop platform for active traders, with all of its code written by AI and every change overseen by engineers
  • Put more than 20 of its own agents, built on Claude Code, to work across architecture, IT operations, DevOps, banking, finance, and marketing
  • Launched its “Know better” rebrand in ten weeks instead of six months or more, using Claude for research and strategy and Claude Design to build pages and components in Figma

The challenge

An AI-first roadmap on a conventional build timeline

etoro had ambitious plans for 2026. The company set out to rebuild its mobile app, launch a pro desktop platform for active traders, open an App Store to outside developers, and carry a new brand across the world. Every piece had to work across trading, investing, wealth management, and neo-banking, and hold up to regulators in multiple markets. “The ambition is not to build a trading app with AI added to it,” said Yoni Assia, etoro’s founder and CEO. “It is to build an intelligent financial ecosystem where people can access the tools and capabilities they need in one place.”

On a conventional schedule, that plan would have taken years. etoro’s original app represented roughly 500 years of cumulative engineering work, and a rebrand at that scale typically takes well over a year. etoro has built its business on arriving early, as it did in social investing and crypto, and a multi-year build would have meant arriving late to AI.

The bottleneck showed up early. After Assia began running his own fleet of Claude agents in January, non-developers using the same agents were shipping working prototypes faster than the engineering team could review them. The hard part had shifted from producing prototypes to turning them into reviewed, compliant product at the pace the plan required.

The solution

Claude Opus to build, Claude Code at the center of every agent

etoro’s engineers made the first call in January 2026. “We realized that Opus was good enough to do a big part of the initial building process,” said Assia. The team selected Claude Opus 4.6 and Claude Opus 4.8, working through Claude Code, to write most of the new mobile app. What set Claude Opus apart was judgment. “We feel it has the best taste and decision-making capabilities,” Assia added.

The same reasoning shaped how etoro rebuilt its internal agents. Its first fleet ran on an open-source framework, and that experience showed the team where the hard work sits. “Being early taught us the hard truth: the demo is easy, the loop is everything,” the team explained. So etoro put Claude Code at the center of every agent rather than maintaining that loop itself. “The engine is Anthropic’s full-time job, and it improves every week,” Assia noted. That left etoro’s engineers to build what only they could: how agents route work, delegate to each other, judge their own output, and stay safe.
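
That division of labor can be sketched as a thin layer of routing and judging around an engine the company does not maintain. This is a minimal sketch, not etoro’s code: the Agent fields, the route and run helpers, the retry limit, and the stub standing in for the engine are all assumptions made for illustration.

```python
from dataclasses import dataclass
from typing import Callable


@dataclass
class Agent:
    """Hypothetical agent record; all fields are assumptions."""
    name: str
    domains: set
    engine: Callable[[str], str]  # stand-in for the external engine
    judge: Callable[[str], bool]  # company-owned quality check


def route(agents, domain):
    """Return the first agent that owns the given business domain."""
    for agent in agents:
        if domain in agent.domains:
            return agent
    raise LookupError(f"no agent owns {domain!r}")


def run(agents, domain, task, max_attempts=3):
    """Route a task, retry on rejection, then escalate to a human."""
    agent = route(agents, domain)
    prompt = task
    for attempt in range(1, max_attempts + 1):
        output = agent.engine(prompt)
        if agent.judge(output):
            return {"agent": agent.name, "status": "accepted", "attempts": attempt}
        # Feed the rejected output back so the next attempt can improve on it.
        prompt = f"{task}\nPrevious attempt was rejected:\n{output}"
    return {"agent": agent.name, "status": "escalated", "attempts": max_attempts}


def stub_engine(prompt):
    # Assumption: a fake engine that adds tests only after a rejection.
    return "patch with tests" if "rejected" in prompt else "patch"


agents = [Agent("devops", {"ci", "deploy"}, stub_engine, lambda out: "tests" in out)]
result = run(agents, "ci", "fix the flaky build")
print(result)  # {'agent': 'devops', 'status': 'accepted', 'attempts': 2}
```

Because the engine is only a callable here, it can improve or be replaced without touching the routing and judging rules around it.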

Code merges only after human review, an automated review checks each pull request for gaps against the spec, and agent changes run through a gated lane so nothing takes effect without approval. New agents pass the same gate. Each agent is defined as code in etoro’s repository, so the engineering team signs off on it through a pull request that must pass CI, and agents must also test the release before every production deploy. What an agent learns is more fluid than its code, because its memory changes as it works. The team is direct about what the review process catches. Claude is “sometimes confidently wrong about our own conventions,” Assia acknowledged, and tests, code review, and staged rollouts catch those slips before they ship.
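
Those gates can be pictured as two checklists, one for merging and a stricter one for deploying. The sketch below is an illustration under stated assumptions: the Change record, its field names, and the blocker messages are hypothetical, and a real setup would likely enforce them in the CI and repository settings.

```python
from dataclasses import dataclass


@dataclass(frozen=True)
class Change:
    """Hypothetical view of a pull request; field names are assumptions."""
    ci_passed: bool
    spec_gaps: tuple  # gaps reported by the automated review
    human_approved: bool
    release_tested_by_agents: bool = False


def merge_blockers(change):
    """List every reason the change may not merge yet."""
    blockers = []
    if not change.ci_passed:
        blockers.append("CI failed")
    blockers.extend(f"spec gap: {gap}" for gap in change.spec_gaps)
    if not change.human_approved:
        blockers.append("awaiting human review")
    return blockers


def deploy_blockers(change):
    """A deploy needs everything a merge needs, plus an agent-run release test."""
    blockers = merge_blockers(change)
    if not change.release_tested_by_agents:
        blockers.append("release not tested by agents")
    return blockers


draft = Change(ci_passed=True, spec_gaps=("no empty state",), human_approved=False)
merged = Change(ci_passed=True, spec_gaps=(), human_approved=True)

print(merge_blockers(draft))    # ['spec gap: no empty state', 'awaiting human review']
print(merge_blockers(merged))   # []
print(deploy_blockers(merged))  # ['release not tested by agents']
```

Returning every blocker, rather than a single yes or no, tells the author (human or agent) all that is left to fix in one pass.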

A replacement app in months, and a pro platform by July

The mobile rebuild moved etoro’s app onto a modern React Native stack, and a small hybrid team of engineers and Claude shipped the complete replacement on time. Assia called it the best app etoro has built. “Engineers spend their day directing and reviewing instead of typing,” he said, “and we were able to do a full rebuild in months instead of years.”

etoro Edge took the approach further. Edge is a customizable desktop workspace that brings market monitoring, research, trading, and portfolio management together for active traders, and the team let agents begin the build. “We ran a process where agents built the whole skeleton of the app autonomously for one week,” Assia explained, “before we (aided by our agents) took over and refined it.” Three engineers and Claude then carried Edge through thousands of commits from May to its July launch. According to etoro, AI wrote all of Edge’s code, with engineers overseeing every change, and a platform like Edge would once have taken more than a year to build.

More than twenty agents across the company

The platform behind etoro’s internal agents shows the same change in what a small team can build. One engineer, pair-programming with Claude, took it from the first line of code to company-wide production in ten weeks, shipping ten releases in nineteen days at peak. Before Claude, this would have taken years. More than 20 agents now work alongside architects, IT operations, DevOps, banking, finance, and marketing, each with its own identity, memory, and sealed environment. That separation is what lets a regulated company trust them. “The neo-banking agent and the marketing agent can’t touch each other’s world, by architecture, not by promise,” as Assia put it.
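
One small way to picture separation “by architecture” is to give each agent a memory handle that can only resolve paths inside its own directory. This is a toy sketch, not etoro’s design: the SealedMemory class and the directory-per-agent layout are assumptions, and a regulated deployment would presumably enforce the boundary with separate environments and credentials rather than an in-process check. It needs Python 3.9 or later.

```python
import tempfile
from pathlib import Path


class SealedMemory:
    """Hypothetical per-agent store confined to one directory (assumption)."""

    def __init__(self, base, agent):
        self._root = (Path(base) / agent).resolve()
        self._root.mkdir(parents=True, exist_ok=True)

    def _path(self, name):
        # resolve() collapses ".." and symlinks before the boundary check.
        path = (self._root / name).resolve()
        if not path.is_relative_to(self._root):
            raise PermissionError(f"{name!r} is outside this agent's environment")
        return path

    def write(self, name, text):
        self._path(name).write_text(text, encoding="utf-8")

    def read(self, name):
        return self._path(name).read_text(encoding="utf-8")


base = tempfile.mkdtemp()
banking = SealedMemory(base, "neobanking")
marketing = SealedMemory(base, "marketing")
banking.write("notes.txt", "banking only")

try:
    marketing.read("../neobanking/notes.txt")
    crossed = True
except PermissionError:
    crossed = False

print(banking.read("notes.txt"))  # banking only
print(crossed)                    # False
```

The point of the pattern is that the marketing agent is not asked to stay away from banking data; its handle simply cannot reach it.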

Know better, built the same way

etoro applied the same approach to how it looks and sounds. Selling an AI-first product, in etoro’s view, only works if the company uses AI on its own work too. The “Know better” rebrand had to cover more than 22 websites and the localized work beneath them, and stay compliant in every territory. With brand-implementation partner Curious Endeavor, etoro’s teams did the research and strategy using custom methods built with Claude, then ran the full implementation through Claude Design.

Compliance became part of how the work gets made instead of a final legal pass. “What would normally take many months went from nothing to a working operation in about ten weeks,” Assia said. “AI didn’t replace anyone. It gave etoro’s marketing team better tools.”
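
Moving compliance into the making of a page, rather than a final pass, could look like a check that runs on every localized draft. The sketch below assumes simple required and forbidden phrases per territory; the territory names and rules are invented placeholders, not legal requirements or etoro’s actual rules.

```python
# Assumption: placeholder territories and rules, for illustration only.
RULES = {
    "territory_a": {"required": ["risk warning"], "forbidden": ["guaranteed returns"]},
    "territory_b": {"required": ["risk warning", "local entity"], "forbidden": []},
}


def violations(territory, copy):
    """Return the rules a draft breaks, using case-insensitive substring matches."""
    rules = RULES[territory]
    text = copy.lower()
    missing = [f"missing: {p}" for p in rules["required"] if p not in text]
    present = [f"forbidden: {p}" for p in rules["forbidden"] if p in text]
    return missing + present


draft = "Know better. Risk warning applies."
print(violations("territory_a", draft))  # []
print(violations("territory_b", draft))  # ['missing: local entity']
```

A check this simple would not replace legal review, but it surfaces the mechanical gaps while the copy is still being written.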

“Claude is changing more than how quickly we write code.”
Yoni Assia, CEO, etoro

The outcome

A full rebuild in months instead of years

etoro rebuilt its mobile app in months rather than years, three engineers with Claude took Edge from a one-week, agent-built skeleton to a July launch, and the rebrand launched across more than 22 sites in ten weeks. Edge usage has grown every month since launch.

When etoro’s software architects needed 577 repositories mapped to business domains and owners, their agent did the mapping, built a verification program, and messaged each architect to review the results. When a team asked for a capability that didn’t exist yet, the agent shipped it the same day, and the first automated monitoring sweep flagged 25 hidden issues before a single user noticed them. Before the agents, production issues surfaced through customer reports or manual log checks. Now agents watch the logs and every release, and most of what they find is fixed within hours.
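
The case study does not describe the verification program itself, but a minimal version might check that every repository is mapped to a known domain and then group the results for each architect to review. The repository names, domains, owners, and both helper functions below are hypothetical.

```python
from collections import defaultdict


def verify(repos, mapping, domains):
    """Report unmapped repos, stale entries, and unknown domains."""
    problems = [f"unmapped: {r}" for r in sorted(set(repos) - set(mapping))]
    problems += [f"stale entry: {r}" for r in sorted(set(mapping) - set(repos))]
    problems += [
        f"unknown domain: {repo} -> {domain}"
        for repo, (domain, _owner) in sorted(mapping.items())
        if domain not in domains
    ]
    return problems


def review_queues(mapping):
    """Group repositories by owner so each architect reviews only their own."""
    queues = defaultdict(list)
    for repo, (_domain, owner) in sorted(mapping.items()):
        queues[owner].append(repo)
    return dict(queues)


# Assumption: invented sample data standing in for a real inventory.
repos = ["app-mobile", "payments-api", "legacy-batch"]
mapping = {
    "app-mobile": ("trading", "architect_a"),
    "payments-api": ("banking", "architect_b"),
    "old-repo": ("banking", "architect_b"),
}
problems = verify(repos, mapping, {"trading", "banking"})
queues = review_queues(mapping)

print(problems)  # ['unmapped: legacy-batch', 'stale entry: old-repo']
print(queues["architect_b"])  # ['old-repo', 'payments-api']
```

The program can confirm that the mapping is complete and consistent; whether each assignment is right is still the architects’ call.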

AI now sits at the center of how fixes reach traders. AutoBuilder takes a Jira ticket to a shipped feature, and AutoFix picks up bugs in the new mobile app and resolves them unattended. According to etoro, bug fixing is about 19 times faster, taking 2.5 hours instead of 48, and the most requested fixes reach users’ phones in one to five days. Traders on Edge report bugs from inside the platform, and most fixes land within a day. When a fix goes live, Edge asks the trader whether it worked, and nearly all say yes. Since February, etoro has delivered more than 450 features and 6,000 major code changes.
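
The speedup follows from the two times quoted (48 / 2.5 = 19.2). The Edge feedback loop can be sketched as a small state machine in which a report closes only when the trader confirms the fix. The state and event names, the review step, and the rule that a “no” reopens the report are assumptions, not a description of etoro’s system.

```python
# Assumption: hypothetical states and events for one bug report.
TRANSITIONS = {
    ("reported", "fix_proposed"): "in_review",
    ("in_review", "approved"): "live",
    ("in_review", "rejected"): "reported",
    ("live", "trader_says_yes"): "closed",
    ("live", "trader_says_no"): "reported",  # reopen and try again
}


def replay(events, state="reported"):
    """Apply events in order; reject any event not valid in the current state."""
    for event in events:
        if (state, event) not in TRANSITIONS:
            raise ValueError(f"{event!r} is not allowed in state {state!r}")
        state = TRANSITIONS[(state, event)]
    return state


speedup = 48 / 2.5  # hours before / hours after, from the figures quoted
confirmed = replay(["fix_proposed", "approved", "trader_says_yes"])
reopened = replay(["fix_proposed", "approved", "trader_says_no"])

print(round(speedup, 1))  # 19.2
print(confirmed)          # closed
print(reopened)           # reported
```

In this sketch there is no path to “closed” that skips review or the trader’s answer.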

Assia’s advice to engineers who think their codebase is too old or too regulated is to start small. “Start with one real bottleneck,” he explained. “Give Claude the relevant context, ask it to map the system, propose changes and write tests, then let engineers review, approve and own the result.”

He sees the rebuild as a beginning. “Claude is changing more than how quickly we write code,” he added. “It is changing how quickly we can learn, build and turn an idea into something real for our users.”

“We feel Claude has the best taste and decision-making capabilities.”
Yoni Assia, CEO, etoro