Case study | Claude Platform

Eve Legal helps plaintiff law firms settle cases 60 days faster with Claude

Industry: Legal
Company size: Startup
Location: North America

60 days faster settlement times for firms on Eve

Cut engineering triage from three hours to minutes with its internal Claude-powered developer tool

Eve Legal is an AI-native platform for plaintiff-side law firms. Roughly two years after launch, over 1,700 firms run on the platform, 500 of them added this quarter alone. Claude runs the platform's heaviest workflows: analyzing a firm's operations and lawyer performance, dissecting case files that stretch to 70,000 pages, and drafting demand letters in each firm's house style. It also monitors thousands of cases across a firm each night, deploying agents based on the findings.

With Claude, Eve and the firms on its platform:

  • Settle cases up to 60 days faster
  • Increase settlement values by up to 30%
  • Take on up to 30 additional cases per lawyer per year
  • Turn case files of 2,000 to 100,000 pages into legal work output automatically
  • Process 12.5 million documents a month
  • Answer, prioritize, and sign potential clients automatically with voice agents
  • Cut engineering triage from three hours to minutes with Wall-E, its internal Claude-powered developer tool

The challenge

Contingency law runs on hours nobody bills

Most plaintiff firms don't work on retainer. They typically take cases on contingency and get paid only when a case settles, so every hour spent on manual casework is an hour the firm absorbs itself until the case resolves. That casework is often demanding. For personal injury attorneys, a single case file can arrive as anywhere from 2,000 to 100,000 pages of unstructured records, which a paralegal previously analyzed line by line to build a medical chronology. The chronology is the ledger of a client’s injuries: the treatment timeline, what it cost, and what came after, all of which must be assembled before any demand can go out.

That labor puts a hard ceiling on how many cases a firm can take, and clients whose cases don't justify the hours often go unrepresented. Earlier software built for the industry typically tracked that labor rather than doing it. "Eve was started to take on all of the heavy manual labor that the legal profession entails," said Jay Madheswaran, CEO & Co-Founder of Eve.

The solution

A 400-suite benchmark where Claude keeps coming out on top

For Eve, taking on that labor started with a decision about how central AI would be. "We went all-in on AI from the start," Madheswaran said. "It's not, 'How can an attorney work with AI to do this task?' Instead, Eve created a new world where attorneys ask, 'What work do I need to approve that Eve has already done for me?'"

Eve evaluates model candidates against a proprietary benchmark it calls PlaintiffBench: around 420 test suites run against every model the company uses. "We are only willing to move forward on a model when we have confidence in those benchmarks," said Matt Noe, Co-founder and Chief Product Officer.
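
PlaintiffBench is proprietary, so its internals aren't described here, but the idea of gating a model change on benchmark results can be sketched. This is a minimal illustration, not Eve's implementation: the suite format, the 90% floor, the no-regression rule, and all function names are assumptions.

```python
from typing import Callable

# Assumption: a model is any prompt -> text callable, and each test case
# pairs a prompt with a check on the model's output.
Model = Callable[[str], str]
TestCase = tuple[str, Callable[[str], bool]]


def pass_rate(model: Model, cases: list[TestCase]) -> float:
    """Fraction of a (non-empty) suite's cases the model passes."""
    passed = sum(check(model(prompt)) for prompt, check in cases)
    return passed / len(cases)


def blocking_suites(
    candidate: Model,
    incumbent: Model,
    suites: dict[str, list[TestCase]],
    floor: float = 0.9,  # hypothetical minimum pass rate
) -> list[str]:
    """Names of suites where the candidate misses the floor or regresses."""
    blocked = []
    for name, cases in suites.items():
        score = pass_rate(candidate, cases)
        if score < floor or score < pass_rate(incumbent, cases):
            blocked.append(name)
    return blocked


# Hypothetical suites and stub models with canned answers.
SUITES: dict[str, list[TestCase]] = {
    "timeline": [("first event?", lambda out: out == "ER visit")],
    "style": [("salutation?", lambda out: out.startswith("Dear"))],
}


def current_model(prompt: str) -> str:
    return {"first event?": "ER visit", "salutation?": "Dear Counsel"}[prompt]


def new_model(prompt: str) -> str:
    return {"first event?": "MRI", "salutation?": "Dear Counsel"}[prompt]


print(blocking_suites(new_model, current_model, SUITES))  # ['timeline']
```

Reporting per suite rather than as one average keeps a regression in a single area, such as timelines, from being hidden by gains elsewhere.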

Claude Opus 4.8 is the production default for the platform's most complex work. Injury cases hinge on timelines, so a model has to reason precisely about when treatments happened and in what order; Noe names Claude's temporal reasoning as the standout. Accuracy across enormous records matters just as much. "Faithfulness and grounding on long documents is another dimension where we measure models, and Claude always stands at the top," Noe noted.
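
Both qualities can be measured mechanically. The sketch below assumes two simple proxies that the case study does not specify: pairwise ordering accuracy for temporal reasoning, and a verbatim-quote check for grounding. The event names and function names are hypothetical.

```python
from itertools import combinations


def order_accuracy(predicted: list[str], reference: list[str]) -> float:
    """Share of reference event pairs the model placed in the right order.

    Assumed metric: a pair counts as wrong if either event is missing.
    """
    rank = {event: i for i, event in enumerate(predicted)}
    pairs = list(combinations(reference, 2))
    if not pairs:
        return 1.0
    correct = sum(
        1 for earlier, later in pairs
        if earlier in rank and later in rank and rank[earlier] < rank[later]
    )
    return correct / len(pairs)


def is_grounded(quote: str, page_text: str) -> bool:
    """Assumed proxy: the cited quote appears on the cited page,
    ignoring case and whitespace differences."""
    def normalize(text: str) -> str:
        return " ".join(text.lower().split())

    return normalize(quote) in normalize(page_text)


# Hypothetical timeline: the model swapped the MRI and the surgery.
reference = ["er_visit", "mri", "surgery"]
predicted = ["er_visit", "surgery", "mri"]
print(round(order_accuracy(predicted, reference), 2))  # 0.67
```

A quote check like this only confirms that the cited text exists; judging whether it actually supports the claim would need a stronger evaluation.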

Firms hand Eve their document templates and expect Eve’s drafts to sound like the firm wrote them. "We found Claude models, in particular Opus, really give us the style adherence of the law firm," Noe said. "It's very personalized to the lawyer's style of writing." Eve routes its hardest scenarios and long, multi-turn tasks to Claude Opus, and uses Claude Sonnet for lighter extraction work.
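
That split between Opus and Sonnet amounts to a routing rule. A minimal sketch follows, assuming hypothetical task fields and thresholds; the returned strings are tier labels for illustration, not API model identifiers, and Eve's actual criteria aren't public.

```python
from dataclasses import dataclass


@dataclass(frozen=True)
class Task:
    kind: str            # hypothetical labels, e.g. "extraction", "demand_draft"
    expected_turns: int  # estimated length of the interaction
    pages: int           # size of the records involved


# Assumed thresholds, chosen only for illustration.
LIGHT_KINDS = {"extraction"}
MAX_LIGHT_TURNS = 1
MAX_LIGHT_PAGES = 500


def choose_tier(task: Task) -> str:
    """Send only clearly light work to Sonnet; default to Opus otherwise."""
    is_light = (
        task.kind in LIGHT_KINDS
        and task.expected_turns <= MAX_LIGHT_TURNS
        and task.pages <= MAX_LIGHT_PAGES
    )
    return "sonnet" if is_light else "opus"


print(choose_tier(Task("extraction", expected_turns=1, pages=40)))     # sonnet
print(choose_tier(Task("demand_draft", expected_turns=6, pages=900)))  # opus
```

Defaulting to the stronger tier means an unrecognized task costs more rather than risking a weaker draft.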

One custom harness, routing traffic across three clouds

Inside Eve, those models carry a case through its entire lifecycle. When a new document lands, Claude classifies it, triggers the right workflow, extracts its contents, and builds it into the chronology and downstream drafts, all of which lawyers work with conversationally, chatting with their cases directly inside Eve. Claude also works at the top of the funnel: Eve transcribes calls coming into a firm's call center and scores each one, so intake teams know immediately which cases they can genuinely help with. These workflows earned their autonomy about a year ago, when Eve moved the whole system from a retrieval-augmented generation (RAG) architecture to an agentic one.
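
The document path described here (classify, trigger a workflow, extract, update the chronology) can be sketched as a small dispatch loop. In this illustration, a keyword check and a regular expression stand in for the model calls, and the record format, document types, review queue, and names are all assumptions.

```python
import bisect
import re
from dataclasses import dataclass, field
from datetime import date


@dataclass(order=True, frozen=True)
class Event:
    when: date    # first field, so events sort by date
    summary: str
    source: str   # document ID, kept so a lawyer can trace the entry


@dataclass
class CaseFile:
    chronology: list[Event] = field(default_factory=list)
    needs_review: list[str] = field(default_factory=list)


def classify(text: str) -> str:
    # Stand-in for a model call; the labels are hypothetical.
    return "medical_record" if "visit:" in text.lower() else "other"


def extract_visits(doc_id: str, text: str) -> list[Event]:
    # Stand-in for model extraction; assumes "Visit: YYYY-MM-DD summary" lines.
    pattern = r"visit:\s*(\d{4}-\d{2}-\d{2})\s+(.+)"
    return [
        Event(date.fromisoformat(m.group(1)), m.group(2).strip(), doc_id)
        for m in re.finditer(pattern, text, re.IGNORECASE)
    ]


WORKFLOWS = {"medical_record": extract_visits}


def ingest(case: CaseFile, doc_id: str, text: str) -> None:
    """Classify a document, run its workflow, and update the chronology."""
    workflow = WORKFLOWS.get(classify(text))
    if workflow is None:
        case.needs_review.append(doc_id)  # no matching workflow: queue for a person
        return
    for event in workflow(doc_id, text):
        bisect.insort(case.chronology, event)  # keep date order on insert


case = CaseFile()
ingest(case, "doc-2", "Visit: 2024-03-10 MRI")
ingest(case, "doc-1", "Visit: 2024-02-01 ER intake")
ingest(case, "doc-3", "Letter from the insurer")
print([e.summary for e in case.chronology])  # ['ER intake', 'MRI']
```

Records can arrive out of order, so inserting by date keeps the chronology sorted after every new document.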

Eve built the infrastructure around the models itself. The harness reaches Claude through three routes (the native Claude Platform, Amazon Bedrock, and Google Cloud) and switches between them automatically so workflows keep running as the company grows. The same engineering care goes into the output itself. "The work product that plaintiff lawyers ship has to have really high quality," Noe noted. "We really take pride in delivering that quality of product work for them that they can put in front of their clients."
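
One common way to switch routes automatically is ordered failover: try each route in turn and move on when one is unavailable. The case study doesn't say which policy Eve uses, so this is only a sketch under that assumption; the exception type, route labels, and stub clients are hypothetical and do not correspond to any provider's SDK.

```python
from typing import Callable

Route = tuple[str, Callable[[str], str]]


class RouteUnavailable(Exception):
    """Hypothetical wrapper for throttling or outage errors from a provider."""


def call_with_failover(prompt: str, routes: list[Route]) -> tuple[str, str]:
    """Return (route name, reply) from the first route that answers."""
    failures = []
    for name, send in routes:
        try:
            return name, send(prompt)
        except RouteUnavailable as err:
            # Only availability errors trigger a switch; anything else
            # (such as a malformed request) propagates to the caller.
            failures.append(f"{name}: {err}")
    raise RuntimeError("all routes failed: " + "; ".join(failures))


# Stub clients standing in for the three real integrations.
def throttled(prompt: str) -> str:
    raise RouteUnavailable("rate limited")


def healthy(prompt: str) -> str:
    return f"reply to {prompt}"


ROUTES: list[Route] = [
    ("claude_platform", throttled),
    ("bedrock", healthy),
    ("google_cloud", healthy),
]
print(call_with_failover("draft", ROUTES))  # ('bedrock', 'reply to draft')
```

A production harness would likely add backoff and temporarily skip routes that keep failing, but the control flow is similar.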

Eve turns the same tooling on itself, building Claude Code into every engineering workflow, including Wall-E, its internal developer productivity system. When a support ticket or production incident hits Slack, Wall-E spins up an isolated environment where Claude agent loops debug the issue and open a merge request, cutting triage from three or four hours to minutes. Even the finance team relies on Claude: dashboards it built flag when the cost of a workflow, like writing a demand draft, creeps up week over week.
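
The week-over-week cost check behind such a dashboard could be as simple as the sketch below. The definition of "creep" (several consecutive increases that add up past a threshold), the parameter values, and the cost figures are all made-up assumptions, not Eve's numbers.

```python
def creeping_workflows(
    weekly_cost: dict[str, list[float]],
    weeks: int = 3,          # assumed: consecutive increases required
    threshold: float = 0.1,  # assumed: minimum cumulative rise (10%)
) -> list[str]:
    """Workflows whose positive cost per run has risen steadily.

    Each list holds the average cost per run by week, oldest first.
    """
    flagged = []
    for name, costs in weekly_cost.items():
        window = costs[-(weeks + 1):]
        if len(window) < weeks + 1:
            continue  # not enough history to compare
        rising = all(b > a for a, b in zip(window, window[1:]))
        if rising and window[-1] / window[0] - 1 > threshold:
            flagged.append(name)
    return flagged


# Illustrative figures only.
COSTS = {
    "demand_draft": [1.00, 1.04, 1.09, 1.15],  # small, steady increases
    "call_scoring": [0.20, 0.25, 0.21, 0.22],  # one spike, then back down
}
print(creeping_workflows(COSTS))  # ['demand_draft']
```

Requiring consecutive increases separates gradual drift from a single noisy week.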

"Faithfulness and grounding on long documents is another dimension where we measure models, and Claude always stands at the top."
Matt Noe, Co-founder and Chief Product Officer, Eve

The outcome

Two months faster to settlement

Firms on Eve settle cases up to 60 days faster, case life cycles run 50% faster, and settlement values are up 30% across customers. "Even the best lawyers at a firm are like, 'Oh, wait, I missed this,'" one of Eve's co-founders said. The gains compound overnight. "You're creating agents powered by Claude that are taking on the work while you are sleeping," Madheswaran explained, "so that when you wake up, you're approving legal work that has been done overnight."

The platform processes more than 12.5 million documents a month. The capacity Eve frees up lets lawyers, in Madheswaran’s words, "get back to practicing law." Firms take on up to 30 additional cases per lawyer per year across personal injury, immigration, and labor and employment. At a firm of 100 or 1,000 people, that compounds into thousands more people represented than before. That reclaimed time goes to the clients themselves. "Eve’s taking on those tasks so that they can actually deal with the human element of what is oftentimes the worst thing that's ever happened to a client," Madheswaran said. "It's nice when altruism and a business model work hand in hand."

None of it is left to chance: a dedicated AI outcomes team guides every new firm through its first 90 days, automating 80% of the work the firm previously did manually. Last month, Eve expanded from managing cases to optimizing firms: attorney workloads, case prioritization, and revenue projections. Next on the roadmap are deeper agentic workflows, multi-step drafting, and agents that learn from a firm's feedback on everything from writing style to case strategy. "Personalizing it per case, per lawyer, and per organization," Noe said. "Those are all the areas where we are pushing towards."

"When you wake up, you're approving legal work that has been done overnight."
Jay Madheswaran, CEO & Co-Founder of Eve
Eve Legal Claude Platform (API) case study | Claude by Anthropic