Case study | Claude

EvenUp cuts document drafting from 15 hours to 15 minutes with Claude

Industry: Legal
Company size: Startup
Location: North America

Documents drafted in minutes, down from 8 to 15 hours of skilled work per case
300% increase in settlement offers with AI Drafts backed by cited evidence

EvenUp built its AI platform around one idea: an injury victim's case shouldn't be weaker just because their firm is smaller. Solo practitioners and multi-state firms use it across the case lifecycle; together they have resolved more than 200,000 cases and secured more than $10 billion in damages for injury victims. Claude models do the reading, extraction, and reasoning. EvenUp adds personal injury (PI) data, domain expertise, and proactive automated workflows on top.

With Claude, EvenUp:

  • Cut document drafting to minutes, down from 8 to 15 hours of skilled work per case
  • Raised settlement offers 300% for firms presenting the full damages picture with cited evidence
  • Tripled customer firms' demand output, with one practice clearing a 45-day backlog
  • Reduced case discovery response time from 5 hours to 30 minutes
  • Increased accuracy on past medical expense totals by 14% on smaller cases
  • Delivered drafts with 16% greater completeness and fewer missing records

The challenge

Weeks of skilled work inside every document

A personal injury case runs on documents: demands, negotiation sheets, discovery responses, medical summaries. Each one has to be correctly formatted, factually airtight, and written in the firm's tone. Before EvenUp, getting there was entirely manual. "A paralegal with a highlighter worked through stacks of records that were weeks late and out of order," said Emre Yamangil, Principal Machine Learning Engineer at EvenUp. "The same visit could be documented three different ways by three different providers."

One California firm juggled 1,500+ active cases, 250 of them in litigation at any given time, and ran its entire demand-writing function through a single person. A 45-day backlog slowed every case behind it. Paralegals at an Ohio-based firm built medical chronologies and totaled bills by hand, spending 8 to 15 hours on each case. Firms faced a choice: take the case and eat the hours, or refer it out.

The solution

Selecting Claude for long-context performance

EvenUp selected Claude, with Opus 4.8 handling the deepest reasoning. The choice came down to two capabilities: consistency and long-context performance. "Other models can write one good paragraph, but Claude stands apart," said Yamangil. "Keeping a single consistent story across thirty pages is the real test." Claude supplies that consistency; the routing and verification EvenUp built around the model turn it into documents a firm can afford and an adjuster can't discount.

"PI law presents some of the toughest challenges for AI," said Rami Karabibar, CEO at EvenUp. "Claude Opus 4.8 delivers a new level of reasoning, reliability, and long-context performance. EvenUp adds PI data, domain expertise, and purpose-built workflows."

Which Claude model gets a task depends on where a mistake could hide. Everyday extraction runs on Sonnet or Haiku. Opus takes the jobs where polish could hide an error: making sure the document's argument holds together. "If a model gets a date wrong, that's easy to catch," added Yamangil. "Attorneys and staff can check the source page. If it builds an argument that's subtly wrong, that mistake looks just as confident and polished as a correct one." 
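That routing rule can be written down in a few lines. The following is a minimal sketch, not EvenUp's router: the Task fields, the choose_model helper, and the split between Sonnet and Haiku are all assumptions made for illustration. Only the core rule, that hard-to-verify work goes to Opus, comes from the team's description.

```python
from dataclasses import dataclass


@dataclass(frozen=True)
class Task:
    """Hypothetical task description; both flags are illustrative assumptions."""
    name: str
    checkable_on_source_page: bool  # can staff confirm the output against a cited page?
    spans_many_pages: bool          # does the task combine several pages?


def choose_model(task: Task) -> str:
    """Hypothetical helper: route by how easily a mistake could be caught."""
    if not task.checkable_on_source_page:
        # A subtly wrong argument looks as polished as a correct one.
        return "opus"
    # Assumption: broader extraction goes to Sonnet, narrow lookups to Haiku.
    return "sonnet" if task.spans_many_pages else "haiku"


visit_date = Task("extract visit date", True, False)
chronology = Task("extract treatment chronology", True, True)
argument = Task("check the argument holds together", False, True)

print(choose_model(visit_date))  # haiku
print(choose_model(chronology))  # sonnet
print(choose_model(argument))    # opus
```

The first test is about verifiability rather than size, so a long extraction job can still run on a cheaper model as long as a person can check it against the page.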

Settle the facts once, then write

A case often arrives as 1,000 pages or more, including records from a dozen providers, billing ledgers, and police reports. AI Drafts, EvenUp's Claude-supported drafting product, reads those records on a ladder, climbing only as far as each page requires.
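A ladder like this amounts to an escalation loop: try the cheapest reader, accept its result if it is good enough, and otherwise move up a rung. Here is a minimal sketch with three rungs (real text, OCR, vision). The confidence score, the 0.9 threshold, the read_page and stub helpers, and the sample pages are assumptions; the readers are stubs rather than real OCR or model calls.

```python
from dataclasses import dataclass
from typing import Callable


@dataclass(frozen=True)
class Reading:
    text: str
    confidence: float  # assumed 0.0 to 1.0 quality score


Reader = Callable[[dict], Reading]


def read_page(page: dict, ladder: list[tuple[str, Reader]],
              threshold: float = 0.9) -> tuple[str, Reading]:
    """Hypothetical helper: return the first rung whose reading is acceptable."""
    for name, reader in ladder[:-1]:
        reading = reader(page)
        if reading.text.strip() and reading.confidence >= threshold:
            return name, reading  # stop early; costlier rungs never run
    # Nothing cheaper was good enough, so pay for the top rung.
    name, reader = ladder[-1]
    return name, reader(page)


def stub(rung: str) -> Reader:
    """Hypothetical stand-in that returns a canned reading stored on the page."""
    return lambda page: page.get(rung, Reading("", 0.0))


# Ordered from cheapest to most expensive.
LADDER = [(rung, stub(rung)) for rung in ("text", "ocr", "vision")]

# Invented sample pages.
typed_note = {"text": Reading("Follow-up visit", 1.0)}
scanned_bill = {"ocr": Reading("T0tal 1,Z40", 0.55),
                "vision": Reading("Total 1,240", 0.97)}

print(read_page(typed_note, LADDER)[0])    # text
print(read_page(scanned_bill, LADDER)[0])  # vision
```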

The system reads each page the most affordable way it can and climbs higher only when it has to: real text first, then standard OCR, then Claude's vision for the scanned bills and checkbox forms neither one can handle. Vision costs the most to run, and it earns that cost, because a misread number hurts the client directly: either the demand asks for too little, or the adjuster catches the error and the firm loses credibility.

Every document is also sorted by type first (billing statement, clinical note, intake form), so the system asks each page only what it can actually answer. Every fact keeps a citation to its source page, duplicates get merged, and the whole record is settled once, before drafting starts. Nothing downstream would catch two parts of the system disagreeing about the same fact, and one contradiction is enough for an adjuster to discount the entire demand.
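One way to picture the settling step is a pass that groups facts by what they describe, merges matching values while keeping every page citation, and sets disagreements aside. This is a sketch under assumptions: the Fact shape, the key names, exact-match merging, and the sample values are hypothetical, and a production system would likely need fuzzier matching for a visit documented three different ways.

```python
from collections import defaultdict
from dataclasses import dataclass


@dataclass(frozen=True)
class Fact:
    """Hypothetical extracted fact with a citation to its source page."""
    key: str
    value: str
    page: int


def settle(facts: list[Fact]) -> tuple[dict, dict]:
    """Hypothetical helper: merge duplicates and surface contradictions."""
    grouped = defaultdict(lambda: defaultdict(set))
    for fact in facts:
        # Assumption: trimming and lowercasing is enough to match duplicates.
        grouped[fact.key][fact.value.strip().lower()].add(fact.page)

    settled, conflicts = {}, {}
    for key, values in grouped.items():
        cited = {value: sorted(pages) for value, pages in values.items()}
        if len(cited) == 1:
            settled[key] = next(iter(cited.items()))  # (value, citing pages)
        else:
            conflicts[key] = cited  # must be resolved before drafting starts
    return settled, conflicts


# Invented sample facts.
settled, conflicts = settle([
    Fact("er_visit.date", "2024-03-02", 12),
    Fact("er_visit.date", "2024-03-02", 87),
    Fact("mri.charge", "1240.00", 40),
    Fact("mri.charge", "1420.00", 203),
])

print(settled)    # {'er_visit.date': ('2024-03-02', [12, 87])}
print(conflicts)  # {'mri.charge': {'1240.00': [40], '1420.00': [203]}}
```

Because each conflicting value carries its page numbers, whoever resolves it knows exactly where to look.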

Only then does drafting begin. Opus sets the blueprint: what legal rules apply, what the other side will attack, what the throughline of the case is. Then it checks those answers for consistency across the whole document, just once. Sonnet writes each section from that blueprint, following state-by-state rules and conventions written in plain English instead of code. "That only works if the model obeys the fortieth instruction, buried deep in a long document, as faithfully as the first," said Yamangil. "Claude did." Every draft still ends with a person: an attorney reads, checks, and signs it.
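The plan, check, and write sequence can be sketched as follows. The prompts, the Draft class, the draft_document helper, and the sample rules are hypothetical, and each model is a plain callable instead of a real API client. The point is the shape of the work: a fixed number of Opus calls per document, one Sonnet call per section, and a draft that starts out unsigned.

```python
from dataclasses import dataclass
from typing import Callable, Optional

Model = Callable[[str], str]  # assumed interface: prompt in, text out


@dataclass
class Draft:
    sections: dict[str, str]
    signed_by: Optional[str] = None  # stays empty until an attorney signs


def draft_document(facts: str, state_rules: list[str], sections: list[str],
                   opus: Model, sonnet: Model) -> Draft:
    """Hypothetical helper: plan once, check once, then write each section."""
    plan = opus("Plan the applicable rules, likely attacks, and throughline.\n" + facts)
    blueprint = opus("Check this plan for consistency and return it corrected.\n" + plan)

    # State conventions stay in plain English and go into every section prompt.
    rules = "\n".join(f"{i}. {rule}" for i, rule in enumerate(state_rules, 1))
    written = {
        name: sonnet(f"Write the {name} section.\nBlueprint:\n{blueprint}\nRules:\n{rules}")
        for name in sections
    }
    return Draft(written)


calls: list[str] = []


def fake(name: str) -> Model:
    """Hypothetical stub that records which model was called."""
    def run(prompt: str) -> str:
        calls.append(name)
        return f"{name} output"
    return run


draft = draft_document("settled facts", ["Cite a page for every amount."],
                       ["liability", "damages"], fake("opus"), fake("sonnet"))

print(calls)            # ['opus', 'opus', 'sonnet', 'sonnet']
print(draft.signed_by)  # None
```

Since every section is written from the same checked blueprint, adding sections adds only Sonnet calls.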

Another feature totals what a case is worth on paper, working from records the pipeline has already extracted and validated. On smaller cases (under 150 pages), a single Opus pass beat a longer chain, lifting accuracy on past medical expense totals by 14 points.
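A result like that could be applied as a simple size check. In this minimal sketch, only the 150-page boundary comes from EvenUp's finding; keeping the longer chain for larger cases, the function names, and the sample amounts are assumptions, and both strategies are stubs that add up validated line items.

```python
from decimal import Decimal
from typing import Callable

SMALL_CASE_PAGES = 150  # cases under this size take the single pass

Totaler = Callable[[list[Decimal]], Decimal]


def past_medical_total(amounts: list[Decimal], page_count: int,
                       single_pass: Totaler, chain: Totaler) -> tuple[str, Decimal]:
    """Hypothetical helper: pick a strategy by case size and report which ran."""
    if page_count < SMALL_CASE_PAGES:
        return "single_pass", single_pass(amounts)
    # Assumption: larger cases stay on the multi-step chain.
    return "chain", chain(amounts)


def add_up(amounts: list[Decimal]) -> Decimal:
    """Stub for either strategy; Decimal avoids binary rounding on currency."""
    return sum(amounts, Decimal("0"))


# Invented, already-validated line items.
bills = [Decimal("1240.00"), Decimal("310.50")]

print(past_medical_total(bills, 120, add_up, add_up))  # ('single_pass', Decimal('1550.50'))
print(past_medical_total(bills, 900, add_up, add_up))  # ('chain', Decimal('1550.50'))
```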

"Getting one case right is easy," Yamangil said. "Getting the hundred-thousandth case right at a cost a firm can actually afford is the hard part." EvenUp tracks the cost of every task, so a spike can be traced to its source within a day. "Cost is something you engineer," he added.
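Per-task tracking is what makes a spike traceable: once each cost is tagged with its task and model, finding the source is a grouping problem. The sketch below assumes a simple rule (today's average cost per run exceeds twice the median of earlier daily averages). That rule, the event format, the find_spikes helper, and the sample costs are illustrative, not EvenUp's method or figures.

```python
from collections import defaultdict
from statistics import mean, median

Event = tuple[int, str, str, float]  # assumed shape: (day, task, model, cost)


def find_spikes(events: list[Event], today: int,
                factor: float = 2.0) -> list[tuple[str, str]]:
    """Hypothetical helper: list (task, model) pairs whose cost per run jumped."""
    costs = defaultdict(lambda: defaultdict(list))
    for day, task, model, cost in events:
        costs[(task, model)][day].append(cost)

    spikes = []
    for source, by_day in costs.items():
        history = [mean(runs) for day, runs in by_day.items() if day < today]
        if today not in by_day or not history:
            continue  # no run today, or no baseline to compare against
        if mean(by_day[today]) > factor * median(history):
            spikes.append(source)
    return spikes


# Invented costs.
events = [
    (1, "extract", "haiku", 0.02), (1, "blueprint", "opus", 1.00),
    (2, "extract", "haiku", 0.02), (2, "blueprint", "opus", 1.10),
    (3, "extract", "haiku", 0.03), (3, "blueprint", "opus", 2.60),
]

print(find_spikes(events, today=3))  # [('blueprint', 'opus')]
```

Averaging per run keeps a busy day from looking like a spike, and the median keeps one earlier outlier from skewing the baseline.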

The outcome

A month of drafting comes back in minutes

Drafts that once took 8 to 15 hours of skilled work now come back finished in about 30 minutes, a 99% decrease. Settlement offers across EvenUp's customer firms are up 300%. At a national personal injury firm that uses EvenUp, a lead case manager said they're "seeing demand output that is 3x over what we've produced internally."

The California firm that ran all of its demand writing through one person adopted EvenUp and cleared its 45-day backlog. Demands that took a month now take about ten minutes, and attorney review moves 75% faster. The firm says that speed hasn't come at the cost of quality, and it has traced its strongest settlement offers back to the detailed explanations in its drafts. After filing suit, the firm now uses AI Drafts to sharpen arguments into mediation briefs, which helped settle a traumatic brain injury case well into six figures. In one early slip-and-fall case, the first offer came back 10x higher than expected. An Oregon firm's drafting turnaround fell from months to days, and its team reported that revenue grew 400% in one year.

The same shift is under way inside EvenUp itself: 200+ employees use Claude Enterprise, and Claude Code is spreading through engineering. Yamangil's team used Claude to build an AI cost-and-forecasting system that now steers the company's model decisions, and a set of agents whose job is debugging the other agents. "Neither project would have ever been staffed on its own," he said. "Both exist now."

The change reads differently from inside a firm. "I've been doing medical billing spreadsheets for over 25 years," said a paralegal at an Ohio personal injury firm that uses EvenUp. "At first, I was hesitant to give up control, but with the way our firm is growing, I just don't have the time I used to. EvenUp has been a huge stress relief. It helps us move cases faster, benefits the client, and supports the whole firm."

That relief is what EvenUp wants to build on. Yamangil's advice to anyone building AI for a specialized industry hasn't changed: "Spend your expensive model where you can't verify cheaply," he said. "The case doesn't end when the demand goes out, and neither does the opportunity to save a firm time on it."
