Case study | Claude Platform

Factory is building Droids for software engineering with Claude

Industry: Software
Company size: Small
Product: Claude Platform
Location: North America

550,000 hours of development time saved

20% reduction in development cycle time

Factory uses Claude to power autonomous Droids that streamline software development for enterprises, saving customers over 500,000 engineering hours and millions of dollars across every step of the software development lifecycle.

  • 550,000 hours of development time saved across customers
  • 20% reduction in development cycle time
  • 3x reduction in code churn

Automating labor-intensive coding tasks

Factory, founded in 2023, is on a mission to bring autonomy to software engineering. The company builds AI-powered systems called “Droids” that automate labor-intensive tasks throughout the software development lifecycle. These Droids can handle everything from code review and documentation to end-to-end coding tasks like refactors, migrations, and feature requests.

“As software is built and companies grow, organizational structure and engineering practices become inconsistent. It leads to bottlenecks and slowdowns,” explains Eno Reyes, CTO and Co-Founder at Factory. “There really wasn’t any one tool or system that could handle the ambiguity required to navigate the entire software lifecycle, especially one that scaled with the organization.”

Factory’s solution is to create autonomous systems that can understand and navigate the complexities of large-scale software development. Their Droids use AI to analyze codebases, make decisions, and execute tasks with minimal human intervention.

Building agentic AI systems with Claude

To create these autonomous systems, Factory needed AI models capable of complex reasoning, planning, and decision-making. They found their solution in the Claude 3 model family.

“We’re trying to model human cognition,” says Reyes. “We need systems that are agentic in nature. They have to have planning, subgoal decomposition, reflection on failure, refinement of tasks as they act. They need memory, both short-term and long-term. They need to be able to retrieve information and use tools. Anthropic and Claude have consistently delivered what we need to get there.”
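The capabilities Reyes lists can be pictured as a single control loop. Below is a minimal sketch, not Factory's design: every name in it (Memory, run_agent, and the plan, act, and reflect callables) is hypothetical, and simple stubs stand in for what would be model and tool calls in a real system.

```python
from dataclasses import dataclass, field
from typing import Callable

# Assumption: all names and behavior here are illustrative, not Factory's code.


@dataclass
class Memory:
    short_term: list[str] = field(default_factory=list)  # notes for the current subgoal
    long_term: dict[str, str] = field(default_factory=dict)  # lessons kept across runs


def run_agent(
    goal: str,
    plan: Callable[[str], list[str]],
    act: Callable[[str, list[str]], tuple[bool, str]],
    reflect: Callable[[str, str], str],
    memory: Memory,
    max_attempts: int = 3,
) -> bool:
    """Return True if every subgoal succeeds within max_attempts tries."""
    for subgoal in plan(goal):  # planning and subgoal decomposition
        memory.short_term.clear()
        if subgoal in memory.long_term:  # retrieval of an earlier lesson
            memory.short_term.append(memory.long_term[subgoal])
        for _ in range(max_attempts):
            ok, observation = act(subgoal, memory.short_term)  # tool use
            if ok:
                break
            lesson = reflect(subgoal, observation)  # reflection on failure
            memory.short_term.append(lesson)  # refines the next attempt
            memory.long_term[subgoal] = lesson
        else:
            return False  # attempts exhausted for this subgoal
    return True


# Hypothetical stubs standing in for model and tool calls.
def plan_stub(goal: str) -> list[str]:
    return ["edit code", "run tests"]


def act_stub(subgoal: str, notes: list[str]) -> tuple[bool, str]:
    if subgoal == "run tests" and "install dependencies first" not in notes:
        return False, "missing module"
    return True, "done"


def reflect_stub(subgoal: str, observation: str) -> str:
    return "install dependencies first"


memory = Memory()
succeeded = run_agent("fix bug", plan_stub, act_stub, reflect_stub, memory)
print(succeeded, memory.long_term)
```

Because the lesson from the failed test run is stored in long-term memory, a second run that reuses the same Memory object passes that subgoal on its first attempt.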

Factory uses Claude 3 Opus for tasks that require heavy reasoning and complex decision-making, and Claude 3 Haiku for high-volume tasks that still need good reasoning but must run very fast. This combination lets Factory build AI systems that handle the ambiguity and complexity inherent in large-scale software development.
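One simple way to split work between two models is a routing rule. This is a minimal sketch, assuming each task carries an estimated reasoning-depth score; the Task fields, the 1 to 5 scale, the threshold, and the sample tasks are all hypothetical, and the model names are display labels rather than API identifiers.

```python
from collections import defaultdict
from dataclasses import dataclass

# Assumption: this scoring scheme is illustrative, not Factory's routing logic.
HEAVY_MODEL = "Claude 3 Opus"   # display label, not an API model ID
FAST_MODEL = "Claude 3 Haiku"   # display label, not an API model ID


@dataclass(frozen=True)
class Task:
    name: str
    reasoning_depth: int  # hypothetical estimate from 1 (shallow) to 5 (deep)


def choose_model(task: Task, threshold: int = 4) -> str:
    """Send deep-reasoning tasks to the heavy model and the rest to the fast one."""
    return HEAVY_MODEL if task.reasoning_depth >= threshold else FAST_MODEL


def route(tasks: list[Task]) -> dict[str, list[str]]:
    """Group task names by the model chosen for them."""
    queues: dict[str, list[str]] = defaultdict(list)
    for task in tasks:
        queues[choose_model(task)].append(task.name)
    return dict(queues)


queues = route([
    Task("plan a migration", 5),
    Task("summarize a changed file", 2),
    Task("label a pull request", 1),
])
print(queues)
```

Lowering the threshold sends more work to the heavier model, trading speed for reasoning depth.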

“The Claude 3 model family is best-in-class for agentic engineering tasks. Claude 3 Opus outperformed comparable models by a fair margin across a variety of our internally-developed benchmarks for software engineering. In addition, Claude 3 Haiku delivered the most impressive combination of performance and speed in its class.”

— Eno Reyes, CTO and Co-Founder at Factory

Streamlining development for enterprise customers

Factory’s Droids are already having a significant impact on the company’s enterprise customers, typically organizations with hundreds to thousands of engineers.

One of their key products is the Review Droid, which automates code review. Once deployed, it analyzes pull requests, adds context, leaves inline comments, and helps other reviewers understand the changes. Another product, the Code Droid, can take a ticket from a project management system like Jira or Linear, work on the task, and open a pull request that implements the requested feature or fix.
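Leaving an inline comment means tying each finding to a file and line in the pull request. As a minimal sketch, assuming the changes arrive as a git-style unified diff, the code below maps added lines to their new line numbers. The function names and sample diff are hypothetical, and a one-rule stub stands in for the model-driven analysis; none of it describes how the Review Droid is built.

```python
import re
from typing import Callable, Iterator, Optional

# Assumption: illustrative only; not the Review Droid's implementation.
# Groups: old line count, new start line, new line count (counts default to 1).
HUNK = re.compile(r"^@@ -\d+(?:,(\d+))? \+(\d+)(?:,(\d+))? @@")


def added_lines(diff: str) -> Iterator[tuple[str, int, str]]:
    """Yield (path, new line number, text) for each line the diff adds."""
    path, line_no, old_left, new_left = "", 0, 0, 0
    for raw in diff.splitlines():
        if old_left > 0 or new_left > 0:  # inside a hunk body
            if raw.startswith("+"):
                yield path, line_no, raw[1:]
                line_no += 1
                new_left -= 1
            elif raw.startswith("-"):  # removed line: absent from the new file
                old_left -= 1
            elif not raw.startswith("\\"):  # context line: present in both files
                line_no += 1
                old_left -= 1
                new_left -= 1
        elif raw.startswith("+++ b/"):
            path = raw[len("+++ b/"):]
        elif match := HUNK.match(raw):
            old_left = int(match.group(1) or 1)
            line_no = int(match.group(2))
            new_left = int(match.group(3) or 1)


def review(diff: str, check: Callable[[str], Optional[str]]) -> list[tuple[str, int, str]]:
    """Collect an inline comment for every added line that check() flags."""
    return [
        (path, line_no, note)
        for path, line_no, text in added_lines(diff)
        if (note := check(text))
    ]


def check_stub(text: str) -> Optional[str]:
    # Hypothetical stand-in for a model call that analyzes the change.
    return "Consider logging instead of print." if "print(" in text else None


DIFF = """\
--- a/app.py
+++ b/app.py
@@ -10,2 +10,3 @@
 def load(path):
-    return open(path).read()
+    print("loading", path)
+    return read_file(path)
"""

comments = review(DIFF, check_stub)
print(comments)
```

Tracking the line counts from each hunk header keeps added code that happens to start with plus signs from being mistaken for a file header.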

[Image: App screen from the Factory platform]

Both Droids are powered by Claude, and both dramatically reduce the time engineers spend on routine tasks, freeing them to focus on higher-level problem-solving and new opportunities. Factory estimates that it has saved approximately 550,000 hours of development time across all of its customers. On average, each organization saves about 2,300 hours, which translates to a 20% reduction in development cycle time.
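As a rough check on how the two hour figures relate, assume both cover the same customers and the same period (the case study does not say so). The symbol N, the implied number of organizations, is introduced here for illustration and is not a figure Factory reports.

$$
N \approx \frac{550{,}000\ \text{hours in total}}{2{,}300\ \text{hours per organization}} \approx 239
$$

Both inputs are rounded estimates, so the result indicates scale only.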

Pushing the boundaries of AI in software development

Factory’s use of Claude goes beyond simple task automation. The company is developing systems that handle complex, multi-step processes in software development.

To cope with the complexity and variability of real-world development tasks, these systems plan, break problems down into sub-steps, and make decisions at each stage of the process.
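Breaking a problem into sub-steps can be modeled as recursive decomposition with a decision at each stage: split the task further or run it, then continue or stop. This is a minimal sketch under that assumption; the execute function, the depth limit, and the sample migration plan are hypothetical, and a lookup table stands in for a model-generated plan.

```python
from typing import Callable

# Assumption: illustrative only; not Factory's planning algorithm.


def execute(
    task: str,
    decompose: Callable[[str], list[str]],
    run: Callable[[str], bool],
    log: list[str],
    depth: int = 0,
    max_depth: int = 3,
) -> bool:
    """Run task, splitting it into ordered sub-steps where possible."""
    # Decision 1: split further, unless the depth limit has been reached.
    substeps = decompose(task) if depth < max_depth else []
    if not substeps:
        log.append(task)
        return run(task)
    # Decision 2: all() stops at the first failed sub-step, so later ones never run.
    return all(
        execute(step, decompose, run, log, depth + 1, max_depth)
        for step in substeps
    )


# Hypothetical plan standing in for model output.
PLAN = {
    "migrate API": ["update callers", "remove old endpoint"],
    "update callers": ["find call sites", "rewrite call sites"],
}


def decompose_stub(task: str) -> list[str]:
    return PLAN.get(task, [])


log: list[str] = []
finished = execute("migrate API", decompose_stub, lambda step: True, log)
print(finished, log)
```

Stopping early matters here: if rewriting the call sites fails, the old endpoint is never removed.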

[Image: App screen on the software development lifecycle]

Factory’s commitment to advancing AI-powered software development is evident in its recent technical report, in which the Code Droid, powered in part by Claude, delivers state-of-the-art performance on software engineering benchmarks.

Looking to the future

Factory continues to grow and refine its AI-powered Droids. Its plans include deepening the skill set of existing Droids and further transforming the software engineering landscape.

With its innovative use of LLMs and its focus on solving real-world problems for enterprise customers, Factory is well positioned to lead the way in bringing true autonomy to software engineering.