Case study | Claude Platform

Figma transforms ideas into interactive software with Claude

Industry: Software
Company size: Large
Product: Claude Platform
Location: North America

Working prototypes in minutes

Designers, developers, and product managers create prototypes or apps without writing code

Claude Opus 4.6 generates complex, interactive apps and prototypes in Figma Make

Introducing Claude Opus 4.6

We’re upgrading our smartest model. The new Claude Opus 4.6 improves on its predecessor’s coding skills. It plans more carefully, sustains agentic tasks for longer, and features a 1M token context window.

Claude Code

Anthropic's agentic coding tool. Claude Code understands your codebase, edits files, runs commands, and helps you ship faster.

Figma is the collaborative design and development platform where teams create digital products, from initial concepts to shipped experiences. With Claude powering Figma Make, teams can quickly turn ideas and static mockups into fully functional, interactive software, shortening the path from imagination to reality.

Key results with Claude

  • Designers, developers, and product managers create working prototypes or apps in minutes, without writing code
  • Teams explore more design and product ideas by automating time-consuming tasks
  • Non-designers can now visualize ideas, bringing more people into the design process
  • Claude Sonnet consistently delivered on code quality, design intent, and speed

The evolution of design

Figma recognized that AI is rapidly changing the role of design. As the leading design platform, it saw an opportunity to expand designers’ creative impact by helping them bring their designs to life, while inviting more people into the design process.

AI unlocks a new way to quickly visualize design ideas and turn static mockups into interactive experiences with a simple prompt. With this capability built into Figma, teams can explore many different directions without building prototypes by hand or writing code.

This evolution also aligned with broader industry shifts. Alex Mullans, a product manager at Figma, noted, “The traditional handoff between design and development creates friction. There’s back-and-forth where the developer returns saying ‘here’s what I built,’ and it doesn’t match the original vision.” Figma’s collaborative platform brings design and development closer together to maintain craft and quality throughout the entire process.

Choosing Claude for technical prowess and design sensibility

When evaluating AI models, Figma sought a solution that could generate high-quality code while understanding design intent and aesthetics.

Mullans described the team’s evaluation process: “We regularly evaluate various models. Claude consistently delivers the right combination of speed, accuracy, and understanding user intent.”

Claude’s design sensibility also sets it apart, the team shared. An engineer for Figma Make explained: “Before Anthropic came around, you saw these AI models were intelligent, but they definitely lacked taste, they lacked character. You would ask them to generate a design and the design would come out rather flat. And then Anthropic came around and now we have both intelligent models and models with taste.”

Holly Li, product manager for Figma Make, had firsthand experience with Claude’s capabilities. “I spent 30 hours teaching myself React to build my website. With Claude, I refactored and improved all that code in a single day, adding features I’d always wanted but couldn’t implement myself.”

The team identified the arrival of Claude Sonnet as its breakthrough moment: the point when code generation became good enough to support its vision for Figma Make.

Interactivity via natural language

Figma integrated Claude into two products that turn ideas into code-backed software. The first lets designers working in Figma Sites add interactivity to existing website designs by describing what they want. They select an element and type a natural language prompt such as “add a hover effect that tilts when my mouse is over it.” Claude quickly generates high-quality code while preserving the details of the original design.
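
To make that prompt concrete, here is a minimal sketch of the kind of code a tilt-on-hover effect could involve. It is not output from Figma Sites. The names (tiltTransform, attachTilt, TiltTarget), the 10-degree maximum, and the 600px perspective are all assumptions chosen for illustration.

```typescript
// Hypothetical types: the small subset of a DOM element this sketch needs.
interface Box { left: number; top: number; width: number; height: number; }
interface PointerPosition { clientX: number; clientY: number; }
interface TiltTarget {
  style: { transform: string };
  getBoundingClientRect(): Box;
  addEventListener(
    type: "pointermove" | "pointerleave",
    listener: (event: PointerPosition) => void,
  ): void;
}

const clampUnit = (value: number): number => Math.max(-1, Math.min(1, value));

// Builds a CSS transform that pushes the edge nearest the pointer away from the viewer.
// maxDeg = 10 and the 600px perspective are assumed values.
function tiltTransform(box: Box, x: number, y: number, maxDeg = 10): string {
  // Pointer offset from the center, scaled so each edge maps to -1 or 1.
  const nx = clampUnit(((x - box.left) / box.width) * 2 - 1);
  const ny = clampUnit(((y - box.top) / box.height) * 2 - 1);
  const rotateX = (-ny * maxDeg).toFixed(1);
  const rotateY = (nx * maxDeg).toFixed(1);
  return `perspective(600px) rotateX(${rotateX}deg) rotateY(${rotateY}deg)`;
}

// Tilts the element while hovered and restores its inline transform on leave.
function attachTilt(element: TiltTarget): void {
  const original = element.style.transform;
  element.addEventListener("pointermove", (event) => {
    const box = element.getBoundingClientRect();
    element.style.transform = tiltTransform(box, event.clientX, event.clientY);
  });
  element.addEventListener("pointerleave", () => {
    element.style.transform = original;
  });
}
```

Because the sketch changes only the transform property and restores it when the pointer leaves, the element’s colors, typography, and layout stay as the designer set them.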

The second product, Figma Make, creates interactive prototypes or apps from descriptions or existing Figma designs. As Li explained: “Figma Make is a way to go from idea to real software. You can either start from scratch or start with an existing design that you’ve created in Figma.” Users can type a prompt describing what they want or copy in pixel-perfect mockups from Figma Design. Claude turns either input into a fully functional prototype with complex logic, animations, and responsive behaviors.
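
The two starting points can be sketched as two ways of building a request to the model. This is an illustration, not Figma’s integration: the Layer type, the buildPrototypeRequest helper, the system prompt wording, the token limit, and the choice to send the design as JSON text are all assumptions. The request fields follow the shape of Anthropic’s Messages API, and the model ID is left to the caller.

```typescript
// Hypothetical, simplified description of one layer in a copied design.
interface Layer {
  name: string;
  x: number;
  y: number;
  width: number;
  height: number;
  fill?: string;
}

interface PrototypeRequest {
  model: string;
  max_tokens: number;
  system: string;
  messages: { role: "user"; content: string }[];
}

// Hypothetical helper: omit `design` to start from scratch,
// or pass it to start from an existing mockup.
function buildPrototypeRequest(
  model: string,
  prompt: string,
  design?: Layer[],
): PrototypeRequest {
  let system = "Generate code for a working, interactive web prototype.";
  let content = prompt;

  if (design !== undefined) {
    // With a mockup, the design becomes a constraint the model is told to keep.
    system += " Preserve the positions, sizes, and colors of the supplied layers.";
    content = `Design layers:\n${JSON.stringify(design)}\n\nRequest: ${prompt}`;
  }

  // 8192 is an assumed output budget.
  return { model, max_tokens: 8192, system, messages: [{ role: "user", content }] };
}
```

In this sketch both paths share one request shape. The only difference is that an existing design is sent along with the prompt, together with an instruction to preserve it.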

Li summed up the team’s design philosophy: “AI should meet designers where they are. If you’ve already crafted the perfect design, you shouldn’t have to start over. Claude adds the interactivity while respecting every pixel you’ve placed.”

The team saw remarkable improvements with each Claude update. Li shared, “A prompt now generates sophisticated designs with gradients, varied typography, and thoughtful motion. One of our designers even said ‘Claude is so good, I want to cry.’”

New models accelerate the vision

The Figma team stays on the cutting edge, constantly testing the latest Claude models.

“Sonnet 4.5 is a very impressive model,” said Dylan Field, Figma CEO. “We’re very impressed so far with how much it can plan ahead, and also how much it can reason about complex codebases.”

Field explained how the model turns Figma designs into functional code. He highlighted the improved round-trip workflow between Figma Design and Make: copying designs in, generating working prototypes, then bringing those prototypes back onto the design canvas to iterate further and compare explorations side by side. “We had no idea how much better this round trip would get with Sonnet 4.5... it’s been a very happy surprise,” he noted. Field called the experience “a joy to play with,” adding that the model “has already really shown quite a difference” in Figma Make’s capabilities.

Figma also introduced an experimental models setting that gives users access to the latest releases, including the new Claude Opus 4.6, as soon as they’re available in Figma Make. “Claude Opus 4.6 generates complex, interactive apps and prototypes in Figma Make with an impressive creative range,” said Loredana Crisan, Chief Design Officer at Figma. “The model translates detailed designs and multi-layered tasks into code on the first try, making it a powerful starting point for teams to explore and build ideas.” The experimental setting lets teams try new capabilities as Claude continues to evolve.

Every new model release unlocks new possibilities for what teams can create. Field shared, “As AI models get better, Figma gets better.”

Making design and software creation accessible to everyone

By lowering technical barriers, Claude enables all kinds of Figma users to validate ideas faster, explore more creative directions, and bring diverse perspectives into the product development process.

Speed transforms what’s possible. Li illustrated this with her own experience, saying, “I prototyped a new product flow with Figma Make in five minutes. Before, that would have been literally impossible for me to do alone as a product manager without design and engineering support.”

This acceleration enables entirely new workflows, and early users have shared compelling examples. One designer prototyped a startup idea in Figma Make over a weekend and impressed a VC with a fully functional demo. Another user brought a long-shelved concept to life in Make, and the interactive version finally got the company talking about it again.

Beyond individual productivity, Claude broadens who can contribute to product development. Mullans observed, “Product managers who think in spreadsheets and data tables can now create visual prototypes to communicate their ideas. Engineers can quickly mock up interfaces without spending time with CSS. Everyone across the organization can contribute more effectively to the design process.”

The shift goes deeper than tools: it is changing how teams approach product development. Engineers can now design, product managers can prototype, and designers can ship software. Figma Make is blurring the boundaries between roles, helping everyone visualize an idea, participate in the design process, and bring a product to life.

“Claude Opus 4.6 generates complex, interactive apps and prototypes in Figma Make with an impressive creative range.”
Loredana Crisan, Chief Design Officer, Figma