Case Study

Firecrawl turns private AI sessions into shared team work with Claude Tag

Industry: Software
Company size: Startup
Product: Claude Tag
Location: North America

770+

pull requests opened through Claude Tag since late June

80%

of those pull requests reviewed and merged

Firecrawl helps more than 1.5 million users pull information from the live web into the AI tools they already work in, and its customers include Replit, Zapier and Retell. Its Alexandria library gives AI agents a single API for official data providers, Firecrawl’s own indexes and the live web. Internally, Firecrawl’s team of about 45 people uses Claude Tag, Anthropic’s agent for team channels, to bring Claude into the Slack threads where its work already happens.

With Claude, Firecrawl:

  • Opened 770+ pull requests through Claude Tag since late June 2026 and merged 620 of them, about 80%
  • Went from a screenshot of a layout bug to a tested pull request in 9 minutes 30 seconds, and from that screenshot to a reviewed, merged fix in under 18 minutes
  • Took a support-tool change from first request to merged pull request in about three hours, with a teammate’s test and an edge-case fix in the same thread

The challenge

AI work stuck in one person’s session

Before Claude Tag, Firecrawl’s engineers worked in Claude Code, teammates ran their own Claude chats, and in January the company built a Claude-powered bot for its support system. Most of that work happened in sessions only one person could see, so the weak point was the handoff. “Someone could investigate a problem with AI, but the rest of the team saw only the answer or the pull request they chose to share,” said Eric Ciarla, cofounder and Chief Growth Officer at Firecrawl. Whoever picked up the work next had to rebuild the background, assumptions and failed attempts still sitting in the first person’s session.

Support felt the cost most. A single customer question can require code knowledge, account context and product history, which often pulls in several people. Each time, an engineer had to stop and reconstruct the problem before work on an answer could start. Support’s own requests for better internal tools added one more handoff before a customer got an answer.

The solution

Claude where the team already talks

In late June, Firecrawl began moving work from its own bot to Claude Tag one workflow at a time. Unlike that bot, Claude Tag reads the whole Slack thread and posts its work back into it, where the team can see and steer it. Firecrawl also doesn’t have to maintain the sandboxes Claude Tag runs in, and it now keeps its own bot only for jobs wired into its support system. Within two days of the September release of Claude Opus 5.5, which has a 1M-token context window, Firecrawl switched Claude Tag over from Claude Opus 5 because the newer model is faster, does better work and costs less to run.
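
The pattern of reading a whole thread and posting work back into it can be sketched as follows. This is a minimal in-memory model, not Claude Tag’s implementation or Slack’s API: Thread, handle_mention, stub_agent and the sample messages are all hypothetical.

```python
from dataclasses import dataclass, field
from typing import Callable


@dataclass
class Thread:
    """Hypothetical stand-in for a Slack thread: (author, text) pairs."""
    messages: list[tuple[str, str]] = field(default_factory=list)

    def post(self, author: str, text: str) -> None:
        self.messages.append((author, text))


def handle_mention(thread: Thread, agent: Callable[[str], list[str]]) -> None:
    """Hypothetical handler: pass the full thread in, post every update back."""
    context = "\n".join(f"{author}: {text}" for author, text in thread.messages)
    for update in agent(context):
        thread.post("agent", update)


def stub_agent(context: str) -> list[str]:
    """Hypothetical placeholder for a model call; counts single-line messages."""
    return [f"Messages read: {len(context.splitlines())}", "Needs review: proposed fix"]


thread = Thread()
thread.post("engineer", "@agent the export button fails")
handle_mention(thread, stub_agent)

# A second teammate steers the same thread; the agent sees all prior messages.
thread.post("support", "@agent it only fails for large files")
handle_mention(thread, stub_agent)
print(thread.messages[4])  # ('agent', 'Messages read: 4')
```

Because the thread is both the input and the output, the second request starts with the first investigation already in context.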

The rollout began in the support and engineering channels and in the channel for Firebrain, Firecrawl’s internal collection of company knowledge, skills and tools. The team then connected GitHub and read-only BigQuery analytics. Each channel carries its own shared instructions and tool access, so a new teammate can tag Claude with no local setup.
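
One way to picture channel-level settings is a lookup keyed by channel rather than by person. The sketch assumes its own structure: ChannelConfig, can_use, the channel names, the tool identifiers and the instructions are hypothetical and do not reflect Claude Tag’s real configuration format or Firecrawl’s settings.

```python
from dataclasses import dataclass


@dataclass(frozen=True)
class ChannelConfig:
    """Hypothetical settings shared by everyone who posts in a channel."""
    instructions: str
    tools: frozenset[str]


# Assumed channel names, instructions and tool identifiers, for illustration.
CHANNELS = {
    "#support": ChannelConfig(
        instructions="List what was verified and what still needs review.",
        tools=frozenset({"github", "bigquery:read"}),
    ),
    "#engineering": ChannelConfig(
        instructions="Run unit tests before opening a pull request.",
        tools=frozenset({"github"}),
    ),
}


def can_use(channel: str, tool: str) -> bool:
    """Hypothetical check: unknown channels and unlisted tools are denied."""
    config = CHANNELS.get(channel)
    return config is not None and tool in config.tools


print(can_use("#support", "bigquery:read"))   # True
print(can_use("#support", "bigquery:write"))  # False
```

Nothing in the lookup depends on who is asking, which is why a new teammate would need no local setup under this model.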

“Claude posts its investigations and progress as an agent in the thread, which helps people see what it did and what still needs review,” Ciarla explained.

One thread from screenshot to merge

On September 15, Ciarla posted a screenshot in #ai-engineers showing divider lines spilling into Firecrawl’s navigation and tagged @Claude. Claude traced the problem to four settings cards and opened a pull request 9 minutes 30 seconds later, with 127 unit tests passing. Because the live page sat behind a login, Claude checked the layout on an isolated copy and said so, which told Ciarla what was still unverified. He reviewed and merged the fix less than 18 minutes after posting the screenshot.

The thread works for requests from outside engineering too. Micah Stairs, Head of Support Engineering, asked Claude for a way to look up teams by their slug, a short text identifier, in his team’s admin panel, and Gaurav Chadha, a Developer Support Engineer, tested the pull request. Chadha found that generated default slugs needed to work too, and Claude updated the same pull request. The change merged about three hours after the first request, all in one conversation.
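
A small sketch shows the kind of edge case involved: a lookup that matches only explicitly set slugs would miss teams still using a generated default. Team, default_slug, find_team and the sample teams are hypothetical, not Firecrawl’s code.

```python
from dataclasses import dataclass
from typing import Optional


@dataclass
class Team:
    """Hypothetical team record."""
    name: str
    default_slug: str
    custom_slug: Optional[str] = None


def find_team(teams: list[Team], slug: str) -> Optional[Team]:
    """Hypothetical lookup: use the custom slug if set, else the default."""
    wanted = slug.strip().lower()
    for team in teams:
        if (team.custom_slug or team.default_slug).lower() == wanted:
            return team
    return None


teams = [Team("Northwind", "team-1", custom_slug="nw"), Team("Acme Labs, Inc.", "team-2")]
print(find_team(teams, "nw").name)      # Northwind
print(find_team(teams, "team-2").name)  # Acme Labs, Inc.
```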

The thread also keeps wrong turns visible. In Firecrawl’s agent product, a follow-up question was showing the previous answer’s results table. Claude first blamed how the frontend polled for results, while flagging the server as a possibility. When Claude tested its own fix, the bug was still there, so it kept looking and found the real cause in the agent’s backend sandbox, which saved files one folder too deep. Its nine-line fix passed all four production QA checks, and the team closed the frontend pull request instead of shipping a fix that wouldn’t have worked.

“A teammate can start an investigation in Slack and leave the working context visible for someone else to steer. The AI session can become part of a team handoff.”
Eric Ciarla, Cofounder and Chief Growth Officer, Firecrawl

The outcome

Investigations the whole team can steer

Since late June, Claude has opened 773 pull requests through Claude Tag, and as of November 5 the team had reviewed and merged 620 of them. For a company of about 40 people, that averages more than 30 merged changes a week, and the pace is growing: in October alone, Claude opened 310 pull requests through Claude Tag and the team merged 252.
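
These rates can be roughly checked from the reported counts. The exact start date is not given, so June 25, 2026 is an assumption standing in for “late June,” and the helper per_week is hypothetical.

```python
from datetime import date


def per_week(count: int, days: int) -> float:
    """Hypothetical helper: average count per seven-day week."""
    return count * 7 / days


opened, merged = 773, 620
start = date(2026, 6, 25)  # assumption: stand-in for "late June"
end = date(2026, 11, 5)

merge_rate = merged / opened
overall_weekly = per_week(merged, (end - start).days)
october_weekly = per_week(252, 31)  # 252 merges over October's 31 days

print(f"{merge_rate:.1%}")      # 80.2%
print(f"{overall_weekly:.1f}")  # 32.6
print(f"{october_weekly:.1f}")  # 56.9
```

The result is not sensitive to the assumed date: any start from June 21 to June 30 gives roughly 32 to 34 merges a week.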

Work also moves between people differently: support engineers now take their own tool requests to a merged fix in a single thread. “A teammate can start an investigation in Slack and leave the working context visible for someone else to steer,” Ciarla said. “The AI session can become part of a team handoff.”

Next, the team is building more systematic pull request testing. “I would like to extend the workflows that help across the company, from gathering research to preparing launch material and answering questions about our data,” Ciarla noted.

“One person can request a change, another can identify an edge case and Claude can update the same pull request in the same conversation.”
Eric Ciarla, Cofounder and Chief Growth Officer, Firecrawl