Case study | Claude Platform

Fountain accelerates frontline workforce hiring and management with Claude

Industry: Recruiting
Company size: Small
Product: Claude Platform
Location: North America

50% reduction in manual screening effort

72 hours to fully staff new fulfillment center

Fountain, a frontline workforce management platform, has partnered with Anthropic to co-create an industry-first, AI-native Frontline Operating System. The collaboration lets customers such as Clear and Sweetgreen use Claude to automate high-volume hiring, streamline onboarding, and improve retention for their frontline workers.

With Claude, Fountain:

  • Reduced manual screening effort by 50%
  • Delivered 30–40% time savings on onboarding workflows
  • Achieved a 2x increase in candidate conversion rates with AI-enabled workflows
  • Decreased HR support tickets by 30% for customers
  • Helped one major logistics customer fully staff a new fulfillment center in under 72 hours

Solving the frontline workforce challenge

Companies across retail, logistics, hospitality, and healthcare face unprecedented challenges in managing their frontline workforces. Traditional hiring processes struggle to keep up with the volume and speed required to staff these operations, while manual screening, onboarding, and support tasks consume a large share of HR resources.

“Fountain set out to reduce the manual effort required to screen, onboard, and support high volumes of frontline workers,” explained Salim Jernite, Chief Product Officer at Fountain.

“Our goal was to automate tedious tasks that were too nuanced for rules-based systems, such as evaluating candidate fit, interpreting worker feedback, and resolving support issues, all while ensuring compliance and accuracy.”

Choosing Claude for reliable reasoning and trust

After evaluating multiple AI models, Fountain selected Claude as the foundation for its AI-native strategy.

“Claude models stood out to us because they align with how we think about trustworthy AI in frontline work,” said Will Jensen, Senior Director of Strategic Projects. The team was particularly impressed by Claude’s reliable reasoning, low hallucination rates, naturally helpful tone, and large context capacity for processing long hiring histories.

Equally important was the alignment on responsible AI deployment. “Anthropic’s values around alignment and trust also closely match our own: to provide human-centered AI, with built-in safeguards to protect against discriminatory hiring practices and ensure compliance,” noted Jernite.

“Claude’s reasoning ability and accuracy gave us confidence to go deeper into what was possible within the frontline and HR space,” explained Jensen. That confidence enabled Fountain to evolve its proven platform into a fully agentic AI architecture.

How Claude transforms frontline operations

Claude powers Fountain’s AI-native platform through three key capabilities: Fountain Copilot, AI Recruiter, and Agent Studio, which lets customers build and test their own bespoke agents using any Claude model.

Fountain Copilot serves as the orchestration agent: users set up, operate, optimize, and support their frontline operations through natural language, while Claude coordinates actions across specialized agents. Claude also powers automated candidate screening, which reviews applications, matches them against criteria, and routes candidates based on fit. Finally, customer-built agents in Fountain Agent Studio run on Claude models, allowing users to add further agentic capabilities with Sonnet and Opus.
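
The general shape of this architecture (an orchestrator that dispatches a natural-language request to specialized agents, one of which screens candidates and one of which a customer registers) might look like the minimal sketch below. It is not Fountain’s implementation: every name, the 0.75 fit threshold, the route labels, and the applicant data are hypothetical. Keyword matching and set overlap are swapped in as simple stand-ins for the planning and fit judgments that Claude would make.

```python
from typing import Callable

# Hypothetical types: an agent turns a payload into an outcome, and a
# planner picks agent names for a natural-language request.
Agent = Callable[[dict], str]
Planner = Callable[[str, list[str]], list[str]]


def keyword_planner(request: str, agent_names: list[str]) -> list[str]:
    """Stand-in for a model call: select agents named in the request."""
    text = request.lower()
    return [name for name in agent_names if name in text]


def screening_agent(payload: dict) -> str:
    """Stand-in for model-judged fit: share of criteria the applicant meets."""
    criteria = set(payload["criteria"])
    met = criteria & set(payload["qualifications"])
    fit = len(met) / len(criteria) if criteria else 0.0
    # Assumed threshold; lower scores go to a person, never to auto-reject.
    return "advance_to_interview" if fit >= 0.75 else "recruiter_review"


class Orchestrator:
    """Hypothetical orchestration agent that dispatches to registered agents."""

    def __init__(self, planner: Planner) -> None:
        self.planner = planner
        self.agents: dict[str, Agent] = {}

    def register(self, name: str, agent: Agent) -> None:
        # Built-in and customer-defined agents share one registry.
        self.agents[name] = agent

    def handle(self, request: str, payload: dict) -> dict[str, str]:
        chosen = self.planner(request, list(self.agents))
        # Ignore any name the planner returns that is not registered.
        return {n: self.agents[n](payload) for n in chosen if n in self.agents}


orchestrator = Orchestrator(keyword_planner)
orchestrator.register("screen", screening_agent)
# A hypothetical customer-defined agent, added the same way.
orchestrator.register("schedule", lambda p: f"follow-up queued for {p['id']}")

applicant = {  # Illustrative data only.
    "id": "A-1",
    "criteria": ["forklift", "nights", "weekends", "inventory"],
    "qualifications": ["forklift", "nights", "weekends"],
}
result = orchestrator.handle("Screen this applicant and schedule a follow-up", applicant)
print(result)
# {'screen': 'advance_to_interview', 'schedule': 'follow-up queued for A-1'}
```

Because the planner is passed in as a parameter, it could be replaced with a model-backed one without changing any agent, and a new agent only needs to be registered to become available.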

“Implementation was fast and straightforward. We were able to get a working prototype live within a couple weeks and quickly expand to production use shortly after,” noted Jensen. “Claude’s performance reduced the need for complex prompt engineering or fallback systems.”

Delivering measurable impact for customers and workers

The collaboration between Fountain and Anthropic has yielded significant results across Fountain’s customer base.

“Claude enables real-time candidate screening, automated document generation, and sentiment analysis at a scale that wasn’t possible before,” explained Jernite. One logistics customer used Fountain’s Claude-powered agents to fully staff a new fulfillment center in under 72 hours, a process that previously took over a week. Another customer reported a 30% drop in HR support tickets after enabling the AI assistant.

The benefits extend beyond operational metrics to worker preference.

“Our reports show that frontline applicants and workers prefer our AI tooling as well, with the majority of applicants opting to speak with our AI Recruiter instead of a human,” shared Jensen. The AI interface is available at any hour and imposes no time constraints, so applicants can complete screening at their convenience.

Internally, development velocity has accelerated dramatically.

“Our team, partnering with Anthropic, is using AI tools like Claude Code to develop products and features at a much faster pace, to the extent that we’re able to launch production-ready features in days instead of weeks,” said Jernite.

Building the future of autonomous frontline operations

Fountain envisions a future where AI handles complete workflows autonomously. The company is developing fully autonomous hiring agents that can reason across systems and act on behalf of HR teams, along with an Agent Studio that lets customers create and deploy their own task-specific agents built on Claude.

“We see Anthropic as a core partner in co-developing the next generation of our platform,” noted Jernite. “As we continue building the agentic Frontline OS and Copilot, Claude models will power the intelligence layer behind every agent, workflow, and insight.” Together, the two companies aim to move from assistance to autonomy and to prove that agentic AI can deliver real-world outcomes for the world’s 2.7 billion frontline workers.