Case study | Claude Platform

Freedom Forever automates permit workflows with Claude

Industry: Energy
Company size: Large
Product: Claude Platform
Location: North America

97.5% benchmark success on complex web automation tests (39 of 40 runs passed), compared to 20–60% for alternative frameworks

~19,000 permit emails processed in the first month of production

Claude Code

Anthropic's agentic coding tool. Claude Code understands your codebase, edits files, runs commands, and helps you ship faster.

Freedom Forever, the largest residential solar installer in the United States, handles the full lifecycle of a solar project, from sales and permitting through design, installation, and ongoing monitoring. The company has 3,000 employees, primarily in field operations and installation crews, and a 50-person software and product team.

With Claude, Freedom Forever:

  • Achieved a 97.5% success rate on a complex web automation benchmark where alternative frameworks hit 20–60%
  • Processed approximately 19,000 permit emails in the first month of production, handling communications from hundreds of utility companies
  • Built a unified agent framework connecting web automation, CRM workflows, file validation, and sales support
  • Reduced agent execution costs to $0.20–$0.35 per run while completing most tasks in about two minutes

The problem

Between a signed contract and solar panels on a roof lies a maze of permits. Every residential solar installation requires submissions to utilities and municipalities, each with its own third-party website, forms, and approval process. Freedom Forever processes about 5,000 individual permits per month, and each permit involves multiple touchpoints: inspection communications, receipt confirmations, payment requirements, correction requests, and approval notifications.

The permit team was drowning in email. Hundreds of utility companies send updates throughout the day, and processing this volume manually meant backlogs kept growing. Some emails sat unprocessed for weeks while customers waited in limbo, their projects stalled for reasons they couldn’t see. “Installation timelines are our most important metric,” said Rob Richardson, VP of Product at Freedom Forever. “We’ve strengthened our systems and processes so every customer gets consistent updates and support throughout the process.”

The company had experimented with AI coding assistants for a small group of developers as part of a broader push to build faster. But complex agentic workflows called for something more robust than existing frameworks could provide, particularly web automation on third-party permit sites with cookie consent pop-ups, iframes, shadow DOM elements, and multi-step forms.

Choosing Claude through rigorous benchmarking

Freedom Forever built a formal benchmark around its hardest problem: automating permit submissions on third-party websites. The team created eight internal mock sites replicating real-world challenges: simple single-page forms, multi-step workflows, blocking interfaces such as cookie consent prompts and pop-ups, iframes, and shadow DOM elements. They ran five iterations per site (40 runs per framework), compared what each framework submitted against the expected results, and used video recordings to verify accuracy.
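
A minimal sketch of how a benchmark of this shape could be scored, assuming each framework can be wrapped as a function that fills in a site's form and returns what was submitted. The names run_benchmark and make_stub_agent, the site names, the form fields, and the exact-match pass rule are all hypothetical; the stub stands in for a real agent only to show the arithmetic of eight sites times five iterations.

```python
import itertools
from typing import Callable

Form = dict[str, str]
# Assumption: an agent takes a site name and the form data, and returns what it submitted.
Agent = Callable[[str, Form], Form]


def run_benchmark(agent: Agent, sites: dict[str, Form], iterations: int = 5) -> tuple[int, int]:
    """Run every site `iterations` times and return (passed, total)."""
    passed = total = 0
    for site, expected in sites.items():
        for _ in range(iterations):
            total += 1
            try:
                submitted = agent(site, dict(expected))
            except Exception:
                continue  # A crash of any kind counts as a failed run.
            if submitted == expected:  # Assumption: a pass requires an exact match.
                passed += 1
    return passed, total


def make_stub_agent(fail_on_call: int) -> Agent:
    """Hypothetical stand-in that submits correctly except on one chosen call."""
    calls = itertools.count(1)

    def agent(site: str, form: Form) -> Form:
        if next(calls) == fail_on_call:
            raise RuntimeError("simulated failure")
        return form

    return agent


# Eight hypothetical mock sites, each with its own expected submission.
mock_sites = {f"site-{i}": {"permit_id": f"P-{i}"} for i in range(8)}
passed, total = run_benchmark(make_stub_agent(fail_on_call=17), mock_sites)
print(f"{passed}/{total} = {passed / total:.1%}")  # 39/40 = 97.5%
```

Scoring on the submitted data rather than on the agent's own report of success keeps the comparison fair across frameworks.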

“Claude Agent SDK scored 97.5% on our benchmark—we couldn’t break it,” said Richardson. “The single failure was a rate limit issue from running dozens of parallel agents, not the agent itself. Other frameworks hit 20–60% at higher cost.”

The team had explored alternatives, including building applications on other agent frameworks. Each showed promise in limited contexts, but Claude Agent SDK handled the full complexity of the company’s web automation workflows. Beyond performance, the SDK proved the easiest to build on: developing and running the benchmark took about three weeks, and the team launched its first production agents two weeks later.

Building the permit automation system

Claude Agent SDK now serves as Freedom Forever’s primary agent framework for production workflows. The system handles permit submissions on third-party utility and municipality websites, processes incoming permit emails in real time, and connects to the company’s custom CRM for scheduling, task completion, file analysis, and human handoffs. A single, unified framework powers automation across the business.
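
One way to picture a unified framework is a shared set of CRM actions that each workflow draws from. The sketch below is plain Python, not the Claude Agent SDK API; the action names, workflow names, and the rule that disallowed actions fall back to a human are assumptions made for illustration.

```python
from typing import Callable

# Hypothetical CRM actions; real ones would call the CRM instead of returning strings.
CRM_ACTIONS: dict[str, Callable[[str], str]] = {
    "schedule": lambda project: f"scheduled {project}",
    "complete_task": lambda project: f"completed task for {project}",
    "analyze_file": lambda project: f"analyzed file for {project}",
    "handoff": lambda project: f"handed {project} to a human",
}

# Hypothetical workflows, each allowed a subset of the shared actions.
WORKFLOWS: dict[str, set[str]] = {
    "permit_email": {"schedule", "complete_task", "handoff"},
    "file_validation": {"analyze_file", "handoff"},
}


def dispatch(workflow: str, action: str, project: str) -> str:
    """Run the action an agent chose, provided its workflow allows it."""
    if action not in WORKFLOWS[workflow]:
        action = "handoff"  # Assumption: out-of-scope requests go to a person.
    return CRM_ACTIONS[action](project)


print(dispatch("permit_email", "schedule", "proj-1"))     # scheduled proj-1
print(dispatch("file_validation", "schedule", "proj-2"))  # handed proj-2 to a human
```

With this layout, a new workflow is mostly a new entry that reuses existing integrations.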

The core agent loop required little custom work, and the SDK handled most of the underlying complexity out of the box. Freedom Forever built an internal “agent console” on top of it to manage workflows, and the foundation came together quickly. As the SDK improves, the team benefits automatically. “When structured outputs rolled out, we stripped out our custom workarounds and just turned it on,” said Richardson. “That kind of speed matters.” Much of the internal tooling, benchmarks, and reporting infrastructure was itself built using Claude Code, Anthropic’s command-line tool for agentic coding.
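
The team's workarounds aren't described in detail, but a common one is scraping JSON out of a free-text reply and checking it by hand. A minimal sketch of that pattern, next to what remains when the reply is assumed to already conform to a JSON Schema. The schema, field names, and both functions are hypothetical, and no SDK calls are shown.

```python
import json
import re

# Hypothetical JSON Schema describing the fields the application needs.
EMAIL_SCHEMA = {
    "type": "object",
    "properties": {"category": {"type": "string"}, "permit_id": {"type": "string"}},
    "required": ["category", "permit_id"],
}


def parse_free_text(reply: str) -> dict:
    """Workaround: locate a JSON object inside prose, then check required fields."""
    match = re.search(r"\{.*\}", reply, re.DOTALL)  # First "{" through last "}".
    if match is None:
        raise ValueError("no JSON object in reply")
    data = json.loads(match.group(0))
    for field in EMAIL_SCHEMA["required"]:
        if not isinstance(data.get(field), str):
            raise ValueError(f"missing or non-string field: {field}")
    return data


def parse_structured(reply: str) -> dict:
    """Assumption: the reply is already JSON that conforms to EMAIL_SCHEMA."""
    return json.loads(reply)


payload = '{"category": "receipt", "permit_id": "P-7"}'
before = parse_free_text(f"Here is the result:\n{payload}\nLet me know if that helps.")
after = parse_structured(payload)
print(before == after)  # True
```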

The outcome

The permit email agent, the company’s highest-volume deployment, processed approximately 19,000 emails in its first month of production, handling communications from hundreds of utility companies. The system categorizes incoming messages (inspection communications, receipt confirmations, payment requirements, correction requests, and more), extracts relevant data, and takes the appropriate action. About 71% of emails are fully processed without human intervention, and the cases that do require a handoff take far less human work. Each execution costs $0.20–$0.35 and completes in about two minutes, roughly one-half to one-fifth of the human equivalent.
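
A minimal sketch of the final routing step, assuming the agent has already categorized the email and extracted a permit ID. The categories come from the description above; the action names, the confidence score, and the 0.9 threshold are hypothetical, since the actual handoff criteria aren't stated.

```python
from dataclasses import dataclass
from enum import Enum
from typing import Optional


class Category(Enum):
    INSPECTION = "inspection"
    RECEIPT = "receipt"
    PAYMENT = "payment"
    CORRECTION = "correction"
    OTHER = "other"


@dataclass(frozen=True)
class Triage:
    category: Category
    permit_id: Optional[str]  # None when extraction found no permit ID.
    confidence: float         # Hypothetical score between 0 and 1.


# Hypothetical action names; OTHER has no automated action.
ACTIONS = {
    Category.INSPECTION: "update_inspection",
    Category.RECEIPT: "log_receipt",
    Category.PAYMENT: "create_payment_task",
    Category.CORRECTION: "open_correction_task",
}


def route(triage: Triage, threshold: float = 0.9) -> dict:
    """Pick an automated action, or hand off with the extracted data attached."""
    action = ACTIONS.get(triage.category)
    if action is None or triage.permit_id is None or triage.confidence < threshold:
        action = "human_handoff"
    # The category and permit ID travel with a handoff, so the person starts with context.
    return {"action": action, "category": triage.category.value, "permit_id": triage.permit_id}


print(route(Triage(Category.RECEIPT, "P-1", 0.97))["action"])     # log_receipt
print(route(Triage(Category.CORRECTION, "P-2", 0.60))["action"])  # human_handoff
```

For a rough sense of scale, assuming one execution per email: 71% of 19,000 is about 13,500 emails handled end to end, and 19,000 runs at $0.20–$0.35 each comes to about $3,800–$6,650 for the month.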

The real discovery came when the team ran a backfill over older email. The agent found messages that had been sitting unprocessed for an average of three weeks, leaving a couple dozen customers waiting for action on the permits that would let their installations proceed. It moved those projects forward, clearing a backlog the team hadn’t fully grasped. “Installation timelines are our most important metric, and we’ve never had faster timelines and better quality,” said Richardson. “I know Claude and our agent system is affecting that.”
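
The selection step of such a backfill might look like the sketch below, assuming each stored email records its project, its arrival date, and whether it was processed. The Email fields, the find_backlog helper, the seven-day cutoff, and the sample records are all hypothetical.

```python
from dataclasses import dataclass
from datetime import date


@dataclass(frozen=True)
class Email:  # Hypothetical record layout.
    project_id: str
    received: date
    processed: bool


def find_backlog(emails: list[Email], today: date, min_age_days: int = 7) -> list[tuple[str, int]]:
    """Return (project_id, days waiting) for stalled projects, longest wait first."""
    waiting: dict[str, int] = {}
    for email in emails:
        age = (today - email.received).days
        if not email.processed and age >= min_age_days:
            # Track the oldest unprocessed email for each project.
            waiting[email.project_id] = max(age, waiting.get(email.project_id, 0))
    return sorted(waiting.items(), key=lambda item: item[1], reverse=True)


inbox = [  # Illustrative sample data.
    Email("A", date(2025, 3, 10), processed=False),
    Email("B", date(2025, 3, 28), processed=False),  # Too recent to count.
    Email("C", date(2025, 3, 1), processed=True),    # Already handled.
    Email("D", date(2025, 3, 17), processed=False),
]
print(find_backlog(inbox, today=date(2025, 3, 31)))  # [('A', 21), ('D', 14)]
```

Grouping by project rather than by email turns an inbox count into a list of customers who are waiting.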

“The main limitation now is just opening up more workflows and going deep enough on each to remove substantial load from teams,” said Richardson. “The limitations are on us building more tools and capabilities, not the agent’s ability to orchestrate and make decisions.”

Expanding across the organization

Freedom Forever continues to expand Claude’s role. The team recently deployed a file validation agent that processes about 1,500 documents, checking utility bills against internal system requirements. These documents often include meter numbers and past usage data displayed in charts rather than text, which traditional OCR struggles to read. Many uploads are photos of someone holding the document; Claude handles these without issue.

“We even found cases where our validation rules had gaps,” said Richardson. “By enabling web search, the agent was able to fill in missing information for deeper validation—and then commit those learnings to a knowledge base so future runs are even more capable.”
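
The loop Richardson describes (look up what is missing, then store it for next time) can be sketched as a lookup with a cache. This assumes the missing information is a meter number format per utility and that fields have already been extracted from the bill. BillValidator, the fake_search stand-in for web search, the utility name, and the pattern are all hypothetical.

```python
import re
from typing import Callable, Optional


class BillValidator:
    """Hypothetical validator that saves rules it has to look up."""

    def __init__(self, search: Callable[[str], Optional[str]]):
        self.search = search                      # Stand-in for a web search step.
        self.knowledge_base: dict[str, str] = {}  # utility -> meter number regex

    def meter_pattern(self, utility: str) -> Optional[str]:
        if utility not in self.knowledge_base:
            found = self.search(utility)
            if found is None:
                return None  # Nothing learned, so nothing is stored.
            self.knowledge_base[utility] = found  # Commit the rule for future runs.
        return self.knowledge_base[utility]

    def validate(self, utility: str, meter_number: str) -> str:
        pattern = self.meter_pattern(utility)
        if pattern is None:
            return "needs_review"
        return "valid" if re.fullmatch(pattern, meter_number) else "invalid"


searches: list[str] = []


def fake_search(utility: str) -> Optional[str]:
    """Records each lookup and knows one made-up format: 'M' plus six digits."""
    searches.append(utility)
    return r"M\d{6}" if utility == "Example Power" else None


validator = BillValidator(fake_search)
print(validator.validate("Example Power", "M123456"))  # valid
print(validator.validate("Example Power", "123"))      # invalid
print(len(searches))                                   # 1
```

The second bill is checked without another search. In practice the knowledge base would need persistent storage, and rules learned from the web would likely merit review before being trusted.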

The company also recently migrated its sales support agent from another framework to Claude Agent SDK. The agent serves as an inbound support line that over 10,000 sales representatives can call or text to check their pipeline, navigate company processes, and interact with internal systems.

The internal agent console now serves as a platform for the entire team: only a handful of developers work directly in the SDK layer, while many more use the console’s UI to configure skills and workflows. “We’re going headfirst with Claude and the Agent SDK,” said Richardson. “We see it as the future for a lot of our work and want to be deeply embedded.”
