Case study | Claude Platform

FutureHouse powers scientific discovery agents with Claude

Industry: Life sciences, Beneficial Deployments
Company size: Small
Product: Claude Platform
Location: North America

4 specialized AI agents for scientific process stages

Expert-level analysis with comprehensive citation tracking

FutureHouse, a nonprofit advancing research automation, uses Claude to power a sophisticated ecosystem of AI agents that help scientists navigate complex literature, generate hypotheses, and accelerate the pace of biological discovery.

With Claude, FutureHouse:

  • Built four specialized AI agents for different stages of the scientific process
  • Achieves superior precision in scientific reasoning
  • Delivers expert-level analysis of scientific literature with comprehensive citation tracking

Breaking through the information barrier in modern science

FutureHouse founders Andrew White and Sam Rodriques experienced the information overload crisis in biological research firsthand. As scientists, they faced an impossible choice between spending hours reading papers and focusing on lab work at the cost of missing critical advances. The challenge intensified as biological techniques generated exponentially more data and publication volumes skyrocketed.

"There is an enormous corpus of literature to consider when approaching any scientific problem," said Sam Rodriques, Co-Founder and CEO. "Even if we had all the information we needed to understand how biology works, we wouldn't necessarily know it, because no one has enough time to read and synthesize all the scientific literature."

This bottleneck has tangible consequences. Graduate students delay research for months-long literature reviews, drug development teams unknowingly duplicate failed approaches, and cross-disciplinary breakthroughs remain undiscovered. White and Rodriques founded FutureHouse to break through this barrier, recognizing that AI offered the only viable path to scale scientific knowledge processing beyond human limitations.

Why FutureHouse chose Claude for scientific reasoning

After evaluating numerous AI models on its LAB-Bench benchmark, FutureHouse selected Claude for three capabilities that scientific applications demand. First, Claude excels at recognizing uncertainty, a fundamental requirement in science. "Claude is a very discerning model," explained Skarlinski of FutureHouse. "When evidence is insufficient, it will clearly indicate this rather than hallucinating an answer, which is crucial when explaining molecular mechanisms or gene interactions."

Second, Claude's contextual understanding enhances research quality. Skarlinski noted, "Claude 3.7 is an excellent model for orchestration," highlighting how Claude processes complex scientific literature while maintaining awareness of important metadata like citation counts and journal quality. This contextual reasoning "significantly improves our final outputs" compared to other approaches.

Third, Claude provides the transparency scientists require. Researchers using FutureHouse's platform can see why specific citations were chosen and the reasoning behind each conclusion, which gives them the provenance that scientific work demands. This combination of precision, contextual understanding, and transparent reasoning made Claude the clear choice for powering FutureHouse's scientific agents.
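To make these three capabilities concrete, here is a minimal sketch of an evidence-selection step that abstains when support is thin, weighs metadata such as citation counts and journal quality, and records why each citation was chosen. It is not FutureHouse's implementation: the Evidence record, the scoring weights, the thresholds, and the sample papers are all hypothetical.

```python
from dataclasses import dataclass
from math import log1p


@dataclass(frozen=True)
class Evidence:
    """Hypothetical record for one source; every field is an assumption."""
    source: str
    relevance: float        # 0 to 1, assumed to be assigned by a model
    citations: int          # citation count metadata
    journal_quality: float  # 0 to 1, assumed external rating


def score(ev: Evidence) -> float:
    # Assumed weights: metadata scales relevance up rather than replacing it.
    boost = 0.1 * log1p(ev.citations) + 0.2 * ev.journal_quality
    return ev.relevance * (1 + boost)


def select_evidence(pool, min_relevance=0.6, min_sources=2):
    """Return ranked citations with reasons, or abstain (thresholds are assumed)."""
    relevant = [ev for ev in pool if ev.relevance >= min_relevance]
    # Uncertainty: decline to answer when too few distinct sources qualify.
    if len({ev.source for ev in relevant}) < min_sources:
        return {"status": "insufficient evidence", "citations": []}
    ranked = sorted(relevant, key=score, reverse=True)
    # Provenance: keep the inputs behind each ranking visible to the reader.
    citations = [
        {
            "source": ev.source,
            "reason": f"relevance={ev.relevance}, citations={ev.citations}, "
                      f"journal_quality={ev.journal_quality}",
        }
        for ev in ranked
    ]
    return {"status": "answerable", "citations": citations}


# Placeholder papers with made-up values, for illustration only.
pool = [
    Evidence("Paper A", 0.9, 10, 0.5),
    Evidence("Paper B", 0.8, 500, 0.9),
    Evidence("Paper C", 0.3, 900, 0.9),
]
result = select_evidence(pool)
print([c["source"] for c in result["citations"]])  # ['Paper B', 'Paper A']
```

Because the relevance filter runs before ranking, a heavily cited but off-topic source such as Paper C cannot be promoted by its metadata alone.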

Building an aviary of specialized scientific agents

FutureHouse has developed an elegant, open-source framework for AI agents called "Aviary." The name follows the organization's bird-themed naming convention. Birds are a fitting mascot: like FutureHouse's agents, they have natural intelligence that is vastly amplified by their ability to use tools. Each agent addresses a different aspect of the scientific workflow, with Claude powering the reasoning across the ecosystem.

The current platform includes:

Crow: This general-purpose agent specializes in literature search and precise answers. It gathers scientific sources, evaluates evidence using Claude, and generates scholarly, cited responses to specific scientific questions. The agent follows a systematic workflow from gathering information to delivering final answers.

Falcon: Designed for deeper analysis and report generation, Falcon has access to several specialized scientific databases, such as OpenTargets, and can produce comprehensive structured documents. When researchers need a thorough literature review or high-level synthesis, Falcon delivers complete reports with abstracts and conclusions, which are particularly valuable to those exploring new domains.

Phoenix (experimental): This specialized agent handles chemical informatics, building on the team's earlier ChemCrow project. It connects to chemistry databases to support molecular prediction and synthesis, and it incorporates safety tools to ensure molecules are both non-toxic and feasible to produce. This capability is essential for drug discovery and materials research.

Owl: Focused on novelty assessment, Owl (previously called "Has Anyone") determines if research ideas have precedent. "Owl emphasizes recall, searching across fields to determine if your hypothesis is truly novel," explained Skarlinski. This helps researchers avoid duplicating existing work while identifying innovative approaches.

These agents operate within FutureHouse's open-source "Aviary" environment, which coordinates their interaction with scientific tools and manages complex research workflows.
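Owl's emphasis on recall can be illustrated with a small sketch: search every field under several phrasings of the same idea and keep any match. Simple keyword matching stands in for whatever search Owl actually performs, and the function, field indexes, and titles are hypothetical rather than part of Aviary's API.

```python
def find_precedent(phrasings, indexes):
    """Hypothetical recall-first check: any phrasing in any field counts as a hit."""
    term_sets = [set(p.lower().split()) for p in phrasings]
    hits = []
    for field, titles in indexes.items():
        for title in titles:
            words = set(title.lower().split())
            # A title matches if it contains all terms of at least one phrasing.
            if any(terms <= words for terms in term_sets):
                hits.append((field, title))
    return hits


# Placeholder indexes with invented titles, for illustration only.
indexes = {
    "biology": ["Enzyme stability under heat"],
    "materials": ["Thermal tolerance of immobilized biocatalyst films"],
}

# One phrasing finds nothing, so the idea looks novel.
narrow = find_precedent(["enzyme thermal tolerance"], indexes)
# A synonym used in another field surfaces the precedent.
broad = find_precedent(
    ["enzyme thermal tolerance", "biocatalyst thermal tolerance"], indexes
)
print(len(narrow), len(broad))  # 0 1
```

Favoring recall suits novelty assessment because a missed precedent leads to duplicated work, while an extra hit costs only a quick review.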

How agentic workflows transform scientific discovery

FutureHouse's Claude-powered agents address the inherently non-linear nature of scientific research. Skarlinski explained, "A lot of problems in science, especially around using literature or using a lot of data sources, are nonlinear. You need to think of some subhypothesis in order to answer a question, look at the quality of that information, and then evaluate it and maybe do a different search after. This process is fundamentally agentic. You can't do it with a linear workflow."
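The cycle Skarlinski describes (search, judge the quality of what came back, form a subhypothesis, search again) can be sketched as a loop. This is a minimal illustration under stated assumptions, not FutureHouse's agent: the function names, the quality threshold, the step limit, and the toy corpus are hypothetical, and the toy functions stand in for model and search calls.

```python
def agentic_search(question, search, assess, refine, threshold=0.8, max_steps=5):
    """Hypothetical loop: repeat until the evidence is good enough or steps run out."""
    query, evidence, trace = question, [], []
    for _ in range(max_steps):
        for doc in search(query):
            if doc not in evidence:
                evidence.append(doc)
        quality = assess(evidence)      # look at the quality of the information
        trace.append((query, quality))  # keep the path visible to the researcher
        if quality >= threshold:
            return {"status": "answered", "evidence": evidence, "trace": trace}
        query = refine(question, evidence)  # pose a subhypothesis and search again
    return {"status": "insufficient evidence", "evidence": evidence, "trace": trace}


# Toy corpus (invented): the answer spans two findings linked through protein Z.
CORPUS = {
    "does gene X affect pathway Y?": ["gene X binds protein Z"],
    "does protein Z affect pathway Y?": ["protein Z activates pathway Y"],
}


def toy_search(query):
    return CORPUS.get(query, [])


def toy_assess(evidence):
    # Assumed quality measure: fraction of key entities the evidence mentions.
    entities = ("gene X", "pathway Y")
    covered = sum(any(e in doc for doc in evidence) for e in entities)
    return covered / len(entities)


def toy_refine(question, evidence):
    if not evidence:
        return question
    # Follow the entity named by the last two words of the newest finding.
    entity = " ".join(evidence[-1].split()[-2:])
    return f"does {entity} affect pathway Y?"


question = "does gene X affect pathway Y?"
linear = agentic_search(question, toy_search, toy_assess, toy_refine, max_steps=1)
agentic = agentic_search(question, toy_search, toy_assess, toy_refine)
print(linear["status"])   # insufficient evidence
print(agentic["status"])  # answered
```

Limiting the loop to a single step mimics a linear workflow. It stalls because the second query depends on a result that only the first search reveals.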

FutureHouse has quantified this advantage in controlled studies, showing that removing the agentic step "statistically significantly decreases the output accuracy of questions" compared with the full agent system. For researchers, the benefits are concrete: literature reviews take days instead of months, and drug discovery teams identify promising candidates more efficiently.

Because the agents explain their reasoning, scientists can make informed decisions about which experimental paths to pursue. Skarlinski noted, "Our agents function like next-generation search tools that not only process vast amounts of data but also explain their reasoning." By automating information-intensive tasks, FutureHouse frees researchers to focus on creative hypothesis generation, ultimately accelerating discovery across the biological sciences.

Building the future of AI-powered scientific discovery

FutureHouse is now expanding beyond literature analysis to create integrated scientific workflows. Skarlinski explained, "Our next frontier is taking experimental data as it's generated and analyzing it as part of the agentic loop." This vision includes automating code generation, data visualization, and hypothesis refinement based on experimental results.

This expansion requires advanced multimodal AI capabilities, especially for interpreting scientific graphs and processing experimental data. FutureHouse also plans to make its platform publicly accessible, with usage limits for individual researchers, putting these tools within reach of scientists worldwide.

"Just as AI has transformed software engineering productivity, these agents will fundamentally change how science is conducted," concluded Skarlinski. "By automating routine information processing, we free scientists to focus on the creative aspects of research—designing novel experiments and advancing human knowledge."