Case study | Claude Platform

Gambit Robotics builds a real-time sous-chef with Claude

Industry: Software
Company size: Small
Product: Claude Platform
Location: North America

97% successful recipe parses across their pipeline

90% of code written with Claude Code

Claude Code

Anthropic's agentic coding tool. Claude Code understands your codebase, edits files, runs commands, and helps you ship faster.

Gambit Robotics uses Claude to power an AI kitchen device that guides home cooks through any recipe in real time, combining a camera, thermal sensors, and voice to deliver step-by-step coaching as they cook.

With Claude, Gambit:

  • Achieves a recipe parse success rate of roughly 97% or higher across their pipeline
  • Writes 90% of their code with Claude Code
  • Built a working prototype within days of first integrating Claude

Better food. Less time. Less stress.

Cooking is one of those daily tasks that’s easy to underestimate. Recipes are hard to follow with busy hands, timing multiple dishes takes real coordination, and the consequences of getting distracted range from a burned dinner to a safety hazard like leaving a burner on.

Nicole Maffeo and Eliot Horowitz founded Gambit Robotics in January 2025 to tackle exactly this. Maffeo’s background spans finance, computer vision, and ML infrastructure at Google AI research; Horowitz is the founder and former CTO of MongoDB ($MDB) and the CEO of Viam. The co-founders picked the kitchen because it cuts across demographics, cultures, and income levels, which makes it both a good environment for training models and a problem worth solving for nearly everyone.

Long term, they believe the future of the home is specialized, distributed robotics, including robotic arms capable of end-to-end cooking. In the near term, though, they see a massive opportunity in augmentation and assistance. “People primarily want assistance to make cooking easier, quicker, and to get better results, not end-to-end automation,” said Maffeo, co-founder of Gambit Robotics. For Gambit, success means better food in less time.

Why Gambit chose Claude

Gambit evaluated several AI models before choosing Claude for their core product. The deciding factors were reasoning, context, and tone.

Cooking involves partial camera views, occlusions, heat changes, and users talking mid-action. Gambit needed a model that could reason through that ambiguity without hallucinating or over-correcting, while holding an entire cooking session in memory. “OCR matters, but reasoning and extended context matter more,” said Maffeo. Claude uses optical character recognition (OCR) to read recipe text from photos, including handwritten recipes, but it stands apart in what it does with that text next. “Claude’s real differentiator is its ability to reason through complex, real-world situations while maintaining long-running context and natural conversation,” she said.
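To make the photo-reading step concrete, here is a minimal sketch of a request body that pairs a recipe photo with an extraction prompt, plus a check on the reply. The image block follows the Claude Messages API format; the prompt, the JSON fields, the token limit, and both function names are illustrative assumptions, not Gambit’s pipeline, and the model ID is a placeholder.

```python
import base64
import json

# Assumption: hypothetical output schema and prompt, not Gambit's.
REQUIRED_FIELDS = ("ingredients", "steps")
PROMPT = (
    "Read this recipe. Reply with JSON only, with keys 'ingredients' and "
    "'steps'. Use null for anything you cannot read; do not guess."
)


def build_recipe_request(image_bytes, media_type="image/jpeg"):
    """Hypothetical helper: wrap a photo and the prompt in one user message."""
    return {
        "model": "MODEL_ID",  # placeholder, replace with a real model ID
        "max_tokens": 2048,  # assumed limit
        "messages": [{
            "role": "user",
            "content": [
                {
                    "type": "image",
                    "source": {
                        "type": "base64",
                        "media_type": media_type,
                        "data": base64.b64encode(image_bytes).decode("ascii"),
                    },
                },
                {"type": "text", "text": PROMPT},
            ],
        }],
    }


def parse_recipe(reply_text):
    """Hypothetical helper: return the recipe dict, or None if it is unusable."""
    try:
        recipe = json.loads(reply_text)
    except json.JSONDecodeError:
        return None
    if not isinstance(recipe, dict):
        return None
    # Missing, null, or empty fields count as a failed parse.
    if not all(recipe.get(field) for field in REQUIRED_FIELDS):
        return None
    return recipe
```

Returning None on an unreadable recipe gives the device a clear cue to ask for another photo rather than fill in the gaps.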

Claude also follows 10–15% more prompt rules than the other models Gambit tested, while keeping response times fast. That means fewer hallucinated steps, more consistent output, and less manual correction. Tone matters too. “Claude’s responses feel like a calm, competent sous-chef next to you, not a robotic checklist or a verbose explainer,” said Maffeo. “That trust and clarity are critical when AI is guiding people in a physical environment.”
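One simple way to compare models on rule-following is to encode each prompt rule as a check and score the share of checks that pass. The sketch below assumes this approach for illustration; the three rules, the sample replies, and the function name are hypothetical and do not describe how Gambit ran its evaluation.

```python
import re

# Assumption: hypothetical prompt rules for spoken cooking guidance.
RULES = {
    # Short enough to be spoken aloud mid-task.
    "brief": lambda reply: len(reply.split()) <= 25,
    # Bulleted lists do not work over a speaker.
    "no_bullets": lambda reply: not any(
        line.lstrip().startswith(("-", "*")) for line in reply.splitlines()
    ),
    # A number of degrees must be followed by C or F.
    "names_unit": lambda reply: re.search(r"\d\s*degrees(?!\s*[CF])", reply) is None,
}


def compliance_rate(replies):
    """Hypothetical helper: fraction of (reply, rule) pairs that pass."""
    results = [check(reply) for reply in replies for check in RULES.values()]
    return sum(results) / len(results)


# Made-up replies: the second one omits the temperature unit.
replies = ["Flip the chicken now.", "Heat the pan to 200 degrees."]
print(round(compliance_rate(replies), 2))  # 0.83
```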

How Claude powers real-time cooking guidance

Gambit’s device is a custom hardware platform with an RGB camera, a thermal camera, a microphone, and a speaker. Claude processes the visual, thermal, and voice input to guide users through any recipe, from any source, in real time.
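As a rough sketch of how such inputs could be combined, the example below reduces a thermal frame to one temperature per burner and joins it with elapsed time and transcribed speech in a line of text that could accompany the RGB image. The burner regions, the readings, the text format, and the function names are all assumptions made for illustration.

```python
from statistics import mean

# Assumption: hypothetical burner regions in the thermal frame,
# given as (row_start, row_end, col_start, col_end).
BURNERS = {
    "front-left": (0, 2, 0, 2),
    "front-right": (0, 2, 2, 4),
}


def burner_temps(frame):
    """Hypothetical helper: mean temperature (Celsius) inside each region."""
    return {
        name: mean(value for row in frame[r0:r1] for value in row[c0:c1])
        for name, (r0, r1, c0, c1) in BURNERS.items()
    }


def describe(elapsed_s, frame, transcript):
    """Hypothetical helper: one text line summarizing time, heat, and speech."""
    temps = ", ".join(f"{name} {t:.0f}C" for name, t in burner_temps(frame).items())
    return f"t={elapsed_s}s | {temps} | user: {transcript}"


# Made-up 2x4 thermal frame: a hot pan on the left, an idle burner on the right.
frame = [
    [180.0, 184.0, 22.0, 24.0],
    [182.0, 186.0, 23.0, 23.0],
]
print(describe(95, frame, "is the pan ready?"))
# t=95s | front-left 183C, front-right 23C | user: is the pan ready?
```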

Here’s what happens during a typical session:

  • Claude reads a recipe from a photo, a URL, or voice input, pulling out ingredients, steps, times, and temperatures
  • It structures the recipe into prep steps, cooking steps, and components like protein, sauce, and sides
  • It builds a live timeline of actions (add, stir, flip, reduce heat, remove), sequenced across burners
  • It keeps the full session in context throughout: the recipe, prior steps, elapsed time, user preferences, and what just happened
  • It watches the stove using vision and thermal data and adjusts guidance based on what’s actually happening
  • When something is unclear, Claude pauses or asks instead of guessing
  • When users swap ingredients, change doneness preferences, or go out of order, Claude updates the plan without restarting
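The timeline, replanning, and ask-instead-of-guess behaviors above can be sketched with plain backward scheduling: delay shorter components so everything finishes together, and rebuild from whatever steps remain when the cook goes off plan. This technique is a stand-in, not Gambit’s method; the recipe, durations, confidence threshold, and function names are hypothetical, and each component is assumed to have its own burner.

```python
# Assumption: made-up recipe as component -> [(action, minutes it takes)].
RECIPE = {
    "protein": [("add chicken", 4), ("flip", 4), ("remove and rest", 3)],
    "side": [("add rice", 15), ("remove from heat", 2)],
}


def build_timeline(recipe, done=frozenset(), now=0):
    """Hypothetical helper: sorted (minute, component, action) events.

    `done` holds (component, action) pairs that are already finished.
    """
    remaining = {
        name: [step for step in steps if (name, step[0]) not in done]
        for name, steps in recipe.items()
    }
    totals = {name: sum(m for _, m in steps) for name, steps in remaining.items()}
    longest = max(totals.values(), default=0)
    started = {name for name, _ in done}

    events = []
    for name, steps in remaining.items():
        # Food already on the heat continues now; the rest is delayed
        # so it finishes together with the longest component.
        t = now if name in started else now + longest - totals[name]
        for action, minutes in steps:
            events.append((t, name, action))
            t += minutes
    return sorted(events)


def next_prompt(timeline, confidence, threshold=0.7):
    """Hypothetical helper: ask when the view of the stove is unclear."""
    if confidence < threshold:  # assumed threshold
        return "I can't see the pan clearly. What does it look like?"
    if not timeline:
        return "All done."
    _, component, action = timeline[0]
    return f"Next, for the {component}: {action}."


print(build_timeline(RECIPE)[0])  # (0, 'side', 'add rice')

# The cook went out of order and seared the chicken first.
replanned = build_timeline(RECIPE, done={("protein", "add chicken")}, now=4)
print(next_prompt(replanned, confidence=0.9))  # Next, for the protein: flip.
```

Because the plan is derived from the remaining steps and the current time, a deviation changes the schedule without restarting the session.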

Users can also show the device their prep work, such as chopped vegetables, and Claude evaluates whether it’s ready for the next step. Over time, the system personalizes recipes to how each user actually cooks.
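One small piece of that personalization might be learning a cook’s pace. The minimal sketch below uses an exponential moving average of actual time over planned time; the technique, the smoothing weight, the sample timings, and the function names are assumptions for illustration, not a description of Gambit’s system.

```python
def update_pace(pace, planned_min, actual_min, alpha=0.2):
    """Hypothetical helper: blend the latest actual/planned ratio into `pace`.

    `alpha` is an assumed weight; larger values adapt faster but are noisier.
    """
    return (1 - alpha) * pace + alpha * (actual_min / planned_min)


def personalized_minutes(planned_min, pace):
    """Hypothetical helper: scale a prep estimate by the learned pace."""
    return round(planned_min * pace, 1)


pace = 1.0  # start by trusting the recipe's estimate
pace = update_pace(pace, planned_min=5, actual_min=10)  # made-up: slow chopping
print(personalized_minutes(10, pace))  # 12.0
```

A factor like this suits hands-on prep steps; cooking times depend on the food and the heat, so they would be left unscaled.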

How Claude Code accelerates Gambit’s development

Claude Code writes 90% of Gambit’s codebase. Most of the team’s engineering work involves complex, stateful logic, and the hardest part is keeping context straight across workstreams. The team runs multiple context windows in parallel for different tickets; Claude keeps each thread coherent while engineers review the output with custom checks and tooling.

“Claude Code has turbo-boosted our development velocity,” said Maffeo. Plan mode has been especially useful: it helps re-establish context when an engineer returns to a task, which cuts ramp-up time and makes it easier to ship features and fix bugs.

The speed showed up early. Gambit had a working prototype within days of integrating Claude. “Claude made it possible to go from idea to working behavior remarkably fast,” said Maffeo. “That speed of iteration let us test, adjust, and validate assumptions almost immediately, which is critical when building an embodied, real-time system.”

What users and testers are seeing

After six months of testing across multiple prototypes, the most consistent user feedback is that real-time, recipe-specific guidance sets Gambit apart. The system adapts as people cook, whether they move faster, slower, or out of order. Combining personalization with long-running context is what makes that adaptive guidance possible.

What’s ahead for Gambit

Gambit already goes beyond simple step-by-step instructions, handling timing, heat, and coordination in the background while conversing naturally with the user. As Claude’s vision, context windows, and speed improve, that background orchestration becomes more seamless, allowing Gambit to anticipate needs, adapt to changing conditions, and stay in sync with how people actually cook.

“Better vision and longer context windows let us understand not just what’s happening in the moment, but how a user cooks over time,” said Maffeo. “Improvements in speed make interactions feel more natural, so Gambit can stay in sync with the user while they cook.”

Gambit sees hardware as the next big wave for AI. As models get cheaper and more capable, the physical devices around them matter more. “If you’re building hardware that operates in the real world, you need a model that can reason under uncertainty, maintain long-running context, and communicate clearly with humans,” said Maffeo. “That’s where Claude stands out.”

“If you’re building hardware that operates in the real world, you need a model that can reason under uncertainty. That’s where Claude stands out.”
Nicole Maffeo, Co-founder, Gambit Robotics