Gamma, an AI-powered presentation platform, went viral after launching in March 2023—but the team was concerned about quality and costs as they scaled. Claude helped Gamma lower costs while increasing user satisfaction by 30% and free-to-paid conversions by 20%.
A viral launch powered by generative AI
Gamma was founded in 2020 to help invent a new way for people to share ideas. Initially, co-founders Jon Noronha, Grant Lee, and James Fox focused on improving the traditional presentation format, which hadn’t changed much since PowerPoint introduced the concept of 16x9 slides in the 1980s. Early explorations were fruitful, but didn’t feel compelling enough.
Fast forward to 2022, and the widespread availability of image generators and large language models put the team on a new path. “We were in between product-market fit,” Jon explains. “People liked our product, there was clearly promise, but it was missing that really strong hook that gave people a reason to abandon something they were really familiar with to use it.”
Generative AI became that hook. Gamma launched their app with a video that quickly went viral. “Ever since then, it’s been a runaway train,” Jon says. Users immediately loved Gamma for two main use cases: generating presentations from scratch and iterating on slide content and design.

As it became clear that the AI generation flow was a primary driver of Gamma’s business growth, the team started to dig into the data to understand just how well their initial LLM choices were performing.
They discovered that while the LLMs performed well on simple tasks, such as one-line prompts in English, they struggled with more advanced ones, like turning a long document into a presentation. User feedback on these advanced use cases was about 50% positive and 50% negative. “That’s an F,” says Jon. “So we were on the lookout for ways to improve.”
Lower costs, improved performance
The team was initially drawn to Claude for its state-of-the-art performance and cost-effective price point, since cost had become a concern as the company’s viral growth continued. They decided to A/B test Claude 3 Haiku against their existing solution.
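Gamma hasn’t described how it split traffic, but one common way to run this kind of test is to hash each user into a stable bucket so that the same person always sees the same model. Here is a minimal sketch of that approach; the function name, the experiment name, the variant labels, and the 50/50 split are all hypothetical.

```python
import hashlib

BUCKETS = 10_000  # Assumption: granularity of the traffic split


def assign_variant(user_id: str, experiment: str, treatment_share: float = 0.5) -> str:
    """Hypothetical helper: map a user to one arm of a model A/B test."""
    # Including the experiment name keeps assignments independent across tests.
    key = f"{experiment}:{user_id}".encode("utf-8")
    # Turn the first 8 bytes of the hash into a bucket from 0 to BUCKETS - 1.
    bucket = int.from_bytes(hashlib.sha256(key).digest()[:8], "big") % BUCKETS
    # The labels below are illustrative, not real API model identifiers.
    return "claude-3-haiku" if bucket < treatment_share * BUCKETS else "existing-llm"


print(assign_variant("user-42", "doc-to-deck"))  # Hypothetical user and experiment
```

Because the assignment depends only on the user and the experiment, nothing needs to be stored, and each piece of feedback can be traced back to the model that produced the presentation.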
After a quick implementation, the team had Claude up and running, and the results surprised them. “In our evaluations, Claude 3 Haiku exceeded our previous LLM on output quality, in spite of being significantly more cost-effective for our business,” Jon says. “I had expected similar quality for lower cost, but Claude 3 Haiku exceeded our expectations.”
Positive feedback for advanced use cases increased by 30%. Gamma users responded particularly well to Claude’s voice and tone. “People had been frustrated that the tone of all of these presentations sounded the same,” Jon says, adding that the previous LLM’s tone was “very salesy.” Users appreciated Claude’s more neutral tone and its ability to adapt to different audiences.
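To see what a 30% increase could mean against the roughly 50% positive baseline, here is a minimal sketch of comparing feedback between two test groups. It assumes the 30% figure is a relative lift rather than a gain in percentage points, which Gamma doesn’t specify. The function names and feedback counts are hypothetical, chosen only to make the arithmetic visible.

```python
def positive_rate(positive: int, negative: int) -> float:
    """Hypothetical helper: share of ratings that were positive."""
    return positive / (positive + negative)


def relative_lift(control: float, treatment: float) -> float:
    """Hypothetical helper: change as a fraction of the control rate."""
    return (treatment - control) / control


# Illustrative counts, not Gamma's data.
control_rate = positive_rate(positive=500, negative=500)    # the ~50% baseline
treatment_rate = positive_rate(positive=650, negative=350)  # assumes a relative 30% lift

print(f"{relative_lift(control_rate, treatment_rate):.0%}")  # prints 30%
```

Under that reading, positive feedback would move from about 50% to about 65%; a gain of 30 percentage points would instead put it near 80%.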
Taking on the next phase of growth
Based on the positive outcome of the A/B test, Gamma quickly shipped the new version of their app to production. The 30% improvement in user satisfaction has since driven a 20% increase in free-to-paid conversions.

Today, Claude powers well over half of Gamma’s AI features. Though they consider themselves an AI-native company, they no longer feel sharp pressure to aggressively hire AI specialists onto their 16-person team, which supports 17 million users. “One benefit of models like Claude being so good is that we haven’t had to build a huge team around AI,” Jon says. “We’ve been able to focus more on productizing the experience versus training our own models or even fine-tuning them, because there’s already so much we can do.”
For their next act, Gamma is taking on websites. The team recently released a Claude-powered feature that lets people use AI to create and publish a website on their chosen domain. With a strong user base, a compelling vision, and a recent Series A led by Accel Partners, they’re well-positioned to succeed.
Implementing Claude took a couple days and about ten lines of code. Claude has driven 30% improvement in user satisfaction, which has translated into a 20% improvement in our free-to-pay conversion rate.
— Jon Noronha, Co-Founder at Gamma
