Q&A | Claude

How the Garvan Institute is changing the way it does science with Claude

Industry: Beneficial Deployments, Life sciences
Company size: Large
Product:
Location: Asia Pacific

20+ software engineers and data scientists actively using agentic development tools
Institute-wide adoption of Claude across research, operations, and administration

The Garvan Institute of Medical Research is one of Australia's leading biomedical research institutes, with deep expertise in genomics, immunology, and cancer. In March 2026, Anthropic announced a collaboration with Garvan, providing a significant investment in Claude credits to support the institute's genomics research. The institute has adopted Claude across its research and operations, and two of its senior researchers, Professor Joseph Powell and Professor Daniel MacArthur (jointly based at Garvan and the Murdoch Children’s Research Institute), receive support through Anthropic's AI for Science program. We spoke with Garvan's Chief Scientific Officer, Professor Sarah Kummerfeld, along with Powell and MacArthur, about upcoming research breakthroughs in drug discovery and rare disease diagnosis, and about how adopting Claude across the institute is changing the way their teams approach science and discovery.

Anthropic: Joseph, your team has been building one of the largest genomic data resources in the world. What are you working toward?

Joseph Powell, Garvan Institute: Our research seeks to address one key challenge: how the genetic differences between people functionally act to cause disease. Once we learn that, we can use it to guide the right therapies to patients and, most importantly, accelerate how we identify new targets for drug development.

We have enormous data resources where we've generated genomic information on individual cells from tens of thousands of people. It's hundreds of terabytes of data. We're using AI tools to accelerate the way we analyse that data to answer those questions. We have a series of major work coming out soon, and we're at an extremely exciting inflection point. Through the analysis of our data, we've been able to identify the specific mechanisms by which about 40% of all disease genetic factors act at the level of individual cells. In some cases, there are already treatments on the market that address some of those mechanisms. But in the vast majority of cases, there are not.
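
As an illustration separate from Powell's remarks, one common way to connect a genetic variant to a cellular mechanism is to test, within each cell type, whether a gene's expression changes with the number of variant copies a person carries (expression quantitative trait locus, or eQTL, mapping). The interview does not say which method Garvan uses, so this is a minimal sketch under that assumption. The function names, donors, cell types, and expression values are all hypothetical.

```python
from collections import defaultdict


def slope(xs, ys):
    """Ordinary least-squares slope of ys on xs (0.0 if xs is constant)."""
    mean_x = sum(xs) / len(xs)
    mean_y = sum(ys) / len(ys)
    cov = sum((x - mean_x) * (y - mean_y) for x, y in zip(xs, ys))
    var = sum((x - mean_x) ** 2 for x in xs)
    return cov / var if var else 0.0


def effect_by_cell_type(cells, dosage):
    """Hypothetical helper: expression change per variant copy, by cell type."""
    grouped = defaultdict(lambda: defaultdict(list))
    for donor, cell_type, expression in cells:
        grouped[cell_type][donor].append(expression)

    effects = {}
    for cell_type, by_donor in grouped.items():
        # Average cells per donor so each person counts once, not once per cell.
        xs = [dosage[donor] for donor in by_donor]
        ys = [sum(values) / len(values) for values in by_donor.values()]
        effects[cell_type] = slope(xs, ys)
    return effects


# Assumed toy data: copies of the variant (0, 1, or 2) carried by each donor.
dosage = {"d1": 0, "d2": 1, "d3": 2}
# Assumed toy data: (donor, cell type, expression of one gene in one cell).
cells = [
    ("d1", "B cell", 1.0), ("d1", "B cell", 3.0),
    ("d2", "B cell", 4.0), ("d3", "B cell", 6.0),
    ("d1", "T cell", 5.0), ("d2", "T cell", 5.0), ("d3", "T cell", 5.0),
]

effects = effect_by_cell_type(cells, dosage)
print(effects)  # {'B cell': 2.0, 'T cell': 0.0}
```

In this toy data the variant shifts expression in one cell type only, the kind of signal that pooling all cells together could dilute. A real analysis would also need covariates, significance tests, and correction for multiple testing.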

That's a striking claim. 40% of disease risk traced to specific cellular mechanisms. What role is Claude playing there, and what does it mean for patients?

Powell: We're using Claude to accelerate the way we can take those findings, identify and inform experiments, and design new treatments for the targets we've discovered. It's a dramatic speed-up in the time it takes to go from a genetic signal to a potential therapy. The acceleration we've had through the intersection of genomics and AI has gotten us to the point where I am confident that by the time that my son—who's currently in primary school—is an adult, we will have effective treatments available for the vast majority of diseases that affect society today.

"We're using Claude to accelerate the way we can take those findings and design new treatments. It's a dramatic speed-up in the time it takes to go from a genetic signal to a potential therapy."
Joseph Powell
Professor, Garvan Institute

Daniel, your work focuses on getting a diagnosis to families affected by rare genetic conditions. How big is the gap right now?

Daniel MacArthur, Centre for Population Genomics (a joint initiative of the Garvan Institute and Murdoch Children’s Research Institute): Our Centre focuses on ways genomics can improve medicine, and in particular how these technologies can be implemented in a way that's equitable across different populations. Our projects include a partnership with underrepresented communities across Australia to make sure they are represented in future genomic resources. We also have a really strong focus on improving the diagnosis of genetic disorders, which are individually rare but collectively affect about one in every 17 Australians.

These are diseases like muscular dystrophy or cystic fibrosis, each of them caused by just one or two genetic changes somewhere in an individual’s genome. The process of genetic diagnosis means finding those one or two changes out of the millions of DNA differences present in every person’s genome. Genomic technologies make that process possible, but right now, we are unable to give over half of all the families affected a clear answer as to exactly what DNA change is responsible. That has real implications: it means they are less likely to get access to family counselling, less likely to understand what the future looks like for their child, and much less likely to get access to targeted therapies or clinical trials.
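
As an illustration separate from MacArthur's remarks, the search for one or two causal changes can be pictured as a series of filters. This is a minimal sketch, assuming each variant already carries a population frequency and a damage prediction, and that a disease gene needs one affected copy (dominant) or two (recessive). The field names, frequency threshold, genes, and variants are hypothetical, and this is not the Centre's pipeline.

```python
from collections import defaultdict
from dataclasses import dataclass


@dataclass(frozen=True)
class Variant:
    """Hypothetical record for one annotated variant in a patient."""
    name: str
    gene: str
    population_freq: float
    damaging: bool  # assumed output of an upstream prediction tool
    copies: int     # 1 = heterozygous, 2 = homozygous


COPIES_NEEDED = {"dominant": 1, "recessive": 2}


def shortlist(variants, inheritance, max_freq=0.001):
    """Return candidate genes; max_freq is an assumed cutoff."""
    by_gene = defaultdict(list)
    for v in variants:
        # Keep only rare variants that are predicted to be damaging.
        if v.population_freq <= max_freq and v.damaging:
            by_gene[v.gene].append(v)

    result = {}
    for gene, found in by_gene.items():
        mode = inheritance.get(gene)
        if mode is None:
            continue  # gene has no known disease link, so it is skipped
        if sum(v.copies for v in found) >= COPIES_NEEDED[mode]:
            result[gene] = [v.name for v in found]
    return result


# Assumed toy data.
inheritance = {"GENE_A": "recessive", "GENE_B": "dominant", "GENE_C": "recessive"}
variants = [
    Variant("v1", "GENE_A", 0.0001, True, 1),
    Variant("v2", "GENE_A", 0.0002, True, 1),
    Variant("v3", "GENE_B", 0.2, True, 1),     # too common
    Variant("v4", "GENE_C", 0.0001, True, 1),  # only one copy, two needed
    Variant("v5", "GENE_D", 0.0001, True, 2),  # gene not in the known list
]

candidates = shortlist(variants, inheritance)
print(candidates)  # {'GENE_A': ['v1', 'v2']}
```

The output is a list of candidates for expert review, not a diagnosis. For example, the sketch does not check whether the two GENE_A variants sit on different copies of the chromosome.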

What's standing between those families and a diagnosis?

MacArthur: It's not sequencing. It's now straightforward to generate a sequence of all 3 billion letters of DNA. The bottleneck is that the standard process for interpretation of genetic variants identified in DNA sequence information is dependent on many, many hours of expert human labor by a small group of experts: pulling together information from databases, clinical registries, published literature, and computational predictions. That can take many hours per variant, and multiple variants may be identified for each patient. It just doesn't scale.

And there's a compounding problem. If your first test doesn't give an answer, you may wait many years before it's analyzed again, even though new disease genes are being published every week. The answer to your child's condition might have been sitting there for the last couple of years, but no one has had the time or capacity to look. We're building AI tools to change that, so we can give answers back to families not in years or even weeks, but ideally in hours.
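
As an illustration separate from MacArthur's remarks, reanalysis could be triggered by new knowledge rather than by the calendar. This minimal sketch assumes each unsolved case stores the genes in which it has unexplained variants, and that a list of known disease genes is refreshed regularly. The case identifiers, gene names, and functions are hypothetical, not the tools his team is building.

```python
from collections import defaultdict


def build_index(unsolved):
    """Hypothetical helper: map each gene to the unsolved cases that involve it."""
    index = defaultdict(set)
    for case, genes in unsolved.items():
        for gene in genes:
            index[gene].add(case)
    return index


def cases_to_review(index, known_genes, latest_genes):
    """Flag cases with variants in genes newly linked to disease."""
    flagged = defaultdict(set)
    # Only genes added since the last check are looked up.
    for gene in latest_genes - known_genes:
        for case in index.get(gene, ()):
            flagged[case].add(gene)
    return {case: sorted(flagged[case]) for case in sorted(flagged)}


# Assumed toy data.
unsolved = {
    "case-1": {"GENE_D", "GENE_E"},
    "case-2": {"GENE_F"},
    "case-3": {"GENE_D"},
}
known_genes = {"GENE_A", "GENE_B"}
latest_genes = {"GENE_A", "GENE_B", "GENE_D"}

flagged = cases_to_review(build_index(unsolved), known_genes, latest_genes)
print(flagged)  # {'case-1': ['GENE_D'], 'case-3': ['GENE_D']}
```

Indexing by gene means each update touches only the cases that a new finding could affect, so curators would not need to reopen every unsolved file.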

How are you using Claude specifically to tackle that?

MacArthur: Our team is working with Anthropic, as well as researchers and engineers at the Murdoch Children’s Research Institute and the Victorian Clinical Genetics Service, on building a multi-agent approach to make this process much faster. These are teams of AI agents, each specialised to search for a particular type of information relevant to a patient's diagnosis. One might check population databases. Another searches clinical registries. Another monitors the published literature. What we’re building towards is teams of agents that work together 24 hours a day, constantly looking at the latest information and updating human curators any time there's something that could be relevant to a particular child's case.

The power of tools like Claude is that they allow us to take all of these different complex types of information and weave them together in ways that human experts can instantly make use of, and that provide easy approaches to validate against the evidence. The goal here isn’t to replace expert human labor, but to allow clinical curators to make more sense of more data at the right time. We think the model of AI tools empowering human expertise is the only way to make this work at scale.
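
As an illustration separate from MacArthur's remarks, the multi-agent pattern he describes can be sketched as a coordinator that queries specialized agents concurrently and passes only new findings to a curator. The interview gives no implementation details, so every name below is an assumption, and the agents are stubs that return fixed values where a real system would call a model and a data source.

```python
import asyncio
from dataclasses import dataclass


@dataclass(frozen=True)
class Finding:
    """Hypothetical record that a human curator would review."""
    agent: str
    summary: str
    evidence_id: str  # lets the curator trace the claim to its source


# Hypothetical stub agents, one per type of information.
async def population_agent(variant):
    return [Finding("population", f"{variant} is rare", "pop-1")]


async def registry_agent(variant):
    return []  # this stub has nothing to report


async def literature_agent(variant):
    return [Finding("literature", f"{variant} appears in a report", "lit-1")]


AGENTS = [population_agent, registry_agent, literature_agent]


async def check_variant(variant, seen):
    """Run all agents concurrently and return findings not yet in seen."""
    batches = await asyncio.gather(*(agent(variant) for agent in AGENTS))
    new = [f for batch in batches for f in batch if f.evidence_id not in seen]
    # Record the evidence so later passes do not repeat the same alert.
    seen.update(f.evidence_id for f in new)
    return new


seen = set()  # assumed to be kept per case
first = asyncio.run(check_variant("VAR_1", seen))
second = asyncio.run(check_variant("VAR_1", seen))
print([f.agent for f in first], second)  # ['population', 'literature'] []
```

The coordinator makes no diagnostic decision. It collects evidence, keeps a pointer to each source, and stays quiet when nothing has changed, which leaves the judgment with the curator.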

Sarah, you're overseeing the institute's broader adoption of Claude. How is it changing the way research gets done?

Sarah Kummerfeld, Garvan Institute: Claude is really changing the way we think about the work that we do, from the most basic tasks to large-scale analyses that people previously wouldn't have been able to do themselves. And people who are already technical are so much more efficient, so they can think about problems at a higher level rather than getting down in the weeds.

You've described your PhD students as "becoming managers." What do you mean by that?

Kummerfeld: Typically, as a PhD student, you're doing all the work and writing every line of code, and it takes a long time. With Claude, even our PhD students are essentially becoming managers. They're managing a team of agents, which means they can be a lot more productive, think at a high level, get into the science, and come up with hypotheses in a way that wasn't possible before.

It's also making research more interdisciplinary. Research becomes very focused very quickly. People are working on a single gene, trying to come up with a way of solving a disease that impacts that one gene. Claude lets us have an individual person interrogate knowledge from all of those different fields, including areas well out of the researcher’s wheelhouse. That wasn't possible when you had to find a human expert in every single one of those fields.

What does this mean for drug development specifically?

Kummerfeld: If you look at developing a new drug, the percentage of drugs that get through every stage and actually get to market is tiny compared to the number in research and development. AI means you can do a better job of screening your hypotheses and make sure you're not spending a huge amount of time in the lab on things that are not going anywhere. You can integrate so many different data sets and bring them together in ways that weren’t possible before.

We've been using machine learning in this space for a long time. Twenty-five years ago, when I was working on protein structure prediction, we were using machine learning and thought we were doing pretty well, getting about 60% accuracy. Now, the models are so much better that you can actually predict protein structure using machine learning without doing an experiment. When you're thinking about designing a new drug, that whole concept of rational drug design is actually becoming a reality. Large language models can help you identify a target and then protein structure prediction tools allow researchers to design new antibodies. Where we had to do a lot of trial and error in the lab, we can now come in with a very specific hypothesis.
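
As an illustration separate from Kummerfeld's remarks, a little arithmetic shows why screening hypotheses before lab work can save so much time. This minimal sketch applies Bayes' rule to a screening step. The base rate, sensitivity, and specificity are assumed values chosen for illustration, not figures from Garvan or from drug development data.

```python
def experiments_per_hit(base_rate, sensitivity, specificity):
    """Hypothetical helper: expected lab experiments per true hypothesis
    when only hypotheses that pass the screen are tested."""
    true_pass = base_rate * sensitivity               # true and kept
    false_pass = (1 - base_rate) * (1 - specificity)  # false but kept
    return (true_pass + false_pass) / true_pass


# Assumption: 5% of hypotheses are true.
base_rate = 0.05

# No screen: everything passes (sensitivity 1, specificity 0).
unscreened = experiments_per_hit(base_rate, 1.0, 0.0)

# Assumption: the screen keeps 80% of true and rejects 90% of false hypotheses.
screened = experiments_per_hit(base_rate, 0.8, 0.9)

print(round(unscreened, 1), round(screened, 1))  # 20.0 3.4
```

Under these assumed numbers the lab effort per success falls from 20 experiments to about 3.4. The cost is that the screen also discards 20% of the true hypotheses.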

"Claude Code has completely transformed the way that I work as a scientist and as a leader."
Daniel MacArthur
Professor, Garvan Institute

There's a common concern that AI will shrink research teams. What are you seeing?

Kummerfeld: I don't see our workforce shrinking. I think the nature of the work will change. Menial tasks can be handled by the agents, and those roles will shift into much more high-level thinking roles. 

Daniel, what would you tell other research organizations thinking about adopting AI?

MacArthur: Claude Code has completely transformed the way that I work as a scientist and as a leader. I’ve used it to build new data visualization portals, to make sense of complex data sets, and to help me learn new topics and bring together information to make better decisions. 

I've spoken to a lot of other research leaders who say they're just too busy to try it out, but they’re excited about their postdocs using it. My response is that research leaders are actually the people who can benefit the most from these technologies: they already have deep experience in carefully designing research questions and interpreting complex results, exactly what’s needed when working with agent-based approaches. It’s hard to imagine a higher-leverage activity right now for a lab head than spending a few afternoons getting up to speed with a system like Claude Code. 

For organizations, it’s easy to express excitement and support for AI, but the big test is how fast you can go from having a postdoc who is excited about using agentic coding tools, to the point where they're actually using those tools to write real software. It’s not just about setting up an enterprise agreement. It's about figuring out how you can support your teams, build the right guardrails, and get everything cleared out of their way so they can start executing as quickly as possible.

It’s worth noting that this isn’t easy, and may require substantial changes to things like IT governance. But I expect we will see a massive difference over the next couple of years in the output from research organizations that successfully empower their teams to use agentic tools.
