Case study | Claude Platform

GC AI powers legal workflows for 1,500 companies, saving lawyers 14 hours a week with Claude

Industry: Legal
Company size: Startup
Product: Claude Platform
Location: North America

14 hours saved per week

average time saved by in-house legal teams using GC AI

14% saved on outside counsel spend

as reported by surveyed GC AI customers

GC AI is a platform for in-house legal teams to research legal questions, review contracts, draft documents, and communicate legal guidance. More than 1,500 companies, including Zscaler, News Corp, and Nextdoor, use the platform. Claude powers the intelligence layer within GC AI’s proprietary legal workflows. These workflows combine company-specific playbooks, institutional knowledge, and a privileged setup built for in-house teams to produce research, contract summaries, issue spotting, and draft responses to internal legal questions.

With Claude, GC AI achieved:

  • 14 hours saved per week on average for in-house legal teams using the platform, based on a survey of more than 100 active customers
  • 14% reduction in outside counsel spend, allowing teams to handle more work internally
  • 21% greater accuracy on legal tasks compared to general-purpose AI tools without legal workflow structuring
  • Verifiable outputs through GC AI’s Exact Quote feature, which links conclusions directly to source text
  • Complete legal citations surfaced through integrated search, connecting analysis to specific statutes, regulations, and official guidance
  • Integration into existing workflows through a Microsoft Word plug-in and Google Drive connectivity
  • Team-level consistency through shared playbooks and company-specific review criteria, allowing legal teams to apply common standards across the legal function and the wider company

The challenge

A single lawyer supports dozens of stakeholders

In-house legal teams at midsize and enterprise companies face a persistent ratio problem: each lawyer supports dozens of internal stakeholders, all with competing deadlines. Even straightforward questions can require hours of research and writing before the lawyer can provide a useful answer. At one company, a solo lawyer using GC AI supports $8 billion in revenue.

“Before using stronger models, legal AI systems required more manual prompting and editing to reach a useful result,” said Cecilia Ziniti, Co-founder and CEO of GC AI. “The technology could assist with drafting and research, but the outputs often required significant cleanup before they were ready for use, which limited the practical value for busy legal teams. Combine that with the need to verify sources, and early AI models alone didn’t save time or yield more excellent results for most lawyers.”

GC AI set out to close that gap. “We needed models that could produce clear, structured outputs that lawyers could review quickly and integrate into their work,” Ziniti explained. “This is built on trust: trust in the process and sources, as well as minimizing hallucination and enabling the lawyers and legal teams in the loop to verify and work at their speed.”

Selecting Claude for structured reasoning

GC AI continuously evaluates leading models using real legal tasks across research questions, contract analysis, legal drafting, and structured explanations. The key measure is whether a lawyer can take the output and turn it into a final answer quickly.
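
One simple way to put a number on that measure is to record how long lawyers take to finalize each output and compare medians per task category. The sketch below assumes that approach; the function name, the model labels, and the timings are hypothetical and are not GC AI’s evaluation data or method.

```python
from collections import defaultdict
from statistics import median


def fastest_model_by_category(reviews):
    """Map each task category to the model with the lowest median time to final.

    Hypothetical helper. `reviews` holds (model, category, minutes) tuples,
    where minutes is how long a lawyer took to finalize the output.
    """
    grouped = defaultdict(lambda: defaultdict(list))
    for model, category, minutes in reviews:
        grouped[category][model].append(minutes)

    # The median keeps one unusually slow review from deciding the result.
    return {
        category: min(by_model, key=lambda m: median(by_model[m]))
        for category, by_model in grouped.items()
    }


# Made-up timings for illustration only.
SAMPLE_REVIEWS = [
    ("model_a", "contract_analysis", 12),
    ("model_a", "contract_analysis", 14),
    ("model_b", "contract_analysis", 20),
    ("model_b", "contract_analysis", 18),
    ("model_a", "drafting", 30),
    ("model_b", "drafting", 25),
]

if __name__ == "__main__":
    print(fastest_model_by_category(SAMPLE_REVIEWS))
```

Scoring per category rather than overall matters because a model can lead on one kind of task and trail on another.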

GC AI uses Claude Sonnet as its primary model for customer-facing workflows because of its balance of performance, speed, and cost, and reserves Opus for more complex reasoning tasks. “Sonnet performed well on tasks that required clear explanations and structured reasoning,” Ziniti said. “That made it easier to integrate into legal workflows where lawyers review the output, verify the reasoning, and refine the answer before sharing or actioning it internally.”
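
A default-plus-escalation split like this can be expressed as a small routing rule. The following is a minimal sketch, not GC AI’s actual logic: the task names, the document-count threshold, and the tier labels (which are not API model identifiers) are all assumptions.

```python
from dataclasses import dataclass

# Placeholder tier labels (assumption), not real API model identifiers.
DEFAULT_TIER = "sonnet"
COMPLEX_TIER = "opus"

# Hypothetical task kinds treated as complex reasoning.
COMPLEX_KINDS = {"multi_document_analysis", "cross_jurisdiction_research"}


@dataclass(frozen=True)
class LegalTask:
    kind: str
    document_count: int = 1


def select_tier(task: LegalTask, max_default_docs: int = 10) -> str:
    """Use the default tier unless the task looks complex.

    The threshold of 10 documents is an arbitrary illustrative value.
    """
    if task.kind in COMPLEX_KINDS or task.document_count > max_default_docs:
        return COMPLEX_TIER
    return DEFAULT_TIER


if __name__ == "__main__":
    print(select_tier(LegalTask("nda_review")))  # sonnet
    print(select_tier(LegalTask("nda_review", document_count=25)))  # opus
```

Keeping the faster, cheaper tier as the fallback means routine requests never pay for the larger model unless a rule explicitly escalates them.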

The team found the strongest differences in contract analysis and clause interpretation. “When identifying nuanced obligations or deviations from standard terms in agreements, Claude was more consistent in both spotting the issue and clearly explaining the reasoning behind it,” Ziniti said.

The solution

Inside GC AI, lawyers typically start by bringing a legal question, issue, contract, or document into the platform. The system routes that input through governed workflows designed for common in-house tasks: contract review, regulatory research, and internal legal guidance. Although GC AI is built on agentic infrastructure, it focuses on reliable, operational outputs rather than open-ended model interaction.

Unlike general-purpose AI tools, GC AI embeds a legal department’s institutional knowledge (approved positions, risk tolerance, preferred language, and internal guidance) into the workflows the team already uses. This keeps results consistent whether lawyers are reviewing a contract, drafting a document, or researching an issue.
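
In outline, a governed workflow might restrict input to a fixed set of task types and attach the same playbook to each request. The sketch below illustrates that idea under stated assumptions: the Playbook fields mirror the four kinds of knowledge named in the text, while the step names, the request shape, and the sample values are hypothetical.

```python
from dataclasses import asdict, dataclass

# Hypothetical step sequences for the three workflow types.
WORKFLOW_STEPS = {
    "contract_review": ("summarize", "spot_issues", "draft_redline"),
    "regulatory_research": ("search_sources", "analyze", "cite"),
    "internal_guidance": ("classify_question", "draft_response"),
}


@dataclass(frozen=True)
class Playbook:
    """Hypothetical container for a department's institutional knowledge."""

    approved_positions: tuple
    risk_tolerance: str
    preferred_language: tuple
    internal_guidance: tuple


def build_request(workflow: str, user_input: str, playbook: Playbook) -> dict:
    """Bundle input, fixed steps, and playbook; reject unknown workflows."""
    if workflow not in WORKFLOW_STEPS:
        raise ValueError(f"unsupported workflow: {workflow}")
    return {
        "steps": WORKFLOW_STEPS[workflow],
        "input": user_input,
        # Every workflow receives the same playbook contents.
        "playbook": asdict(playbook),
    }


# Made-up playbook values for illustration only.
SAMPLE_PLAYBOOK = Playbook(
    approved_positions=("mutual confidentiality",),
    risk_tolerance="low",
    preferred_language=("use 'shall' for obligations",),
    internal_guidance=("escalate uncapped liability",),
)
```

Rejecting unknown workflow types is what separates this pattern from open-ended chat: each request follows a predefined path.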

A central design principle is verifiability. GC AI’s Exact Quote feature links conclusions directly to source text, so lawyers can trace each finding to its origin. The platform also uses integrated search to surface primary and secondary legal materials, producing complete citations to specific statutes, regulations, and official guidance.
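
How Exact Quote works internally is not described here, but the underlying idea of tying a finding to source text can be sketched as a check that a quoted passage really appears in the document. This example assumes a simple whitespace-tolerant literal match; the function name and the sample clause are hypothetical.

```python
import re
from typing import Optional, Tuple


def locate_quote(quote: str, source: str) -> Optional[Tuple[int, int]]:
    """Return (start, end) offsets of `quote` in `source`, or None if absent.

    Hypothetical helper. Wording and case must match exactly; only the
    whitespace between words (such as line wraps) may differ.
    """
    words = quote.split()
    if not words:
        return None
    # Escape each word so punctuation is literal, then allow any whitespace run.
    pattern = r"\s+".join(re.escape(word) for word in words)
    match = re.search(pattern, source)
    return match.span() if match else None


# Made-up contract clause, wrapped across two lines.
CLAUSE = "Either party may terminate this Agreement\nupon thirty (30) days' notice."

if __name__ == "__main__":
    span = locate_quote("this Agreement upon thirty (30) days", CLAUSE)
    if span:
        print(CLAUSE[span[0]:span[1]])
    # A paraphrase is not a quote, so it is not found.
    print(locate_quote("upon 30 days", CLAUSE))  # None
```

The returned offsets could drive a highlight in the source document. A match only confirms that the words exist; whether they support the conclusion remains the lawyer’s call.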

“Many of our users are working with dozens of documents exceeding 100,000 tokens each, quickly filling available context windows,” Ziniti noted. To handle this, GC AI built a proprietary knowledge management system that ensures relevant documents, sections, and metadata are available at the right time for each attorney’s workflow. This system manages the complexity of large document sets across matters, something that requires purpose-built infrastructure beyond what a general-purpose model can provide out of the box.
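
To see the scale, two dozen documents at 100,000 tokens each already total 2.4 million tokens, so only selected sections can be sent to the model at once. GC AI’s system is proprietary; the sketch below shows just one generic technique, greedy selection by relevance under a token budget. The Section fields, scores, token counts, and budget are assumptions.

```python
from dataclasses import dataclass


@dataclass(frozen=True)
class Section:
    """Hypothetical document section with a precomputed relevance score."""

    doc_id: str
    heading: str
    tokens: int
    relevance: float


def pack_context(sections, budget):
    """Greedily keep the most relevant sections that fit within `budget` tokens."""
    chosen, used = [], 0
    for section in sorted(sections, key=lambda s: s.relevance, reverse=True):
        # Skip a section that would overflow; a smaller one may still fit.
        if used + section.tokens <= budget:
            chosen.append(section)
            used += section.tokens
    return chosen


# Made-up sections for illustration only.
SAMPLE_SECTIONS = [
    Section("msa", "Indemnification", 6_000, 0.9),
    Section("msa", "Definitions", 5_000, 0.7),
    Section("dpa", "Breach notice", 3_000, 0.6),
]

if __name__ == "__main__":
    picked = pack_context(SAMPLE_SECTIONS, budget=10_000)
    print([s.heading for s in picked])  # ['Indemnification', 'Breach notice']
```

Greedy packing is simple but not guaranteed optimal, and it ignores dependencies between sections: here it drops the definitions that an indemnification clause may rely on.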

In addition to the web interface, GC AI integrates into the tools lawyers already use, including Microsoft Word and Google Drive, with a consistent intelligence layer that carries the lawyer’s company-specific context, playbooks, and prior work product across every surface. Lawyers review the output, check the reasoning, and confirm the relevant legal sources before finalizing advice or documents.

“We can deliver legal AI workflows that lawyers actually use every day,” Ziniti said. “Instead of treating AI as a separate experiment, GC AI embeds it directly into the way in-house lawyers complete their work.”

“When identifying deviations from standard terms, Claude was more consistent in both spotting the issue and clearly explaining the reasoning.”
Cecilia Ziniti, Co-founder and CEO

The outcome

Faster, higher-quality, cited first drafts and more time for judgment

In a structured survey of more than 100 active GC AI customers, in-house legal teams reported saving an average of 14 hours per week. That recovered time shifts how lawyers spend their days. “GC AI becomes their first stop when they encounter a legal question,” Ziniti said. “Instead of starting with open-ended research or outside counsel calls, they begin by analyzing the issue in GC AI and then decide how to proceed.”

The same survey found a 14% reduction in outside counsel spend and 21% greater accuracy on legal tasks compared to general-purpose AI tools without legal workflow structuring.

“Our legal team supports a global sales organization closing deals across dozens of countries,” Ziniti said. “Before GC AI, a single NDA redline cycle could take half a day between research, markup, and internal review. Now our attorneys run contracts through GC AI with our playbook loaded, and they get a first-pass redline with cited reasoning in minutes. We’ve been able to absorb a 30% increase in deal volume without adding costs to the legal team.”

Looking ahead

GC AI’s architecture now supports coordinated multi-agent workflows, with specialized agents handling different parts of a task: retrieving relevant statutes, analyzing documents, and synthesizing findings into structured legal analysis.
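
One plausible way to coordinate those three roles is a fan-out/fan-in pattern, sketched below. It assumes retrieval and document analysis are independent and can run concurrently; the agent functions are hypothetical stubs standing in for model and search calls, and the authority name is a placeholder rather than a real citation.

```python
import asyncio


async def retrieve_statutes(question: str) -> list:
    """Stub agent (hypothetical): a real one would query a legal search index."""
    return [f"placeholder authority for: {question}"]


async def analyze_document(document: str) -> list:
    """Stub agent (hypothetical): flags lines containing the word 'shall'."""
    return [line for line in document.splitlines() if "shall" in line.split()]


async def synthesize(question: str, authorities: list, findings: list) -> dict:
    """Stub agent (hypothetical): merges both results into one structure."""
    return {"question": question, "authorities": authorities, "findings": findings}


async def run_workflow(question: str, document: str) -> dict:
    # Fan out: gather schedules both agents and returns results in call order.
    authorities, findings = await asyncio.gather(
        retrieve_statutes(question),
        analyze_document(document),
    )
    # Fan in: synthesis starts only after both results are available.
    return await synthesize(question, authorities, findings)


# Made-up contract text for illustration only.
SAMPLE_DOC = "Vendor shall notify Customer.\nThis is a recital."

if __name__ == "__main__":
    print(asyncio.run(run_workflow("breach notice duties", SAMPLE_DOC)))
```

Returning authorities and findings as separate fields keeps each agent’s contribution visible to the reviewing lawyer.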

As Claude’s capabilities advance, GC AI continues to turn those improvements into deeper, more specialized legal workflows that a horizontal AI tool cannot replicate. “Our roadmap is focused on making the legal function operate at the speed of the business and driving more agency across all a company’s legal needs,” Ziniti said. “That means proactive legal operations and more strategic impact.”

“We needed models that could produce clear, structured outputs that lawyers could review quickly and integrate.”
Cecilia Ziniti, Co-founder and CEO