Genspark is an AI workspace for non-technical knowledge workers, where one prompt produces slides, spreadsheets, documents, design posters, or websites. The product is built around the Super Agent, which uses Claude to coordinate more than 150 specialized tools in response to whatever a user asks for.
With Claude, Genspark:
- Surpassed $250 million in annual recurring revenue after pivoting to the Super Agent in early 2025
- Orchestrates 150+ specialized tools end-to-end with its Super Agent architecture
- Creates AI slides, spreadsheets, and documents driven by Claude’s coding capability
- Built an internal engineering culture where 100% of code is written by AI
The challenge

A rigid workflow that couldn’t keep up
Genspark launched out of stealth in mid-2024 as an AI search product, then steadily expanded into parallel search and asynchronous deep research that would email users a finished analysis after running for several minutes. “If we positioned the product as search, it needed to return to the user in one second, or at most ten seconds,” said Kay Zhu, co-founder and CTO at Genspark. “Ten seconds was too short for the system to do meaningful work.”
The team kept expanding the runtime, first to parallel queries and then to background workflows that ran for minutes, because each expansion let them tackle harder problems for users. One paying user spent a week with a traditional search engine comparing credit cards against a long list of personal criteria, then handed the same question to Genspark’s asynchronous agent and reached the same conclusion in 15 minutes.
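
The two expansions, parallel queries and background delivery, can be sketched in a few lines. This is a minimal illustration of the general pattern, not Genspark’s code: `search`, `research`, `submit`, and the `outbox` list (standing in for email) are all hypothetical.

```python
from concurrent.futures import Future, ThreadPoolExecutor
from typing import Callable


def search(query: str) -> str:
    """Hypothetical stand-in for a real search backend."""
    return f"results for {query}"


def research(question: str, subqueries: list[str]) -> str:
    """Run all subqueries in parallel and join the findings in input order."""
    with ThreadPoolExecutor(max_workers=4) as pool:
        findings = list(pool.map(search, subqueries))
    return f"{question}: " + "; ".join(findings)


def submit(background: ThreadPoolExecutor, question: str,
           subqueries: list[str], notify: Callable[[str], None]) -> Future:
    """Queue the job and return at once; `notify` fires when it finishes."""
    def job() -> str:
        report = research(question, subqueries)
        notify(report)  # assumption: a real system would send an email here
        return report
    return background.submit(job)


outbox: list[str] = []  # hypothetical stand-in for the user's inbox
with ThreadPoolExecutor(max_workers=1) as background:
    future = submit(background, "best card",
                    ["annual fee", "travel rewards"], outbox.append)
# Leaving the `with` block waits for the queued job to complete.
print(outbox[0])  # best card: results for annual fee; results for travel rewards
```

Because the caller gets control back as soon as the job is queued, the work is no longer bound by a ten-second response window.
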
The architecture underneath, though, was a directed graph of predefined workflow nodes, and that design was hitting a ceiling. “It was too rigid,” Zhu said. “It often broke on edge cases.” Across the industry, user satisfaction with search has hovered around 80% for a decade, Zhu noted, no matter how much the underlying systems improve. Users adapt: as the system handles more, they ask harder questions, and the satisfaction rate stays flat. Genspark was seeing the same pattern. Simple questions ran through too many steps. Hard questions hit walls the workflow didn’t know how to route around. The system that had taken Genspark to millions of users could no longer go where users wanted to go.
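
A toy workflow graph shows both failure modes. The node names, the edge table, and the one-entry index are hypothetical; the sketch only assumes that every transition has to be written down in advance.

```python
from typing import Callable, Optional

State = dict[str, str]
INDEX = {"capital of france": "Paris"}  # hypothetical document index


def rewrite(state: State) -> str:
    state["query"] = state["query"].strip().lower()
    return "ok"


def search(state: State) -> str:
    if state["query"] not in INDEX:
        return "empty"  # an outcome the graph's author did not plan for
    state["docs"] = INDEX[state["query"]]
    return "found"


def summarize(state: State) -> str:
    state["answer"] = f"Answer: {state['docs']}"
    return "done"


# Hypothetical nodes and edges; (node, outcome) maps to the next node.
NODES: dict[str, Callable[[State], str]] = {
    "rewrite": rewrite, "search": search, "summarize": summarize,
}
EDGES: dict[tuple[str, str], Optional[str]] = {
    ("rewrite", "ok"): "search",
    ("search", "found"): "summarize",
    ("summarize", "done"): None,  # None marks the end of the workflow
}


def run(query: str) -> tuple[str, list[str]]:
    """Walk the fixed graph, returning the answer and the nodes visited."""
    state: State = {"query": query}
    node: Optional[str] = "rewrite"
    path: list[str] = []
    while node is not None:
        path.append(node)
        outcome = NODES[node](state)
        if (node, outcome) not in EDGES:
            raise RuntimeError(f"no edge for {node} -> {outcome}")
        node = EDGES[(node, outcome)]
    return state["answer"], path


print(run("Capital of France"))  # even a trivial query visits every node
try:
    run("best card for frequent flyers")
except RuntimeError as err:
    print(err)  # no edge for search -> empty
```

Each new edge case needs a new hand-written edge, so the graph only covers the questions its authors anticipated.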

The solution

An agent loop that finally worked
The ReAct-style agentic loop, in which a model decides each next step rather than following a fixed plan, had been on Zhu’s mind since 2023. “The idea is very elegant,” he said. “If the model is powerful enough, it should be able to know when to call which tool and when to stop.” He tested it against every new frontier model that came out, roughly every three months, for two years. The failures were always the same: the model fell into infinite loops, hit the same error repeatedly, or failed to recognize when it had enough information to stop.
In early 2025, Zhu tried again at home with Claude Sonnet 3.7, the newest Claude release at the time. “To my surprise, it was very intelligent,” he explained. “It knew when to stop and knew which tools to call. When some tool returned an error message, it would know what alternative way to try.” That recovery behavior was the missing piece. Genspark rewrote the product around it.
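
A minimal sketch of a ReAct-style loop shows why the model’s judgment matters so much. The tools are hypothetical, and `scripted_model` is a hard-coded stand-in for a real model call; none of this is Genspark’s implementation. The loop has no plan of its own: it executes whatever the model chooses and feeds results, including errors, back as observations.

```python
from dataclasses import dataclass
from typing import Callable


@dataclass(frozen=True)
class Action:
    thought: str  # the model's reasoning for this step
    tool: str     # a tool name, or "finish" to stop
    arg: str      # tool input, or the final answer


class ToolError(Exception):
    """Raised by a tool that cannot complete its call."""


def primary_search(query: str) -> str:  # hypothetical tool that fails
    raise ToolError("rate limited")


def backup_search(query: str) -> str:  # hypothetical alternative tool
    return f"3 documents about {query}"


TOOLS = {"primary_search": primary_search, "backup_search": backup_search}
History = list[tuple[Action, str]]


def scripted_model(task: str, history: History) -> Action:
    """Assumption: hard-coded choices that imitate a capable model."""
    if not history:
        return Action("Start with the main tool.", "primary_search", task)
    _, observation = history[-1]
    if observation.startswith("ERROR"):
        return Action("That failed; try another.", "backup_search", task)
    return Action("Enough information.", "finish", f"Summary of {observation}")


def run_agent(task: str, model: Callable[[str, History], Action],
              max_steps: int = 10) -> tuple[str, History]:
    history: History = []
    for _ in range(max_steps):  # the cap bounds a model that never stops
        action = model(task, history)
        if action.tool == "finish":
            return action.arg, history
        tool = TOOLS.get(action.tool)
        try:
            if tool is None:
                raise ToolError(f"unknown tool {action.tool}")
            observation = tool(action.arg)
        except ToolError as err:
            observation = f"ERROR: {err}"  # the error becomes model input
        history.append((action, observation))
    raise RuntimeError("step budget exhausted")


answer, trace = run_agent("credit cards", scripted_model)
print(answer)  # Summary of 3 documents about credit cards
```

A model that keeps calling the failing tool would simply exhaust the step budget. The cap limits the damage, but only the model’s choices can turn an error into a finished task.
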
The Super Agent that launched in early 2025 is model-agnostic by design, with different frontier models doing different jobs. Claude plays two central roles. The first is the agent loop itself: at each step in a task, Claude decides which of the 150+ available tools to call next, when to gather more information, when to backtrack, and when to summarize and return a result. For the most demanding planning problems, Genspark fans out to multiple frontier models in parallel and uses Claude to reconcile their plans into one. The second is code generation. Behind the AI slides, AI spreadsheets, and AI documents that users see, Claude generates the code that produces the final artifact.
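
The fan-out-and-reconcile step might look roughly like this sketch. The three planners are hypothetical stand-ins for different frontier models. Where Genspark uses Claude to reconcile the plans, the example swaps in a simple heuristic (ordering steps by their average position) so that it runs offline.

```python
import asyncio
from statistics import mean

Plan = list[str]


# Hypothetical planners; each would call a different model in practice.
async def planner_a(task: str) -> Plan:
    return ["research market", "draft outline", "build slides"]


async def planner_b(task: str) -> Plan:
    return ["research market", "collect financials", "build slides"]


async def planner_c(task: str) -> Plan:
    raise TimeoutError("provider did not respond")


def reconcile(plans: list[Plan]) -> Plan:
    """Assumed heuristic replacing the model: take the union of all steps
    and sort by each step's mean index across the plans that contain it."""
    positions: dict[str, list[int]] = {}
    for plan in plans:
        for index, step in enumerate(plan):
            positions.setdefault(step, []).append(index)
    return sorted(positions, key=lambda step: mean(positions[step]))


async def plan_task(task: str) -> Plan:
    planners = (planner_a, planner_b, planner_c)
    # return_exceptions=True keeps one failed planner from sinking the rest.
    results = await asyncio.gather(
        *(planner(task) for planner in planners), return_exceptions=True
    )
    plans = [r for r in results if not isinstance(r, BaseException)]
    if not plans:
        raise RuntimeError("every planner failed")
    return reconcile(plans)


merged = asyncio.run(plan_task("investor pitch deck"))
print(merged)
# ['research market', 'draft outline', 'collect financials', 'build slides']
```

The heuristic only merges steps whose text matches exactly. A model in that role can also recognize paraphrased duplicates and resolve plans that contradict each other.
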
“The old way was running on a rail,” Zhu said of the original architecture. “If everything goes well, the train runs very fast. But if something goes wrong, the train gets flipped. The Super Agent is more like an experienced driver with a GPS and a goal in mind. It will try every means to reach the goal, and if there are detours or obstacles in between, it will find a way out.”
That shift, from architecture as constraint to architecture as adaptive runtime, changes what a startup competes on. “Nobody really has a moat anymore,” Zhu said. “The moat is execution speed.” That belief shapes how Genspark operates internally. Roughly 50 engineers produce all of the company’s code through AI tools. Some have built what they call a “lights-out factory” where issue creation, pull request composition, code review, merging, and testing all run automatically. Zhu personally writes code in Claude Code’s plan mode. “It’s like talking to a very experienced software engineer, someone who’s super intelligent and knows the codebase really well,” he said.
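
The control flow of a lights-out factory can be sketched as an unattended pipeline over those five stages. Every function here is a hypothetical stub for an AI agent or CI job.

```python
from typing import Optional


def create_issue(signal: str) -> str:  # hypothetical triage agent
    return f"Issue: {signal}"


def compose_pr(issue: str, feedback: list[str]) -> str:  # hypothetical coding agent
    return f"patch for {issue}" + (" with tests" if feedback else "")


def review(patch: str) -> Optional[str]:  # hypothetical review agent
    """Return None to approve, or a comment requesting changes."""
    return None if "with tests" in patch else "please add tests"


def run_tests(patch: str) -> bool:  # hypothetical CI job
    return "with tests" in patch


def lights_out(signal: str) -> list[str]:
    """Drive one change from issue to tested merge, logging each stage."""
    log = ["issue"]
    issue = create_issue(signal)
    feedback: list[str] = []
    while True:
        patch = compose_pr(issue, feedback)
        log.append("pr")
        comment = review(patch)
        if comment is not None:
            log.append("review:rejected")
            feedback.append(comment)  # the next attempt sees the comment
            continue
        log += ["review:approved", "merge"]
        log.append("test:passed" if run_tests(patch) else "test:failed")
        return log


events = lights_out("export button crashes")
print(events)
```
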
The outcome

From experiment to $250M ARR
The Super Agent helped Genspark grow past $200 million in annualized revenue. The feedback the team hears most from users, Zhu said, is from people who realize “other AI tools just chat. Genspark actually works.” With a team of roughly 50 engineers, the company has been shipping major versions of AI Workspace on a roughly two-month cadence, with 3.0 the most recent release, and 4.0 already in planning.
Users invented use cases nobody at Genspark had planned for. A New York real estate analyst now produces investor pitch decks in hours, work that used to take weeks of multi-person research, and has started winning contracts away from larger firms. Japanese seafood industry CEOs use Genspark to analyze domestic demand and source new leads. One customer used Genspark’s agent to resign from a job he found too uncomfortable to quit in person.
Where Zhu sees model capability heading in 2026 shapes what Genspark is building next: effectively infinite context built through scaffolding around the model, long-horizon agents that can run for hours or days on complex tasks instead of minutes, and orchestration models capable of driving fleets of sub-agents in parallel. Genspark has internal experiments running against each.
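
One common way to scaffold long context is compaction: keep recent steps verbatim, fold older ones into a bounded summary, and archive the originals for later lookup. This sketch assumes that approach for illustration; Genspark has not said its experiments work this way. Word counts stand in for tokens, and `summarize` is a hypothetical placeholder for a model call.

```python
def summarize(summary: str, message: str, limit: int = 6) -> str:
    """Hypothetical summarizer: append the message's first two words,
    then keep only the last `limit` words so the summary stays bounded."""
    words = summary.split() + message.split()[:2]
    return " ".join(words[-limit:])


class Context:
    def __init__(self, budget: int) -> None:
        self.budget = budget          # assumption: measured in words
        self.summary = ""             # compressed view of evicted messages
        self.recent: list[str] = []   # verbatim messages the model sees
        self.archive: list[str] = []  # full text kept outside the window

    def size(self) -> int:
        return sum(len(m.split()) for m in [self.summary, *self.recent])

    def add(self, message: str) -> None:
        self.recent.append(message)
        # Evict the oldest messages until the window fits the budget,
        # always keeping at least the newest one.
        while self.size() > self.budget and len(self.recent) > 1:
            oldest = self.recent.pop(0)
            self.archive.append(oldest)
            self.summary = summarize(self.summary, oldest)

    def recall(self, keyword: str) -> list[str]:
        """Look up evicted messages that contain the exact word."""
        return [m for m in self.archive if keyword in m.split()]


ctx = Context(budget=20)
for step in range(100):
    ctx.add(f"step {step} found item-{step}")

print(ctx.size())            # 18
print(ctx.recall("item-3"))  # ['step 3 found item-3']
```

The window stays within its budget over all 100 steps, while evicted details remain reachable on demand.
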
Genspark spells out the bet on a billboard along US-101 in San Francisco: a three-day work week. The premise is that AI can handle the busywork (aligning slide bullets, building pivot tables, formatting documents) so people can spend their time on what they actually value. “We want to bring the Claude Code experience that software engineers have to all white-collar workers,” Zhu said. “The model is so intelligent right now. The distribution is super uneven. Some people experience the latest capability and their lives change totally. A lot of people haven’t experienced that yet. We want to accelerate that transition.”
