GitLab, the most comprehensive DevSecOps platform, uses Claude to power AI features across software development, deployment, and security. With Claude, GitLab delivers new AI capabilities while maintaining the stability and security its customers demand.
- Several Claude-powered features are implemented across the platform
- Claude delivers accurate, context-aware code generation for users
- Claude accelerates development and deployment of AI features for GitLab’s engineering team
Balancing innovation with stability in DevSecOps
GitLab’s AI-powered platform helps companies manage the entire software development lifecycle. With security and speed at the core of its value proposition, GitLab needed to balance AI’s potential with a privacy-first approach to embedding AI capabilities across the platform.
“Our mission is to enable everyone to contribute to and co-create the software that powers our world,” says Taylor McCaslin, Group Manager of Product, Data Science AI/ML at GitLab. “That’s a major undertaking we do not take lightly.”
As GitLab began integrating generative AI, it recognized that collaborating with an AI company like Anthropic would be the most effective way to bring the technology into its platform. GitLab Principal Engineer Jessie Young explains, “As a company that specializes in APIs, we wanted to weave AI into various features without reinventing the wheel. Partnering with Anthropic allowed us to access powerful and easy-to-use AI models that could seamlessly integrate with our platform.”
Implementing a multi-model approach with Claude
GitLab hit its stride when more advanced AI models became available. The company has now integrated AI throughout its platform, with features for code generation, interactive chat, planning summarization, and vulnerability explanation and remediation. To make sure it uses the best tool for each task, GitLab created a model evaluation team that assesses new vendors and new model versions.
“Since we have AI-powered use cases across the entire software development lifecycle, we need an approach that enables us to choose the right model for the right use case. This makes the Claude model family approach a huge advantage for our team,” says McCaslin.
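Choosing the right model for each use case can be pictured as a small routing rule driven by evaluation results. The following is a minimal sketch, not GitLab’s implementation. The model names, costs, scores, quality threshold, and the "cheapest model that passes" policy are all hypothetical placeholders; only the four use cases come from the features described here.

```python
from dataclasses import dataclass


@dataclass(frozen=True)
class Candidate:
    """A hypothetical model plus its evaluation results."""
    name: str
    relative_cost: float      # assumed unit: cost relative to the smallest model
    scores: dict[str, float]  # use case -> evaluation score in [0, 1]


def pick_model(use_case: str, candidates: list[Candidate], min_score: float) -> Candidate:
    """Return the cheapest model meeting min_score, else the best-scoring one."""
    evaluated = [c for c in candidates if use_case in c.scores]
    if not evaluated:
        raise ValueError(f"no model has been evaluated for {use_case!r}")
    passing = [c for c in evaluated if c.scores[use_case] >= min_score]
    if passing:
        return min(passing, key=lambda c: c.relative_cost)
    # No model clears the bar, so fall back to the highest score.
    return max(evaluated, key=lambda c: c.scores[use_case])


# Placeholder names and numbers for illustration only; not real benchmark data.
CANDIDATES = [
    Candidate("small-model", 1.0,
              {"code": 0.62, "chat": 0.81, "planning": 0.88, "vulnerability": 0.55}),
    Candidate("medium-model", 3.0,
              {"code": 0.84, "chat": 0.86, "planning": 0.90, "vulnerability": 0.74}),
    Candidate("large-model", 10.0,
              {"code": 0.91, "chat": 0.88, "planning": 0.91, "vulnerability": 0.79}),
]

# Build a use case -> model name table with an assumed threshold of 0.80.
routing = {
    use_case: pick_model(use_case, CANDIDATES, min_score=0.80).name
    for use_case in ("code", "chat", "planning", "vulnerability")
}
print(routing)
```

In a setup like this, assessing a new vendor or model version means adding one more candidate and recomputing the table, while the features that consume the table stay unchanged.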
GitLab chose Claude 3 models to power its GitLab Duo AI features because of their performance and fully featured developer experience. “We see consistently strong performance from Claude 3 models for thoughtful, holistic, and contextualized code generation and other software development-related tasks,” McCaslin notes, attributing this partly to Claude’s long context window.
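One way to see why a long context window can help code generation is to count how much surrounding code fits in a single prompt. This is a rough sketch under stated assumptions, not how GitLab Duo builds its prompts. The file names, token budgets, helper functions, and the four-characters-per-token estimate are all hypothetical.

```python
def estimate_tokens(text: str) -> int:
    """Crude assumption: about four characters per token. Real tokenizers differ."""
    return max(1, len(text) // 4)


def build_prompt(task: str, files: list[tuple[str, str]], budget: int) -> tuple[str, list[str]]:
    """Greedily add files (most relevant first) while the estimate stays within budget."""
    parts: list[str] = []
    included: list[str] = []
    used = estimate_tokens(task)  # reserve room for the task itself
    for path, source in files:
        block = f"### {path}\n{source}\n"
        cost = estimate_tokens(block)
        if used + cost > budget:
            continue  # skip this file; a smaller one later may still fit
        parts.append(block)
        included.append(path)
        used += cost
    return "".join(parts) + task, included


# Hypothetical repository files; repeated characters stand in for source code.
FILES = [
    ("app/billing.py", "x" * 400),
    ("app/models.py", "y" * 400),
    ("tests/test_billing.py", "z" * 400),
]
TASK = "Add a refund function."

_, short_context = build_prompt(TASK, FILES, budget=150)
_, long_context = build_prompt(TASK, FILES, budget=1000)
print(short_context)  # only the first file fits
print(long_context)   # all three files fit
```

With the larger budget, the model would see the related data models and tests alongside the file being edited, which is the kind of context that can make generated code fit the existing project.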

Empowering engineers and ensuring reliability
Anthropic’s intuitive developer tools have enabled GitLab’s team to build AI-powered features efficiently.
“The tooling Anthropic provides us is approachable for somebody who doesn’t have a machine learning background,” says Young. “Anthropic’s developer tools and docs enable us to have dozens of people with more traditional software engineering backgrounds work on AI features.”
GitLab values Anthropic’s commitment to transparency and privacy in a rapidly evolving AI landscape. That commitment makes Anthropic a reliable partner, which is essential as GitLab works to deliver stable, secure software development tools to its customers.
Anthropic shares our values of privacy and transparency and are straightforward to work with. That’s especially important for us as an enterprise organization that builds reliable software.
— Taylor McCaslin, Group Manager of Product, Data Science AI/ML
Looking to an AI-powered future
As GitLab continues to evolve its platform, the company is well positioned to lead in AI-driven DevSecOps. With Claude powering key Duo features and providing a foundation for future use cases, GitLab can focus on delivering cutting-edge capabilities that its customers can rely on.
In Claude, GitLab has found foundation models that provide powerful AI capabilities and align with its commitment to stability and security in software development.
