Case study | Claude Enterprise

GitLab enhances productivity with Claude

Industry: Software
Company size: Medium
Product: Claude Enterprise
Location: North America

98% satisfaction reported by GitLab team members

25-50% productivity gains across teams

GitLab, the leading AI-powered DevSecOps platform, adopted Claude for Work to empower teams to create high-quality content, gain deeper data insights, and accelerate sales cycles. During an initial pilot program, GitLab saw the following gains from incorporating Claude into key workflows:

  • 98% of GitLab team members surveyed reported being satisfied or very satisfied with Claude for Work
  • 25-50% productivity gains
  • Significant time savings in RFP responses and content generation
  • Improved collaboration and skill sharing across teams
  • Team members more likely to take on complex tasks

Empowering teams across GitLab with Claude

GitLab saw AI's potential to transform both its product offerings, through the Anthropic API, and its internal processes, through the Claude Enterprise plan.

Taylor McCaslin, product lead for AI and ML tech at GitLab, is focused on putting Claude's AI capabilities in the hands of team members across departments, from engineering to marketing. McCaslin says, "By using the same Claude models internally that we offer externally, we're better able to build AI solutions that we trust and use ourselves."

Choosing Claude

GitLab was impressed with Anthropic's commitment to data privacy and user protections. "We agree with Anthropic's focus on alignment, trust, and safety; that all felt incredibly aligned and ready for business at scale," McCaslin notes.

After first integrating Anthropic's API to add Claude to its product offerings, GitLab has steadily expanded its use of Claude across the organization. The company recently adopted Claude for Work, bringing AI capabilities to GitLab team members across a variety of internal functions. Features like single sign-on (SSO) have greatly streamlined this rollout, making it easier and more secure to control team member access to Claude.

Claude's advanced capabilities and human-like communication style influenced GitLab's decision to adopt the Claude Enterprise plan. One of Claude's key advantages is its expanded context window, which allows for more natural and context-aware conversations. McCaslin emphasizes, "It's a game-changer. I can have extensive conversations with Claude while maintaining the context of the entire chat."

Streamlining workflows across departments

GitLab has discovered a wide range of use cases for Claude across departments, improving how teams work and collaborate. As McCaslin shares, "We are finding endless use cases for Claude. It's the most utilized new tool I've seen."

GitLab team members reported using Claude for Work for tasks including writing, brainstorming, research, and problem-solving. These tasks support more specific workflows across the organization:

  • RFP responses: The sales team uses Claude to quickly generate and customize responses to RFPs, saving significant time on repetitive tasks.
  • Content creation and translation: The marketing team uses Claude to efficiently generate and translate content.
  • Documentation: Technical writers use Claude to rewrite and improve documentation, ensuring consistency and clarity.
  • Internal tool development: Developers use Claude to create small applications and scripts, introducing new automation into their workflows.
  • Data analysis: Teams upload reports and use Claude to ask questions and gain insights from the data.

Transformative impact and productivity gains

The impact of Claude extends beyond individual use cases, fostering a culture of efficiency, empowerment, and collaboration. "Everyone who uses Claude emphasizes that it enhances productivity. That is consistent across the board," says McCaslin.

GitLab team members are taking on more complex tasks, using Claude as an extension of their capabilities. McCaslin shares, "Claude offers our team members a tool that feels like an extension of their work and expertise, allowing us to take on more complex tasks and deliver greater impact while ensuring GitLab's IP remains private and protected."

The ability to share specific chats has also fostered a collaborative environment around AI use. Team members are eager to share their experiences and discoveries with their colleagues. "There's a variety of people sharing links to chats to show the cool things they've done. The collaboration aspect is very powerful," McCaslin notes.

Looking to the future

GitLab is eager to integrate Claude more deeply into its products through the Anthropic API and to drive adoption of Claude internally, spurring innovation and adding value for customers and team members alike.

McCaslin sees the partnership between GitLab and Anthropic as a key driver of this future. "We continue to be impressed," McCaslin says. "Anthropic is a leader on the model development front, particularly at the speed of releasing models. The models are constantly getting better, faster, and cheaper. Together, we're not just adapting to the AI revolution - we're leading it."
