Case study | Claude Platform

Grab scales personalized merchant support across Southeast Asia with Claude

Industry: Ecommerce
Company size: Medium
Product: Claude Platform
Location: Asia Pacific

5.7pp increase in merchant issue resolution rate

25% reduction in negative merchant sentiment

Grab, Southeast Asia’s leading super-app, uses Claude to democratize business consulting for millions of merchant partners. With its Merchant AI Assistant, Grab gives businesses and everyday entrepreneurs access to the kind of expert guidance traditionally available only to large enterprises.

Key results with Claude:

  • 5.7 percentage point increase in resolution rate
  • 8% growth in inbound merchant conversations
  • 25% reduction in negative sentiment
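These results appear to mix two units: the resolution rate moves in percentage points (an absolute difference), while the other two figures read as relative percentages. A minimal sketch of the distinction follows. The baseline rates are hypothetical, since no baselines are given here, and treating the 25% figure as a relative change is an assumption.

```python
def point_change(before: float, after: float) -> float:
    """Absolute difference between two rates given in percent (percentage points)."""
    return after - before


def relative_change(before: float, after: float) -> float:
    """Difference expressed as a percentage of the starting value."""
    return (after - before) / before * 100


# Hypothetical baseline: resolution rate rises from 60.0% to 65.7%.
print(f"{point_change(60.0, 65.7):.1f} pp")   # 5.7 pp
print(f"{relative_change(60.0, 65.7):.1f}%")  # 9.5%

# Hypothetical baseline: negative sentiment falls from 20% to 15% of conversations.
print(f"{point_change(20.0, 15.0):.1f} pp")   # -5.0 pp
print(f"{relative_change(20.0, 15.0):.1f}%")  # -25.0%
```

The same movement can look quite different in each unit, so the two kinds of figures are not directly comparable without the baseline.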

The challenge of scaling personalized merchant support

Grab serves over 44 million monthly transacting users across mobility, deliveries, and financial services. Its merchant network spans multiple countries and ranges from small vendors to large retail chains, each with unique needs.

“One of our challenges stems from our rapid growth and extensive merchant network across Southeast Asia. We identified a crucial need: providing consistent, high-quality support to our merchant partners at scale,” said Chris Collard, Product Manager at Grab.

Traditional support models couldn’t serve this diverse merchant base efficiently while still offering the personalized advice that drives success. Small merchants needed different support than more established ones, yet both deserved the same quality of assistance. Grab’s challenge was to democratize enterprise-level account management: making high-quality business recommendations available to every merchant partner, regardless of size, at any time of day, across the region’s diverse markets and languages.

Choosing Claude for performance and partnership

Grab evaluated multiple AI models, rigorously testing both their technical capabilities and their real-world business impact. The team tracked each model’s performance on merchant engagement and retention and interviewed merchant partners to understand their experiences.

“We ran evaluations focused on our GrabMerchant AI Assistant use case, and Claude models demonstrated the best performance for our requirements,” Collard explained. Claude’s ability to maintain an authentic, empathetic, human tone with Grab’s wide range of users was especially important.
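A use-case-focused evaluation generally runs every candidate model over the same merchant questions and ranks them on a shared score. The sketch below shows that general shape, not Grab’s evaluation framework. The test cases, the keyword-coverage scorer, and the two stub models are all hypothetical.

```python
from statistics import mean
from typing import Callable

# Hypothetical test cases: a merchant question and the topics a good reply should cover.
CASES = [
    {"question": "My orders dropped this week. What can I do?", "topics": ["promotion"]},
    {"question": "How do I make my menu more appealing?", "topics": ["photo"]},
]


def coverage(reply: str, topics: list[str]) -> float:
    """Hypothetical scorer: fraction of expected topics mentioned in the reply."""
    return sum(topic in reply.lower() for topic in topics) / len(topics)


def rank(models: dict[str, Callable[[str], str]]) -> list[tuple[str, float]]:
    """Average each model's score over the same cases and sort best first."""
    scores = {
        name: mean(coverage(ask(case["question"]), case["topics"]) for case in CASES)
        for name, ask in models.items()
    }
    return sorted(scores.items(), key=lambda pair: pair[1], reverse=True)


# Hypothetical stubs with fixed replies, standing in for real model calls.
candidates = {
    "model_a": lambda q: "Try a lunch promotion and add a photo to each dish.",
    "model_b": lambda q: "Add a photo to each dish.",
}

ranking = rank(candidates)
print(ranking)  # [('model_a', 1.0), ('model_b', 0.5)]
```

Keyword matching cannot capture qualities such as an empathetic tone, which is one reason to pair automated scores with engagement metrics and merchant interviews.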

Beyond performance, Grab valued Anthropic’s approach to problem-solving. The collaboration went further than licensing technology, extending to architectural support and shared evaluation frameworks. Collard added, “Anthropic works alongside our teams to solve business challenges, making them a true strategic collaborator in our AI journey.”

How Claude creates a 24/7 business advisor

Claude powers the conversational heart of Grab’s Merchant AI Assistant, processing merchant-specific data to deliver recommendations tailored to each business. The Assistant operates across Grab’s eight regional markets, handling multiple languages with consistent quality.
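One common way to personalize replies like this is to place merchant data and the preferred language in the system prompt of each request. The following is a minimal sketch under that assumption, not Grab’s implementation. The request keys (model, max_tokens, system, messages) follow Anthropic’s Messages API, while the merchant fields, the prompt wording, and the model ID placeholder are hypothetical.

```python
import json


def build_request(merchant: dict, question: str) -> dict:
    """Assemble a Messages API request body grounded in one merchant's data."""
    # Hypothetical prompt wording: role, reply language, then the merchant's data.
    system = (
        "You are a business advisor for a merchant on a delivery platform. "
        f"Reply in {merchant['language']}. "
        "Base your advice only on the merchant data below.\n"
        # ensure_ascii=False keeps non-Latin text readable in the prompt.
        + json.dumps(merchant["data"], ensure_ascii=False)
    )
    return {
        "model": "<claude-model-id>",  # placeholder, not a real model ID
        "max_tokens": 1024,
        "system": system,
        "messages": [{"role": "user", "content": question}],
    }


# Hypothetical merchant record.
merchant = {"language": "Thai", "data": {"city": "Bangkok", "weekly_orders": 120}}
request = build_request(merchant, "How can I grow my lunch sales?")
print(request["system"])
```

With a real model ID in place, this dictionary could be sent using the Anthropic Python SDK as anthropic.Anthropic().messages.create(**request). Keeping language and data as parameters lets one prompt template serve every market.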

The AI Assistant functions like a dedicated business consultant available around the clock, providing:

  • Practical guidance: Detects missing menu photos and guides merchants to add them step-by-step
  • Strategic recommendations: Suggests new menu items based on local trends and competitor analysis
  • Marketing insights: Offers advice on effective promotional campaigns when competitors boost sales through promos
  • Business analysis: Helps merchants analyze performance data and identify growth opportunities
  • Operational support: Provides guidance on navigating the GrabMerchant app and platform features

This approach transforms the Assistant from a simple help desk into a true business advisor that understands each merchant’s unique context and goals.
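The first capability in the list, detecting missing menu photos, illustrates how such context might be gathered. One plausible design, sketched here as an assumption rather than Grab’s actual approach, runs a simple check over the menu and hands the finding to the model to phrase as guidance. The MenuItem fields, the function name, and the sample menu are hypothetical.

```python
from dataclasses import dataclass
from typing import Optional


@dataclass
class MenuItem:
    """Hypothetical menu record."""
    name: str
    photo_url: Optional[str] = None


def missing_photo_finding(menu: list[MenuItem]) -> Optional[str]:
    """Summarize items without a photo, or return None if there are none."""
    missing = [item.name for item in menu if not item.photo_url]
    if not missing:
        return None
    return f"{len(missing)} of {len(menu)} items have no photo: {', '.join(missing)}"


# Hypothetical sample menu with placeholder file names.
menu = [
    MenuItem("Pad Thai", "pad_thai.jpg"),
    MenuItem("Green Curry"),
    MenuItem("Iced Tea"),
]

finding = missing_photo_finding(menu)
print(finding)  # 2 of 3 items have no photo: Green Curry, Iced Tea
```

Computing the fact in code keeps it exact, leaving the model to explain why it matters and to walk the merchant through the fix.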

[Image: Grab product screen]

Driving business growth across the region

Grab’s Merchant AI Assistant has transformed how merchants operate their businesses, becoming a trusted advisor they turn to throughout their entrepreneurial journey. Rather than just answering basic questions, the Assistant engages in strategic conversations about growth opportunities and performance optimization.

This merchant success has created a ripple effect throughout Grab’s ecosystem. When merchants act on the Assistant’s recommendations, such as adding menu photos, launching targeted promotions, or optimizing their listings, consumers find a more vibrant platform with engaging offers and diverse options. Better-performing merchants lead to more satisfied customers, creating a virtuous cycle that strengthens the platform.

The Assistant’s deployment across diverse regional markets showcases Claude’s multilingual capabilities: a small vendor in Bangkok receives the same quality of advice as a large restaurant chain in Jakarta, each in their preferred language.

Expanding AI’s role in regional commerce

Grab sees Claude as the long-term foundation for its merchant support ecosystem. The company plans to expand the Assistant’s capabilities and to streamline development through standardized infrastructure that lets multiple engineering teams contribute innovations more efficiently. It is also exploring the Model Context Protocol (MCP) for its backend infrastructure to speed up the implementation of new features across teams.
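MCP (Model Context Protocol) can help here because it gives every team the same way to describe and expose a backend capability as a tool. The sketch below imitates only the shape of the protocol’s JSON-RPC tools/list and tools/call messages; it omits initialization, transport, authentication, and argument validation, which an MCP SDK and surrounding infrastructure would normally handle. The registry, the get_weekly_orders tool, and its data are hypothetical.

```python
import json

TOOLS = {}  # hypothetical shared registry: tool name -> handler and description


def register(name: str, description: str, input_schema: dict):
    """Hypothetical decorator a team uses to publish a tool."""
    def wrap(fn):
        spec = {"name": name, "description": description, "inputSchema": input_schema}
        TOOLS[name] = {"fn": fn, "spec": spec}
        return fn
    return wrap


@register(
    "get_weekly_orders",  # hypothetical tool
    "Return a merchant's order count for the past week.",
    {
        "type": "object",
        "properties": {"merchant_id": {"type": "string"}},
        "required": ["merchant_id"],
    },
)
def get_weekly_orders(merchant_id: str) -> dict:
    return {"merchant_id": merchant_id, "orders": 120}  # stub data


def handle(request: dict) -> dict:
    """Answer one JSON-RPC request for listing or calling tools."""
    reply = {"jsonrpc": "2.0", "id": request["id"]}
    if request["method"] == "tools/list":
        reply["result"] = {"tools": [tool["spec"] for tool in TOOLS.values()]}
    elif request["method"] == "tools/call":
        params = request["params"]
        output = TOOLS[params["name"]]["fn"](**params.get("arguments", {}))
        reply["result"] = {"content": [{"type": "text", "text": json.dumps(output)}]}
    else:
        # -32601 is the JSON-RPC 2.0 code for an unknown method.
        reply["error"] = {"code": -32601, "message": "Method not found"}
    return reply


response = handle({
    "jsonrpc": "2.0", "id": 1, "method": "tools/call",
    "params": {"name": "get_weekly_orders", "arguments": {"merchant_id": "m-1"}},
})
print(response["result"]["content"][0]["text"])  # {"merchant_id": "m-1", "orders": 120}
```

Because clients discover tools through tools/list, a team could add a capability by registering one function, without changing the code that dispatches requests.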

The company’s mission extends beyond technology to economic empowerment: giving small and medium-sized businesses and everyday entrepreneurs across the region access to the same high-quality recommendations and insights that drive success in the digital economy.