Case study | Claude Platform

Gradial scales enterprise marketing execution with Claude Opus 4.7

Industry: Software
Company size: Startup
Location: North America

300+ hours of bulk content operations now take less than 10 hours

90% faster campaign execution time with Gradial using Opus 4.7 for one technology customer

Gradial is an AI-native platform for enterprise teams that executes the operational work between a marketing brief and a live campaign. Its AI agents handle workflow execution, including content authoring, asset tagging, governance, QA, and AI search optimization.

With Claude, Gradial:

  • Delivers higher first-pass accuracy on content execution, which translates to 90%+ faster time-to-live for campaigns.
  • Handles complex enterprise design systems, brand rules, and CMS architectures with less manual effort.
  • Builds dynamic, personalized web pages and emails by reasoning across large campaigns and multi-step workflows.
  • Deploys across AWS, Azure, and GCP, meeting compliance requirements for highly regulated customers in financial services and healthcare.

The challenge

Executing marketing workflows at enterprise scale

Enterprise marketing workflows are highly bespoke and involve many stakeholders and dimensions, with fragmented context and many governance requirements. Between a marketing brief and a live campaign, enterprise teams face 20-plus operational steps, including brief building, authoring, design, QA, asset tagging, stakeholder approval chains, and coordination across fragmented tools and agencies. This tangle of steps can stretch campaign execution timelines to weeks and make marketers’ day-to-day work harder. “Enterprise marketing teams don’t have a creation problem,” said Anish Chadalavada, co-founder of Gradial. “They have an execution problem. And existing software tools don’t understand or integrate with the workflow context needed to solve it.”

Gradial built its architecture and agent harness to be multi-model from the start, with an orchestration engine that routes each task to the best-fit model for that customer’s context. Some tasks need strong reasoning and instruction-following, some need speed, and some need memory. The biggest challenge was orchestrating tasks in which the model had to do three things at once: follow conditional instructions precisely, maintain governance across long workflows, and author content within complex design systems. “Enterprises need a true agent harness for marketing that orchestrates across complex workflows at scale,” Chadalavada said.
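
One way to picture best-fit routing is as a weighted match between what a task needs and what each model offers. This is a minimal sketch, not Gradial’s engine: the model names, capability scores, task weights, and per-customer allow list are all hypothetical.

```python
from dataclasses import dataclass


@dataclass
class ModelProfile:
    name: str
    scores: dict[str, float]  # capability -> strength between 0 and 1


# Hypothetical models with placeholder scores, not measured values.
MODELS = [
    ModelProfile("model-a", {"reasoning": 0.9, "speed": 0.4, "memory": 0.8}),
    ModelProfile("model-b", {"reasoning": 0.6, "speed": 0.9, "memory": 0.5}),
]


def route(needs: dict[str, float], models: list[ModelProfile],
          allowed: set[str]) -> ModelProfile:
    """Return the allowed model with the highest weighted capability score."""
    candidates = [m for m in models if m.name in allowed]
    if not candidates:
        raise ValueError("no model is approved for this customer")
    # Weight each capability by how much this task depends on it.
    return max(
        candidates,
        key=lambda m: sum(w * m.scores.get(c, 0.0) for c, w in needs.items()),
    )


both = {"model-a", "model-b"}
print(route({"reasoning": 0.7, "memory": 0.3}, MODELS, both).name)  # model-a
print(route({"speed": 1.0}, MODELS, both).name)  # model-b
```

Filtering by the allow list before scoring keeps customer constraints absolute, so a higher-scoring model can never override them.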

The solution

Improving long-context reasoning with Claude Opus 4.7

Gradial addresses this orchestration challenge by continuously evaluating models against real customer workloads and selecting the best model for each task in that customer’s context. The team built several evaluation frameworks, including one that tested models against 25 real content execution tasks from enterprise campaign workflows, spanning easy, medium, and hard difficulty levels. Tasks ranged from adding compliance disclosure components to creating full dynamic web pages and emails with multi-section layouts and table structures.
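
An evaluation of this shape could be tallied per difficulty level so that easy tasks do not mask differences on hard ones. The sketch assumes a simple pass/fail grade per task; the model names and results are placeholders, not Gradial’s data.

```python
from collections import defaultdict

# Placeholder results as (model, difficulty, passed); not real evaluation data.
RESULTS = [
    ("model-a", "easy", True), ("model-b", "easy", True),
    ("model-a", "medium", True), ("model-b", "medium", True),
    ("model-a", "hard", True), ("model-b", "hard", False),
    ("model-a", "hard", False), ("model-b", "hard", False),
]


def pass_rates(results):
    """Return the pass rate for each (model, difficulty) pair."""
    tally = defaultdict(lambda: [0, 0])  # [passed, attempted]
    for model, level, passed in results:
        tally[(model, level)][0] += int(passed)
        tally[(model, level)][1] += 1
    return {key: passed / total for key, (passed, total) in tally.items()}


def best_model(rates, level):
    """Return the model with the highest pass rate at one difficulty level."""
    at_level = {model: r for (model, lv), r in rates.items() if lv == level}
    return max(at_level, key=at_level.get)


rates = pass_rates(RESULTS)
print(best_model(rates, "hard"))  # model-a
```

With these placeholder results, both models tie on easy and medium tasks, and only the hard level separates them.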

Two capabilities separated current Claude models from the other models Gradial tested. The first was the 1-million-token context window with maintained reasoning quality. “When we can feed the model a full brand guideline document, a page’s complete component structure, and detailed authoring instructions without needing to compress or chunk, the output quality goes up measurably,” said Doug Tallmadge, co-founder and CEO of Gradial. “Less compaction means fewer lost constraints.”
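
A token budget makes the compaction trade-off concrete. In this minimal sketch, dropping a whole section stands in for compressing or chunking it; the section sizes, the 200,000-token comparison window, and the output reserve are assumptions chosen for illustration.

```python
# Hypothetical inputs in priority order, as (name, assumed token count).
SECTIONS = [
    ("authoring instructions", 20_000),
    ("component structure", 90_000),
    ("brand guidelines", 150_000),
]


def fit_context(sections, window, reserve=16_000):
    """Split sections into those sent intact and those needing compaction.

    `reserve` is an assumed allowance held back for the model's output.
    """
    budget = window - reserve
    intact, compacted = [], []
    for name, tokens in sections:
        if tokens <= budget:
            intact.append(name)
            budget -= tokens
        else:
            compacted.append(name)  # constraints in here are at risk
    return intact, compacted


print(fit_context(SECTIONS, 200_000)[1])    # ['brand guidelines']
print(fit_context(SECTIONS, 1_000_000)[1])  # []
```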

The second was structural awareness. In Gradial’s evaluations, the leading models all achieved near-perfect content accuracy. Claude stood apart in how it placed content within complex design systems. “On tasks requiring precise component nesting, like placing a content card inside a specific sub-container rather than a generic parent element, Opus often demonstrates better understanding of existing page structure,” Tallmadge noted. “In enterprise environments where design systems and customer journeys are complex, that structural intelligence is critical.”
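
Correct content and correct placement can be graded separately by treating a page as a component tree. The sketch below assumes a nested-dictionary page format with hypothetical component IDs; real CMS schemas will differ.

```python
def find(node, target_id, parent_id=None):
    """Depth-first search returning (node, parent_id), or None if absent."""
    if node["id"] == target_id:
        return node, parent_id
    for child in node.get("children", []):
        match = find(child, target_id, node["id"])
        if match is not None:
            return match
    return None


def score(page, target_id, expected_text, expected_parent):
    """Grade content accuracy and placement independently."""
    match = find(page, target_id)
    if match is None:
        return {"content": False, "placement": False}
    node, actual_parent = match
    return {
        "content": node.get("text") == expected_text,
        "placement": actual_parent == expected_parent,
    }


# Hypothetical pages: same card text, different nesting.
card = {"id": "card", "text": "Spring offer"}
nested = {"id": "main", "children": [{"id": "card-grid", "children": [card]}]}
flat = {"id": "main", "children": [{"id": "card-grid"}, card]}

print(score(nested, "card", "Spring offer", "card-grid"))
# {'content': True, 'placement': True}
print(score(flat, "card", "Spring offer", "card-grid"))
# {'content': True, 'placement': False}
```

A text-only metric would rate both pages as correct, even though the second card sits in the generic parent element instead of the intended sub-container.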

Claude’s availability on AWS, Azure, and GCP reinforced the decision, enabling Gradial to meet customer compliance requirements across cloud providers.

How Gradial executes enterprise content with Claude

Claude operates within Gradial’s orchestration engine across core workflows. When a marketer assigns a task, such as building a landing page from a Figma file, executing a content update from a Jira ticket, or creating page variants for experimentation, the engine breaks it into subtasks. Claude often handles the subtasks that require detailed instruction-following: authoring content into specific CMS components while respecting governance constraints and design system specifications.
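
Decomposition can be sketched as a small dependency graph that is sorted into an execution order. The subtask names, their dependencies, and the capability labels are hypothetical, and a fixed template stands in for however the real engine plans a job.

```python
from graphlib import TopologicalSorter

# Hypothetical plan: each subtask maps to the subtasks it depends on.
PLANS = {
    "landing_page_from_figma": {
        "parse_design": set(),
        "load_brand_rules": set(),
        "map_components": {"parse_design"},
        "author_content": {"map_components", "load_brand_rules"},
        "validate": {"author_content"},
    },
}

# Assumed set of subtasks that need detailed instruction-following.
INSTRUCTION_HEAVY = {"author_content"}


def decompose(job_type):
    """Return (subtask, capability) pairs with dependencies ordered first."""
    order = TopologicalSorter(PLANS[job_type]).static_order()
    return [
        (step, "instruction-following" if step in INSTRUCTION_HEAVY else "general")
        for step in order
    ]


for step, capability in decompose("landing_page_from_figma"):
    print(step, capability)
```

Tagging each subtask with the capability it needs lets a single job use different models for different steps.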

For QA and governance, Claude helps perform brand compliance checks, accessibility validation against WCAG 2.2, and content QA against customer-defined rules. Every output is validated before it goes live. During customer onboarding, Claude processes brand guidelines, design system documentation, and component libraries to extract the structured rules that drive downstream execution.
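
Once rules are structured, some of these checks can run as plain code. This minimal sketch covers the WCAG 2.2 Level AA contrast minimum of 4.5:1 for normal-size text, a missing alt text check, and one brand rule; the component fields and the banned phrase list are hypothetical, and full WCAG validation involves many more criteria.

```python
def luminance(rgb):
    """Relative luminance of an 8-bit sRGB color, per the WCAG definition."""
    def linear(value):
        c = value / 255
        return c / 12.92 if c <= 0.04045 else ((c + 0.055) / 1.055) ** 2.4

    r, g, b = (linear(v) for v in rgb)
    return 0.2126 * r + 0.7152 * g + 0.0722 * b


def contrast(fg, bg):
    """Contrast ratio between two colors, from 1 to 21."""
    lighter, darker = sorted((luminance(fg), luminance(bg)), reverse=True)
    return (lighter + 0.05) / (darker + 0.05)


def validate(component, banned_phrases):
    """Return a list of issues; an empty list means the component may go live."""
    issues = []
    if contrast(component["fg"], component["bg"]) < 4.5:
        issues.append("low contrast")
    # An empty alt is valid for decorative images, so only a missing one fails.
    if "image" in component and component.get("alt") is None:
        issues.append("missing alt text")
    text = component["text"].lower()
    issues += [f"banned phrase: {p}" for p in banned_phrases if p in text]
    return issues


# Hypothetical component and customer rule.
draft = {"text": "Guaranteed returns", "image": "hero.png",
         "fg": (153, 153, 153), "bg": (255, 255, 255)}
print(validate(draft, ["guaranteed"]))
# ['low contrast', 'missing alt text', 'banned phrase: guaranteed']
```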

Gradial deploys Claude both directly and through cloud providers, integrated into a larger execution harness the team built around it. The harness includes the orchestration engine that decomposes marketing jobs into subtasks and routes them to the best model, a knowledge graph that stores each customer’s brand and workflow context, integration connectors and skills for enterprise marketing systems, and governance layers that check every output.
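
The four parts of such a harness might fit together as follows. This is a sketch under stated assumptions: a dictionary stands in for the knowledge graph, a list stands in for the CMS connector, a stub function stands in for the model call, and every name is hypothetical.

```python
from dataclasses import dataclass
from typing import Callable


@dataclass
class Harness:
    knowledge: dict      # customer -> context (stand-in for a knowledge graph)
    decompose: Callable  # job -> list of subtasks
    route: Callable      # subtask -> model function
    checks: list         # governance checks returning an issue or None
    publish: Callable    # connector to the target marketing system

    def run(self, customer, job):
        context = self.knowledge[customer]
        drafts = [self.route(s)(s, context) for s in self.decompose(job)]
        results = [check(d, context) for d in drafts for check in self.checks]
        issues = [r for r in results if r is not None]
        if issues:
            return issues  # nothing is published if any draft fails
        for draft in drafts:
            self.publish(draft)
        return []


def stub_model(subtask, context):
    """Hypothetical stand-in for a model call."""
    return f"{context['brand']}: {subtask}"


def banned_check(draft, context):
    hits = [w for w in context["banned"] if w in draft.lower()]
    return f"banned: {hits[0]}" if hits else None


cms = []
harness = Harness(
    knowledge={"example": {"brand": "ExampleCo", "banned": ["guaranteed"]}},
    decompose=lambda job: job.split("; "),
    route=lambda subtask: stub_model,
    checks=[banned_check],
    publish=cms.append,
)
print(harness.run("example", "Spring hero; Footer disclosure"))  # []
print(harness.run("example", "Guaranteed returns"))  # ['banned: guaranteed']
```

Running every check before the first publish call keeps a partially failed job from reaching the live site.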

“Workloads that weren’t feasible previously became possible.”
Doug Tallmadge, Co-founder and CEO, Gradial

The outcome

Higher first-pass accuracy at scale

The gains compound across Gradial’s execution pipeline. When Claude’s output quality improves at any layer, every downstream job benefits. “Improvements in first-pass accuracy on content operations tasks can automate work that would otherwise require hundreds of hours of effort and QA,” Tallmadge said. “These time savings allow teams to scale to deliver more contextual, personalized experiences.” Bulk component update operations that used to take 300+ hours can now be done in less than 10 hours, with perfect accuracy.
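
A rough calculation puts both claims in perspective. The first two lines use only the reported bounds of 300+ hours and less than 10 hours. The last two assume a hypothetical five-stage pipeline whose stages each succeed independently with probability p; the stage count and the values 0.95 and 0.99 are illustrative, not Gradial’s figures.

```latex
% Lines 1-2: reported bounds. Lines 3-4: hypothetical five-stage pipeline.
\begin{aligned}
\text{speedup} &> \frac{300}{10} = 30 \\
\text{time saved} &> 1 - \frac{10}{300} \approx 96.7\% \\
P(\text{all stages pass}) &= \prod_{i=1}^{5} p_i = p^5 \\
0.95^5 \approx 0.77 &\quad \text{versus} \quad 0.99^5 \approx 0.95
\end{aligned}
```

Under those assumptions, a four-point gain at each stage raises the share of jobs that need no rework from about 77% to about 95%.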

Higher first-pass accuracy means content clears governance checks sooner, which translates to higher throughput and 90%+ faster time-to-live for campaigns. The complexity ceiling has also risen: enterprise environments with hundreds of component types, conditional brand rules across business units, and highly custom CMS architectures, which previously required heavy manual support, are now within reach for agentic automation.
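
The link between first-pass accuracy and time-to-live can be sketched with a simple retry model. It assumes each author-and-review round takes time t and passes independently with probability p, so the number of rounds N is geometric; the symbols and the example values are assumptions for illustration only.

```latex
% Hypothetical retry model; the numeric values are illustrative.
\begin{aligned}
E[N] &= \frac{1}{p}, \qquad E[T] = \frac{t}{p} \\
\frac{E[T_{\text{new}}]}{E[T_{\text{old}}]}
  &= \frac{t_{\text{new}}}{t_{\text{old}}} \cdot \frac{p_{\text{old}}}{p_{\text{new}}} \\
&= \frac{1}{6} \cdot \frac{0.54}{0.90} = 0.10
\end{aligned}
```

In this model, shorter rounds and fewer repeated rounds multiply, so a 90% reduction can come from the two effects combined.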

As Claude’s reasoning capabilities have improved with Opus 4.6 and 4.7, the scale of what’s possible has grown rapidly. “Workloads that weren’t feasible previously became possible,” Tallmadge explained. “The better the model’s reasoning, the more complex the tasks we can automate.”

Claude has also changed how Gradial operates internally. Claude Code shifted how the engineering team works, and Cowork brought that same capability to the rest of the organization. Gradial’s sales and marketing teams adopted Claude for everything from understanding product issues to tracking a rapidly growing customer base. “When you’re scaling as fast as we are, having that kind of capability across every team is a force multiplier,” Tallmadge noted.

Gradial is expanding Claude’s role across its execution stack, particularly in campaign execution, cross-channel content optimization, and Generative Engine Optimization. In that last area, the company helps brands structure web content for both human visitors and the AI models that reference it, with execution built in. “The broader direction is toward more intelligent execution,” Chadalavada said. “Today, a marketer assigns a job and Gradial executes it. Tomorrow, marketers lay out the strategy and vision, and agents proactively execute it, recommend optimizations, and make improvements continuously.”

“The better the model’s reasoning, the more complex the tasks we can automate.”
Doug Tallmadge, Co-founder and CEO, Gradial