Case study | Claude Platform

Gradient Labs transforms financial services customer support with Claude

Industry: Financial services
Company size: Small
Product: Claude Platform
Location: Europe

80-90% resolution rates for automated support

98% satisfaction outcomes with AI automation

Gradient Labs is transforming customer support for financial institutions by building an AI-powered platform that follows standard operating procedures with the precision and reliability required in highly regulated environments.

With Claude, Gradient Labs achieves:

  • 80-90% resolution rates for customer support automation, with customer satisfaction as high as 98%
  • The flexibility to automate almost 80% of tasks within customer support and operations functions
  • Profitable outcome-based pricing that enables teams to automate complex resolutions
  • An AI agent platform that is safe and compliant enough to operate in regulated banks

AI for the most demanding regulatory environments

While at Monzo, Dimitri Masin, Neal Lathia, and Danai Antoniou recognized an emerging pattern in customer support automation. Companies reported 40-50% automation rates, but they were automating only simple queries that took little time to handle in the first place.

This insight revealed the real opportunity: automating the complex, time-consuming queries that create meaningful operational impact. Rather than building a generic solution, Gradient Labs focused on financial services. The team’s deep understanding of regulatory requirements, such as detecting vulnerable customers and preventing unauthorized financial advice, allowed it to build appropriate guardrails from the start.
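
The gap between a headline automation rate and real operational impact comes down to weighting queries by handling time. The following is a minimal sketch of that arithmetic; the query types, volumes, handling times, and function names are all hypothetical and are not Gradient Labs data.

```python
from dataclasses import dataclass


@dataclass(frozen=True)
class QueryType:
    """Hypothetical category of support query."""
    name: str
    volume: int          # number of queries in the period
    minutes_each: float  # human handling time per query
    automated: bool      # whether automation handles this category


def automation_rate(mix: list[QueryType]) -> float:
    """Share of queries automated, counting every query equally."""
    total = sum(q.volume for q in mix)
    return sum(q.volume for q in mix if q.automated) / total


def time_saved_share(mix: list[QueryType]) -> float:
    """Share of total human handling time that automation removes."""
    total = sum(q.volume * q.minutes_each for q in mix)
    saved = sum(q.volume * q.minutes_each for q in mix if q.automated)
    return saved / total


# Assumption: made-up numbers, chosen only to illustrate the effect.
mix = [
    QueryType("simple", volume=50, minutes_each=2, automated=True),
    QueryType("complex", volume=50, minutes_each=18, automated=False),
]

print(f"{automation_rate(mix):.0%}")   # 50%
print(f"{time_saved_share(mix):.0%}")  # 10%
```

With these illustrative numbers, automating half of all queries removes only 100 of 1,000 agent minutes, because most of the workload sits in the complex queries.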

Selecting Claude for human-like responses and superior reasoning

After evaluating multiple AI models, Gradient Labs chose Claude to power the majority of its platform. According to Masin, “Claude’s ability to generate more natural, human-like, and authentic responses compared to other models” made it the company’s primary choice for response formulation, intent classification, and reasoning over its knowledge graph.

Claude handles the most critical functions of Gradient Labs’ platform: understanding customer queries in context and executing standard operating procedures (SOPs) by determining appropriate next steps. Masin highlighted “Claude’s proficiency in understanding customer queries within the context of their knowledge graph to provide accurate responses and its effectiveness in executing SOPs by determining the next appropriate steps and utilizing relevant tools.”

Delivering results through intelligent automation

Gradient Labs uses Claude for several key capabilities:

  • Intent classification and reasoning: Claude analyzes customer queries and determines the appropriate response path using Gradient Labs’ knowledge graph
  • Standard operating procedure execution: Claude follows complex multi-step processes required in financial services, determining next steps and utilizing relevant tools
  • Response generation: Claude creates natural, human-like responses that maintain the quality and tone required for regulated financial institutions
  • Knowledge graph integration: Claude understands customer queries within the context of Gradient Labs’ comprehensive knowledge base to provide accurate, contextual responses
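
One way these four capabilities could fit together is sketched below. This is not Gradient Labs’ architecture: the intent, SOP steps, knowledge graph contents, and every function name are hypothetical. A dictionary stands in for the knowledge graph, and simple hard-coded rules stand in for the points where Claude would classify the query, choose the next step, and write the reply.

```python
from dataclasses import dataclass
from typing import Callable, Optional

# Hypothetical knowledge graph: each intent links to a fact and an SOP entry step.
KNOWLEDGE_GRAPH = {
    "lost_card": {
        "fact": "A frozen card cannot be used for new payments.",
        "first_step": "verify_identity",
    },
}


def classify_intent(query: str) -> Optional[str]:
    """Stand-in for a model call: keyword matching instead of Claude."""
    text = query.lower()
    return "lost_card" if "lost" in text and "card" in text else None


# Hypothetical SOP steps. Each acts on the case and names the next step.
def verify_identity(case: dict) -> str:
    return "freeze_card" if case.get("verified") else "escalate"


def freeze_card(case: dict) -> str:
    case["card_frozen"] = True  # stand-in for a call to a banking tool
    return "done"


STEPS: dict[str, Callable[[dict], str]] = {
    "verify_identity": verify_identity,
    "freeze_card": freeze_card,
}


@dataclass
class Outcome:
    resolved: bool
    trace: list[str]  # SOP steps executed, in order
    reply: str


def handle(query: str, case: dict, max_steps: int = 10) -> Outcome:
    handoff = "I'm passing you to a colleague who can help."
    node = KNOWLEDGE_GRAPH.get(classify_intent(query))
    if node is None:
        return Outcome(False, [], handoff)  # unknown intent goes to a human

    step, trace = node["first_step"], []
    # Run steps until a terminal name is reached or the step budget runs out.
    while step in STEPS and len(trace) < max_steps:
        trace.append(step)
        step = STEPS[step](case)

    if step != "done":
        return Outcome(False, trace, handoff)
    # Stand-in for response generation, grounded in the graph's fact.
    return Outcome(True, trace, f"Your card is now frozen. {node['fact']}")


result = handle("I lost my card", {"verified": True})
print(result.trace)  # ['verify_identity', 'freeze_card']
```

In this sketch, anything the procedure cannot complete falls back to a human agent, and the recorded trace shows which steps ran for each case.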

Transforming customer support quality and efficiency

The impact on Gradient Labs’ clients has been substantial. Rather than focusing solely on automation percentages, the company prioritizes resolution rates for end-to-end query handling without human intervention. “We focus on achieving 80-90% resolution rates, which leads to real operational savings,” said Masin.

This approach delivers meaningful value. While competitors might automate simple queries with minimal impact, Gradient Labs’ high resolution rates translate to substantial time savings for financial institutions. Its outcome-based pricing model, which includes tiered pricing for more complex resolutions, aligns the company’s incentives with its customers’ goal of achieving higher automation rates.
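
A minimal sketch of how a resolution rate and tiered, outcome-based pricing might be computed, assuming that only queries resolved end to end without human intervention are billed. The tier names, prices, and sample tickets are hypothetical and do not reflect Gradient Labs’ actual pricing.

```python
from dataclasses import dataclass

# Assumption: made-up per-resolution prices, in cents, by complexity tier.
PRICE_CENTS = {"simple": 50, "standard": 150, "complex": 400}


@dataclass(frozen=True)
class Ticket:
    """Hypothetical record of one support query."""
    tier: str
    resolved_without_human: bool


def resolution_rate(tickets: list[Ticket]) -> float:
    """Share of tickets handled end to end with no human intervention."""
    return sum(t.resolved_without_human for t in tickets) / len(tickets)


def invoice_cents(tickets: list[Ticket]) -> int:
    """Bill only resolved tickets, each at the price of its tier."""
    return sum(PRICE_CENTS[t.tier] for t in tickets if t.resolved_without_human)


tickets = [
    Ticket("simple", True),
    Ticket("simple", True),
    Ticket("standard", True),
    Ticket("complex", True),
    Ticket("complex", False),  # escalated to a human, so not billed
]

print(f"{resolution_rate(tickets):.0%}")  # 80%
print(invoice_cents(tickets))             # 650
```

Under these assumptions, the vendor earns nothing on escalated tickets and earns the most on complex resolutions, so revenue grows with the work the customer most wants automated.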

For customers, the experience feels seamless and professional. The AI handles complex queries with the precision and compliance awareness that regulated institutions require, while maintaining the conversational quality that customers expect from premium financial services.

Building the future of intelligent customer support

Gradient Labs envisions AI transforming customer support by handling repetitive tasks while enabling human agents to focus on complex, relationship-building work. “AI handles the repetitive and often tedious aspects of customer support, freeing human agents to focus on more complex issues and providing exceptional, above-and-beyond service, similar to the early days of Monzo,” said Masin.

Gradient Labs continues to refine its platform to handle complex scenarios while maintaining the regulatory compliance and quality standards that financial services demand. With Claude as its core AI foundation, the company can tackle advanced customer operations use cases, such as money laundering and fraud investigations, and transform how financial institutions deliver customer support.