Case study | Claude Platform

Grafana transforms observability workflows with Claude-powered multi-agent assistant

Industry: Software
Company size: Medium
Product: Claude Platform
Location: North America

Under 8 weeks from prototype to full private preview

Complex queries generated using natural language prompts

Grafana Labs uses Claude to power a multi-agent assistant that helps people at every experience level, from CTOs to junior Site Reliability Engineers (SREs), explore observability data through natural language conversations.

With Claude, Grafana delivers:

  • Prototypes built in under one week, full private preview in under eight weeks
  • Complex dashboards and queries created using simple natural language
  • Automatic PromQL and LogQL query generation, eliminating technical barriers
  • Intelligent workflow automation across the entire Grafana ecosystem

Making observability accessible to every team

Since 2014, Grafana Labs has transformed how organizations visualize and understand their data. Its stack includes Grafana for visualization, Mimir for metrics, Loki for logs, Tempo for traces, and Pyroscope for continuous profiling. Companies worldwide rely on Grafana’s tools to monitor critical systems, from everyday applications to high-stakes environments where downtime isn’t an option.

Observability means analyzing and making sense of millions of data points every day. Traditional approaches required deep technical expertise to write queries, create dashboards, and navigate complex workflows. That barrier often kept valuable insights away from the teams who needed them most.

“Grafana’s AI evolution progressed in stages. Where we started with traditional methods to forecast and detect outliers, we rapidly moved into the GenAI space to provide auto-summaries for incidents or explain flame graphs,” said Maurice Rochau, Senior Product Manager at Grafana Labs. “These tasks were mostly single prompt, single action, single outcome.”

The team recognized that observability problems called for something more capable: a system that could combine context with prompts, execute multiple actions, and drive several outcomes at once.

Selecting Claude for technical complexity and accessibility

When building Grafana Assistant, the team needed AI models that could handle observability’s technical complexity while remaining accessible to users of all skill levels. They chose Claude Sonnet 3.7 (soon to be upgraded to Sonnet 4) and Claude Haiku 3 as the main models powering their multi-agent system.

“We use Claude Sonnet 3.7 and Claude Haiku 3 as main models for our Grafana Assistant,” Rochau explained. “With Claude Sonnet 3.7, we tackle more technically complex tasks while Haiku 3 handles simpler summarization tasks.”

Claude consistently performed best on the nuanced requirements of observability data, from understanding database queries to generating accurate visualizations. Drawing on a family of models proved particularly valuable, because Grafana could optimize for deep technical analysis or for quick responses depending on the use case.
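One simple way to picture this split is a router that maps each kind of task to a model. The sketch below is illustrative only and is not Grafana’s implementation: the task categories, the pick_model helper, and the model labels are all assumptions, and the labels are placeholders rather than real API model identifiers.

```python
from enum import Enum


class TaskKind(Enum):
    """Hypothetical task categories an observability assistant might see."""

    QUERY_GENERATION = "query_generation"
    DASHBOARD_CREATION = "dashboard_creation"
    INVESTIGATION = "investigation"
    SUMMARIZATION = "summarization"


# Placeholder labels (assumption), not real API model identifiers.
COMPLEX_MODEL = "sonnet-placeholder"
FAST_MODEL = "haiku-placeholder"

# Assumption: only summarization counts as a "simple" task.
SIMPLE_TASKS = {TaskKind.SUMMARIZATION}


def pick_model(kind: TaskKind) -> str:
    """Send simple tasks to the fast model and everything else to the larger one."""
    return FAST_MODEL if kind in SIMPLE_TASKS else COMPLEX_MODEL


for kind in TaskKind:
    print(f"{kind.value} -> {pick_model(kind)}")
```

Listing the simple tasks explicitly means any newly added task type defaults to the more capable model, trading some speed for safety until someone confirms the faster model handles it well.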

Implementation was straightforward thanks to thorough documentation and Grafana’s open-source nature. “Integration with Claude is easy due to the available docs and best practices,” Rochau noted. Because Grafana is an open-source company with extensive public documentation, community contributions, and openly available code, it also benefits from Claude’s deep understanding of its ecosystem. Together, these factors let Grafana move quickly from concept to working prototype.

How Claude enables intelligent observability workflows

Grafana’s AI assistant runs as a sidebar inside the Grafana interface, providing contextual help wherever users work. It combines Claude’s capabilities with Grafana-specific best practices and a deep understanding of observability workflows.

The multi-agent system handles sophisticated observability tasks:

  • Natural language query generation: Users ask questions like “What’s the request latency for my checkout service?” and the assistant finds the relevant metrics and constructs the appropriate queries
  • Dashboard creation: The assistant builds entire multi-panel dashboards, selecting visualizations, writing titles and descriptions, and placing panels, work that typically takes significant time and expertise
  • Intelligent investigations: When asked about a service issue, the assistant searches logs and metrics, identifies errors, analyzes latency patterns, and provides a root cause analysis with recommended actions
  • Multi-step automation: The assistant breaks complex observability tasks into logical steps, showing its reasoning and tool usage throughout
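To show what the checkout-latency question might translate into, here is a minimal sketch of its two steps: find a relevant metric, then construct a PromQL query. Simple keyword matching stands in for the model’s judgment here, and the metric names, the service label, the 95th percentile, the 5-minute window, and the helper functions are all assumptions for illustration rather than details of Grafana’s assistant.

```python
import re

# Hypothetical catalog: metric name -> words that suggest it is relevant.
METRIC_CATALOG = {
    "http_request_duration_seconds_bucket": {"request", "latency", "duration"},
    "http_requests_total": {"request", "traffic", "errors"},
    "process_resident_memory_bytes": {"memory"},
}


def find_metric(question: str) -> str:
    """Pick the metric whose keywords overlap most with the question.

    Keyword overlap is a stand-in (assumption) for a model choosing a metric.
    """
    words = set(re.findall(r"[a-z]+", question.lower()))
    return max(METRIC_CATALOG, key=lambda name: len(METRIC_CATALOG[name] & words))


def find_service(question: str) -> str:
    """Return the word that comes right before 'service' in the question."""
    match = re.search(r"(\w+) service", question.lower())
    if match is None:
        raise ValueError("no service named in the question")
    return match.group(1)


def latency_query(metric: str, service: str,
                  quantile: float = 0.95, window: str = "5m") -> str:
    """Build a PromQL quantile query over a histogram's bucket series."""
    # Assumption: series carry a label named "service".
    selector = f'{metric}{{service="{service}"}}'
    # Aggregating by "le" keeps the bucket boundaries histogram_quantile needs.
    return f"histogram_quantile({quantile}, sum by (le) (rate({selector}[{window}])))"


question = "What's the request latency for my checkout service?"
query = latency_query(find_metric(question), find_service(question))
print(query)
```

Even this one-line question hides several decisions (which metric, which percentile, which time window, which label to aggregate by), and those are the details a user would otherwise need to know before writing the query by hand.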

The assistant uses specialized tools to query metrics, navigate between Grafana views, fix broken panels, and adjust visual elements such as color schemes across multiple panels at once.
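A common pattern for this kind of tool use is a loop in which the model picks a tool, the application runs it, and the result informs the next step. The following is a rough sketch under stated assumptions: the tool names, the simplified panel fields, and the run_agent helper are hypothetical and do not reflect Grafana’s tools or dashboard schema, and a scripted planner stands in for the model.

```python
from typing import Any, Callable, Optional

Step = dict[str, Any]

# Simplified, hypothetical dashboard state (not Grafana's real schema).
dashboard = {
    "panels": [
        {"id": 1, "type": "timeseries", "color": "green"},
        {"id": 2, "type": "table", "color": "green"},
        {"id": 3, "type": "timeseries", "color": "red"},
    ]
}


def list_panels(state: dict) -> list:
    """Hypothetical tool: report each panel's id and type."""
    return [{"id": p["id"], "type": p["type"]} for p in state["panels"]]


def set_color(state: dict, panel_ids: list, color: str) -> list:
    """Hypothetical tool: recolor several panels and return the ids changed."""
    changed = []
    for panel in state["panels"]:
        if panel["id"] in panel_ids:
            panel["color"] = color
            changed.append(panel["id"])
    return changed


TOOLS = {"list_panels": list_panels, "set_color": set_color}


def run_agent(state: dict, next_step: Callable[[list], Optional[Step]],
              max_steps: int = 10) -> list:
    """Run tools until the planner stops, recording each step in a trace."""
    trace = []
    for _ in range(max_steps):  # The cap prevents an endless loop.
        step = next_step(trace)
        if step is None:
            break
        tool = TOOLS.get(step["tool"])
        if tool is None:
            # Record the error so the planner can see it and try something else.
            result = {"error": f"unknown tool: {step['tool']}"}
        else:
            result = tool(state, **step["args"])
        trace.append({"reason": step["reason"], "tool": step["tool"], "result": result})
    return trace


def scripted_planner(trace: list) -> Optional[Step]:
    """Stand-in (assumption) for a model asked to make all time series blue."""
    if not trace:
        return {"reason": "Find the panels", "tool": "list_panels", "args": {}}
    if len(trace) == 1:
        ids = [p["id"] for p in trace[0]["result"] if p["type"] == "timeseries"]
        return {"reason": "Recolor time series panels", "tool": "set_color",
                "args": {"panel_ids": ids, "color": "blue"}}
    return None  # Nothing left to do.


trace = run_agent(dashboard, scripted_planner)
for entry in trace:
    print(entry["reason"], "|", entry["tool"], "|", entry["result"])
```

Keeping a trace of reasons, tool names, and results is one way an interface could show users how a multi-step task was carried out.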

Democratizing observability insights

Claude is changing how Grafana customers interact with their observability data. The assistant removes the need for deep technical expertise to reach actionable insights, so teams at every level can put their data to use.

“CTOs and CEOs can query their data like a seasoned SRE,” Rochau observed. Decision-makers can now get insights directly, without specialized technical knowledge or hours of data analysis. Tasks like dashboard creation take minutes through natural language conversations, letting teams focus on interpreting results and taking action rather than wrestling with query syntax.

For customers, this is a shift from reactive to proactive observability. Instead of manually investigating issues after they arise, teams receive analysis and recommendations that flag problems before they escalate.

Building the future of AI-enhanced observability

Grafana envisions AI transforming observability in profound ways. “AI will greatly shape the observability space,” Rochau predicted. “The combination of humans and agents is powerful: Agents help sift through relevant incidents and data to give a cohesive map of the situation while you focus on delivering fixes.”

Looking ahead, Grafana plans to explore Model Context Protocol integrations further, aiming to give customers more tools for solving observability challenges. Working with Anthropic, the company is pushing the boundaries of what’s possible in observability while keeping powerful insights accessible to organizations of all sizes.