Case study | Claude Platform

LaunchNotes pioneers next-gen engineering team productivity with Claude in Amazon Bedrock

Industry: Software
Company size: Small
Product: Claude Platform
Partner: AWS
Location: North America

5x faster incident identification for SRE teams

50% reduction in meeting time with automated updates

LaunchNotes uses Claude in Amazon Bedrock both to power key capabilities in its core product management platform and as the foundation of Graph, its new developer productivity solution for engineering teams. Graph combines data from GitHub, Jira, and Linear with Claude’s analysis to help R&D teams understand the context behind their development metrics.

Teams using Graph with Claude in Amazon Bedrock have achieved:

  • 5x faster incident identification for site reliability engineering (SRE) teams
  • 50% reduction in meeting time through personalized, automated updates
  • Generation of customized release notes and technical docs in seconds

Meeting the challenge of scaled engineering management

Engineering teams face increasing pressure to maintain productivity despite a recent wave of downsizing. As companies streamline their organizational structures, many engineering managers find themselves overseeing significantly larger teams.

“The macroeconomic environment has forced companies to tighten their belts, which has particularly impacted middle management in product engineering,” said Jake Brereton, COO at LaunchNotes. “Many engineering managers who previously oversaw teams of five now manage fifteen, yet still need to deliver the same quality of leadership and results.”

This rapid expansion of management scope makes it harder to keep teams aligned, maintain real-time project visibility, and address bottlenecks and anomalies early. Traditional development tools weren’t designed for these challenges.

Why LaunchNotes standardized on Claude in Amazon Bedrock

LaunchNotes first adopted Claude in its core product announcements platform. After seeing Claude’s impact there, the company found it a natural choice for Graph. “Without Claude, we might not have felt confident enough to take the bet on Graph,” said Tyler Davis, CEO at LaunchNotes. “Having a platform our engineering team was familiar with made all the difference. Claude has literally enabled us, as a business, to attack an entirely new market opportunity.”

Running Claude in Amazon Bedrock gave LaunchNotes direct model access without giving up control of customer data. “What we value most about Bedrock is the straightforward access to the Anthropic foundational models while keeping our customers’ data within our control,” said Davis. “This means we can focus on building a great user experience while ensuring our data privacy and security are sound.”

Amazon Bedrock’s deep integration with Amazon Web Services (AWS) infrastructure proved particularly valuable as LaunchNotes scaled. “Bedrock has enabled deeper integrations with our database and search infrastructure, allowing us to scale real-time updates more efficiently,” said Davis. “Cross-region inference has allowed us to maintain true high availability. Additionally, our teams have been building systems in AWS for years. Bedrock allows them to build with these new capabilities with confidence.”
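
With cross-region inference, the caller passes an inference profile ID instead of a plain model ID, and Bedrock routes the request to one of the Regions that profile covers. A minimal sketch of such a call, assuming the boto3 Converse API and a profile ID formed by adding a geography prefix such as "us." to the model ID, might look like this. The helper names, Region, and token limit are hypothetical, and this is not LaunchNotes’ code.

```python
def make_client(region: str = "us-east-1"):
    """Create a Bedrock runtime client. The default Region is an assumption."""
    import boto3  # Imported lazily; requires boto3 and AWS credentials.

    return boto3.client("bedrock-runtime", region_name=region)


def profile_id(model_id: str, geography: str = "us") -> str:
    """Hypothetical helper: prefix a model ID with a geography code.

    Assumption: a profile with this ID exists for the chosen model.
    """
    return f"{geography}.{model_id}"


def ask(client, model_id: str, prompt: str, geography: str = "us") -> str:
    """Send one user message through an inference profile; return the text."""
    response = client.converse(
        modelId=profile_id(model_id, geography),
        messages=[{"role": "user", "content": [{"text": prompt}]}],
        inferenceConfig={"maxTokens": 512},  # Illustrative limit.
    )
    # Concatenate the text blocks and skip any non-text blocks.
    blocks = response["output"]["message"]["content"]
    return "".join(block.get("text", "") for block in blocks)
```

Only the ID changes, so the application needs no Region-selection logic of its own. Which profiles exist varies by model and geography, so the ID should be checked against the Bedrock documentation.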

How Claude powers intelligent engineering management

LaunchNotes’ new product, Graph, uses Claude to transform engineering data into actionable insights. “Graph functions as an ETL platform with Claude managing the data pipelines,” said Davis. “For example, when an engineering manager asks for sprint analysis, Graph creates a pipeline that pulls data from Linear and GitHub, processes it, and delivers meaningful results.”
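
One way to picture this extract, transform, load (ETL) flow is a model that selects an ordered list of steps from an approved set, with ordinary code running them. The following is a minimal sketch under that assumption, not Graph’s actual design. The step names, record fields, and sample data are hypothetical, and a hard-coded plan stands in for Claude’s output.

```python
from typing import Any, Callable

Context = dict[str, Any]

# Hypothetical sample records standing in for Linear and GitHub responses.
ISSUES = [
    {"key": "ENG-1", "points": 3, "done": True},
    {"key": "ENG-2", "points": 5, "done": False},
    {"key": "ENG-3", "points": 2, "done": True},
]
PULLS = [
    {"issue": "ENG-1", "merged": True},
    {"issue": "ENG-2", "merged": True},
    {"issue": "ENG-3", "merged": False},
]


def extract_linear(ctx: Context) -> None:
    ctx["issues"] = ISSUES


def extract_github(ctx: Context) -> None:
    ctx["pulls"] = PULLS


def summarize_sprint(ctx: Context) -> None:
    """Total the points and flag open issues whose pull request has merged."""
    merged = {p["issue"] for p in ctx["pulls"] if p["merged"]}
    issues = ctx["issues"]
    ctx["result"] = {
        "done_points": sum(i["points"] for i in issues if i["done"]),
        "total_points": sum(i["points"] for i in issues),
        "merged_but_open": [
            i["key"] for i in issues if i["key"] in merged and not i["done"]
        ],
    }


# The approved set: a plan may only name steps registered here.
STEPS: dict[str, Callable[[Context], None]] = {
    "extract_linear": extract_linear,
    "extract_github": extract_github,
    "summarize_sprint": summarize_sprint,
}


def run_pipeline(plan: list[str]) -> Any:
    """Reject unknown steps up front, then run the plan in order."""
    unknown = [name for name in plan if name not in STEPS]
    if unknown:
        raise ValueError(f"unknown steps: {unknown}")
    ctx: Context = {}
    for name in plan:
        STEPS[name](ctx)
    return ctx["result"]


# Assumption: a model would return a plan like this for "sprint analysis".
plan = ["extract_linear", "extract_github", "summarize_sprint"]
print(run_pipeline(plan))
# {'done_points': 5, 'total_points': 10, 'merged_but_open': ['ENG-2']}
```

Joining the two sources surfaces something neither shows alone: in the sample data, ENG-2 has merged code but is still open.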

The core LaunchNotes product uses Claude to power three key features:

  • Embedded AI writing assistant that can turn any product requirements document (PRD) or tech spec into a marketing-grade announcement in seconds
  • Direct Jira integration for automated announcement creation from any epic or set of issues
  • Loom video transcription and announcement synthesis
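
Turning an epic or set of issues into an announcement plausibly starts with assembling the ticket data into a prompt. A minimal sketch of that step follows, assuming the issues have already been fetched from Jira. The Issue fields, the "Done" status filter, and the prompt wording are hypothetical rather than taken from LaunchNotes’ integration.

```python
from dataclasses import dataclass


@dataclass
class Issue:
    """Hypothetical, simplified view of a Jira issue."""
    key: str
    summary: str
    status: str


def announcement_prompt(epic: str, issues: list[Issue]) -> str:
    """Build a drafting prompt that lists only completed issues."""
    # Assumption: the workflow marks shipped work with the status "Done".
    shipped = [issue for issue in issues if issue.status == "Done"]
    if not shipped:
        raise ValueError("no completed issues to announce")
    lines = "\n".join(f"- {issue.key}: {issue.summary}" for issue in shipped)
    return (
        f"Write a customer-facing announcement for: {epic}\n"
        "Describe only the changes listed and do not add features.\n"
        f"Completed work:\n{lines}"
    )


# Hypothetical sample data; the unfinished issue is left out of the prompt.
prompt = announcement_prompt(
    "Export improvements",
    [
        Issue("APP-1", "Add CSV export", "Done"),
        Issue("APP-2", "Add PDF export", "In Progress"),
    ],
)
print(prompt)
```

Filtering in code, before the model sees the data, keeps unshipped work from leaking into a public announcement.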

Transforming team effectiveness through AI-powered insights

LaunchNotes helps engineering leaders maintain effective oversight as their teams expand. Graph delivers immediate impact across multiple workflows:

  • Makes incident identification up to 5x faster for SRE teams
  • Cuts stand-up meeting time by 50% through automated updates
  • Generates tailored, up-to-date release notes in seconds
  • Provides shared context for team meetings without manual preparation

“Our goal is to help engineering managers anticipate and prevent problems before they escalate,” said Davis. “Graph transforms hours of manual analysis into instant insights.”

The impact extends beyond customers to LaunchNotes’ own 16-person team, where Claude has become central to daily operations. “When we switched to Claude, we asked everyone to stop paying for other AI tools and standardize on the team plan,” said Brereton.

Looking toward an AI-powered future of engineering management

LaunchNotes wants to transform how engineering teams operate in an AI-driven world. While the market has focused on tools for senior leadership and individual contributors, the company sees an opportunity to serve the essential but often overlooked middle management layer.

“Most engineering tools today target either VPs and CTOs with analytics dashboards or individual contributors with coding assistance,” said Brereton. “But that middle management layer—keeping engineering teams aligned and productive—has been overlooked. That’s where we’re heading, with Claude in Amazon Bedrock as our backbone.”

Through its collaboration with Anthropic and AWS, LaunchNotes aims to let engineering managers focus on what matters most: building strong teams, making strategic decisions, and driving innovation. As companies continue to streamline their organizational structures, LaunchNotes is positioning Graph to help engineering managers not just adapt to change but thrive while leading larger, more complex teams.