Case study | Claude Platform

Graphite speeds up code review by 40x with Claude

Industry: Software
Company size: Small
Product: Claude Platform
Location: North America

800x faster

35 minutes vs 3 weeks for analysis

Human-level

performance on biomedical benchmarks

Graphite, a modern end-to-end developer platform, uses Claude to power an AI code reviewer that catches bugs and suggests fixes, changing how engineering teams at companies like Snowflake, Asana, and Ramp approach software development.

With Claude, Graphite achieves:

  • 40x faster pull request feedback loop, from 1 hour to 90 seconds
  • 96% positive feedback rate on AI-generated comments
  • 67% implementation rate of suggested changes
  • Support for hundreds of thousands of pull requests across their customer base
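
As a quick check, the 40x figure follows from the two feedback times in the first bullet, assuming "1 hour" is taken as exactly 3,600 seconds:

$$
\text{speedup} = \frac{3600\ \text{s}}{90\ \text{s}} = 40
$$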

The challenge of scaling modern code review

Code review is a critical bottleneck in modern software development. While big tech companies like Google and Facebook have sophisticated internal tools to manage this process, most engineering teams struggle with basic GitHub workflows. “The open secret in dev tools is that almost every company builds tooling on top of GitHub to improve it for teams,” said Tomas Reimers, Co-founder at Graphite.

Without proper tools, developers face mounting delays. They wait hours or days for feedback, then start another time-consuming cycle of fixes and re-reviews. In early 2023, after repeated requests from development teams, Graphite began exploring AI-powered code review. Early experiments proved disappointing. “The models would hallucinate and confidently claim problems in pull requests that didn’t exist,” said Reimers. “When the bot generated incorrect but specific statements, people were frustrated.” The team needed a model that understood code as well as a human reviewer and was accurate enough that developers could trust its comments.

Choosing Claude for superior code comprehension

After testing leading AI models, Graphite found that only Claude met its standards for code review. The team’s evaluation framework ran each model against 500 pull requests, a mix of synthetic and real-world examples containing known bugs that even experienced engineers struggled to spot. “Claude was especially good at code understanding, which for code review is incredibly important,” said Alyssa Baum, Lead AI Engineer at Graphite.
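
An evaluation of this kind might be scored along the lines of the minimal sketch below. It assumes each pull request is labeled with the line numbers of its known bugs and that precision and recall are the metrics of interest; the case study does not describe Graphite’s actual format or metrics. The names `EvalCase`, `score`, and `review` and the sample data are hypothetical.

```python
from dataclasses import dataclass
from typing import Callable


@dataclass(frozen=True)
class EvalCase:
    """Hypothetical eval record: a diff plus the lines known to contain bugs."""
    diff: str
    known_bug_lines: frozenset[int]


def score(cases: list[EvalCase], review: Callable[[str], set[int]]) -> dict[str, float]:
    """Compare the lines a reviewer flags against the labeled bug lines."""
    tp = fp = fn = 0
    for case in cases:
        flagged = review(case.diff)
        tp += len(flagged & case.known_bug_lines)   # labeled bugs that were caught
        fp += len(flagged - case.known_bug_lines)   # flags with no matching label
        fn += len(case.known_bug_lines - flagged)   # labeled bugs that were missed
    return {
        "precision": tp / (tp + fp) if tp + fp else 0.0,
        "recall": tp / (tp + fn) if tp + fn else 0.0,
    }


# Made-up data; a dictionary lookup stands in for the model call.
cases = [
    EvalCase("diff-a", frozenset({3, 7})),
    EvalCase("diff-b", frozenset()),
]
canned_flags = {"diff-a": {3}, "diff-b": {5}}
result = score(cases, lambda diff: canned_flags[diff])
print(result)  # {'precision': 0.5, 'recall': 0.5}
```

Precision is the number that penalizes hallucinated problems. A flag outside the labels is not always wrong, though, so those cases are worth a manual look before being counted against the model.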

The release of Claude 3.5 Sonnet marked a decisive breakthrough. Baum said, “Not only did our eval performance skyrocket, but it identified bugs in our test dataset that we hadn’t even realized were bugs.” Through A/B testing, the team confirmed Claude’s superior performance. “When Claude 3.5 came out, we plugged it into our system and the performance for our users was incredible.”
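
One common way to run such an A/B test is sketched below, assuming each pull request is assigned to a model by hashing its ID and counts as a success when at least one AI comment on it is implemented. The assignment scheme, the success definition, the two-proportion z-test, the function names, and the counts are all illustrative assumptions rather than Graphite’s method.

```python
import hashlib
import math


def assign_arm(pr_id: str, experiment: str) -> str:
    """Hypothetical split: the same PR always lands in the same arm."""
    digest = hashlib.sha256(f"{experiment}:{pr_id}".encode()).digest()
    return "A" if digest[0] % 2 == 0 else "B"


def two_proportion_z(hits_a: int, n_a: int, hits_b: int, n_b: int) -> tuple[float, float]:
    """Return (z, two-sided p-value) for the difference in success rates, B minus A."""
    pooled = (hits_a + hits_b) / (n_a + n_b)
    std_err = math.sqrt(pooled * (1 - pooled) * (1 / n_a + 1 / n_b))
    z = (hits_b / n_b - hits_a / n_a) / std_err
    # Two-sided tail probability of the standard normal distribution.
    p_value = math.erfc(abs(z) / math.sqrt(2))
    return z, p_value


# Made-up counts: PRs with an implemented comment, out of PRs reviewed per arm.
z, p = two_proportion_z(hits_a=50, n_a=100, hits_b=70, n_b=100)
print(f"z = {z:.2f}, p = {p:.4f}")
```

Counting outcomes per pull request rather than per comment keeps the unit of measurement the same as the unit of randomization, which the test’s independence assumption relies on.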

The partnership with Anthropic built on these technical advantages. Anthropic’s team provided guidance on evaluation frameworks and implementation strategies through a dedicated Slack channel. When Graphite’s October 2024 launch drew unexpected demand, Anthropic quickly helped raise Graphite’s rate limits to meet customer needs. “We’ve had great support from the Anthropic team,” said Reimers. “We found it to be incredibly helpful just for getting advice on how we should structure our evals and our code in general.”

Transforming code review through advanced AI architecture

Graphite’s implementation combines Claude’s reasoning capabilities with the team’s expertise in effective code review. The architecture breaks complex code analysis into discrete steps, so Claude handles one specific task at a time. Multiple validation layers, including voting, chain of reasoning, and self-critique, ensure that only high-quality comments reach developers.
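
A minimal sketch of how those three layers could fit together: sample the reviewer several times with its reasoning attached, keep findings that enough samples agree on, then let a critique pass veto the survivors. The ordering, the thresholds, and the names `Finding`, `propose`, and `critique` are assumptions for illustration, and canned stubs stand in for the model calls.

```python
from collections import Counter
from dataclasses import dataclass
from typing import Callable


@dataclass(frozen=True)
class Finding:
    """Hypothetical candidate comment, with the model's reasoning attached."""
    line: int
    kind: str
    reasoning: str


def vote(samples: list[list[Finding]], min_votes: int) -> list[Finding]:
    """Keep findings whose (line, kind) appears in at least min_votes samples."""
    counts: Counter = Counter()
    first_seen: dict[tuple[int, str], Finding] = {}
    for sample in samples:
        # Deduplicate within a sample so each sample casts one vote per finding.
        for key, finding in {(f.line, f.kind): f for f in sample}.items():
            counts[key] += 1
            first_seen.setdefault(key, finding)
    return [first_seen[key] for key, n in counts.items() if n >= min_votes]


def review(
    diff: str,
    propose: Callable[[str], list[Finding]],
    critique: Callable[[str, Finding], bool],
    n_samples: int = 3,   # assumed value
    min_votes: int = 2,   # assumed value
) -> list[Finding]:
    samples = [propose(diff) for _ in range(n_samples)]   # reasoning step
    agreed = vote(samples, min_votes)                     # voting step
    return [f for f in agreed if critique(diff, f)]       # self-critique step


# Canned samples stand in for three independent model responses.
canned = iter([
    [Finding(4, "swapped-args", "caller passes height first"),
     Finding(9, "naming", "a longer name might read better")],
    [Finding(4, "swapped-args", "argument order differs from signature"),
     Finding(9, "naming", "variable name is short")],
    [Finding(12, "null-check", "value might be None")],
])

posted = review(
    "example diff",
    propose=lambda diff: next(canned),
    critique=lambda diff, f: f.kind != "naming",  # stub: veto a subjective comment
)
print([(f.line, f.kind) for f in posted])  # [(4, 'swapped-args')]
```

Each layer removes a different kind of noise here: voting drops the finding only one sample raised, and the critique pass drops the one the samples agreed on but that is a matter of taste.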

The platform focuses on objective bugs, not subjective suggestions. It addresses issues like:

  • Function parameter ordering errors
  • Copy-paste mistakes
  • Security vulnerabilities
  • Logic inconsistencies
  • Best practice violations
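
To make the first category concrete, the sketch below shows a parameter ordering error and why it counts as objective: the call can be checked against the function’s signature. It uses a simple rule-based check on Python’s `ast` module as a stand-in, not the Claude-based analysis Graphite uses, and the names `find_swapped_args`, `resize`, and `thumbnail` are hypothetical.

```python
import ast


def find_swapped_args(source: str) -> list[tuple[int, list[str], list[str]]]:
    """Flag calls whose argument names match the parameters in a different order."""
    tree = ast.parse(source)
    # Map each function defined in the file to its positional parameter names.
    params = {
        node.name: [a.arg for a in node.args.args]
        for node in ast.walk(tree)
        if isinstance(node, ast.FunctionDef)
    }
    findings = []
    for node in ast.walk(tree):
        if not (isinstance(node, ast.Call) and isinstance(node.func, ast.Name)):
            continue
        expected = params.get(node.func.id)
        # Only handle known functions called with plain variable arguments.
        if expected is None or not all(isinstance(a, ast.Name) for a in node.args):
            continue
        actual = [a.id for a in node.args]
        if actual != expected and sorted(actual) == sorted(expected):
            findings.append((node.lineno, actual, expected))
    return findings


# Hypothetical code under review: the call on line 5 swaps the arguments.
SOURCE = """\
def resize(width, height):
    return (width, height)

def thumbnail(width, height):
    return resize(height, width)
"""

print(find_swapped_args(SOURCE))
# [(5, ['height', 'width'], ['width', 'height'])]
```

A rule like this only works when argument names happen to mirror parameter names; catching the same mistake under different names requires understanding what the values mean.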

When it identifies an issue, the system automatically generates a suggested fix that developers can apply with a single click, shortening the traditional fix-and-review cycle.
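
One familiar mechanism for one-click fixes is GitHub’s suggested changes, where a review comment contains a fenced block labeled `suggestion` that replaces the commented line. The sketch below, with hypothetical helpers `suggestion_comment` and `apply_fix`, only illustrates the idea.

```python
FENCE = "`" * 3  # three backticks open and close the suggestion block


def suggestion_comment(explanation: str, replacement: str) -> str:
    """Hypothetical helper: build a review comment body with a suggested change."""
    return f"{explanation}\n\n{FENCE}suggestion\n{replacement}\n{FENCE}"


def apply_fix(source: str, line: int, replacement: str) -> str:
    """Hypothetical helper: mimic accepting the suggestion on a 1-indexed line."""
    lines = source.splitlines()
    lines[line - 1] = replacement
    return "\n".join(lines) + "\n"


# Made-up copy-paste mistake: the second line should read point.y.
original = "x = point.x\ny = point.x\n"
fix = "y = point.y"

body = suggestion_comment("Likely copy-paste mistake: y is assigned point.x.", fix)
patched = apply_fix(original, line=2, replacement=fix)
print(body)
print(patched)
```

Because the comment carries the exact replacement text, accepting it skips the step where the author rewrites the line by hand.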

Graphite product screen

Delivering measurable impact for development teams

Graphite’s AI-powered approach has transformed the development workflow for its customers. Brian Michel of The Browser Company said, “Graphite Reviewer strikes a good balance between showing problems and not being annoying. It’s different from other AI tools because it actually works. I’m able to iterate faster and produce something that is workable faster. This helps as a single developer because you’re really not alone anymore.”

The impact extends beyond individual developers to entire engineering organizations. “Graphite has been a game-changer for the team at Ramp,” said Nik Koblov, Head of Engineering at Ramp. “The AI reviewer’s automatic comments catch subtle errors before they become bugs, helping us maintain quality without slowing down. Overall, Graphite has made our workflow smoother and more productive.”

This quality-at-speed advantage resonates across Graphite’s customer base. “Graphite Reviewer is impressively high-signal: it has already caught several real bugs before they make it to customers, which is a valuable addition to our developer workflow,” said Ben Kraft from Notion.

The system currently provides actionable feedback on one in five pull requests, approaching the industry standard for human reviewers, who comment on one in three. With 67% of AI suggestions leading to code changes and a 96% positive feedback rate, Graphite shows that AI can match human-level code review quality while operating at machine speed.
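
Two of these figures use different denominators, which the sketch below makes explicit. Coverage is measured per pull request and implementation per suggestion; the `Comment` record and sample data are hypothetical.

```python
from dataclasses import dataclass


@dataclass(frozen=True)
class Comment:
    """Hypothetical log entry for one AI review suggestion."""
    pr_id: int
    implemented: bool


def review_metrics(comments: list[Comment], total_prs: int) -> dict[str, float]:
    """Compute two rates, each with its own denominator."""
    return {
        # Share of all PRs that received at least one comment.
        "coverage": len({c.pr_id for c in comments}) / total_prs,
        # Share of suggestions that led to a code change.
        "implementation": sum(c.implemented for c in comments) / len(comments),
    }


# Made-up log: four comments across two of four pull requests.
log = [
    Comment(1, True),
    Comment(1, True),
    Comment(2, False),
    Comment(2, True),
]
metrics = review_metrics(log, total_prs=4)
print(metrics)
```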

Looking ahead to AI-augmented development

Graphite envisions a fundamental transformation in software development over the next decade. Reimers said, “Our belief here at Graphite is 10 years from now, individuals aren’t going to write software. LLMs will write the majority of the code, and they’ll be guided by or collaborate with humans who connect their product to the outside world.”

Through its partnership with Anthropic, Graphite is leading this shift. By automating time-consuming reviews, catching subtle bugs, and enabling one-click fixes, it frees developers to focus on what humans do best: making the high-level architectural decisions that shape the future of software. Together, Graphite and Claude are turning code review from a bottleneck into an accelerator of human creativity and engineering excellence.