Case study | Claude Agent SDK

Greptile builds truly agentic code review with Claude Agent SDK

Industry: Software
Company size: Small
Product: Claude Agent SDK, Claude Code
Location: North America

~90% cache hit rates

Prompt caching through the Agent SDK dramatically reduces costs and increases compute efficiency

1 million

Issues caught per month

Greptile builds AI agents that review pull requests with full codebase context. The company serves more than 2,000 organizations, from startups to enterprises like NVIDIA, Brex, and Coinbase, helping engineering teams catch bugs and anti-patterns before they ship to production.

With Claude Agent SDK, Greptile:

  • Achieves ~90% cache hit rates, dramatically reducing costs for both Greptile and self-hosting customers
  • Enables multi-hop code investigation that follows leads across git history, similar functions, and pull request context
  • Ships new capabilities faster by focusing engineering time on specialized tooling rather than harness infrastructure
  • Powers autonomous code review that iteratively investigates issues rather than following rigid workflows
  • Provides enterprise customers with cost-effective self-hosting options through efficient compute usage

The problem

Most AI code review tools follow predetermined paths. They scan a pull request, run through a fixed checklist, and surface findings in a predictable sequence. Greptile sees code review as an investigation, not a checklist. When skilled engineers spot something unusual, they don’t follow a script. They dig deeper, examine context, trace history, and connect dots across the codebase.

Greptile’s team recognized this gap. They had built specialized tools for the investigative work: utilities for grabbing codebase context, finding semantically similar functions, retrieving git history, and more. But their orchestration layer forced these tools into a rigid flowchart. Each step revealed new information, but the system couldn’t act on those discoveries because it was locked into a predetermined sequence.
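
The limitation is easier to see in a minimal sketch of a fixed pipeline. This is not Greptile’s code: the tool names, their order, and their canned outputs are all hypothetical stand-ins for the utilities described above.

```python
# Hypothetical stand-ins for review tools; outputs are canned for illustration.
def get_context(pr: str) -> list[str]:
    return [f"context for {pr}"]


def get_history(pr: str) -> list[str]:
    return [f"recent commits for {pr}"]


def find_similar(pr: str) -> list[str]:
    return ["lead: calc_total differs from similar functions"]


# Assumed order: fixed before the review starts.
PIPELINE = [get_context, get_history, find_similar]


def fixed_review(pr: str) -> list[str]:
    findings: list[str] = []
    for step in PIPELINE:
        # Each step receives only the PR, never the findings gathered so far.
        findings.extend(step(pr))
    return findings


print(fixed_review("example-pr")[-1])
# lead: calc_total differs from similar functions
```

In this sketch the most interesting lead arrives in the last step. The history lookup has already run, so nothing can go back and ask why that function changed.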

“We wanted to build a system where Greptile could be truly multi-hop and autonomous, where every step reveals new information, and the next step can be based on that information instead of following a rigid flowchart,” says Daksh Gupta, Co-founder and CEO of Greptile.

The team needed an orchestration layer as intelligent as their tooling, one that would let their code review agent think like a skilled engineer.

Building an agentic code review system with the Agent SDK

The Greptile team considered building their own agent harness but quickly realized where their time would be better spent. “It became clear to us that the value was to spend all of our time building better tools for code review,” Gupta says. For a team of 10 engineers, that focus matters.

The Claude Agent SDK offered a powerful orchestration layer that would let them focus on their domain expertise rather than infrastructure. The decision also reflected a technical intuition: agent harnesses and models are tightly coupled. “It was clear to us that models and harnesses would be coupled, and the models were the best,” Gupta explains. “That was a really big advantage for the Anthropic SDK.”

Greptile uses Claude for multi-hop code investigation

Claude now powers Greptile’s investigative approach to code review. When the agent spots a calculation that looks unusual or a function that differs from similar ones across the codebase, it can autonomously decide what to investigate next. It might examine git history to understand why something changed, trace a commit back to its original pull request to read the context, or compare the code against patterns elsewhere in the repository. “It’s acting like an investigative reporter or detective,” Gupta explains. “We have all the tooling for the detective, and what we wanted was a really powerful orchestrator for it.”
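
The multi-hop pattern can be sketched as a loop in which the evidence so far selects the next tool call. This is a rough illustration, not Greptile’s implementation or the Agent SDK’s API: every name and canned result is hypothetical, and a small scripted policy stands in for the model’s decision.

```python
from typing import Callable, NamedTuple, Optional


class Action(NamedTuple):
    tool: str
    arg: str


Evidence = list[tuple[Action, str]]

# Hypothetical tools with canned results.
TOOLS: dict[str, Callable[[str], str]] = {
    "compare_similar": lambda fn: "differs" if fn == "calc_total" else "consistent",
    "git_history": lambda fn: "commit:abc123",
    "find_pull_request": lambda sha: f"pull request context for {sha}",
}


def scripted_policy(evidence: Evidence) -> Optional[Action]:
    """Assumption: simple rules replace the model's choice of next step."""
    action, result = evidence[-1]
    if result == "differs":
        return Action("git_history", action.arg)
    if result.startswith("commit:"):
        return Action("find_pull_request", result.split(":", 1)[1])
    return None  # No open lead remains, so the investigation ends.


def investigate(first: Action, max_hops: int = 10) -> Evidence:
    evidence: Evidence = []
    action: Optional[Action] = first
    # The hop limit keeps a runaway investigation bounded.
    while action is not None and len(evidence) < max_hops:
        evidence.append((action, TOOLS[action.tool](action.arg)))
        action = scripted_policy(evidence)
    return evidence


print([a.tool for a, _ in investigate(Action("compare_similar", "calc_total"))])
# ['compare_similar', 'git_history', 'find_pull_request']
print([a.tool for a, _ in investigate(Action("compare_similar", "format_date"))])
# ['compare_similar']
```

The same starting step yields three hops for the unusual function and one for the ordinary function, because the path depends on what each step returns.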

Greptile runs on Claude Opus 4.5. “We believe it to be the best coding model for everything we’re trying to achieve with detecting bugs and anti-patterns in code,” Gupta says. “The prompt caching works well for our use case, and the integration with MCP has been valuable.”

Greptile also makes heavy use of the SDK’s sub-agent capabilities. One sub-agent handles memory retrieval, pulling from a bank that includes the team’s stated coding standards, idiosyncrasies Greptile has learned about the codebase, and context from documentation, CLAUDE.md files, and Cursor rules. This accumulated knowledge informs every review.
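
A minimal sketch of the retrieval task such a sub-agent performs might look like the following. The memory entries and function names are hypothetical, and plain keyword overlap is swapped in for whatever retrieval method Greptile actually uses.

```python
import re
from typing import NamedTuple


class Memory(NamedTuple):
    source: str
    text: str


# Hypothetical memory bank, drawn from several kinds of source.
BANK = [
    Memory("coding standard", "Use Decimal for currency amounts"),
    Memory("learned quirk", "Billing stores currency amounts as cents"),
    Memory("CLAUDE.md", "Run lint before every commit"),
    Memory("Cursor rules", "Prefer named exports"),
]


def tokens(text: str) -> set[str]:
    return set(re.findall(r"[a-z0-9]+", text.lower()))


def retrieve(query: str, bank: list[Memory], k: int = 2) -> list[Memory]:
    """In this sketch, relevance is the number of words shared with the query."""
    wanted = tokens(query)
    scored = [(len(wanted & tokens(m.text)), m) for m in bank]
    relevant = [pair for pair in scored if pair[0] > 0]
    relevant.sort(key=lambda pair: pair[0], reverse=True)
    # Only the top k entries are handed back to the main reviewer.
    return [m for _, m in relevant[:k]]


hits = retrieve("billing diff changes currency amounts", BANK)
print([m.source for m in hits])
# ['learned quirk', 'coding standard']
```

In this sketch, the main reviewer receives a few relevant entries instead of the whole bank.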

The team also uses hooks to inject determinism where it matters. For code review, that means ensuring every file in a pull request gets examined, an essential guarantee for enterprise customers who need thorough, consistent coverage.
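
One way such a guarantee could work is sketched here, assuming the harness runs one callback after each file read and another when the agent tries to finish. The class, method names, and file paths are hypothetical and do not mirror the SDK’s hook signatures or Greptile’s code.

```python
from typing import Iterable, Optional


class CoverageGuard:
    """Hypothetical hook state: the changed files not yet examined."""

    def __init__(self, changed_files: Iterable[str]) -> None:
        self.pending = set(changed_files)

    def on_file_read(self, path: str) -> None:
        # Assumption: reading a file counts as examining it.
        # discard() ignores reads of files outside the pull request.
        self.pending.discard(path)

    def on_stop(self) -> Optional[str]:
        # Return a reason to keep going, or None to let the agent finish.
        if self.pending:
            return "Still unreviewed: " + ", ".join(sorted(self.pending))
        return None


guard = CoverageGuard(["src/api.py", "src/db.py"])
guard.on_file_read("src/api.py")
print(guard.on_stop())  # Still unreviewed: src/db.py
guard.on_file_read("src/db.py")
print(guard.on_stop())  # None
```

Under these assumptions the model still chooses its own path through the review, while ordinary code decides whether coverage is complete.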

The outcome

Greptile catches a precision calculation bug in NVIDIA’s PhysicsNeMo, then backs it up with evidence when the author pushes back.

The shift to the Agent SDK delivered immediate efficiency gains. Greptile now achieves cache hit rates close to 90%, which translates to meaningful cost savings across its operation. Customers who self-host Greptile on their own Anthropic instances can roll out AI code review at larger scale without proportional cost increases. “Now with the Agent SDK, we have true autonomy: every step creates new information, and the next step can be based on that information,” Gupta says. “This has fundamentally changed how our code review agent operates.”
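
A back-of-the-envelope sketch suggests why the hit rate matters so much. It assumes the hit rate is a share of input tokens, that every miss is written to the cache, and that cache reads cost 0.1x and cache writes 1.25x the base input price. Those multipliers are assumptions to check against current pricing, output tokens are ignored, and the results are not Greptile’s reported savings.

```python
def relative_input_cost(
    hit_rate: float,
    read_mult: float = 0.10,   # Assumed cache-read price vs. base input price.
    write_mult: float = 1.25,  # Assumed cache-write price vs. base input price.
) -> float:
    """Input cost as a fraction of the uncached cost (1.0 means no savings)."""
    if not 0.0 <= hit_rate <= 1.0:
        raise ValueError("hit_rate must be between 0 and 1")
    # Hits are billed as cache reads; misses are assumed to be cache writes.
    return hit_rate * read_mult + (1.0 - hit_rate) * write_mult


print(f"{relative_input_cost(0.9):.3f}")  # 0.215
print(f"{relative_input_cost(0.5):.3f}")  # 0.675
```

Under these assumptions, a 90% hit rate brings input cost to roughly a fifth of the uncached figure, compared with about two thirds at 50%.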

The deeper impact is in what Greptile can now build. “The Agent SDK has allowed us to ship faster with far more cost effectiveness and allows us to focus deeply on building specialized tooling,” Gupta says. “We can focus all our energy on building highly specialized tools for the specific types of things we want to achieve.”

Rather than maintaining harness infrastructure, the team invests that engineering time in the tools that make code review useful: better codebase understanding, smarter similarity detection, and richer git history analysis.

The results show up in production. In one example from an NVIDIA open-source repository, Greptile flagged an issue that the reviewing engineer initially disputed. The agent responded with additional evidence, including comparisons to similar functions across the codebase and relevant git history, and the engineer acknowledged the catch was correct. The agentic architecture enables exactly this kind of multi-step investigation, in which the agent can defend its findings with evidence.

Customers have noticed the difference. “Despite having a tech stack that has repeatedly proven difficult for AI to grasp, Greptile has delivered consistent review insights with a good signal-to-noise ratio that has won over even our most discerning engineers,” says Jarrod Ruhdland, Principal Engineer at Brex.

Greptile continues to expand what’s possible with the Agent SDK, building new capabilities that would have been far more difficult to develop and maintain without it. For a company reviewing over a billion lines of code each month, the ability to focus on domain expertise rather than infrastructure has become a strategic advantage.
