Case study | Claude Platform

Gumroad’s customer support team ships code with Claude

Industry: Software
Company size: Small
Product: Claude Platform
Location: North America

300% increase in new features shipped to production

4x faster feature deployment with AI assistance

Gumroad, an e-commerce platform for digital creators, uses Claude to let every team member make a meaningful impact on its product. With Claude, Gumroad has improved its customer support, shipped features faster, and built a “just fix it” culture across the company.

  • 300% increase in new features shipped to production
  • 4x faster feature deployment
  • Significantly less context switching for engineers, who are pulled away less often to answer customer support tickets

Enhancing agility in a remote-first culture

Gumroad, which lets creators sell digital products directly to their audience, wanted to strengthen its innovative edge. As a remote-first, cooperative company, it depended on every team member being able to respond swiftly to customer needs and contribute to product development.

Sahil Lavingia, founder and CEO of Gumroad, said, “Gumroad’s remote-first culture and cooperative business approach make it special. We’ve pioneered a unique model where team members, including customer support staff, contribute to product development.” This flat structure fostered innovation, but it also created a need for tools that help non-technical staff take on technical tasks.

Lavingia approached AI cautiously at first. “I was concerned about its potential impact on creative industries,” he said. That view shifted once he saw what Claude could do. “Seeing how Claude enhances productivity without replacing human creativity changed my perspective,” Lavingia explained. “I realized AI could be a powerful tool for creators and our team.”

Choosing Claude for speed, accuracy, and versatility

Gumroad chose Claude 3.5 Sonnet for its speed, accuracy, and versatility in coding tasks.

“Claude 3.5 Sonnet is the only model fast and smart enough to assist in writing code more efficiently than a human engineer. It has virtually no hallucinations, which is important when writing code, and it’s super fast.”

— Sahil Lavingia, Founder and CEO of Gumroad

Vatsal Kaushik, from Gumroad’s customer support team, added, “Claude is also quite accurate at locating the appropriate files and sections of the codebase that require editing. This saves a lot of time for customer supporters who lack the contextual knowledge of engineers when dealing with an evolved codebase.”

Initially, some Gumroad engineers were reluctant to switch to an integrated development environment (IDE) that supported Claude, but every engineer has since made the move. On convincing the team to switch, Lavingia said, “There’s no way to know how delicious something is without tasting it. To achieve that, I had to do a little ‘Founder Mode’, but it did not take more than a couple months for the entire team of 30+ people to be on board.”

Claude improves customer support and expedites feature development

Since adopting Claude, Gumroad’s customer support team has gone beyond answering queries and now proactively improves the platform.

“Our customer support team uses Claude to triage and often fix issues, reducing the load on our engineering team,” Lavingia explained. This enables support staff to take on tasks that previously required engineering intervention.

With these new capabilities, the customer support team led development of the following features:

  • Keyboard shortcuts for replying to tickets, to shorten response times
  • Sorting based on creator earnings, to improve the user experience
  • Removal of assigned tickets from the “all” queue, to make the workflow more efficient
  • Support ticket analytics, to provide insight into support activity
  • Broad updates to the help documentation, to give users more complete guidance
  • Improved purchase lookup, to resolve issues more quickly

Kaushik said, “Claude has effectively promoted us customer supporters at Gumroad. Just months ago, we primarily answered creators’ questions after they reached out. Now, not only do we resolve queries faster but also actively improve the platform by shipping features and squashing bugs.”

Driving impressive business results and user benefits

The integration of Claude has improved Gumroad’s operations and user experience. Lavingia reported, “Quantitatively, the team has increased our shipping pace by 300% — shipping 4 commits in the time it took to ship 1.”
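
A quick worked check shows why “300%” and “4x” describe the same change. This is a minimal sketch that takes the quoted ratio at face value; the symbols are illustrative assumptions, with $T$ as the time once needed to ship one commit, and $r_0$ and $r_1$ as the shipping rates before and after.

$$
% Illustrative symbols: T, r_0, r_1 are assumptions, not Gumroad metrics
r_0 = \frac{1}{T}, \qquad r_1 = \frac{4}{T}
$$

$$
\frac{r_1}{r_0} = 4, \qquad \frac{r_1 - r_0}{r_0} = \frac{4 - 1}{1} = 3 = 300\%
$$

Under the same assumptions, the average time per commit falls from $T$ to $T/4$, a 75% reduction.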

The impact extends beyond productivity. Job satisfaction at Gumroad has increased as team members expand their skills and contribute more directly to product development. For users, the result is a more responsive platform that evolves to meet their needs and makes it easier to monetize their creative work.

Looking forward: AI-powered innovation for creators

Using Claude’s evolving capabilities, Gumroad aims to build a more robust ecosystem for creators, one in which AI enhances human creativity rather than replacing it. This positions Gumroad at the forefront of e-commerce for digital creators, with Claude as a key driver of its success and innovation.

Lavingia outlined what may come next for Gumroad: “We’re exploring ways AI can help creators improve product descriptions and generate new product ideas. We’re also exploring AI applications for legal document generation, natural language account management, and automated content moderation.”

More generally, Lavingia envisions a future where AI empowers rather than replaces human creativity. “I don’t think artists, writers, and engineers will be ‘unemployed’ by AI. Instead, they’ll be promoted to directors, editors, and product managers. This is an exciting future for humans who enjoy being creative and thoughtful—like everyone we hire at Gumroad.”