Case study | Claude Platform

Harvey transforms legal work with Claude

Industry: Legal
Company size: Small
Product: Claude Platform
Location: North America

Under 1 month

deployment across enterprise platform

Highest performance

on BigLaw Bench evaluation

Harvey helps law firms and Fortune 500 enterprises transform how they handle contract analysis, due diligence, and litigation by integrating Claude’s advanced reasoning into its domain-specific AI platform.

Key results with Claude:

  • Deployed Claude across the platform in under one month
  • Achieved one of the highest performance scores on Harvey’s proprietary BigLaw Bench evaluation
  • Delivered statistically significant improvements on complex workflows requiring long-context reasoning
  • Rolled out Claude at enterprise scale with enterprise-grade security and privacy

AI for legal professionals must reason deeply over thousands of documents while maintaining the precision that legal work demands. With customers ranging from global law firms to Fortune 500 enterprises, Harvey needs AI models that excel at contract analysis, due diligence, compliance, and litigation support.

“Our secret sauce is this environment where we have domain experts embedded into teams and processes,” said Niko Grupen, Head of Applied AI at Harvey. “We have legal researchers who are former Big Law attorneys sitting alongside AI researchers and engineers. They whiteboard together from concept, mapping legal problems to model problems.”

This deep domain expertise drives Harvey’s rigorous approach to model selection. “Evaluation of models for domain-specific tasks is one of our core strengths at Harvey,” said Grupen. The company tests every model on BigLaw Bench, its proprietary benchmark that measures an AI model’s ability to complete real-world legal tasks. Model outputs are graded for both substance (including accuracy, materiality, and hallucination rates) and form (such as tone, length, and formatting).
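
A minimal sketch of how a substance-and-form rubric like this could be scored. Only the six criteria come from the description above. The 0-to-1 scale, the equal averaging within each group, the 75/25 weighting, and the names Grade and score are all assumptions for illustration, not BigLaw Bench’s actual method.

```python
from dataclasses import dataclass

# Hypothetical weights: how BigLaw Bench combines its criteria is not stated.
SUBSTANCE_WEIGHT = 0.75
FORM_WEIGHT = 0.25


@dataclass(frozen=True)
class Grade:
    """Hypothetical per-output grade; every field is assumed to lie in [0, 1]."""
    accuracy: float
    materiality: float
    hallucination_rate: float  # lower is better, unlike the other fields
    tone: float
    length: float
    formatting: float


def score(g: Grade) -> dict:
    # Invert the hallucination rate so that higher is better for every term.
    substance = (g.accuracy + g.materiality + (1 - g.hallucination_rate)) / 3
    form = (g.tone + g.length + g.formatting) / 3
    overall = SUBSTANCE_WEIGHT * substance + FORM_WEIGHT * form
    # Return the two sub-scores alongside the blended number.
    return {"substance": substance, "form": form, "overall": overall}


# Made-up grade: well formatted, but weak on substance.
polished_but_wrong = score(Grade(0.5, 0.5, 0.5, 1.0, 1.0, 1.0))
```

Reporting substance and form separately keeps a polished draft from hiding factual problems behind a single blended score.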

Harvey chose Claude for superior long-context performance

When Harvey evaluated models for its platform expansion, Claude ranked among the top performers. “We found that Claude is one of the highest performing models on our evaluations,” said Grupen.

What distinguished Claude was its long-context reasoning, a critical capability for legal work involving extensive documents. “We’ve seen it perform really well on complex workflows that require long-context reasoning,” Grupen explained. “The ability to effectively reason over a maximally-utilized context window remains a significant challenge, and Claude performs really well at upper token thresholds.”
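
One way to check performance at upper token thresholds is to group evaluation scores by how much of the context window each task fills. This is a rough sketch, not Harvey’s procedure: the function name, the quartile bucket edges, the window size, and the sample scores are all made up for illustration.

```python
from collections import defaultdict
from statistics import mean


def score_by_context_use(results, window_tokens, edges=(0.25, 0.5, 0.75, 1.0)):
    """Hypothetical helper: mean score per context-utilization bucket.

    results is an iterable of (prompt_tokens, score) pairs. Each key in the
    returned dict is the upper edge of a non-empty bucket.
    """
    buckets = defaultdict(list)
    for tokens, task_score in results:
        used = tokens / window_tokens
        if used > edges[-1]:
            raise ValueError("task exceeds the largest bucket edge")
        # Place the task in the first bucket whose upper edge covers it.
        upper = next(edge for edge in edges if used <= edge)
        buckets[upper].append(task_score)
    return {edge: mean(buckets[edge]) for edge in edges if edge in buckets}


# Made-up scores and an assumed window size, not real benchmark data.
sample = [(10_000, 0.5), (20_000, 1.0), (90_000, 0.25), (100_000, 0.75)]
by_bucket = score_by_context_use(sample, window_tokens=100_000)
print(by_bucket)  # {0.25: 0.75, 1.0: 0.5}
```

A drop between the lowest and highest buckets shows degradation on long inputs that an overall average would hide.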

Harvey’s three-pillar evaluation process tested models on BigLaw Bench, in real-world product environments, and through unstructured assessments by both AI and legal researchers. Claude delivered statistically significant improvements on complex workflows where long-context reasoning is essential. This performance, combined with Harvey’s commitment to offering customers a choice of models, made Claude an ideal addition to the platform.
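
The statistical test behind that result is not specified. As one plausible approach, a paired sign-flip permutation test compares two models graded on the same tasks and asks how often a gap this large would appear if neither model were better. The function name and scores in this sketch are hypothetical.

```python
from itertools import product


def paired_sign_flip_p(baseline, candidate):
    """Exact two-sided p-value for paired scores (hypothetical helper).

    Enumerates all 2**n sign assignments, so it suits small n only.
    """
    if len(baseline) != len(candidate):
        raise ValueError("both models must be scored on the same tasks")
    diffs = [c - b for b, c in zip(baseline, candidate)]
    observed = abs(sum(diffs))
    # Under the null hypothesis, each difference is equally likely to be + or -.
    extreme = sum(
        1
        for signs in product((1, -1), repeat=len(diffs))
        # The small tolerance guards against floating-point rounding.
        if abs(sum(s * d for s, d in zip(signs, diffs))) >= observed - 1e-12
    )
    return extreme / 2 ** len(diffs)


# Made-up grades for six tasks; the candidate wins every one.
p_value = paired_sign_flip_p([6, 7, 5, 8, 6, 7], [8, 8, 7, 9, 8, 8])
print(p_value)  # 0.03125
```

Pairing by task removes variation caused by some tasks being harder than others. For larger task sets, sampling random sign assignments would replace full enumeration.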

Claude available across Harvey’s platform

Harvey customers can select Claude models across key product surfaces, including Assistant, Vault, and Workflows, to review and draft documents more efficiently and in the voice and tone of their organization or end customers. The Workflows product, in particular, is highly customizable and well suited to Claude’s instruction-following capabilities.

“We’re taking complex legal tasks and turning them into end-to-end, interactive journeys. Instead of wrestling with natural-language prompts, you can engage with a Harvey agent that guides the process — proactively asking for input, asking the right follow-up questions, handling the heavy lifting behind the scenes, and surfacing intermediate work product for review.”

This human-in-the-loop approach is pivotal. “At every checkpoint you can step in (add, edit, delete, or reshape content) before giving it your stamp of approval,” Grupen explained. “The Harvey system then comes up with the final work product from there.”
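
The checkpoint pattern Grupen describes can be sketched as a loop in which each step’s draft passes through a reviewer before the next step runs. This is an illustration only, not Harvey’s implementation: run_workflow, the step names, the stub functions standing in for model calls, and the convention that returning None withholds approval are all assumptions.

```python
class WorkflowHalted(Exception):
    """Hypothetical signal that the reviewer withheld approval."""


def run_workflow(request, steps, review, finalize):
    """Run named steps in order, pausing for human review after each one."""
    approved = request
    for name, step in steps:
        draft = step(approved)          # intermediate work product
        decision = review(name, draft)  # approved text (possibly edited) or None
        if decision is None:
            raise WorkflowHalted(f"stopped at checkpoint: {name}")
        approved = decision             # later steps see only approved text
    return finalize(approved)


# Hypothetical stubs standing in for model calls.
steps = [
    ("issues", lambda text: f"{text} | issues: indemnity cap"),
    ("summary", lambda text: f"{text} | summary drafted"),
]


def reviewer(name, draft):
    # Stand-in for a lawyer who adds a missed issue at the first checkpoint.
    return draft + ", governing law" if name == "issues" else draft


result = run_workflow("Review NDA", steps, reviewer, lambda t: f"FINAL: {t}")
print(result)
# FINAL: Review NDA | issues: indemnity cap, governing law | summary drafted
```

Because each step consumes the reviewed text rather than the raw draft, a correction made early carries through to the final work product.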

Rapid deployment meets enterprise security demands

Harvey integrated Claude into its platform in under a month, a remarkable pace for an enterprise deployment. “Initial feedback from beta testers has been quite strong,” Grupen noted.

The deployment had to meet stringent enterprise requirements: security and privacy standards, strict compliance protocols, and significant capacity across multiple regions (in accordance with local data processing requirements). The swift implementation reflected both Harvey’s technical capabilities and Anthropic’s support throughout the process. “Working with the Anthropic team has been a real delight. We’ve had support from day one, from leadership all the way to the implementation team,” Grupen shared. “We’re a company that moves at the speed of light, and having a partner that’s in the trenches with us goes a long way.”
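
Spreading capacity across regions while honoring local data processing requirements typically means treating region as a hard constraint on routing. The sketch here shows one way to do that; the Deployment type, region labels, and capacity figures are hypothetical and do not describe Harvey’s or Anthropic’s infrastructure.

```python
from dataclasses import dataclass


@dataclass(frozen=True)
class Deployment:
    """Hypothetical record of a model deployment and its spare capacity."""
    name: str
    region: str
    free_slots: int


def route(required_region, deployments):
    """Pick the in-region deployment with the most free capacity."""
    eligible = [
        d for d in deployments
        if d.region == required_region and d.free_slots > 0
    ]
    if not eligible:
        # Fail closed: never spill a request into another region.
        raise RuntimeError(f"no capacity available in {required_region}")
    return max(eligible, key=lambda d: d.free_slots)


# Made-up fleet for illustration.
fleet = [
    Deployment("eu-a", "eu", 2),
    Deployment("eu-b", "eu", 5),
    Deployment("us-a", "us", 40),
    Deployment("apac-a", "apac", 0),
]
print(route("eu", fleet).name)  # eu-b
```

The region filter runs before any load balancing, so spare capacity elsewhere cannot override a data processing requirement.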

With Claude on Harvey’s platform, legal teams are better equipped for their most complex matters. Whether conducting due diligence on massive data rooms, drafting sophisticated agreements, or navigating intricate regulatory requirements, lawyers across Harvey’s global customer base have AI that understands the nuances of their work.

Looking ahead, Harvey plans to expand Claude’s role in areas where deep reasoning matters most. The team is particularly excited about the growing interplay between models and agents, especially in products like Workflows. “This ecosystem of models and their instruction-following capabilities become really important as we innovate,” said Grupen. “We’re optimistic about how we can evolve and grow together.”