Case study | Claude Platform

Headstart accelerates software development by up to 100x with Claude

Industry: Software
Company size: Small
Product: Claude Platform
Location: North America

10-100x faster software development

90-97% of client code written by Claude

Headstart, an AI-native software development company, uses Claude to deliver enterprise software projects in weeks instead of months while maintaining high security standards.

With Claude, Headstart has achieved:

  • 10-100x faster software development
  • 90-97% of client code written by Claude
  • Project timelines cut from months to weeks

Making AI-powered software development accessible

When Nicole Hedley founded Headstart in December 2022, she saw an opportunity to radically accelerate software development with AI. As an experienced engineer, she recognized that traditional development incentives and timelines didn’t match what AI could now do. Headstart helps companies put AI to work to speed up their development process. “I started it by taking on projects I knew I could complete. And then all of a sudden, I could complete a lot more,” Hedley explains.

Why Headstart chose Claude

Headstart uses multiple AI models but defaults to Claude for most coding tasks. After the release of Claude 3.5 Sonnet, the company went all-in on Claude, drawn by its performance and user experience. “When Sonnet 3.5 launched, I once again defaulted to it,” explains Hedley. She particularly values Claude’s intuitive interface: “I much prefer Anthropic’s UX. I think it’s great.” Support for working with individual files, easy copy-paste, and fast responses make it her go-to tool. Although she has access to AI-integrated code editors, Hedley consistently chooses Claude’s native interface: “I find it so much easier and faster to use through the Claude UX than through a code editor.”

Headstart product screenshot

For Headstart’s enterprise clients in industries like healthcare and financial services, data privacy is paramount. The team uses Claude’s Projects feature to work with entire codebases while maintaining the security those clients require. That combination of capability and trust has made Claude indispensable to the team’s workflow.

How Claude transforms software development

Claude has reshaped Headstart’s development process, chiefly by generating nearly all of the code that client projects require. “Claude does 90 to 97% of the code implementation so I can focus my time on architecture design & problem solving,” says Hedley.

This automation extends to rapid application development: Hedley can build entire applications in a fraction of the usual time. She notes, “I built an entire iPhone app for a client on Friday just using screenshots. It’s absolutely mind-blowing to me.”

Headstart product screenshot

Claude’s large context window has also changed how the team handles large codebases. When the 200K-token context window was released, Headstart no longer needed retrieval-augmented generation (RAG) to select which material the model saw. Hedley says they “ripped out the entire RAG and just put it in the context window instead and it went from 60 percent accuracy to 98. It was quicker, cheaper, better, everything.” This combination of automation, speed, and accuracy has fundamentally changed how Headstart approaches software development.
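
To make that switch concrete, here is a minimal sketch of the general pattern: skip the retrieval step, place every source file in one prompt, and check that the result fits in the window. It is not Headstart’s implementation. Only the 200K figure comes from Hedley’s account; the function names, the file-header format, the 20,000-token reserve, and the three-characters-per-token estimate are all assumptions for illustration.

```python
from pathlib import Path

CONTEXT_WINDOW_TOKENS = 200_000  # window size cited in the case study
RESERVED_TOKENS = 20_000         # assumption: room for instructions and the reply
CHARS_PER_TOKEN = 3              # assumption: rough heuristic, not a real tokenizer


def estimate_tokens(text: str) -> int:
    """Approximate the token count, rounding up (hypothetical helper)."""
    return -(-len(text) // CHARS_PER_TOKEN)


def load_sources(root: Path, suffixes: set[str]) -> dict[str, str]:
    """Read every file under root whose extension is in suffixes (hypothetical helper)."""
    return {
        path.relative_to(root).as_posix(): path.read_text(encoding="utf-8")
        for path in root.rglob("*")
        if path.is_file() and path.suffix in suffixes
    }


def build_full_context_prompt(files: dict[str, str], question: str) -> str:
    """Put all files in one prompt instead of retrieving a subset (hypothetical helper)."""
    # Sort by path so the same codebase always produces the same prompt.
    sections = [f"=== {path} ===\n{body}" for path, body in sorted(files.items())]
    prompt = "\n\n".join(sections + [f"Question: {question}"])

    # Fail loudly rather than silently dropping files that do not fit.
    budget = CONTEXT_WINDOW_TOKENS - RESERVED_TOKENS
    needed = estimate_tokens(prompt)
    if needed > budget:
        raise ValueError(f"prompt needs ~{needed} tokens; budget is {budget}")
    return prompt
```

One plausible reason this can improve accuracy is that a retriever may miss a relevant file, whereas a full-context prompt cannot. The trade-off is size: a codebase that exceeds the budget would still need filtering or retrieval, and a production version would count tokens with the provider’s own tooling rather than a character estimate.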

Transforming client expectations and outcomes

With Claude, Headstart has changed what clients can expect in software development timelines and costs. The team quotes timelines 10x faster than the industry standard and consistently delivers on them. On one recent project, Headstart completed in two weeks what the client’s CTO had estimated would take 4-8 months. That speed lets Headstart charge a flat fee rather than bill by the hour, passing the efficiency gains on to clients.
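
As a rough check, the two-week project can be expressed as a speedup over the CTO’s estimate. The conversion of 52/12 weeks per month is an assumption, as is treating both figures as calendar time.

```latex
% Assumption: 1 month = 52/12 weeks, both durations in calendar time
\text{speedup} = \frac{\text{estimated weeks}}{\text{actual weeks}}, \qquad
\frac{4 \times 52/12}{2} \approx 8.7, \qquad
\frac{8 \times 52/12}{2} \approx 17.3
```

Under those assumptions the project ran roughly 9x to 17x faster than estimated, a range that includes the 10x figure Headstart quotes to clients.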

The impact extends beyond speed: AI-native development also lets Headstart handle multiple complex projects at once. As Hedley notes, “The more you can do, the more there is to do.” This approach appeals to clients who want to use new technology for a competitive advantage.

Looking toward an AI-native future

Hedley envisions a future where AI handles implementation details, freeing humans to focus on high-level problem solving and innovation. She explains, “I have this picture of the AI coding and people doing the fun stuff like having conversations, solving problems, and whiteboarding.” She believes the development paradigm will shift, potentially eliminating traditional coding environments: “If the AI is truly coding, it doesn’t need a coding editor, so what does that look like?”

For Headstart, the goal is to remain “AI-native” as the company grows, using tools like Claude to sustain exponential productivity gains instead of scaling linearly with headcount. “My hypothesis is software engineers will be way more expensive, and the expertise will be more important with what good looks like, and how to plug the pieces together,” Hedley says. The team is eager to keep pushing boundaries with Anthropic and sees each update as a chance to rethink how software gets built.

“I think Claude is the greatest thing in the world. I can’t believe more people don’t use it. I really am shocked.”

— Nicole Hedley, Headstart Co-founder