Case study | Claude Platform

Hebbia helps knowledge workers save thousands of hours with Claude

Industry: Financial services
Company size: Small
Product: Claude Platform
Location: North America

1/3 of top 50 asset managers served

95% time reduction

with prompt caching

Hebbia is the AI platform for knowledge work, serving over 1/3 of the top 50 asset managers as well as Tier 1 investment banks and law firms. Hebbia uses Claude to power its platform, which analyzes large volumes of complex documents and generates actionable insights.

Knowledge workers across industries face a critical challenge: processing, analyzing, and extracting insights from large volumes of complex information, both efficiently and accurately. As the volume of data grows, traditional retrieval methods such as retrieval-augmented generation (RAG) fall short because they cannot handle the nuance, context, and scale that meaningful insights require.

This challenge is particularly acute in finance and law, where workers must analyze thousands of dense documents to make critical decisions that require multiple steps of reasoning. The available tools compound the problem: basic AI chat applications fail to handle 84% of real-world queries, according to Divya Mehta, Product Manager at Hebbia. “These questions required analyzing vast amounts of data across multiple documents. Simple retrieval of relevant text wasn’t enough; users needed comprehensive analysis to generate meaningful insights,” she explained.
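
A toy example may help show one way retrieval alone can fail. The sketch below asks a counting question that depends on every document, then compares an answer built from the top few retrieved documents with one built by reading them all. The documents, the word-overlap scorer, and the names `top_k` and `has_clause` are hypothetical stand-ins for a real retriever and a real model call, not Hebbia’s method.

```python
def overlap(query: str, text: str) -> int:
    # Hypothetical relevance score: number of distinct words shared with the query.
    return len(set(query.lower().split()) & set(text.lower().split()))


def top_k(query: str, docs: list, k: int) -> list:
    # Retrieval step: keep only the k highest-scoring documents.
    return sorted(docs, key=lambda d: overlap(query, d), reverse=True)[:k]


def has_clause(doc: str) -> bool:
    # Hypothetical stand-in for a model reading one document.
    return "change of control" in doc.lower()


# Made-up corpus: every even-numbered agreement contains the clause.
docs = [
    f"Agreement {i}: includes a change of control clause" if i % 2 == 0
    else f"Agreement {i}: standard terms only"
    for i in range(20)
]
query = "how many agreements include a change of control clause"

retrieved_count = sum(has_clause(d) for d in top_k(query, docs, k=3))
full_count = sum(has_clause(d) for d in docs)
print(retrieved_count, full_count)  # 3 10
```

Every retrieved document is relevant, yet the retrieval-based count can never exceed `k`, so it misses most of the matches.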

Why Hebbia chose Claude

Hebbia uses Claude in two ways: it offers Claude as a model choice for customers, and it uses Claude to power core platform features. For customers, Claude excels at complex analysis tasks. “Users choose Claude for analysis over technical documents, credit agreements, or legal documents, especially when asking nuanced questions requiring detailed and descriptive answers,” Mehta said.

Internally, Hebbia builds key platform features on Claude, and meta-prompting is a cornerstone of that work. “All of our meta-prompting in Hebbia is done using Sonnet,” Mehta explained. In meta-prompting, one prompt instructs the model to write another, which lets Hebbia automatically generate prompts tailored to different types of analysis tasks. Its prompt generator, for instance, was “largely inspired by the Anthropic prompt generator.” As a result, users don’t need to master prompt engineering themselves.
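
As a minimal sketch, meta-prompting can be pictured as two model calls: the first turns a plain-language request into a reusable prompt, and the second applies that prompt to a document. The meta-prompt wording, the `<<DOCUMENT>>` placeholder, and the functions `generate_prompt`, `analyze`, and `stub_llm` are all assumptions for illustration; the case study doesn’t describe Hebbia’s actual prompts.

```python
from typing import Callable

PLACEHOLDER = "<<DOCUMENT>>"  # hypothetical marker for the document text

# Hypothetical meta-prompt: a prompt whose output is another prompt.
META_PROMPT = (
    "You write prompts for a document-analysis model.\n"
    "Turn the request into a precise prompt that states the task and answer format.\n"
    "Put the marker {marker} where the document text belongs.\n"
    "Document type: {doc_type}\n"
    "Request: {request}"
)


def generate_prompt(llm: Callable[[str], str], request: str, doc_type: str) -> str:
    # Stage 1: ask the model to write the analysis prompt.
    prompt = llm(META_PROMPT.format(marker=PLACEHOLDER, doc_type=doc_type, request=request))
    if PLACEHOLDER not in prompt:
        raise ValueError("generated prompt has no slot for the document")
    return prompt


def analyze(llm: Callable[[str], str], prompt: str, document: str) -> str:
    # Stage 2: fill in the document and run the generated prompt.
    return llm(prompt.replace(PLACEHOLDER, document))


def stub_llm(text: str) -> str:
    # Hypothetical offline stand-in for a model call, returning canned output.
    if text.startswith("You write prompts"):
        return f"List each financial covenant as one line.\n{PLACEHOLDER}"
    return f"analyzed: {text.splitlines()[-1]}"


prompt = generate_prompt(stub_llm, "what covenants are in here?", "credit agreement")
answers = [analyze(stub_llm, prompt, doc) for doc in ["Deal A", "Deal B"]]
print(answers)  # ['analyzed: Deal A', 'analyzed: Deal B']
```

The prompt is generated once and reused for every document, so each one is analyzed under the same instructions.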

“Investment analysts who leverage Hebbia love that they no longer need to become prompt engineers thanks to Hebbia’s ability to translate natural language into the most performant prompts,” noted Raymond Verbeke, Strategy Lead at Hebbia. Relying on Claude for critical platform features lets Hebbia focus on its core innovation: orchestrating complex document analysis.

How Claude powers the Hebbia platform

Hebbia’s Matrix lets users analyze hundreds of documents simultaneously. When a user enters a query, Claude helps in several ways:

  • Generates prompts for complex analysis
  • Provides metadata and quick summaries through Claude Haiku
  • Offers detailed analysis of technical documents
  • Enables natural language interactions so users don’t need to write technical prompts

Hebbia delivers speedy document analysis with Claude

Hebbia accelerates document analysis and improves accuracy by integrating Claude into its platform. Because the platform processes large document sets in parallel, “running 700 rows is actually not that different than running 10,” said Mehta. Speed is paramount for Hebbia’s customers, and the company keeps working to deliver faster results.
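
A small simulation suggests why row count can matter so little. Assuming each row is an independent model call with a fixed latency, total time is roughly that latency multiplied by the number of rows divided by the concurrency limit, rounded up. The 0.05-second latency, the limit, and the names `analyze_row`, `run_rows`, and `timed` are hypothetical; this is a sketch of the general pattern, not Hebbia’s scheduler.

```python
import asyncio
import time

LATENCY = 0.05  # hypothetical seconds per model call


async def analyze_row(doc: str) -> str:
    # Stand-in for one network-bound model call.
    await asyncio.sleep(LATENCY)
    return f"answer for {doc}"


async def run_rows(docs: list, limit: int) -> list:
    gate = asyncio.Semaphore(limit)  # caps the number of calls in flight

    async def worker(doc: str) -> str:
        async with gate:
            return await analyze_row(doc)

    # gather returns results in input order, so answers line up with rows.
    return await asyncio.gather(*(worker(d) for d in docs))


def timed(n_rows: int, limit: int) -> tuple:
    docs = [f"doc-{i}" for i in range(n_rows)]
    start = time.perf_counter()
    results = asyncio.run(run_rows(docs, limit))
    return results, time.perf_counter() - start


for n in (10, 700):
    results, seconds = timed(n, limit=1000)
    print(f"{n} rows: {seconds:.2f}s")
```

With a limit above the row count, both runs finish in about one call’s latency plus scheduling overhead, whereas running 700 rows one at a time would take 35 seconds. In practice, provider rate limits cap how much concurrency is available.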

Hebbia is particularly excited about Claude’s prompt caching, which speeds up analysis by reusing input the model has already processed. In Hebbia’s document processing, “the prompt is a handful of tokens, but the document is exactly the same every single time,” Mehta said. With 95% of tokens repeated across document analysis, prompt caching can reduce response times by up to 85%. This matters most for follow-up questions, where users need to iterate rapidly on their analysis. “Customers want the best answer in the fastest amount of time,” Mehta noted. “With prompt caching, the minute users ask a follow-up question, we can load responses instantly.” This speed will let users dive deeper into their analysis and explore different angles in real time.
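
Prompt caching works on a shared prefix, so the unchanging document should come before the changing question. The sketch below builds request bodies in the shape of Anthropic’s Messages API, marking the end of the document with `cache_control`, without sending them. The system instruction, model placeholder, token counts, and the helpers `build_request` and `repeated_share` are assumptions for illustration, not Hebbia’s integration.

```python
def build_request(model: str, document: str, question: str) -> dict:
    # Hypothetical helper: stable content first, variable content last.
    return {
        "model": model,
        "max_tokens": 1024,
        "system": [
            {"type": "text", "text": "Answer using only the document below."},
            {
                "type": "text",
                "text": document,
                # Marks the end of the prefix to cache.
                "cache_control": {"type": "ephemeral"},
            },
        ],
        "messages": [{"role": "user", "content": question}],
    }


def repeated_share(prefix_tokens: int, question_tokens: int) -> float:
    # Fraction of input tokens that stay the same between requests.
    return prefix_tokens / (prefix_tokens + question_tokens)


document = "full text of a long credit agreement"  # placeholder content
first = build_request("MODEL_ID", document, "What is the maturity date?")
follow_up = build_request("MODEL_ID", document, "Who are the lenders?")

print(first["system"] == follow_up["system"])  # True: identical cacheable prefix
# Made-up token counts chosen to give a 95% share.
print(f"{repeated_share(9500, 500):.0%}")  # 95%
```

A real document would need to meet the model’s minimum cacheable length, and the follow-up would need to arrive before the cache entry expires.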

Shaping the future of work

Hebbia envisions a future where AI augments knowledge workers’ capabilities, freeing them from routine tasks so they can focus on strategic, high-value work. “Today’s smartest people graduate college and work in finance, consulting, or at law firms spending a majority of their time looking at documents, filling out spreadsheets, and doing mundane tasks,” said Mehta. By automating these time-consuming activities, Hebbia aims to unlock the full potential of human talent. “If you armed all knowledge workers with this technology, the industry could do so much more,” she added.

Looking ahead, Hebbia is advancing toward its vision of a fully autonomous AI knowledge worker. “In three months, users will simply drop a folder into Hebbia, and it will orchestrate the analysis, split the document by categories, run all the matrices, and create the final report,” said Mehta. In five years, Hebbia expects AI to achieve true autonomy and work alongside humans as an invaluable partner in knowledge work.

With Claude as a key enabler, Hebbia is changing document analysis and reimagining the future of knowledge work, one in which people can think bigger, dive deeper, and achieve more than ever before.