Case study | Claude Platform

Hostinger helps non-technical users build a website in minutes with Claude

Industry: Software
Company size: Medium
Product: Claude Platform
Location: Europe

3.5 million users served across 150+ countries

Minutes instead of weeks to launch a fully functional website

Having grown from a bootstrapped startup into a web services platform serving more than 3.5 million users across 150+ countries, Hostinger is on a mission to make the internet accessible to everyone. Their customers range from first-time bloggers to professional design firms, all drawn by Hostinger’s core pillars: reliable, high-performance web solutions, 24/7 user support, and exceptional affordability. Now the company has partnered with Anthropic to launch Hostinger Horizons, a website and app builder that turns natural language prompts into fully functional websites and apps.

The problem

Aspiring entrepreneurs and creators come to Hostinger to bring their ideas to life online. At least half of this customer base, though, consists of business owners and creators who are experts in their own fields but lack coding skills, design expertise, or technical knowledge. Many of these new users were abandoning their projects out of frustration before they finished or launched their website or app.

“The steep learning curve of traditional web builders was frustrating for these less-technical users, and this technical friction was driving substantial early-stage user churn,” said Dainius Kavoliunas, Head of Product for Hostinger Horizons. Simply making the existing platform easier to use wasn’t enough, though: the users who were leaving wanted to describe their vision in natural language and have their site or app come to life instantly.

The company needed an AI solution that could serve as a true creative partner, not just another tool. That meant finding technology that could interpret a natural language prompt and generate a complete online presence, including a functional codebase, conversion-optimized layouts, professional copy, and an SEO-ready structure, all from a single interaction. Doing so would not only improve retention among Hostinger’s existing customers but also open up a new market of creative users intimidated by traditional web building platforms.

With Claude, Hostinger:

  • Launched Hostinger Horizons, the first AI-powered coding tool with integrated e-commerce capabilities
  • Transformed web creation from a days-long technical challenge into a conversational process that takes just minutes
  • Enabled less-technical users to build custom applications and online stores through natural language prompts
  • Expanded their addressable market to include ambitious creators who previously couldn’t navigate traditional website builders
  • Removed the steep learning curve, delivered immediate results, and reduced early-stage user churn

From concept to launch in a single conversation

The natural solution, the company decided, was an AI-powered website and web app builder they dubbed Hostinger Horizons. The goal was to let less-technical users like entrepreneurs and business owners simply describe what they wanted to build (say, a fitness tracker or a specialized tool for their business) and have the system create a working application customized to their needs.

Claude powers the core of Horizons, interpreting user descriptions to generate websites (complete with codebase, layouts, professional copy, and SEO structure) from a single API call. “Quality-wise, versus other models, we were blown away by the detail and scope of what Claude makes possible from a single API call,” Kavoliunas explained. The team found that Claude’s ability to follow complex, multi-step instructions let them deliver complete sites with near-zero technical overhead for users.
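
A minimal sketch of what a single-call design could look like, assuming the model is asked to return every part of the site as one JSON object. The request and response shapes follow Anthropic’s Messages API (model, max_tokens, system, messages, and a list of content blocks). The system prompt, the four JSON keys, the function names, and the model name are hypothetical, not Hostinger’s implementation, and a canned reply stands in for the network call.

```python
import json

# Hypothetical output contract: one key per part of the site.
REQUIRED_KEYS = ("files", "layout", "copy", "seo")

# Hypothetical system prompt asking for everything in one reply.
SYSTEM_PROMPT = (
    "You build websites from plain-language descriptions. Reply with only a "
    "JSON object with the keys: " + ", ".join(REQUIRED_KEYS) + "."
)


def build_request(description: str, model: str, max_tokens: int = 8000) -> dict:
    """Build a Messages API request body for a single generation call."""
    return {
        "model": model,
        "max_tokens": max_tokens,
        "system": SYSTEM_PROMPT,
        "messages": [{"role": "user", "content": description}],
    }


def parse_site(response: dict) -> dict:
    """Join the reply's text blocks, decode the JSON, and check that no part is missing."""
    text = "".join(b["text"] for b in response["content"] if b["type"] == "text")
    site = json.loads(text)
    missing = [key for key in REQUIRED_KEYS if key not in site]
    if missing:
        raise ValueError(f"incomplete site, missing: {missing}")
    return site


# "model-id-here" is a placeholder, not a real model name.
request = build_request("A simple fitness tracker", model="model-id-here")

# Canned reply with illustrative content, used instead of a live API call.
canned_site = {
    "files": {"index.html": "<h1>Fitness Tracker</h1>"},
    "layout": ["hero", "workout-log"],
    "copy": {"headline": "Track every workout"},
    "seo": {"title": "Fitness Tracker"},
}
response = {"content": [{"type": "text", "text": json.dumps(canned_site)}]}
site = parse_site(response)
print(site["seo"]["title"])  # Fitness Tracker
```

Validating the reply before using it matters in a one-call design: a truncated or partial answer fails early instead of reaching the user as a broken site.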

The Horizons architecture was not built from scratch; it is a hybrid of Claude’s code generation capabilities and Hostinger’s existing infrastructure. Kavoliunas, who led the Horizons project, said that the implementation proved remarkably straightforward. “Integrating Claude family models was a breeze,” he said. “The API documentation made it simple, clear and fast to get started.”

Claude interprets prompts and generates the code for ready-to-launch website components, while Hostinger’s platform provides related services like hosting, domains, and professional email. Most critically, the team integrated Claude with Hostinger’s internally built e-commerce engine, which handles backend functionality like inventory, order management, and secure payments. That integration makes Hostinger Horizons the first AI-powered coding tool with integrated online store functionality.
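
One way to picture this division of labor is the sketch below, which assumes the model only produces storefront files while hosting, email, and inventory stay in existing services. Every class, function, domain, and SKU here is a hypothetical in-memory stand-in rather than a Hostinger API, and payments are left out.

```python
import html
from dataclasses import dataclass, field
from typing import Callable


@dataclass
class CommerceEngine:
    """Hypothetical stand-in for the backend that owns inventory and orders."""
    stock: dict[str, int]
    orders: list[tuple[str, int]] = field(default_factory=list)

    def place_order(self, sku: str, qty: int) -> bool:
        # Reject invalid quantities and orders that exceed available stock.
        if qty <= 0 or self.stock.get(sku, 0) < qty:
            return False
        self.stock[sku] -= qty
        self.orders.append((sku, qty))
        return True


@dataclass
class Platform:
    """Hypothetical stand-in for hosting and email services."""
    sites: dict[str, dict[str, str]] = field(default_factory=dict)
    mailboxes: list[str] = field(default_factory=list)

    def host(self, domain: str, files: dict[str, str]) -> str:
        self.sites[domain] = files
        return f"https://{domain}"

    def create_mailbox(self, user: str, domain: str) -> None:
        self.mailboxes.append(f"{user}@{domain}")


Generator = Callable[[str, list[str]], dict[str, str]]


def launch_store(description: str, domain: str, generate: Generator,
                 platform: Platform, commerce: CommerceEngine) -> str:
    """Generate the storefront, then hand it to the platform services."""
    # The generator sees product IDs only; stock levels stay in the engine.
    files = generate(description, sorted(commerce.stock))
    url = platform.host(domain, files)
    platform.create_mailbox("hello", domain)
    return url


def fake_generate(description: str, skus: list[str]) -> dict[str, str]:
    """Placeholder for the model call: one buy button per product ID."""
    buttons = "".join(f'<button data-sku="{html.escape(s)}">Buy</button>' for s in skus)
    return {"index.html": f"<h1>{html.escape(description)}</h1>{buttons}"}


platform = Platform()
commerce = CommerceEngine(stock={"print-a4": 3})
url = launch_store("Art prints", "prints.example", fake_generate, platform, commerce)
first = commerce.place_order("print-a4", 2)   # True: 3 in stock
second = commerce.place_order("print-a4", 2)  # False: only 1 left
print(url, first, second)  # https://prints.example True False
```

Under this assumed split, the storefront can be regenerated freely because inventory and order rules live in the engine, not in generated code.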

The solution

Today, Hostinger Horizons delivers on what Kavoliunas calls their “no code, no wait” promise. Users begin by describing their idea in their own words. Within minutes, they receive a unique, fully functional website complete with professional copy, optimized layouts, and thoughtful design. They can iterate with the Horizons agent and, once satisfied, publish their new website with a single click. “Before, we offered tools that made a complex process easier,” Kavoliunas said. “Now, we offer a product that entirely removes complexity.”
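
The describe, iterate, publish flow can be sketched as a small session object. The class, its methods, and the fake generator are hypothetical and are not how Horizons is confirmed to work.

```python
import html
from typing import Callable, Optional

Message = dict[str, str]


class BuilderSession:
    """Hypothetical chat session that tracks a draft and a published version."""

    def __init__(self, generate: Callable[[list[Message]], str]) -> None:
        self._generate = generate
        self.messages: list[Message] = []
        self.draft: Optional[str] = None
        self.published: Optional[str] = None

    def send(self, text: str) -> str:
        """Record the user's request and produce a new draft from the full history."""
        self.messages.append({"role": "user", "content": text})
        self.draft = self._generate(list(self.messages))
        self.messages.append({"role": "assistant", "content": self.draft})
        return self.draft

    def publish(self) -> str:
        """Promote the current draft to the live version."""
        if self.draft is None:
            raise RuntimeError("nothing to publish yet")
        self.published = self.draft
        return self.published


def fake_generate(messages: list[Message]) -> str:
    """Placeholder for the model call: one section per user request so far."""
    requests = [m["content"] for m in messages if m["role"] == "user"]
    return "".join(f"<section>{html.escape(r)}</section>" for r in requests)


session = BuilderSession(fake_generate)
session.send("Minimalist portfolio")  # describe the idea
session.send("Add a print shop")      # iterate
live = session.publish()              # the single click
print(live)  # <section>Minimalist portfolio</section><section>Add a print shop</section>
```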

The impact has been transformative for Hostinger’s customer base. One freelance graphic designer, previously frustrated by restrictive e-commerce platforms, used Horizons to describe their vision: a clean, minimalist portfolio site with a shop section for selling art prints, categories for different sizes, and a checkout. Within minutes, Claude helped Horizons generate a fully functional e-commerce site with a product gallery, an integrated payment gateway, and an appealing design.

“This user was able to launch their business in a single afternoon, saving what would have been thousands of dollars and weeks of work with a traditional developer,” Kavoliunas said. “With Claude, we can finally fulfill the ultimate promise of our mission: we can help someone launch an idea they’ve been sitting on with virtually zero friction.”

Claude has also helped Hostinger’s bottom line. “Operationally, integrating Claude has significantly accelerated our feature development cycle for Horizons,” he continued. “Because the model is capable of understanding complex, multiple-steps instructions, we can prototype and deploy new application templates in response to user demand.” This is a major competitive advantage for Hostinger, he added.

Looking to the future

Hostinger views their partnership with Anthropic as central to their long-term mission of simplifying technology and empowering creators, and the launch of Hostinger Horizons is just the beginning. With each advance in Claude’s capabilities, the team explores new features like Hostinger Reach, an AI marketing assistant that designs and writes polished, mobile-ready emails.

But each new tool is simply part of the fundamental shift that’s already happened: the evolution from platform to partner. “We are no longer just a service provider,” Kavoliunas said. “Now we are an active AI-powered partner in the creation process, turning user vision into reality in minutes.”

“The quality and the detail of what’s possible to achieve from a single API call from Claude models is quite mind blowing compared to other LLMs.”
Dainius Kavoliunas, Head of Product for Hostinger Horizons