Case study | Claude Platform

HubSpot reclaims time for creativity with Claude

Industry: Software
Company size: Large
Product: Claude Platform
Location: North America

Up to 40% productivity increase

Across web development and content creation workflows

From 3-5 days to under an hour

Time savings when customer success managers (CSMs) used Claude to troubleshoot customer escalation workflows directly

HubSpot is an agentic customer platform that helps marketing, sales, and customer service teams drive growth. The company serves hundreds of thousands of customers worldwide, from startups to enterprise organizations, with tools designed to unify customer context to make growth easier and faster.

With Claude, HubSpot:

  • Achieved up to 40% productivity increases across web development and content creation workflows
  • Reduced complex technical troubleshooting from 3-5 days to under an hour
  • Accelerated developer onboarding, enabling new engineers to ship to production faster
  • Built hundreds of Claude projects across teams to centralize context and best practices
  • Shifted customer success conversations from product-focused to business outcome-focused

The problem

HubSpot’s teams faced a common challenge: too much manual work competing for too little time. Engineers spent significant hours on migrations and maintenance, work that was necessary but didn’t directly add customer value. Marketing teams produced a constant stream of content assets while struggling to keep context consistent across campaigns. Customer success managers wanted to provide personalized guidance but couldn’t scale it beyond their highest-priority accounts.

“I could be the best CSM and give the best strategic guidance, but without that handholding or accountability, I never saw the follow-through,” said Sarah Caruthers, Senior Customer Success Manager at HubSpot. “It would take me an hour, maybe even more, to create personalized content for a customer. I had to reserve that personalization for key customers rather than applying it to my full book of business.”

On the engineering side, the challenge was navigating HubSpot’s distributed codebase, in which thousands of services interact with one another daily. When teams needed to tackle large-scale migrations or understand unfamiliar code, the learning curve slowed them down.

Choosing Claude for integration and intelligence

After evaluating multiple AI tools, HubSpot chose Claude as one of the preferred solutions in its AI tech stack. For engineering, Claude Code’s support for the Model Context Protocol (MCP) was decisive: it allowed the team to connect Claude directly to HubSpot’s existing services and internal systems.

“When Claude Code came out with Model Context Protocol (MCP) first-class citizen support, we were excited to give it a go,” said Francesco Signoretti, Engineering Lead on HubSpot’s Developer Experience AI team. “It did a superior job compared to some of the other tools we were developing or trying when it comes to solving real problems that HubSpotters were tasked with on a day-to-day basis.”
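To give a sense of what connecting Claude to an internal system over MCP can look like, here is a minimal sketch, not HubSpot’s setup. MCP messages use JSON-RPC 2.0: a client discovers a server’s tools with `tools/list` and invokes one with `tools/call`. The tool name `get_service_owner`, the `handle` function, and the service catalog are all hypothetical, and the sketch leaves out the initialization handshake, the transport, and authentication.

```python
import json

# Hypothetical stand-in for an internal service catalog (not HubSpot data).
SERVICE_OWNERS = {"billing-api": "payments-team", "contacts-api": "crm-team"}

# Hypothetical tool, described with a JSON Schema so the client knows its inputs.
TOOLS = [
    {
        "name": "get_service_owner",
        "description": "Return the team that owns an internal service.",
        "inputSchema": {
            "type": "object",
            "properties": {"service": {"type": "string"}},
            "required": ["service"],
        },
    }
]


def handle(message: str) -> str:
    """Hypothetical helper: answer one JSON-RPC request with a JSON response."""
    request = json.loads(message)
    response = {"jsonrpc": "2.0", "id": request["id"]}
    method = request["method"]

    if method == "tools/list":
        # Discovery: advertise the available tools and their input schemas.
        response["result"] = {"tools": TOOLS}
    elif method == "tools/call":
        params = request["params"]
        if params["name"] != "get_service_owner":
            response["error"] = {"code": -32602, "message": "Unknown tool"}
        else:
            service = params["arguments"]["service"]
            owner = SERVICE_OWNERS.get(service)
            # A failed lookup is reported inside the result so the model can see it.
            text = owner if owner is not None else f"Unknown service: {service}"
            response["result"] = {
                "content": [{"type": "text", "text": text}],
                "isError": owner is None,
            }
    else:
        response["error"] = {"code": -32601, "message": "Method not found"}
    return json.dumps(response)


call = {
    "jsonrpc": "2.0",
    "id": 1,
    "method": "tools/call",
    "params": {"name": "get_service_owner", "arguments": {"service": "billing-api"}},
}
print(handle(json.dumps(call)))
```

A production server would more likely be built on an MCP SDK and query a live system, but the pattern is similar: each internal capability becomes a named tool the model can discover and call.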

The team ran internal benchmarks using a battery of engineering tasks drawn from real HubSpot work. Claude consistently required the least human intervention to reach finished solutions. Signoretti noted a particular improvement with Claude Sonnet 4.5: “I’ve seen Claude Sonnet 4.5 asking for four pieces of information at the same time, whereas Claude Sonnet 4 was more sequential in the way it asked for information. That allowed us to speed up the development process even further.”
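The speedup Signoretti describes can be illustrated with a minimal sketch, assuming the four requests are independent lookups that can run concurrently. The query names, the helper functions, and the 0.05-second delay are hypothetical; the code simulates waiting time only and does not call Claude or any HubSpot system.

```python
import asyncio
import time

# Hypothetical pieces of information an agent might request.
QUERIES = ["service owner", "build status", "recent deploys", "open incidents"]
DELAY_SECONDS = 0.05  # Assumed latency per lookup, chosen for illustration.


async def lookup(query: str) -> str:
    """Hypothetical lookup that waits to simulate a remote call."""
    await asyncio.sleep(DELAY_SECONDS)
    return f"result for {query}"


async def sequential(queries):
    # Each lookup starts only after the previous one finishes, so waits add up.
    return [await lookup(q) for q in queries]


async def concurrent(queries):
    # All lookups start together; gather returns results in the input order.
    return list(await asyncio.gather(*(lookup(q) for q in queries)))


def timed(strategy, queries):
    """Run a strategy and return its results with the elapsed seconds."""
    start = time.perf_counter()
    results = asyncio.run(strategy(queries))
    return results, time.perf_counter() - start


seq_results, seq_time = timed(sequential, QUERIES)
con_results, con_time = timed(concurrent, QUERIES)
print(f"sequential: {seq_time:.2f}s, concurrent: {con_time:.2f}s")
```

Under these assumptions, the sequential run waits for roughly the sum of the four delays, while the concurrent run waits for roughly the longest one. The gain disappears when each request depends on the answer to the previous one.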

For marketing and customer success, Claude projects were the catalyst for adoption. “Once somebody’s done the hard work of finding the right context and creating a project with strong instructions, it just starts getting used and adopted,” said Kipp Bodnar, Chief Marketing Officer at HubSpot. “Those projects covered the tangential use cases that other teams needed.”

The outcome: HubSpot uses Claude across engineering, marketing, and customer success

Claude now supports multiple teams across HubSpot’s organization. Engineering uses Claude Code for development work, connecting it to HubSpot’s infrastructure through MCP. Marketing relies on Claude projects and artifacts to centralize campaign context and create content faster. Customer success managers use Claude to prepare for customer conversations and generate personalized follow-ups.

“One of the things we love about Claude is that it has really good taste, and marketing’s all about taste,” said Bodnar. “The Claude models have always been very strong at writing, whether it be writing code or writing prose.”

The impact is measurable across departments. Marketing reports a 40% productivity increase across web development and content creation workflows, thanks in part to the use of Claude. Customer success managers who once spent hours crafting personalized follow-ups now generate them in minutes, freeing time for deeper strategic conversations.

“Claude gives me the support and time to be a more strategic partner for my customers,” said Caruthers. “As a result, they’re now telling me our conversations are more meaningful than ever.”

For engineering, the changes run equally deep. During HubSpot’s 2025 rebranding, teams used Claude Code to accelerate a frontend migration that would have otherwise required months of manual work. New engineers now ship meaningful code to production faster than ever. “An intern recently joined my team and they’ve shipped updates to production much quicker compared to when I joined HubSpot four years ago,” said Signoretti.

Looking ahead, HubSpot sees Claude models as fundamental to how businesses will operate. The company’s internal success with Claude points to the technology’s potential for businesses everywhere. “Claude can be a huge support to those who need it, from small business owners to growing organizations and beyond,” said Caruthers.

For engineers, the shift is about more than productivity. “Claude Code has helped me become a better engineer,” said Signoretti. “As AI continues to evolve, I expect my role to become more and more creative—unlocking a lot of time for system design, as well as understanding the ideal user workflow that we want to develop.”

*Quoted statistics are based on HubSpot’s internal analysis of select customer implementations within specific departments through 2025. Metrics are illustrative only; results vary by configuration, usage, and context.
