Q&A | Claude Cowork

HubSpot product and marketing leaders on scaling Claude Cowork

Industry: Software
Company size: Large
Product: Claude Cowork
Location: North America

Hundreds of marketers using Claude Cowork across HubSpot’s marketing organization

Multi-week internal builds compressed to three hours

HubSpot is an agentic customer platform that helps marketing, sales, and customer service teams drive growth. Its product and marketing organizations are both scaling Claude Cowork across their teams. We spoke with nine HubSpot leaders about how their teams use Cowork in practice.

How did your teams first start using Claude Cowork, and what were you hoping it would help with?

Chloe Tambe, Director, AI Transformation: The HubSpot Marketing team didn’t come to Cowork as strangers to Claude. We were already extensive Claude users: individual chats, shared projects, artifacts, integrations woven into daily work. So when Cowork came along, the question wasn’t “should we try this?” It was “how fast can we go further?”

Cowork’s automation really appeals to the Marketing team. We have hundreds of marketers with very different jobs, and the administrative load is real. Cowork gives us the ability to schedule and run tasks even when people are offline, taking busywork off their plates so they can focus on actually being marketers. A thought partner that works alongside the team, not just on demand, is a meaningful shift.

Kathie Lui, Product Manager, Central AI: The specific pain point was connector sprawl. As Claude Cowork rolled out across HubSpot, I was managing requests to add new tool integrations through ServiceNow requests and Asana tickets, while simultaneously fielding questions in Slack, tracking approvals in Google Sheets, and coordinating with our security review team. It was the same kind of work happening in four different places. Cowork didn’t just help with one workflow. It was the first tool that could sit on top of all the others. For someone who collaborates across a lot of different teams and platforms, that continuity is a big shift.

Walk us through a specific Cowork workflow that’s become part of a regular routine for your team.

Sejal Parikh, Staff Product Manager: The biggest shift was thinking about skills as team assets, not personal ones. If I’ve built a workflow that saves me 30 minutes a day, my whole team probably needs it too. We have a team-level context repository where customer insights, decisions, data analysis, RFCs, and key Slack threads all live in one place, so any of us, or any agent, can pull from the same source instead of redoing the research. Run agents in parallel for the heavy lifting, it saves time and keeps your own context window clean. We also share skills for repeatable tasks so anyone on the team can use them.

Tim B., Principal AI Technical Specialist: I needed to build an internal AI enablement hub for our blog team: walkthroughs, prompt frameworks, Loom tutorials, polished UI. The kind of thing that normally takes weeks of wrangling across HubSpot’s scattered doc infrastructure. Instead I built it as a Claude artifact on our enterprise plan, gated to HubSpot by default, using skills I built and iterated on in a single Cowork session. The flow: record a Loom, paste the transcript, a skill I built converts it into a formatted walkthrough and links the video automatically. All my reference context lived in a local folder Cowork could reach directly. No upload loops, no re-establishing context. Full V1 in about 3 hours. Updates now take as long as it takes to record a Loom.
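
The formatting half of that flow can be sketched in a few lines of Python. This is a minimal illustration, not HubSpot’s skill: it assumes one spoken step per transcript line with an optional leading timestamp, and it uses simple string cleanup. The function name, output layout, and sample URL are hypothetical.

```python
import re

# Assumption: lines may start with a timestamp such as 0:05 or 1:02:03.
TIMESTAMP = re.compile(r"^\s*(?:\d{1,2}:)?\d{1,2}:\d{2}\s*")


def transcript_to_walkthrough(title: str, video_url: str, transcript: str) -> str:
    """Hypothetical helper: turn a pasted transcript into numbered steps."""
    # Strip timestamps and surrounding whitespace from every line.
    cleaned = [TIMESTAMP.sub("", line).strip() for line in transcript.splitlines()]
    # Drop empty lines, then number what remains as walkthrough steps.
    steps = [line for line in cleaned if line]
    numbered = [f"{n}. {step}" for n, step in enumerate(steps, start=1)]
    # Put the video link near the top so readers can watch or read.
    return "\n".join([f"# {title}", "", f"Video: {video_url}", "", *numbered]) + "\n"


if __name__ == "__main__":
    sample = "0:05 Open the prompt library\n\n0:21 Copy the outline prompt"
    # Hypothetical URL, used only for illustration.
    print(transcript_to_walkthrough("Outline a post", "https://example.com/video", sample))
```

Because the layout is fixed in one place, every new recording produces a walkthrough in the same shape.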

Oscar Estrada, Senior AI Creative Technologist: I built a dashboard for my team that tracks all the AI video tools we’re piloting. That dashboard is a Claude artifact that uses a JSON file on the back end, containing the entries for the various tools, with all the metadata that populates the dashboard. I also have a Claude skill that’s in charge of updating that dashboard periodically with new information pulled from notes, meetings, and other web sources. The dashboard also connects users to trainings and workflows. Leveraging Cowork’s file system access and sub-agents has been key in helping me keep the JSON file up to date.
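
One way the update step for such a JSON-backed dashboard might look is sketched here. It is not the team’s actual skill: it assumes the file holds a list of objects keyed by a unique name field, and the function name, file name, other fields, and tool names are all hypothetical.

```python
import json
import tempfile
from pathlib import Path


def upsert_tools(path: Path, updates: list[dict]) -> list[dict]:
    """Hypothetical helper: merge new findings into the dashboard's JSON file."""
    # Assumption: the file is a JSON list and "name" uniquely identifies a tool.
    existing = json.loads(path.read_text(encoding="utf-8")) if path.exists() else []
    by_name = {tool["name"]: tool for tool in existing}

    for update in updates:
        # New tools are added; known tools keep fields the update does not mention.
        by_name.setdefault(update["name"], {}).update(update)

    merged = sorted(by_name.values(), key=lambda tool: tool["name"])

    # Write to a temporary file first, then swap it in, so a failed write
    # does not leave a half-written file behind the dashboard.
    tmp = path.with_suffix(".tmp")
    tmp.write_text(json.dumps(merged, indent=2), encoding="utf-8")
    tmp.replace(path)
    return merged


if __name__ == "__main__":
    with tempfile.TemporaryDirectory() as folder:
        tools_file = Path(folder) / "tools.json"  # hypothetical file name
        upsert_tools(tools_file, [{"name": "Tool A", "status": "piloting", "owner": "video"}])
        print(upsert_tools(tools_file, [{"name": "Tool A", "status": "approved"}]))
```

If several sub-agents gather updates in parallel, it is likely safer to collect their results and make one call like this than to let each agent write the file, since concurrent writers could overwrite each other’s changes.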

When you’re using Cowork to generate first drafts of documents or plans, what do you provide as input, and how usable is the initial output versus what you end up revising?

Daniel Jacobson, Director of Product Management, Developer Products: Most of my first-draft work in Cowork is strategy memos and decision docs. The input is usually a short brief plus pointers: a Slack thread or a meeting transcript. I wrote a memo-writer skill that captures my voice and decision frameworks so I don’t have to re-prompt that every time. The first output is usually 60 to 70% of the final shape. It pulls in context from connectors I didn’t have to paste. Most of my revision is sharpening claims, cutting hedge language, and adding the spiky take only I can write. The unlock isn’t “AI writes my doc.” It’s that the time from idea to reviewable draft collapsed from two hours to twenty minutes.
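
To make the idea of capturing a voice once concrete, the sketch here writes a small skill folder. It assumes the skill is a folder containing a SKILL.md file with name and description fields in YAML frontmatter, followed by instructions. The helper function and the sample rules are hypothetical and are not Jacobson’s actual memo-writer skill.

```python
import json
import tempfile
from pathlib import Path


def write_skill(root: Path, name: str, description: str, rules: list[str]) -> Path:
    """Hypothetical helper: create <root>/<name>/SKILL.md and return its path."""
    folder = root / name
    folder.mkdir(parents=True, exist_ok=True)

    # Assumption: frontmatter carries name and description. json.dumps quotes
    # the description so characters such as ":" do not break the YAML.
    lines = ["---", f"name: {name}", f"description: {json.dumps(description)}", "---", ""]
    # The body lists the standing instructions, one bullet per rule.
    lines += [f"- {rule}" for rule in rules]

    skill_file = folder / "SKILL.md"
    skill_file.write_text("\n".join(lines) + "\n", encoding="utf-8")
    return skill_file


if __name__ == "__main__":
    with tempfile.TemporaryDirectory() as tmp:
        path = write_skill(
            Path(tmp),
            "memo-writer",
            "Drafts strategy memos and decision docs from a short brief.",
            # Hypothetical voice and framework rules.
            ["Lead with the decision.", "List options and trade-offs.", "Cut hedge language."],
        )
        print(path.read_text(encoding="utf-8"))
```

The point of the pattern is that the rules live in a file, so each new memo needs only the brief and the pointers to source material.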

Estrada, Senior AI Creative Technologist: When I’m building docs, I provide multiple inputs, including Slack messages, documents, Asana tasks, and anything that can be connected to Claude. What I find most helpful is having Claude list its assumptions and ask me any questions it needs before building the doc. Cowork also makes it easy to edit docs without having to copy and paste from the artifact to a separate file and back. If I’m creating a type of document multiple times, I usually create a skill for it. That gets me over 80% of the way there.

Maggie Flinn, Lead Program Manager: I give Cowork the raw materials and a clear ask. For a recent enablement roadmap, I described the parameters: quarterly goals, monthly milestones, focus on user engagement across our AI tools, plus context about team structure, adoption data, and governance needs. What came back was a six-pillar roadmap with phased goals across the full year, specific deliverables on timelines, and a logical progression from foundation to scale to optimization. That structural thinking is what saves the most time. Organizing parallel workstreams into a coherent, sequenced plan is what would normally take me hours. Instead I was refining a draft that already had a point of view.

For executive decks, same pattern. I upload raw analysis from a tool rollout and say “8 slides, cut the granular data, spotlight adoption momentum, end with three asks.” I get back a narrative arc with speaker notes and strategically placed data points. The structure and framing are usually 80 to 90% usable. Where I do rework is the stuff that requires my context, like pressure-testing whether the asks are realistic given actual resourcing constraints.

Iteration matters. I don’t take the first output and run. I’ll say “flag where I’m under-resourced” or “reframe this as an ask instead of a status update.” Each round sharpens it. The workflow is now less “generate and hope” and more fast collaborator who gets me to a strong starting point in minutes. Now I spend more time on judgment calls.

What surprised you most about how Cowork has spread inside HubSpot?

Kolin Koehl, Sr. Director of Product Management, GM of Service Hub: How quickly it clicked for PMs. It started as a pilot and immediately turned into us onboarding our entire PM org. We have a Slack channel for PMs to share their AI experiments, and after rolling out Cowork, PMs filled it with demos of how they set up their Cowork brain and what workflows they’re executing. The learning was contagious. Cowork is not just a tool for PMs, it’s a new way to get product work done.

How did this work look before Cowork, in terms of time and people involved?

Tim B., Principal AI Technical Specialist: Before Cowork, the content wasn’t hard, the infrastructure was. At HubSpot, building something polished and gated for non-technical writers means filing requests, learning new tools, or producing something that looks DIY. The bigger hidden cost was context: before using Claude Cowork, I’d be manually uploading docs and re-establishing context every session. Now everything lives in one local folder for the entire build. One person, one session, three hours with rave feedback the same week. The quality was way better than it would have been without Cowork. A multi-week project with multiple teams involved is now typically reduced down to a few hours.

Jon Blackwell, Manager, Business Systems: Writing a Business Requirements Document used to be the part of every project that nobody looked forward to. The process was the same every time, and not in a good way. It involved reviewing handwritten notes, comparing versions across the team, and coordinating reviews before anything could be finalized. It was days or weeks of overhead before the real work could begin.

Now, the BRD shows up to the kickoff meeting before we do. Using Cowork, we developed custom document-formatting skills built specifically for how our team works. By the time we sit down for that first meeting, a first draft is already built. As the project moves forward, meeting transcripts and new inputs get added to the session, and the document evolves with them.

What advice would you give to another team thinking about getting started with Cowork?

Jacobson, Director of Product Management, Developer Products: Three things made this work for our team. First, build skills, not prompts. The first time I asked Claude to write a memo, the output was generic. The hundredth time, with a memo-writer skill that captured my voice and decision frameworks, it was 70% there. Skills compound. Prompts don’t. Second, connect everything. The leverage isn’t the model. It’s the model with access to your Slack, transcripts, Calendar, issue tracker, and Gmail. A daily briefing that pulls live data is worth ten generic productivity tools. Wire up connectors before you spend time prompting.

Third, treat your personal and team knowledge bases as architecture. Information scaffolding improvements often compound as much as, or more than, model improvements. Spend the time investing in your information scaffolding and it will pay dividends. Pitfall: don’t let it stay generic. Week one feels magical, week five feels disappointing if you didn’t invest in scaffolding. Skills + connectors + structured memory turn it from a chatbot into a thinking partner.

Blackwell, Manager, Business Systems: Don’t skip the setup. Invest time upfront to establish your connections, identify relevant pre-built skills, and configure settings that fit your workflow. Build out a thorough personal context file. The more context Claude has, the more useful its outputs will be. Think of it less like configuring software and more like onboarding a new teammate. An early win: start with a Mission Control Dashboard. Once your connections are configured (Google Drive, Asana, Slack, calendar), Claude can pull context from all of them into one place. It’s a low-effort, high-visibility win that makes the power of connected context tangible, and tends to be the moment teams go from curious to convinced.

Parikh, Staff Product Manager: The skill I’d never give up is my daily reflection. It pulls from Gmail, Calendar, Fellow, Slack, Google Docs, and Linear and hands me a short EOD recap with top follow-ups already drafted in my voice. A writing style guide skill keeps every draft sounding like me. My context lives in my Obsidian vault, so I move between Claude Code and Cowork without losing anything.
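
The shape of a recap like that, many sources merged into one short summary, can be sketched as follows. This is an illustration under stated assumptions, not Parikh’s skill: the items are taken as already fetched from the connectors, the priority score and the limit of three follow-ups are hypothetical, and the step that drafts replies in her voice is left out.

```python
from collections import Counter
from dataclasses import dataclass


@dataclass
class Item:
    """Hypothetical record for one message, event, or ticket from a connector."""
    source: str
    summary: str
    needs_follow_up: bool
    priority: int  # assumption: a higher number means more urgent


def daily_recap(items: list[Item], limit: int = 3) -> str:
    """Hypothetical helper: count activity per source and list top follow-ups."""
    counts = Counter(item.source for item in items)
    activity = ", ".join(f"{source} {n}" for source, n in sorted(counts.items()))

    # Keep only open follow-ups, most urgent first, capped so the recap stays short.
    pending = [item for item in items if item.needs_follow_up]
    top = sorted(pending, key=lambda item: item.priority, reverse=True)[:limit]

    lines = [f"Activity: {activity}", "Top follow-ups:"]
    lines += [f"- [{item.source}] {item.summary}" for item in top]
    return "\n".join(lines)


if __name__ == "__main__":
    # Hypothetical sample data.
    print(daily_recap([
        Item("Slack", "Answer the launch question", True, 2),
        Item("Linear", "Review the blocked ticket", True, 3),
        Item("Calendar", "Planning sync", False, 1),
    ]))
```

Converting every source to one record type first means a new connector can be added without changing the ranking logic.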

Koehl, Sr. Director of Product Management, GM of Service Hub: Feed it your actual work. Tell it to run your weekly competitive analysis and ask it to find pain points in customer interviews you may have missed. If you only use Cowork for five-minute chores, you’ll never feel the step-change in leverage.
