Case study | Claude Platform

Humach enhances AI-powered customer experience solutions with Claude

Industry: Software
Company size: Small
Product: Claude Platform
Location: North America

15-20% increase in operational efficiency

20% increase in customer support automation

Humach, a customer experience (CX) solutions provider, uses Claude to power AI-assisted agents and digital workers that streamline customer interactions across multiple channels. With Claude in Amazon Bedrock, Humach has built a one-stop solution for customer experience management.

With Claude, Humach delivers:

  • 15-20% increase in operational efficiency
  • 20% increase in customer support call automation
  • Improved customer satisfaction through expanded self-service knowledge
  • Increased scalability and flexibility in CX operations

Transforming digital customer interactions

Humach (humans + machines), a leader in customer experience solutions for over 35 years, wanted to modernize and future-proof its business for a digital, AI-driven market. Bruce Sharpe, Chief Product Officer at Humach, saw the need to overhaul the company’s CX operations by introducing real-time insights into customer interactions and strengthening its digital agent layer. The goal was to handle repetitive requests and enable customer self-service, demonstrating a new approach to customer experience.

Humach also wanted to free human agents for more complex customer interactions, with the aim of higher job satisfaction, longer agent tenure, and a better customer experience. Amid global service shortages, effective self-service was key to preventing poor call experiences and dissatisfied customers.

Choosing Claude for versatility, accuracy, and integration

To address these challenges, Humach partnered with Innovative Solutions, an Amazon Web Services (AWS) Premier Tier Services Partner specializing in AWS AI and machine learning services. Travis Rehl, CTO at Innovative Solutions, led the implementation of large language model (LLM) technology from Amazon Bedrock, which provides access to a range of LLMs, including Claude.

Humach and Innovative Solutions chose Claude in Amazon Bedrock for several key reasons:

  1. Versatility: Claude’s ability to handle multiple use cases within a single model family was a significant advantage. Kelly Uhlrich, COO at Humach, emphasized the importance of a unified solution for customer experience management without relying on multiple vendors.
  2. Accuracy: Claude demonstrated superior responsiveness and output quality compared to other models, ensuring high-quality customer interactions.
  3. Integration: Claude’s availability in Amazon Bedrock simplified deployment and management, allowing seamless integration with Humach’s existing AWS infrastructure.
  4. Cost-effectiveness: By using a single model family for multiple tasks, Humach avoided integrating disparate solutions, saving time and resources in implementation and maintenance.
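
To illustrate the versatility and cost points above, here is a minimal sketch of how one model family can serve several tasks through a single Amazon Bedrock integration by changing only the system prompt. It is not Humach’s implementation. The task names, prompts, inference settings, and helper functions (SYSTEM_PROMPTS, build_request, run_task) are hypothetical, and the use of Bedrock’s Converse API is an assumption, since the case study does not say which API Humach calls.

```python
from typing import Any

# Hypothetical task names and prompts, for illustration only.
SYSTEM_PROMPTS = {
    "voice_reply": "Answer the caller in one or two short spoken sentences.",
    "agent_summary": "Summarize this conversation for a human support agent.",
    "sentiment": "Reply with one word: positive, neutral, or negative.",
    "classification": "Reply with the single best category for this text.",
}


def build_request(model_id: str, task: str, text: str) -> dict[str, Any]:
    """Build keyword arguments for a Bedrock Converse call (assumed API)."""
    if task not in SYSTEM_PROMPTS:
        raise ValueError(f"unknown task: {task}")
    return {
        "modelId": model_id,
        # Only the system prompt differs from one task to the next.
        "system": [{"text": SYSTEM_PROMPTS[task]}],
        "messages": [{"role": "user", "content": [{"text": text}]}],
        # Short outputs.
        "inferenceConfig": {"maxTokens": 300},
    }


def run_task(client: Any, model_id: str, task: str, text: str) -> str:
    """Send one task to the model and join the text blocks of its reply."""
    response = client.converse(**build_request(model_id, task, text))
    blocks = response["output"]["message"]["content"]
    return "".join(block["text"] for block in blocks if "text" in block)
```

In practice, client would be a boto3 "bedrock-runtime" client and model_id the identifier of a Claude model enabled in the AWS account. Because every task shares the same request path, a new use case means adding a prompt rather than integrating another vendor.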

How Claude powers Humach’s comprehensive CX solution

Innovative Solutions worked with Humach to develop a Custom Language Model (CLM) framework for Humach-specific and customer-specific interactions. Powered by Claude in Amazon Bedrock, the solution brings several AI capabilities into Humach’s mAI Pilot platform:

  • Digital Voice Agent: Enables natural language interactions with customers through voice channels, providing quick and accurate responses.
  • Live Agent Assistance: Helps human agents by summarizing information and providing relevant knowledge during customer interactions.
  • Custom Language Models (CLMs): Process and index client-specific content, creating tailored knowledge bases for digital and human agents.
  • Sentiment Analysis: Analyzes customer interactions for insights on sentiment and satisfaction.
  • Content Classification: Categorizes and organizes large volumes of customer and business data for easy retrieval and analysis.

This solution allows Humach to offer a fully integrated, AI-powered CX platform without relying on multiple vendors or technologies.

Transforming customer service efficiency and quality

The collaboration between Humach and Innovative Solutions, built on Claude in Amazon Bedrock, has measurably improved Humach’s customer service operations. Optimized Custom Language Model responses have increased operational efficiency by 15-20%, and customer adoption of AI-powered self-service options has allowed Humach to automate about 20% of calls.

Claude has also changed how human agents work. By quickly summarizing relevant information and offering context-aware suggestions, Claude helps agents resolve customer issues faster and more accurately. Customers are more satisfied, and so are agents, who spend less time on repetitive tasks and more on complex, high-value interactions.

The impact extends to Humach’s clients as well. The AI-powered platform’s self-service knowledge lets users find answers quickly without speaking to a live agent, which improves customer satisfaction. Humach’s clients can deliver better customer experiences while controlling operational costs.

Looking forward: The future of AI in customer experience

As Humach continues to innovate in CX, it sees AI playing a crucial role in the future of customer interactions. Sharpe envisions AI-powered digital workers that handle complex tasks from natural language requests, eliminating the need for elaborate, predefined workflows.

“Think of it as an individual persona that you can send information or requests to, and it does it on your behalf,” explains Sharpe. This vision aligns with Humach’s commitment to blending human expertise with advanced AI capabilities.

Humach plans to expand its use of Claude and other AI technologies to enhance its mAI Pilot platform. The company is exploring AI-powered testing and evaluation of its own systems, deeper sentiment analysis, and more sophisticated content generation.

By partnering with Anthropic and building on Claude’s capabilities, Humach aims to stay at the forefront of CX innovation. The company sees Claude as key to its mission of providing more personalized, efficient, and satisfying customer experiences while freeing human agents to focus on high-value interactions.