IFS Nexus Black builds AI-powered software for companies in manufacturing, field service, energy, aerospace, and defense. In these industries, keeping planes in the air, power grids running, and factory lines moving isn’t negotiable.
Its flagship product, Resolve, is an AI assistant built on Claude that works alongside engineers on transmission poles, in engine rooms, and out in the field. It spots what humans might miss by analyzing equipment images and correlating sensor readings, catching problems before they become failures.
With Claude, IFS Nexus Black:
- Helps manufacturers move from reactive repairs to predictive maintenance, with William Grant & Sons set to save millions annually at one distillery site
- Resolves asset faults 25% faster, whether at a plant, on site, or in the field, with AI built for working engineers
The challenge
Industrial companies need AI that works in their actual operating environments. Engineers can’t type into a chatbot when they’re wearing gloves. Offshore wind farms need systems that work without signal. Manufacturing plants require solutions that speak the language of their 40-year-old machinery.
In these environments, one mistake can prolong a power outage, shut down a production line, or cost millions in wasted inventory. Results have to come fast.
IFS Nexus Black brings together AI specialists and the industrial knowledge of IFS, a global software company with four decades of experience across manufacturing, energy, utilities, telecoms, construction and engineering, aerospace, and defense.
Claude enables production-ready AI for critical industries
Claude opened up approaches that weren’t possible before. Resolve uses Claude’s multimodal capabilities to analyze thousands of equipment images, correlate sensor readings, and connect patterns across visual inspections and operational data, catching problems before they become failures.
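To make the pairing of images and sensor data concrete, here is a minimal sketch of one way it could work: compute a Pearson correlation between two sensor series, then send that summary alongside an equipment photo in a single user message. The image and text content blocks follow the shape used by Anthropic’s Messages API. The helper names, asset ID, sensor values, and prompt wording are hypothetical, and this is not Resolve’s actual implementation.

```python
import base64
from math import sqrt
from statistics import fmean


def pearson(xs: list, ys: list) -> float:
    """Pearson correlation coefficient of two equal-length series."""
    mx, my = fmean(xs), fmean(ys)
    cov = sum((x - mx) * (y - my) for x, y in zip(xs, ys))
    sxx = sum((x - mx) ** 2 for x in xs)
    syy = sum((y - my) ** 2 for y in ys)
    if sxx == 0 or syy == 0:
        raise ValueError("correlation is undefined for a constant series")
    return cov / sqrt(sxx * syy)


def build_inspection_message(jpeg: bytes, asset: str,
                             vibration: list, temperature: list) -> dict:
    """Hypothetical helper: combine a photo and a sensor summary in one message."""
    r = pearson(vibration, temperature)
    prompt = (
        f"Asset {asset}: vibration and temperature correlate at r={r:.2f}. "
        "Does the photo show anything that could explain this pattern?"
    )
    return {
        "role": "user",
        "content": [
            {
                "type": "image",
                "source": {
                    "type": "base64",
                    "media_type": "image/jpeg",
                    "data": base64.b64encode(jpeg).decode("ascii"),
                },
            },
            {"type": "text", "text": prompt},
        ],
    }


# Placeholder bytes and made-up readings, for illustration only.
message = build_inspection_message(
    b"\xff\xd8\xff", "PUMP-07", [1, 2, 3, 4], [50, 52, 54, 56]
)
print(message["content"][1]["text"])
```

Doing the arithmetic in code and leaving the visual interpretation to the model keeps the numeric part deterministic and easy to audit.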
The Model Context Protocol (MCP), built and open-sourced by Anthropic, makes it easier to connect systems, including legacy infrastructure that has traditionally been hard to integrate. This lets Claude bridge the data silos that have long complicated industrial operations. Skills by Claude helps IFS manage the complex context that comes with decades of industrial data, so engineers get relevant, accurate information without drowning in documentation.
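As a rough illustration of how MCP can front a legacy system, the sketch below handles the protocol’s JSON-RPC 2.0 methods tools/list and tools/call. It shows only the message shapes: a real server would also need a transport, and would normally use an official MCP SDK. The read_tag tool, the tag name, and the in-memory table standing in for an old plant data store are all assumptions.

```python
import json

# Hypothetical stand-in for a legacy plant data store.
LEGACY_TAGS = {"PUMP-07.TEMP": 71.5}

# Hypothetical tool, described with a JSON Schema so a client can discover it.
TOOLS = [{
    "name": "read_tag",
    "description": "Read the latest value of a plant sensor tag.",
    "inputSchema": {
        "type": "object",
        "properties": {"tag": {"type": "string"}},
        "required": ["tag"],
    },
}]


def handle(raw: str) -> str:
    """Answer one JSON-RPC request (no transport shown)."""
    request = json.loads(raw)
    reply = {"jsonrpc": "2.0", "id": request["id"]}
    method = request["method"]
    if method == "tools/list":
        reply["result"] = {"resultType": "complete", "tools": TOOLS}
    elif method == "tools/call":
        params = request["params"]
        if params["name"] != "read_tag":
            reply["error"] = {"code": -32602, "message": "Unknown tool"}
        else:
            tag = params["arguments"]["tag"]
            found = tag in LEGACY_TAGS
            text = str(LEGACY_TAGS[tag]) if found else f"unknown tag: {tag}"
            # Lookup failures go in the result so the model can see them.
            reply["result"] = {
                "resultType": "complete",
                "content": [{"type": "text", "text": text}],
                "isError": not found,
            }
    else:
        reply["error"] = {"code": -32601, "message": "Method not found"}
    return json.dumps(reply)


call = json.dumps({
    "jsonrpc": "2.0", "id": 1, "method": "tools/call",
    "params": {"name": "read_tag", "arguments": {"tag": "PUMP-07.TEMP"}},
})
response = json.loads(handle(call))
print(response["result"]["content"][0]["text"])  # prints 71.5
```

The legacy system stays unchanged; only the thin adapter needs to know how to query it.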
“We’re working in environments where safety and compliance aren’t optional,” said Kriti Sharma, CEO of IFS Nexus Black. “If you don’t build AI safety-first in our world, lives are put at risk.”
Anthropic’s commitment to safe and reliable AI aligns with the operational requirements of industries where system failures have severe consequences.
Transforming a Scottish distillery’s operations
William Grant & Sons, whose iconic distilleries produce Grant’s whisky and Hendrick’s gin, had just completed a major expansion at its facility on Scotland’s west coast and saw an opportunity to run its operations more efficiently.
Fragmented data meant technicians had to react to problems instead of preventing them: 38% of repairs were reactive, leading to costly downtime.
With Resolve, the distillery can now predict failures before they happen. Resolve reads complex plant schematics like a trained engineer and connects to existing sensors to catch problems early. During repairs, it diagnoses faults in real time by combining Claude’s multimodal capabilities with IFS’s domain expertise.
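How Resolve forecasts failures isn’t detailed here, but one simple technique shows what predicting from existing sensors can mean: fit a least-squares trend line to recent readings and estimate when it will cross an alarm limit. The function name, the daily vibration values, and the limit of 7.0 are all invented for this sketch.

```python
from statistics import fmean
from typing import Optional


def days_until_limit(readings: list, limit: float) -> Optional[float]:
    """Hypothetical helper: extrapolate a linear trend over daily readings.

    Returns days from the last reading until the fitted line reaches `limit`,
    or None if the trend is flat or falling.
    """
    if len(readings) < 2:
        raise ValueError("need at least two readings")
    days = range(len(readings))
    mean_x, mean_y = fmean(days), fmean(readings)
    sxy = sum((x - mean_x) * (y - mean_y) for x, y in zip(days, readings))
    sxx = sum((x - mean_x) ** 2 for x in days)
    slope = sxy / sxx
    if slope <= 0:
        return None
    intercept = mean_y - slope * mean_x
    crossing_day = (limit - intercept) / slope
    # Clamp at zero when the fitted line is already past the limit.
    return max(0.0, crossing_day - days[-1])


# Made-up vibration readings rising by 0.5 per day toward an assumed limit.
lead_time = days_until_limit([2.0, 2.5, 3.0, 3.5, 4.0], limit=7.0)
print(lead_time)  # prints 6.0
```

Real wear is rarely linear, so an estimate like this would serve as a prompt to schedule an inspection rather than as a failure date.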
“IFS Nexus Black understood our industry—they weren’t trying to apply something generic,” said Badri Narasimhan, Chief Technology & Business Growth Officer for William Grant & Sons. “It’s been innovation that’s practical, fast, and connected to results, not theory.”
The distillery has slashed downtime and boosted output. The team estimates that once operations reach business-as-usual mode, these changes will save £8.4 million a year at this site alone.
Moving disaster relief beyond clipboards
The IFS Nexus Black team used Anthropic’s Agent SDK to develop agentic capabilities that coordinate multiple field service workflows, from initial diagnostics to parts ordering and final verification. Possible use cases extend from the factory floor to disaster recovery.
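The handoff from diagnostics to parts ordering to verification can be sketched as a plain sequential pipeline that escalates to a person when a step can’t complete. This is ordinary Python rather than the Agent SDK’s API, and in an agentic system the model would typically choose which tool to call next. The Job fields, lookup tables, step names, and pass limit are hypothetical.

```python
from dataclasses import dataclass, field
from typing import Optional

# Hypothetical lookup data standing in for model output and inventory systems.
FAULTS = {"high vibration": "worn bearing"}
PARTS = {"worn bearing": "BRG-100"}
STOCK = {"BRG-100": 2}
PASS_LIMIT = 3.0  # assumed maximum acceptable reading after a repair


@dataclass
class Job:
    symptom: str
    reading_after_repair: float
    fault: Optional[str] = None
    part: Optional[str] = None
    completed: list = field(default_factory=list)


def diagnose(job: Job) -> bool:
    job.fault = FAULTS.get(job.symptom)
    return job.fault is not None


def order_parts(job: Job) -> bool:
    job.part = PARTS.get(job.fault)
    if STOCK.get(job.part, 0) < 1:
        return False
    STOCK[job.part] -= 1  # reserve one unit for this job
    return True


def verify(job: Job) -> bool:
    return job.reading_after_repair <= PASS_LIMIT


def run(job: Job) -> str:
    """Run each step in order, stopping at the first one that fails."""
    for step in (diagnose, order_parts, verify):
        if not step(job):
            return f"escalate to engineer at {step.__name__}"
        job.completed.append(step.__name__)
    return "closed"


job = Job(symptom="high vibration", reading_after_repair=2.1)
status = run(job)
print(status)  # prints closed
```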
Resolve assesses when storms could intensify and identifies which areas face the highest risk of disruption. It then directs utility technicians to the highest-priority sites and coordinates teams across different utilities for a faster response. On-site, Resolve acts as an extension of an engineer’s expertise, advising on repairs from captured images or video and automatically redirecting essential parts.
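Directing technicians to the highest-priority sites could, in its simplest form, be a greedy ranking by expected impact. The sketch below assumes priority is disruption risk multiplied by customers served, with crews pooled across utilities. That scoring rule, the site and crew names, and the numbers are illustrative assumptions, not Resolve’s method.

```python
from typing import NamedTuple


class Site(NamedTuple):
    name: str
    risk: float     # assumed probability of disruption, from 0 to 1
    customers: int  # customers served by the site


def dispatch(sites: list, crews: list) -> tuple:
    """Hypothetical helper: assign crews greedily by expected customers affected."""
    ranked = sorted(sites, key=lambda s: s.risk * s.customers, reverse=True)
    # zip stops when crews run out; the remaining sites wait in priority order.
    assigned = {crew: site.name for crew, site in zip(crews, ranked)}
    waiting = [site.name for site in ranked[len(crews):]]
    return assigned, waiting


# Made-up sites and crews drawn from two different utilities.
sites = [Site("A", 0.9, 2000), Site("B", 0.4, 10000), Site("C", 0.7, 500)]
assigned, waiting = dispatch(sites, ["utility1-crew", "utility2-crew"])
print(assigned)  # {'utility1-crew': 'B', 'utility2-crew': 'A'}
print(waiting)   # ['C']
```

Site B ranks first despite having the lowest risk because far more customers depend on it. A production system would likely also weigh travel time, crew skills, and critical loads.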
The outcome
Resolve is the first major product from IFS Nexus Black’s work with Anthropic, and its applications will continue to extend beyond emergency response and manufacturing.
“Industries like these may not make headlines,” said Kriti Sharma. “But there’s a quiet transformation happening here—supporting the workers who keep the lights on, the shelves stocked, and the world turning.”
“With Anthropic, the AI we build goes where it’s needed most.”
