Case study | Claude Enterprise
IG Group boosts productivity and saves operational costs with Claude for Work
IG Group, a global leader in online trading and financial services, uses Claude for Work to streamline internal processes across teams and departments. By putting Claude in employees’ hands, the company has raised productivity, shortened time-to-market, and achieved significant cost savings.
With Claude, IG Group saw:
- 100% productivity increase in some use cases
- 70 hours saved weekly for analysts with AI-assisted analytics and query handling
- Payback period of less than 3 months on its AI investment
- Triple-digit percentage improvements in speed-to-market
- Significant reduction in outsourcing costs
Meeting complex challenges in global financial services
IG Group operates in a highly regulated financial environment across multiple international markets, which creates distinct operational challenges. Its teams need to produce high-quality content in several languages while navigating complex regulatory requirements and responding quickly to market changes. Its technical and strategic communications demand precise, nuanced language.
By adopting Claude for Work, IG Group aimed to give employees an AI solution that would understand financial context, improve cross-team collaboration, accelerate content production, and reduce dependence on external agencies. Pairing human expertise with Claude’s assistance transformed the company’s internal processes and produced efficiency gains across the organization.
Choosing the right AI partner
The Data and AI transformation team at IG Group, led by Olga Pirog, focused on integrating generative AI into the company’s core business processes. The team ran a comprehensive experimentation program to evaluate potential use cases and technology partners.
During this evaluation, IG Group tested multiple AI providers, and Claude consistently outperformed its competitors. Pirog notes, “Claude could solve problems that other models could not.” The team was particularly impressed with Claude’s reasoning capabilities and ease of use.
What truly distinguished Claude was its sophisticated understanding of nuance and context, which proved valuable for a global financial services organization where precision in communication is essential. “Claude’s natural communication style won over colleagues,” explains Pirog. “It doesn’t just provide information—it challenges your thinking, identifies overlooked areas, and offers valuable suggestions.”
Adoption across teams
The team designed Claude’s rollout across IG Group to maximize adoption and impact. It developed a phased implementation plan, running from December to April, that included tiered training programs and specific adoption targets, with a goal of at least 60% adoption across the organization.
Anthropic provided crucial support during IG Group’s implementation. Pirog explains, “What differentiated Anthropic was their commitment to coming on the journey with us. Their teams demonstrated exceptional problem-solving abilities, even navigating difficult conversations with stakeholders or complex approval processes.”
Claude’s conversational design and human-like communication style significantly reduced the learning curve for non-technical employees. Pirog says, “For non-technical stakeholders who might struggle with typical AI interfaces, Claude’s natural conversation style made adoption seamless. There’s no complex setup or extensive training needed—once we provide access, teams intuitively understand how to interact with it and start getting value immediately.”
IG Group identified effective rollout strategies by analyzing adoption patterns. Pirog notes, “In teams where managers actively use Claude, team-wide adoption rates were significantly higher than in teams that relied solely on individual champions.” This insight prompted the team to train and engage managers first, which accelerated adoption across departments.
Productivity gains across the organization
IG Group deployed Claude across a range of functional teams, each of which found its own ways to transform its workflows:
In HR, Claude helps managers follow a consistent approach to performance management by generating feedback templates and suggesting effective language for different scenarios. Pirog notes, “This seemingly simple use case has gained traction. Several executive committee members use Claude to streamline performance reviews. They find it incredibly helpful because it handles nuances well and saves time, while maintaining a high quality bar.”
The marketing team uses Claude for content creation and translation, both crucial for a global business. Pirog says, “We need to produce an immense amount of content in various languages, and Claude’s writing and translation capabilities have enabled us to scale globally.” These capabilities have accelerated the team’s global content production pipeline.
In technical departments, Claude assists with coding and query generation. Analysts use it to write SQL queries and automate routine data processing tasks, while technical teams use it for quality assurance (QA). Development teams report that Claude helps bring QA processes “to an unprecedented speed.”
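To make the analyst use case concrete, here is a minimal sketch of how AI-assisted query writing might look, assuming a SQLite database. It is an illustration rather than IG Group’s actual workflow: the `trades` table, its rows, the prompt wording, and both helper functions are hypothetical, and a hand-written query stands in for the assistant’s reply.

```python
import sqlite3

# Hypothetical schema; not taken from IG Group's systems.
SCHEMA = "CREATE TABLE trades (id INTEGER PRIMARY KEY, region TEXT)"


def build_sql_prompt(schema: str, question: str) -> str:
    """Hypothetical prompt template pairing a schema with a plain-language question."""
    return (
        "Write one SQLite SELECT statement that answers the question.\n"
        f"Schema: {schema}\n"
        f"Question: {question}\n"
        "Return only the SQL."
    )


def run_read_only(conn: sqlite3.Connection, sql: str) -> list:
    """Hypothetical helper: block writes on the connection, then run the query."""
    conn.execute("PRAGMA query_only = ON")
    return conn.execute(sql).fetchall()


# Load made-up rows into an in-memory database.
conn = sqlite3.connect(":memory:")
conn.execute(SCHEMA)
conn.executemany(
    "INSERT INTO trades (region) VALUES (?)",
    [("EMEA",), ("EMEA",), ("APAC",)],
)
conn.commit()

prompt = build_sql_prompt(SCHEMA, "How many trades came from each region?")

# Assumed reply, written by hand here instead of returned by a model.
suggested_sql = "SELECT region, COUNT(*) FROM trades GROUP BY region ORDER BY region"

rows = run_read_only(conn, suggested_sql)
print(rows)  # [('APAC', 1), ('EMEA', 2)]
```

In this sketch, including the schema in the prompt lets the assistant refer to real column names, and the read-only setting means a mistaken suggestion cannot modify the data while the analyst reviews it.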
Measurable business impact
Claude’s implementation delivered exceptional returns across multiple business metrics. Pirog explains, “We achieved full ROI within the first three months, through productivity improvements, speed-to-market gains, and agency cost reductions. In some use cases, productivity increased by 100%, beyond my wildest expectations.”
The IG Group analytics team saves about 70 hours weekly through AI-assisted workflows, allowing them to focus on higher-value analysis. Marketing teams have achieved triple-digit improvements in speed-to-market, significantly enhancing campaign agility. These efficiency gains reduced dependence on external agencies, generating substantial cost savings while maintaining quality.
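One simple way to see how saved hours and lower agency spend could add up to a payback period is sketched below. Only the 70 hours a week comes from IG Group; the function, its parameters, and every cost figure are hypothetical placeholders, so the result illustrates the arithmetic rather than IG Group’s own ROI calculation.

```python
def payback_months(
    upfront_cost: float,
    hours_saved_per_week: float,
    hourly_cost: float,
    monthly_agency_savings: float,
    monthly_running_cost: float,
) -> float:
    """Hypothetical simple payback: upfront cost divided by net monthly benefit."""
    # Convert weekly time savings to a monthly value (52 weeks over 12 months).
    monthly_time_savings = hours_saved_per_week * hourly_cost * 52 / 12
    net_monthly_benefit = (
        monthly_time_savings + monthly_agency_savings - monthly_running_cost
    )
    if net_monthly_benefit <= 0:
        raise ValueError("No payback: running costs meet or exceed savings")
    return upfront_cost / net_monthly_benefit


months = payback_months(
    upfront_cost=50_000,           # assumed placeholder
    hours_saved_per_week=70,       # figure reported by IG Group
    hourly_cost=60,                # assumed placeholder
    monthly_agency_savings=6_800,  # assumed placeholder
    monthly_running_cost=5_000,    # assumed placeholder
)
print(f"{months:.1f} months")  # 2.5 months
```

This sketch leaves out speed-to-market gains, which Pirog also credits, because they are harder to express as a fixed monthly amount.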
Beyond operational metrics, Claude has transformed team collaboration. Employees use it as a strategic advisor, surfacing blind spots with prompts like “If you were my coach, how would you critique this?” This approach has proven invaluable for preparing executive communications, where it helps employees craft messages that resonate with specific stakeholders.
To demonstrate Claude’s capabilities to leadership, the team created a structured exercise that walked executives through a complete business analysis workflow. Pirog says, “We designed an activity that showed how Claude could assist with every step of a strategic project, from brainstorming to presentation. When executives saw how Claude transformed a days-long process into under two hours, they were completely blown away. This hands-on experience immediately expanded their vision of AI’s potential across our business.”
Looking ahead to an AI-powered future
IG Group’s AI implementation provides a blueprint for continued innovation in financial services. By balancing advanced technology with strategic change management, the company has positioned itself as a leader in AI-powered financial operations.
The partnership with Anthropic remains foundational to this success. Pirog notes, “Anthropic is the only generative AI company that delivered on time, all the time. For our organization driving business transformation, having a reliable partner is priceless.”
As IG Group evolves its AI strategy, it is focused on empowering teams to work smarter by improving collaboration, innovation, and value delivery. In an industry where speed, accuracy, and insight define competitive advantage, IG Group demonstrates how AI can help financial services firms not just adapt to change but lead it.

