Case study | Claude

How Impel is building an agent for every job with Claude

Industry: Automotive
Company size: Medium
Location: North America

Ramp time cut to 1 month, down from the 3 to 6 months reps once needed per new product

85% less prep time per dealer business review

Impel builds vertical AI solutions for automotive dealers and OEMs, including digital voice assistants that field dealership calls. Inside the company, AI adoption starts from a stack-rank of its biggest business problems; the agents that address them are funded like investments and built on Claude. One agent workflow draws on Claude’s analysis of more than 150,000 recorded dealer calls so that 150+ customer-facing reps can practice hard conversations in advance.

With Claude, Impel:

  • Cut new-product ramp time to an average of 1 month of roleplay and certification, down from 3 to 6 months
  • Reduced monthly business review prep to about 30 minutes, down from 3 to 4 hours, with briefs Claude drafts from Snowflake data
  • Handles 20% more support cases, with reclaimed time going to migrations and strategic projects
  • Saw roughly 25% of go-to-market staff practicing voluntarily in the past month, beyond any certification requirement
  • Built the flagship roleplay agent in about 3 weeks
  • Maps 30 to 40 agent opportunities into six root-cause problem clusters, funded in priority order
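
The “85% less prep time” figure can be roughly checked against the reported before-and-after times. The quick calculation below assumes a 3.5-hour midpoint as the typical case, which the reported range does not state.

```python
def reduction(before_min: float, after_min: float) -> float:
    """Fraction of time saved, e.g. 0.5 means half the time."""
    return (before_min - after_min) / before_min


AFTER_MIN = 30  # about 30 minutes per review, as reported

# 3 and 4 hours are the reported range; 3.5 hours is an assumed midpoint.
for hours in (3, 3.5, 4):
    print(f"{hours} h -> {reduction(hours * 60, AFTER_MIN):.1%} saved")
# 3 h -> 83.3% saved
# 3.5 h -> 85.7% saved
# 4 h -> 87.5% saved
```

The range of roughly 83% to 88% brackets the 85% headline.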

The challenge

A product engine that outran its own training

Impel’s training problem started with its own success. Once its product and engineering teams adopted Claude Code and became, in the team’s words, “10x engineers,” features shipped faster than its 150-plus customer-facing reps (out of nearly 500 employees) could learn to sell and support them.

Presentations and FAQ documents were never going to close that gap. “People only really learn when they go and do the thing,” said Britt DeJohn, SVP of Operations at Impel. “We didn’t want our team to stumble in the market and practice for the first time with actual dealers.” The audience includes dealership staff with 20-plus years of expertise. Small-group roleplay with colleagues felt inauthentic, and practicing on live dealers risked real relationships.

Reps needed 3 to 6 months, sometimes more, to get comfortable with a new product, and in the meantime they pulled solutions engineers and sales leaders into conversations they could not yet carry alone. Account reps assembled every monthly business review by hand, spending 3 to 4 hours on each, and every quarter brought strategic projects nobody was free to run.

The solution

The first model trusted to carry the work

Impel selected Opus for the multi-step work needed across engineering and product. “The tipping point was Opus 4.5: it felt like the first truly agentic model we had used,” said Benjy Kest, Chief of Staff at Impel. “We could hand off multistep workflows across MCPs and trust it to carry the work through without hardcoding every step. It felt like learning how to work effectively with a coworker.”

The push beyond engineering started when engineers shared what they had been building with Claude Code: “We realized that these powerful capabilities had applications far beyond just product development,” Kest said. “As a company trusted by thousands of automotive dealers, we needed powerful models without compromising company or customer data, and our InfoSec and Legal teams were particularly impressed with Anthropic.” Impel now runs 400-plus Claude Enterprise seats across knowledge work and engineering.

Impel runs a mix of foundation models alongside its own verticalized models, and the work that goes to Claude is the complex, reasoning-intensive kind that spans large datasets and multiple systems. “We use frontier models like Opus 5 and Fable 5.1 where stronger reasoning matters most: designing new agents, navigating messy context, solving workflows we haven’t mapped before,” Kest explained. “Once a flow is proven, we test lighter models like Sonnet and routinely find they deliver sufficient results as executor agents.”
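
That selection policy can be sketched as a simple rule: stay on a frontier model until a flow is proven, then move to a lighter one only if it passes testing. This is an illustration rather than Impel’s implementation; the tier labels, the Workflow record, and the 90% pass threshold are all assumptions.

```python
from dataclasses import dataclass, field

# Hypothetical tier labels, not API model identifiers.
FRONTIER, EXECUTOR = "frontier", "executor"
MIN_PASS_RATE = 0.9  # assumed bar for "sufficient results"


@dataclass
class Workflow:  # hypothetical record
    name: str
    proven: bool  # has the flow been mapped and shown to work?
    executor_trials: list[bool] = field(default_factory=list)  # lighter-model test outcomes


def choose_tier(wf: Workflow) -> str:
    # Unproven or untested flows stay on the stronger model.
    if not wf.proven or not wf.executor_trials:
        return FRONTIER
    pass_rate = sum(wf.executor_trials) / len(wf.executor_trials)
    return EXECUTOR if pass_rate >= MIN_PASS_RATE else FRONTIER


print(choose_tier(Workflow("new agent design", proven=False)))  # frontier
print(choose_tier(Workflow("routine lookup", True, [True] * 19 + [False])))  # executor
```

Defaulting to the frontier tier when there are no trials means a flow is never downgraded without evidence.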

Fable for the unmapped work, Sonnet for the proven

Roughly 70 to 80% of Fable usage sits with engineering for code generation; the rest is knowledge work where reasoning is the bottleneck. “We found Fable to be much more opinionated than the other models, in a good way,” said Kest. “It’s more willing to make decisions instead of taking a neutral path or referring back to the user. It absorbs the context and acts on what it thinks is the best path forward, which is really helpful because it’s usually right.” Depending on how much users want to stay in the loop, he added, “the smarter models need less babysitting and are more likely to get to the right output on a first attempt, even with less context.”

For example, Kest pointed Fable at Salesforce to map every object, field, and relationship into a reusable skill for lighter models. “Now if I have a quick question about Salesforce, I’m using Sonnet because it’s a lightweight one-off task,” he explained. “It references the skill Fable made and performs almost five times better, and the reliability is almost 100% at this point. When it comes to documenting business processes and mapping out our internal systems, we’ve found Fable to do that in a way that the other models haven’t been able to.”
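
The pattern is to pay for the mapping once and reuse it on every quick question. A minimal sketch, assuming the map is stored as plain text and prepended to the lighter model’s prompt: the two-object schema is a hand-written stand-in, and the helper names and text layout are hypothetical, not the skill Fable produced.

```python
# Hand-written stand-in for a schema map a stronger model might produce once.
SCHEMA = {
    "Account": {"fields": ["Id", "Name"], "links": {}},
    "Opportunity": {
        "fields": ["Id", "Name", "AccountId"],
        "links": {"AccountId": "Account"},  # field -> object it points to
    },
}


def render_reference(schema: dict) -> str:
    """Hypothetical helper: flatten objects, fields, and relationships to text."""
    lines = []
    for obj, spec in sorted(schema.items()):
        lines.append(f"{obj}: {', '.join(spec['fields'])}")
        for field_name, target in spec["links"].items():
            lines.append(f"  {obj}.{field_name} -> {target}")
    return "\n".join(lines)


def build_prompt(reference: str, question: str) -> str:
    """Hypothetical helper: give the lighter model the map along with the question."""
    return f"Schema reference:\n{reference}\n\nQuestion: {question}"


reference = render_reference(SCHEMA)  # built once, reused for every question
print(build_prompt(reference, "Which object links a deal to its account?"))
```

With the relationships spelled out up front, the lighter model reads the structure instead of rediscovering it.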

The outcome

One-month certifications, thousand-review weeks

With Claude in the hands of 400-plus employees, leadership collected close to 100 agent candidates and culled the list to fewer than 40. “We started asking: what are the biggest business problems?” DeJohn said. Each candidate mapped to one of six root-cause clusters, from revenue leak & retention risk to talent performance & ramp speed. Each cluster was then scored on impact and build complexity and placed in one of three buckets: fund-now, back-half, or next-year.
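
One way such a stack-rank could work is to divide impact by build complexity and cut the result into the three buckets. Only the two criteria and the bucket names come from Impel; the 1-to-5 scale, the ratio, the cutoffs, and the sample clusters are assumptions for illustration.

```python
def bucket(impact: int, complexity: int) -> str:
    """Assumed rule: scores run 1 to 5, priority is impact per unit of complexity."""
    ratio = impact / complexity
    if ratio >= 2:  # assumed cutoff
        return "fund-now"
    if ratio >= 1:  # assumed cutoff
        return "back-half"
    return "next-year"


# Placeholder clusters with made-up (impact, complexity) scores.
clusters = {"cluster C": (2, 5), "cluster A": (5, 2), "cluster B": (4, 4)}

# Stack-rank: highest impact-to-complexity ratio first.
ranked = sorted(clusters, key=lambda c: clusters[c][0] / clusters[c][1], reverse=True)
for name in ranked:
    print(name, bucket(*clusters[name]))
# cluster A fund-now
# cluster B back-half
# cluster C next-year
```

Scoring clusters rather than individual agents keeps the funding decision tied to the root cause.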

Training ranked near the top of that first stack-rank on the strength of one question: “How do you encode in-the-room judgment that veteran reps have developed through years of experience?” DeJohn said. The dealer roleplay agent is Impel’s answer. Every dealer-facing call at the company is recorded, and Claude worked through that archive to build the training, “digging through more than 150 thousand Gong calls and our entire Salesforce instance,” in Kest’s words, “analyzing an amount of data that no team of even 20 humans could reasonably get through in two months.”

“Standing it up with Claude was the easy part,” DeJohn noted: the build took about 3 weeks, against the 1 to 2 months spent aligning go-to-market leaders on scenarios and rubrics.

The agent runs custom tracks from sales through support, converses via speech-to-text and text-to-speech, and opens in character (“I’ve got about 30 minutes before I need to jump into a floor meeting, so let’s make this count. I’m Derek”). It scores each session on objection handling, rapport, product knowledge, and next steps, then sends the scorecard as a Slack direct message.
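
The scoring step might look something like the sketch below, which checks that all four rubric dimensions were graded and formats a message. The dimensions are Impel’s; the 1-to-5 scale, equal weighting, message layout, and sample scores are assumptions, and the grading and Slack delivery are left out.

```python
DIMENSIONS = ("objection handling", "rapport", "product knowledge", "next steps")
MAX_SCORE = 5  # assumed scale: 1 to 5


def scorecard(scores: dict[str, int]) -> str:
    """Hypothetical helper: validate rubric scores and format them as a message."""
    for dim in DIMENSIONS:
        # A missing dimension defaults to 0 and fails the range check.
        if not 1 <= scores.get(dim, 0) <= MAX_SCORE:
            raise ValueError(f"missing or out-of-range score: {dim}")
    lines = [f"{dim}: {scores[dim]}/{MAX_SCORE}" for dim in DIMENSIONS]
    overall = sum(scores[dim] for dim in DIMENSIONS) / len(DIMENSIONS)  # equal weights
    lines.append(f"overall: {overall:.1f}/{MAX_SCORE}")
    return "\n".join(lines)


# Made-up scores for one practice session.
session = {"objection handling": 4, "rapport": 5, "product knowledge": 3, "next steps": 4}
print(scorecard(session))  # last line: overall: 4.0/5
```

Rejecting incomplete scores keeps every scorecard comparable across sessions.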

Ramp time on new products, which used to run 3 to 6 months, now averages 1 month of structured roleplay and certification, and escalations have fallen with it. Reps who once had to call in a solutions engineer or the VP of sales now carry the conversation themselves. “With this method, there’s up to 20% fewer escalations in the first two months of a new product or feature rollout, because they’re feeling more comfortable in that knowledge themselves,” DeJohn explained. In the past month, roughly 25% of the go-to-market organization logged in to practice on their own time. “That wasn’t mandated,” DeJohn said. “That was them seeing the value in this sandbox practice environment.”

Other clusters show results too. Support reps handle 20% more cases with Claude-based triage agents that read open cases against account history and draft resolution notes, and the reclaimed time goes to platform migrations and what DeJohn calls “plenty of side quests.” Account teams build monthly business reviews in about 30 minutes, with Claude drafting each brief straight from Snowflake and surfacing the moments worth spotlighting, which helped the team deliver close to 1,000 reviews in a single week, a company record.
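
The triage step, reading open cases against account history before drafting a note, can be sketched as a join followed by a model call. The record fields, prompt wording, and sample data are hypothetical, and a stub function stands in for the call to Claude.

```python
from collections import defaultdict
from typing import Callable


def triage(cases: list[dict], history: list[dict],
           draft: Callable[[str], str]) -> dict[str, str]:
    """Hypothetical helper: return a draft note per open case, keyed by case id."""
    by_account = defaultdict(list)
    for event in history:  # index past events by account
        by_account[event["account"]].append(event["summary"])

    notes = {}
    for case in cases:
        if case["status"] != "open":
            continue  # only open cases are triaged
        past = "; ".join(by_account.get(case["account"], [])) or "none"
        notes[case["id"]] = draft(f"Case: {case['subject']} | History: {past}")
    return notes


# Made-up records; field names are assumptions.
cases = [
    {"id": "c1", "account": "a1", "status": "open", "subject": "login error"},
    {"id": "c2", "account": "a2", "status": "closed", "subject": "billing"},
]
history = [{"account": "a1", "summary": "password reset last week"}]

# The lambda is a stub for a model call; it just echoes the prompt.
notes = triage(cases, history, draft=lambda prompt: f"DRAFT {prompt}")
print(notes["c1"])  # DRAFT Case: login error | History: password reset last week
```

Passing the drafting step in as a function makes it easy to test a lighter model without touching the join logic.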

Leadership re-scores the portfolio each month against whatever new problems the company is seeing, with the team aiming for an agent for every job, department, role, and process. Rob Murphy, Impel CMO, sees the whole effort as a mirror of Impel’s own pitch to dealers. “Our entire business is about bringing highly specialized vertical AI solutions to dealers and OEMs,” he said. “The things we’ve done with Anthropic’s models and tools have delivered the same impact that we have with dealers: making the employee experience better, driving business results, and improving relationships with our customers.”
