Case study | Claude Platform

Inscribe cut time spent on fraud review 20x with Claude

Industry: Financial services
Company size: Small
Product: Claude Platform
Location: North America

20x reduction

in fraud review time, from 30 minutes to 90 seconds

70x increase

in output for one client

Inscribe uses Claude to power AI Risk Agents that automate fraud detection, document verification, and risk analysis for banks and fintechs.

With Claude, Inscribe was able to:

  • Reduce fraud review time by 20x, from 30 minutes to 90 seconds
  • Increase output by 70x for one client
  • Implement its new AI models in one day
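
As a quick check, the 20x figure follows from the two review times reported above. The symbols t_manual and t_agent are labels assumed here for illustration, and the calculation assumes both times describe a comparable single review.

$$
\frac{t_{\text{manual}}}{t_{\text{agent}}} = \frac{30 \times 60\ \text{s}}{90\ \text{s}} = \frac{1800\ \text{s}}{90\ \text{s}} = 20
$$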

Confronting the growing challenge of financial fraud

Financial institutions face an uphill battle against increasingly sophisticated fraud tactics as digital transactions surge. Once a reliable safeguard, manual review processes now create bottlenecks that hinder growth and customer satisfaction. Inscribe recognized this critical pain point in the industry, especially among emerging fintechs and digital-first banks.

Conor Burke, CTO and co-founder of Inscribe, describes the company’s mission: “We aim to create instant trust in financial services and unlock superhuman abilities for risk teams with AI.” This goal required an AI solution that could automate tasks while maintaining strict data privacy and security standards, a delicate balance in the highly regulated financial sector.

Choosing Claude for unmatched performance and security

After evaluating AI technologies, Inscribe chose Claude for its speed, accuracy, and privacy measures. Burke explains, “Claude stood out for its performance, low latency, and ability to scale costs according to task complexity. Crucially, Claude’s approach to data privacy aligned with our need to protect sensitive financial information.”

Claude also fit directly into Inscribe’s existing Amazon Web Services (AWS) infrastructure, which shortened the path to deployment. “We started testing and deploying Claude in Amazon Bedrock within a day,” notes Burke, “allowing us to iterate and refine our AI Risk Agents quickly.”
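
To give a sense of what calling Claude in Amazon Bedrock can involve, here is a minimal sketch that sends a PDF and a question through Bedrock’s Converse API. It is not Inscribe’s integration: the choice of the Converse API, the model ID placeholder, the system prompt, and the helper names `build_request` and `review_document` are all assumptions made for illustration.

```python
# Assumption: placeholder only; substitute a Claude model ID enabled in your AWS account.
MODEL_ID = "YOUR_CLAUDE_MODEL_ID"

# Assumption: hypothetical prompt, not Inscribe's.
SYSTEM_PROMPT = "You review financial documents and list any signs of tampering."


def build_request(pdf_bytes: bytes, question: str) -> dict:
    """Hypothetical helper: assemble keyword arguments for a Converse call."""
    return {
        "modelId": MODEL_ID,
        "system": [{"text": SYSTEM_PROMPT}],
        "messages": [
            {
                "role": "user",
                "content": [
                    # Attach the PDF as a document block.
                    {
                        "document": {
                            "format": "pdf",
                            "name": "application-document",
                            "source": {"bytes": pdf_bytes},
                        }
                    },
                    # Follow it with the question about the document.
                    {"text": question},
                ],
            }
        ],
        "inferenceConfig": {"maxTokens": 1024},
    }


def review_document(client, pdf_bytes: bytes, question: str) -> str:
    """Hypothetical helper: send the request and join the text blocks of the reply."""
    response = client.converse(**build_request(pdf_bytes, question))
    blocks = response["output"]["message"]["content"]
    return "".join(block["text"] for block in blocks if "text" in block)
```

In practice the client would come from `boto3.client("bedrock-runtime")`, using existing AWS credentials. Passing it in as an argument lets a team swap in a stub while iterating on prompts.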

How Claude powers Inscribe’s AI-driven risk management

Inscribe uses Claude to drive its suite of AI Risk Agents, automating key aspects of the risk management process:

  • Fraud detection: Claude analyzes patterns and anomalies in application data to flag potential fraud quickly and accurately.
  • Document verification: Claude authenticates financial documents, drastically reducing manual review time.
  • Risk analysis: Claude summarizes complex financial data and provides nuanced risk assessments, enabling faster decision-making.

The recently launched AI Fraud Analyst exemplifies these capabilities. “Our AI Fraud Analyst can detect fraud in images and PDFs, verify applicant details through KYC and KYB checks, uncover risky transactions, and provide auditable risk reports – all in about 90 seconds,” says Burke.
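
The workflow Burke describes can be pictured as a series of independent checks whose findings feed one auditable report. The sketch below illustrates only that shape, not how the AI Fraud Analyst works: simple rules stand in for the model-driven analysis, and every name, field, threshold, and sample value is hypothetical.

```python
from dataclasses import asdict, dataclass
from datetime import datetime, timezone

LARGE_TXN = 10_000  # Assumption: hypothetical threshold for a risky transaction.


@dataclass(frozen=True)
class Finding:
    """Hypothetical record of one check's result and the evidence behind it."""
    check: str
    flagged: bool
    evidence: str


def check_document(app: dict) -> Finding:
    # Stand-in for document fraud detection: line items should match the stated total.
    total = sum(app["line_items"])
    stated = app["stated_total"]
    return Finding("document", total != stated, f"items={total}, stated={stated}")


def check_identity(app: dict) -> Finding:
    # Stand-in for a KYC/KYB check: compare names, ignoring case and outer spaces.
    given = app["applicant_name"].strip().casefold()
    record = app["record_name"].strip().casefold()
    return Finding("identity", given != record, f"given={given}, record={record}")


def check_transactions(app: dict) -> Finding:
    # Stand-in for transaction analysis: collect amounts at or above the threshold.
    risky = [amount for amount in app["transactions"] if amount >= LARGE_TXN]
    return Finding("transactions", bool(risky), f"risky={risky}")


def build_report(app: dict) -> dict:
    """Run every check and keep all findings so the decision can be audited."""
    checks = (check_document, check_identity, check_transactions)
    findings = [check(app) for check in checks]
    return {
        "generated_at": datetime.now(timezone.utc).isoformat(),
        # Assumption: any flagged finding routes the application to a human reviewer.
        "decision": "manual_review" if any(f.flagged for f in findings) else "pass",
        "findings": [asdict(f) for f in findings],
    }


# Hypothetical sample application.
sample = {
    "line_items": [1200, 800],
    "stated_total": 2500,
    "applicant_name": "Jane Doe",
    "record_name": "jane doe",
    "transactions": [50, 12_000],
}
report = build_report(sample)
print(report["decision"])  # prints "manual_review"
```

Recording the evidence for every check, including those that pass, is one way to make a report auditable: a reviewer can see what was examined as well as what was flagged.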

[Image: Inscribe product screenshot]

Transforming the financial landscape

Inscribe’s Claude-powered solutions have had a measurable impact on its clients’ operations. A representative from a leading fintech client shares, “We’ve increased our loan application processing capacity by 70 times without adding headcount with Inscribe’s AI Risk Agents. This has been transformative for our business growth and customer satisfaction.”

Beyond speed, Inscribe’s AI-driven approach is reshaping fairness in financial services. Its tools expand access to financial products for underserved populations by reducing reliance on traditional credit metrics. “We’re working towards increased fairness in financial services, opening doors for thin-file, unbanked, and credit-invisible individuals who are creditworthy but often overlooked,” Burke explains.

For end users, this means faster application processing and potentially greater access to financial services. With less manual review, financial institutions can offer more cost-effective products and better customer experiences.

Building on Claude gives Inscribe a significant competitive edge. Burke notes, “Our ability to rapidly deploy and iterate AI solutions puts us leagues ahead in the risk management space. We’re not just keeping pace with fraud tactics; we’re staying several steps ahead.”

Shaping the future of AI in financial services

Looking ahead, Inscribe sees AI as the cornerstone of a transformed financial services industry. Burke outlines the company’s goal: “We’re driving towards mass adoption of AI in financial services, helping the industry achieve the full potential of digital transformation.”

To realize its vision, Inscribe plans to expand its suite of AI Risk Agents, automating and improving fraud, credit, and compliance workflows. The company sees its partnership with Anthropic as key to staying at the forefront of AI innovation in the financial sector.

“Our journey with Claude is just beginning,” Burke concludes. “We’re inspired by Anthropic’s relentless innovation and confident that together, we’ll continue to push the boundaries of what’s possible in financial risk management. The future of finance is AI-driven, and with Claude, we’re leading that revolution.”

As financial services evolve in a digital world, Inscribe and Claude stand at the forefront, creating more efficient, fair, and secure risk management processes that benefit institutions and consumers alike.