Case study | Claude Platform

Intercom provides customer service tech that delivers up to 86% resolution rates with Claude

Industry: Software
Company size: Medium
Product: Claude Platform
Location: Europe

86% resolution rate with human-quality support responses

51% average resolution rate out of the box

Intercom is a leading customer service platform that uses Claude to help its more than 25,000 customers automatically resolve millions of support queries with human-quality responses. Powered by Claude, Intercom’s AI agent Fin gives customers instant, accurate answers 24/7, delivers personalized, conversational support, and frees human agents to focus on more complex queries.

With Claude, Intercom’s Fin:

  • Resolves up to 86% of a customer’s support volume with human-quality, personalized responses
  • Achieves a 51% average resolution rate out of the box
  • Reduces response times from 30 minutes to seconds
  • Delivers responses in over 45 languages for global customers
  • Provides a customized tone of voice and answer length for each business

The challenge of delivering human-quality support at scale

As a pioneer in customer service software, Intercom has consistently pushed the boundaries of what’s possible. Over years of experience, the company saw traditional support models breaking under modern pressures: support teams were stretched thin, customers expected instant, human-quality answers, and businesses needed to scale support without sacrificing the personal touch.

“Customer support is very expensive to deliver,” said Fergal Reid, VP of AI at Intercom. “Support reps spend a lot of time searching for authoritative answers, even for questions they’ve seen before. Meanwhile, businesses must choose between slower response times, lower quality, or hiring to scale their team in an unsustainable fashion.”

While other AI agents focused on deflecting customer inquiries, Intercom saw an opportunity to build something fundamentally different with Fin. “We never wanted to build a deflection engine that would just frustrate a customer and get in their way. We’ve always believed that truly resolving customer questions is the better approach to customer support in the long run,” said Reid.

Choosing Claude for superior intelligence and reliability

“Our testing process is exhaustive,” said Pedro Tabacof, Staff Machine Learning Scientist at Intercom. “Every change, from minor tweaks to major updates, is rigorously tested against our production baseline.” The evaluation covers answer accuracy, resolution rates, customer satisfaction, and response quality. Most importantly, each model must prove it can deliver consistent, high-quality responses at scale.

After analyzing millions of real customer conversations, Intercom chose Claude for three key reasons:

  • Superior performance: In comprehensive evaluations, Claude consistently outperformed other models. “We switched to Anthropic because its Claude models are the best at providing high-quality answers to our customers at scale,” said Reid. Fin achieves a 51% average resolution rate out of the box, before any customization or tuning.
  • Reliability and scale: Claude demonstrated enterprise-grade reliability at global scale across Intercom’s diverse customer base. Claude helps Fin maintain high-quality responses while handling millions of support queries daily, delivering consistent results whether serving startups or global enterprises. This scalability enables Intercom’s customers to grow their support operations without compromising on quality or response time.
  • Strategic partnership: Intercom’s relationship with Anthropic has proven valuable beyond model performance. “The partnership with Anthropic was excellent because we had very good solutions engineers who shared important expertise,” noted Tabacof. This collaboration helped Intercom optimize its implementation and unlock new capabilities, including personalized answer length and tone, policy-aware responses, and sophisticated conversation analysis.

The strongest validation of Intercom’s approach is that Anthropic chose Fin as its own customer service AI agent. Mike Krieger, Chief Product Officer at Anthropic, describes the Intercom linkup as his “favorite kind of partnership” because it’s based on “experimentation and evaluation.” Des Traynor, Co-founder & Chief Strategy Officer of Intercom, adds, “Working with Anthropic keeps us at the forefront of AI, letting us explore the future and work on the bleeding edge, while delivering stable, reliable, and incredible results for our customers.”

The four pillars of high-quality AI support

After testing and refinement, Intercom integrated Claude into its Fin AI agent to transform customer support through four key capabilities:

  • Knowledge: Fin learns about a company’s products and services, drawing on that company’s entire knowledge base to generate accurate answers. “Previously, someone might spend 30 minutes searching through help articles. With Fin powered by Claude, they get their answer instantly,” said Reid.
  • Behavior: Fin adapts its communication style to match each business, maintaining a consistent tone of voice while following specific policies and procedures. This ensures reliable, personalized support that aligns with each company’s brand and guidelines.
  • Actions: Rather than just providing information, Fin can take concrete actions on behalf of customers, from processing refunds to managing account changes. “This capability to handle complex workflows autonomously will take us from 50% average resolution rates to potentially 80 or 90%,” said Tabacof.
  • Insights: Fin provides visibility across the entire support operation through AI-generated analytics. This helps businesses ensure consistently high-quality support while identifying areas for improvement.

[Image: Intercom product screen]

Customer success: How companies like Synthesia, Fundrise, and Lightspeed measure the business value of Claude

Through rigorous testing and monitoring, Intercom has documented that Fin, powered by Claude, achieves a 51% average resolution rate across its customer base. The impact is evident at organizations of all sizes.

For startups like Synthesia, results came quickly. Within six months of implementing Fin, the software company saw the AI agent resolve over 6,000 conversations, save over 1,300 hours, and achieve self-serve support rates as high as 87%.

Growing companies like Fundrise underwent a similar transformation. Within three months of implementing Fin, the real estate investment platform automated over 50% of its total support volume while maintaining a 95% response accuracy rate. During seasonal support spikes, Fin helped reduce its case volume by nearly 50% year over year.

Large enterprises like Lightspeed demonstrate Fin’s ability to scale without losing quality. Using AI across its global support operations, Lightspeed achieves resolution rates of up to 65% while keeping customer satisfaction scores stable. AI is involved in 99% of its conversations, enabling support agents to close 31% more conversations daily while reducing training time and cost to serve.

The impact extends beyond automation metrics. By handling routine inquiries, Fin enables support teams to focus on more strategic work. “We’re seeing people deploy Fin and switch roles. The customer service team does things they couldn’t do before and move up the value chain,” said Reid. At Fundrise, this meant the Investor Relations team could focus on complex investment strategy questions rather than routine password resets or account statement queries.

[Image: Intercom product screen]

Leading the future of human-AI collaboration in customer support

With Claude, Intercom is reimagining the partnership between AI and human support teams. Its next frontier is enabling Fin to handle complex tasks, such as processing refunds and managing account changes, autonomously.

Intercom has already seen how AI can elevate the role of support teams, shifting their time from repetitive tasks to strategic work. “When people deploy Fin, they don’t do layoffs. Instead, the customer service team moves up the value chain, doing things they couldn’t do before,” said Reid.

Looking ahead, Intercom envisions support teams becoming strategic operators who enhance AI systems while focusing on the most complex customer needs. “We build product at the very boundary of what’s possible,” said Reid.

With Claude, we’re not just automating customer service—we’re elevating it to truly human quality. This lets support teams think more strategically ab
Fergal Reid, VP of AI, Intercom