Case study | Claude Platform

Intuit helps millions of customers confidently file taxes with federal tax explainers powered by Claude

Industry: Financial services
Company size: Large
Product: Claude Platform
Location: North America

Millions served: TurboTax customers during peak season
Higher ratings: for helpfulness vs. non-Claude experiences

Intuit, the global financial technology platform for consumers and small businesses, integrated Claude into its AI financial assistant to generate clear, accurate tax explanations for millions of TurboTax customers. The integration helped more customers successfully file their taxes in 2024 and raised helpfulness ratings. With Claude, Intuit:

  • Served millions of TurboTax customers during peak season.
  • Achieved higher helpfulness ratings compared to non-Claude-powered experiences last tax season.
  • Improved conversion rates for completed federal tax filings.
  • Increased performance and output quality through its partnership with Anthropic.

Making tax filing fast, accurate, and understandable

Intuit’s flagship product, TurboTax, helps millions of Americans accurately prepare and file their taxes each year.

“There is a lot of fear associated with doing your taxes because you’re worried about unintentionally making a mistake,” explains Nhung Ho, Vice President of AI at Intuit. “We want to build experiences that help our customers feel much more confident at every step.”

Drawing on years of domain expertise, a robust data set, and its proprietary tax knowledge engine, Intuit worked closely with Anthropic and Amazon Web Services (AWS) to further boost filer confidence. The teams integrated Claude, via Amazon Bedrock, into Intuit’s AI financial assistant, Intuit Assist for TurboTax. During the federal tax review, where customers see a summary of their return, the assistant explains the tax calculations in simple terms, helping users understand how their result was reached and feel assured that their taxes were completed correctly.
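
To make the shape of such an integration concrete, here is a minimal sketch of how an already computed return summary could be packaged into a request for Claude on Amazon Bedrock. It is not Intuit’s implementation: the field names, dollar amounts, prompt wording, token limit, and the build_explainer_body helper are all hypothetical. Only the outer JSON layout follows the Anthropic Messages request format that Bedrock accepts.

```python
import json

# Hypothetical output of a tax engine; the names and amounts are made up.
return_summary = {
    "total_tax": 6200,
    "federal_withholding": 7450,
    "refund": 1250,
}

# Assumed prompt wording: the model explains the figures, it does not compute them.
SYSTEM_PROMPT = (
    "Explain this federal tax summary in plain language. "
    "Use only the figures provided and do not recalculate them."
)


def build_explainer_body(summary, max_tokens=400):
    """Hypothetical helper: serialize a Messages-format request body as JSON."""
    # One "name: $amount" line per figure, with thousands separators.
    figures = "\n".join(f"{name}: ${amount:,}" for name, amount in summary.items())
    body = {
        "anthropic_version": "bedrock-2023-05-31",
        "max_tokens": max_tokens,
        "system": SYSTEM_PROMPT,
        "messages": [
            {"role": "user", "content": [{"type": "text", "text": figures}]}
        ],
    }
    return json.dumps(body)


request_body = build_explainer_body(return_summary)
print(request_body)
```

The resulting string could be passed as the body argument to invoke_model on a boto3 bedrock-runtime client, along with the ID of the chosen Claude model. In this sketch the arithmetic stays in the tax engine and the model only supplies the wording.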

Combining tax domain expertise with trusted AI

As an early adopter of generative AI in its products and services, Intuit is always on the lookout for cutting-edge technologies.

By combining Claude’s advanced natural language capabilities with its own extensive tax knowledge engine, Intuit gives consumers more comprehensive, precise, and helpful AI-generated explanations throughout the tax filing experience.
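
One way a tax engine can keep generated explanations precise is to act as the source of truth for every figure the model mentions. The minimal sketch below assumes a simple post-generation check of that kind: it flags any dollar amount in a draft explanation that the engine did not produce. The check itself, the unsupported_amounts helper, the field names, and the amounts are hypothetical illustrations, not a description of how TurboTax works.

```python
import re
from decimal import Decimal

# Matches amounts such as $85, $1,250, or $1,250.00.
AMOUNT = re.compile(r"\$(\d{1,3}(?:,\d{3})+|\d+)(\.\d{2})?")


def unsupported_amounts(explanation, engine_values):
    """Hypothetical check: list dollar amounts not found in the engine's output."""
    allowed = {Decimal(str(value)) for value in engine_values.values()}
    unsupported = []
    for whole, cents in AMOUNT.findall(explanation):
        # Drop thousands separators so "$1,250" compares equal to 1250.
        amount = Decimal(whole.replace(",", "") + cents)
        if amount not in allowed:
            unsupported.append(amount)
    return unsupported


# Made-up engine output and a draft with two digits swapped in the refund.
engine_values = {"total_tax": 6200, "federal_withholding": 7450, "refund": 1250}
draft = "You paid $7,450 and owed $6,200, so your refund is $1,520."

print(unsupported_amounts(draft, engine_values))  # [Decimal('1520')]
```

A non-empty result could trigger a regeneration or a fallback to static help text. A check like this only catches mismatched figures; it cannot tell whether a valid figure was attached to the wrong label.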

Intuit’s tax engine codifies more than 100,000 pages, including descriptions and interpretations of the tax code, as well as more than 15,000 federal and state tax forms for individual and business filers in the U.S. Customers know they can count on TurboTax to reflect the latest tax laws as it guides them through the filing process.

To further optimize Claude’s performance for TurboTax, Intuit collaborated extensively with Anthropic’s team. “Anthropic provides exceptional support, giving us direct access to expert researchers who help us get the most out of Claude,” remarks Nhung. “Our close partnership has been instrumental in pushing output quality for our customers.”

Increasing confidence for millions of tax filers

After powering federal tax explanations with Claude, Intuit saw customer helpfulness ratings rise compared to previous experiences that weren’t powered by Claude. The company also observed a higher conversion rate for successful federal tax filings, a win for both customers and Intuit.

Notably, Claude scaled to serve millions of customers during peak tax season, a necessity because filing activity is concentrated in a small number of days. Intuit could depend on Claude’s safety, security, and reliability to deliver optimal performance to its customers.

Looking ahead, Nhung notes, “We are incredibly excited about Anthropic’s current Claude models and future developments, as each advancement has the potential to unlock more capabilities.”