Case Study | Claude Enterprise

The International Rescue Committee turns fragmented health data into faster decisions with Claude

Industry: Nonprofit
Company size: Large
Product: Claude Enterprise
Location: North America

Under 30 minutes

To prepare management-ready analysis that previously took a full working day

4+ hours per month

Saved by half of surveyed pilot users

The International Rescue Committee (IRC) delivers health care and humanitarian aid in some of the hardest places to work, serving 16.8 million people annually through more than 2,700 health facilities in 40 countries. At that scale, teams need timely, practical data to adapt programs, target outreach, and plan staffing and supplies. Much of this information originates in national health systems and is captured in a mix of paper and digital formats, which leaves room to help teams bring data together, identify trends, and act on insights more quickly.

With Claude, the IRC gained:

  • Offline HTML dashboards covering more than 15 core health and reproductive health indicators, with no changes to how Ministry of Health facilities collect data
  • A drag-and-drop workflow where staff load facility Excel files locally, no connectivity or coding required
  • Time savings for every surveyed pilot user, with half saving four or more hours per month
  • Data analysis that surfaced a sharp rise in sexually transmitted infection (STI) consultations among under-18s, validating the team’s youth outreach efforts
  • Visibility into a previously invisible gap between prenatal care and facility births, prompting a field investigation
  • Multi-month trend analysis that caught an early respiratory infection spike, informing staffing and supply planning

The challenge

Health data trapped in paper notebooks

Data-driven decision-making is central to how the IRC operates, particularly in its health programs. The organization relies on program data to know when to shift a program model, where to focus outreach, and how to plan staffing and supplies. But most of the health facilities the IRC supports are run by national ministries of health, so the IRC can’t control what data gets collected or how. Formats differ from country to country and even between sites in the same region.

In much of sub-Saharan Africa, that data starts life in a paper register at the facility. Sometimes the numbers land in DHIS-2, a digital health system. More often they stay on paper until IRC staff transfer the aggregate numbers into Excel by hand, a time-consuming process that delays analysis. “With health programs, there’s a lot of seasonality to it, or windows for intervention periods close,” said Kristy Crabtree, global lead of technology for programs at the IRC. “You might catch something, but it’s too late to do anything about it.”

Standardizing the data was never a realistic option. “The scale of this problem is significant,” Crabtree explained. “It’s close to 2,000 healthcare facilities in sub-Saharan Africa that have the same problem. Claude created an opportunity for us to build flexible tools, helping teams make better use of the data already available to them.”

The solution

An offline dashboard built in the chat window

Rather than overhaul the data pipeline, the team changed a single variable: visualization. In 2025, the IRC piloted the approach by deploying Claude Enterprise to frontline health staff and measurement specialists. Burkina Faso served as one of the pilot sites, supported by an in-kind license from Anthropic. Staff load aggregate facility data, not individual patient records, into the dashboard locally. No connectivity or coding is required, and the data is not sent externally or stored on Claude’s servers.

“We went into this truly as an experiment,” Crabtree said. “Can Claude efficiently generate high quality visualizations of this data that’s in these inconsistent formats that we’re taking from tally sheets? Will people trust these visualizations? And are they going to bring these into their decision-making around programs?”

Working from the Burkina Faso team’s list of 15 core indicators, the IRC used Claude to create a customized visualization template rendered as a single HTML file. That choice addressed two problems at once: cost and connectivity. Building and customizing an HTML dashboard the traditional way “would have required engineers involved in the process,” Crabtree said. “It would have been costly, and given the number of facilities that would need unique visualizations, we just wouldn’t have gone down that road.” Claude let the team prototype and adapt the tool directly, at a scale that would otherwise have been out of reach.
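
To make the single-file idea concrete, here is a minimal sketch of a page that keeps its styling and charts inline, so it needs no external scripts, fonts, or images. The case study does not publish the IRC’s template; the function name render_dashboard, the bar-chart layout, the indicator names, and the counts are all hypothetical, and this static version leaves out the interactive file loading.

```python
from html import escape


def render_dashboard(title: str, indicators: dict[str, dict[str, int]]) -> str:
    """Hypothetical helper: one HTML page with an inline SVG bar chart per indicator."""
    sections = []
    for name, by_month in indicators.items():
        peak = max(by_month.values(), default=0) or 1  # avoid dividing by zero
        bars = []
        for row, (month, count) in enumerate(by_month.items()):
            y = row * 24
            width = round(300 * count / peak)  # the largest bar is 300 px wide
            bars.append(
                f'<text x="0" y="{y + 15}">{escape(month)}</text>'
                f'<rect x="80" y="{y}" width="{width}" height="18"/>'
                f'<text x="{85 + width}" y="{y + 15}">{count}</text>'
            )
        chart = "".join(bars)
        height = 24 * len(by_month)
        sections.append(
            f"<h2>{escape(name)}</h2>"
            f'<svg width="460" height="{height}">{chart}</svg>'
        )
    # CSS is embedded, so the page references nothing outside itself.
    style = "<style>body{font-family:sans-serif} rect{fill:teal}</style>"
    return (
        '<!DOCTYPE html><html><head><meta charset="utf-8">'
        f"<title>{escape(title)}</title>{style}</head>"
        f"<body><h1>{escape(title)}</h1>" + "".join(sections) + "</body></html>"
    )


# Invented placeholder counts, not IRC data.
page = render_dashboard(
    "Example facility",
    {
        "Prenatal visits": {"Jan": 120, "Feb": 150},
        "Attended births": {"Jan": 40, "Feb": 35},
    },
)
```

Saving the returned string as an .html file gives something any browser can open from disk, which is the property that makes the format easy to pass along.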

Most importantly, the dashboard works where the internet doesn’t. “It’s a super light file that I can send to a facility manager and say, here’s the file,” Crabtree said. “Then they can take their Excel file from that local facility and just drag and drop it in there. No connectivity needed.”
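
Formats differ between sites. The sketch below shows one way to match each facility’s column names to a shared set of indicators with an alias table. It assumes the spreadsheet has been exported to CSV (the pilot loads Excel files in the dashboard itself), and the ALIASES entries, the load_facility helper, and the sample rows are hypothetical.

```python
import csv
import io

# Hypothetical alias table: local column name (lowercased) -> shared indicator key.
ALIASES = {
    "month": "month",
    "mois": "month",
    "anc visits": "prenatal_visits",
    "cpn": "prenatal_visits",
    "births attended": "attended_births",
    "accouchements": "attended_births",
}


def load_facility(text: str) -> tuple[list[dict], list[str]]:
    """Hypothetical helper: return normalized rows plus the columns it could not map."""
    reader = csv.DictReader(io.StringIO(text))
    mapping = {h: ALIASES.get(h.strip().lower()) for h in reader.fieldnames or []}
    unmapped = [h for h, key in mapping.items() if key is None]
    rows = []
    for raw in reader:
        row = {}
        for header, key in mapping.items():
            value = (raw[header] or "").strip()
            if key is None or not value:
                continue  # skip unknown columns; leave blank cells missing, not zero
            row[key] = value if key == "month" else int(value)
        rows.append(row)
    return rows, unmapped


# Invented sample exports from two sites with different headers.
site_a = "Month,ANC visits,Births attended\n2026-01,120,40\n"
site_b = "Mois,CPN,Accouchements,Notes\n2026-01,95,,register incomplete\n"
rows_a, unmapped_a = load_facility(site_a)
rows_b, unmapped_b = load_facility(site_b)
```

Returning the unmapped columns lets a measurement advisor see what was ignored and extend the table, while the facility keeps collecting data exactly as before.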

IRC Measurement Advisor Banny Attiey serves as the local measurement focal point in Burkina Faso, updating the dashboard through natural-language instructions as health facility teams request changes. “The team was able to make the dashboard ‘speak’ and steer the data presentation in the desired direction without needing any special expertise; it’s a step forward in real-time support for decision making,” Attiey said.

The outcome

Data reviews that turn into decisions

The shift showed up immediately in how teams worked. “We saw really quickly, even in their first data review meeting, how health care workers went pretty immediately into, ‘how can we think about this strategically,’” Crabtree said. The pilot health team’s strategic planning now draws on all core indicators rather than the two or three it previously worked from.

In pilot feedback surveys, every health and measurement respondent reported working more efficiently: half are saving four or more hours per month, and another 30% are saving two to three hours. One program user now prepares analysis and slides for senior management in under 30 minutes, work that previously took a full day. A senior program coordinator said portfolio-level synthesis that once required more than a month of manual Excel work is now immediately available.
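
The survey brackets imply a rough floor on the average time saved. As a conservative sketch, take each group at the bottom of its range and count the remaining 20% of respondents as zero (an assumption, since their savings are not reported). The symbol $\bar{h}$, introduced here for illustration, is the mean hours saved per respondent per month:

$$
\bar{h} \ge 0.5 \times 4 + 0.3 \times 2 + 0.2 \times 0 = 2.6
$$

The true mean is probably higher, because the top bracket is open-ended and every respondent reported some gain.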

The improved visibility is already influencing how teams investigate trends and plan services. Across three health facilities, the dashboard flagged that STI consultations among people under 18 had jumped since April 2025 from an average of 21 per month to 88, more than four times the earlier level. The health team investigated and concluded that both awareness of and access to its youth-friendly services had increased. As a result, young people who previously would not have sought care were coming forward. “Rather than this being a cause for alarm, they were able to confirm from that data that their modified approach on outreach to youth was having a positive impact,” Crabtree said.
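
One simple way a dashboard could raise such a flag is to compare a recent monthly average with an earlier one. This is a minimal sketch using the two reported averages; the flag_change helper and the doubling threshold are assumptions, since the case study does not describe the rule the dashboard uses.

```python
def flag_change(baseline_avg: float, recent_avg: float,
                threshold: float = 2.0) -> tuple[float, bool]:
    """Hypothetical helper: return the ratio and whether it reaches the threshold."""
    if baseline_avg <= 0:
        raise ValueError("baseline average must be positive")
    ratio = recent_avg / baseline_avg
    return ratio, ratio >= threshold  # threshold of 2.0 is an assumed default


# Monthly averages reported in the case study.
ratio, flagged = flag_change(baseline_avg=21, recent_avg=88)
print(f"{ratio:.1f}x, flagged={flagged}")  # prints "4.2x, flagged=True"
```

A rule like this only marks a change for review. It cannot tell rising infections from better access to care, which is why the team’s investigation mattered.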

The dashboard also surfaced a cross-facility gap no one had seen before: from January through May 2026, more than 6,000 pregnant women attended prenatal checkups at IRC-supported facilities, while only 1,762 births in the same areas were attended by medical personnel. A field investigation revealed how women in conflict-affected areas navigate pregnancy and childbirth, from traveling to relatives in safer locations to relying on trained community midwives when health centers close. Those findings now inform service access, planning, and outreach.
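
A back-of-the-envelope calculation shows the size of the gap. Here $P$ (prenatal attendees) and $B$ (attended births) are labels introduced for illustration. Because the reported figure is “more than 6,000,” the ratio is an upper bound and the difference a lower bound:

$$
\frac{B}{P} < \frac{1762}{6000} \approx 0.294, \qquad P - B > 6000 - 1762 = 4238
$$

The ratio is best read as a signal rather than a coverage rate, since not every woman seen for prenatal care in those five months would have given birth within the same window.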

The dashboard also enabled multi-month trend analysis, which was impossible when data was reviewed one month at a time. That view let the team catch a February 2026 spike in respiratory infections, more than 25,000 pneumonia cases in a single month, and trace it to unusually warm, dusty harmattan winds arriving ahead of the usual seasonal peaks. The team can now anticipate surges and plan staffing, supplies, and outreach accordingly.
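
A single month has nothing to be compared against; a series does. As one possible illustration, the sketch below flags any month that exceeds the median of the preceding months by a set factor (a trailing-median check). The technique, the find_spikes helper, the three-month window, the 1.5 factor, and the counts are all assumptions, not the pilot’s method or data.

```python
from statistics import median


def find_spikes(series: list[tuple[str, int]], window: int = 3,
                factor: float = 1.5) -> list[str]:
    """Hypothetical helper: months above factor times the median of the prior window."""
    spikes = []
    for i in range(window, len(series)):
        month, count = series[i]
        baseline = median(c for _, c in series[i - window:i])
        if baseline > 0 and count > factor * baseline:
            spikes.append(month)
    return spikes


# Invented placeholder counts, not IRC data.
cases = [("M1", 100), ("M2", 110), ("M3", 105),
         ("M4", 120), ("M5", 260), ("M6", 130)]
spikes = find_spikes(cases)
print(spikes)  # prints ['M5']
```

The median keeps one unusual month from distorting the baseline for the months after it. A trailing window will also flag normal seasonal peaks, so telling an early surge from an expected one still takes earlier years of data or local knowledge.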

“One of the most exciting parts of this is that it’s going to let us turn data we already had but couldn’t visualize into something we can actually use to make the decisions that we want to make,” Crabtree said.

The pilot in Burkina Faso ran about six months from onboarding to active use, and the teams there have no intention of stopping. “The teams were clear that the pilot will conclude, but they want to keep going,” Crabtree said. “They can no longer do without the insights these analyses provide.” The nutrition and economic recovery teams have asked for the same approach to visualization, and the regional measurement advisor plans to deploy dashboards to other countries in West and Central Africa. “We’ve given a lot of thought to the best approaches and options for adopting and integrating artificial intelligence into our workplace,” Attiey said. “Now that adoption seems to be moving so quickly, we’re focusing on how to better guide its use and ensure its security, reliability, and integrity.”

“The lesson from Burkina Faso is not simply that AI can make analysis faster,” Crabtree added. “It’s that, when paired with local expertise and appropriate safeguards, it can help teams turn existing information into earlier action—strengthening how programs respond to the needs of the people and communities they serve.”
