Q&A | Claude Enterprise

A conversation with IRC on turning frontline health data into action in Burkina Faso

Industry: Nonprofit
Company size: Large
Product: Claude Enterprise
Location: North America

2,700+ health facilities across 40 countries

20 minutes to create HTML dashboards in Claude

The International Rescue Committee (IRC) delivers health care and humanitarian aid in some of the hardest places to work, serving 16.8 million people annually through more than 2,700 health facilities in 40 countries. Kristy Crabtree, the IRC’s global lead of technology for programs, has spent 15 years at the organization working where humanitarian programs and technology meet. We spoke with her about a pilot in Burkina Faso that uses Claude to turn inconsistent frontline health data into offline dashboards.

Anthropic: As the IRC’s global lead for technology in programs, you describe yourself as an AI skeptic. How do those fit together?

Kristy Crabtree, IRC: As excited as I am about new technology, I start from a place of caution. My approach to any of these tools is, “Prove it to me.” I don’t go into it thinking, “This is going to save us all.” I needed to see the actual impact on our work for myself, and that’s what convinced me.

Anthropic: You’ve been at the IRC for 15 years. What does “technology for programs” mean day to day?

Crabtree: The way IRC is structured, we have technical units at headquarters that drive our global practice areas: malnutrition, immunization, contraception, cash assistance, anticipatory action, early education, infectious disease control, violence prevention, social work and crisis. In Technology for Programs, we work with the global practice leads on priority projects that have identified some way that technology can help drive or deliver or measure or scale the program. This example in Burkina Faso came from a higher level need around visualization for our data across sub-Saharan Africa. We reached out to six different countries, and Burkina Faso was one of them. They were actually the ones that raised their hands first.

Anthropic: For you, a lot of that proof came from a pilot in Burkina Faso. Give us the short version: what were you testing?

Crabtree: We did a pilot in Burkina Faso that was starting with our real world constraints and seeing where AI could address some of these challenges. We went into this truly as an experiment of saying, can Claude efficiently generate high quality visualizations of this data that’s in these inconsistent formats that we’re taking from tally sheets? Will people trust these visualizations? Can they use them in sites that have low or poor connectivity? And are they going to bring these visualizations into their decision-making around programs?

We really weren’t sure with any of those things how it was going to turn out, because it’s a pretty big change for folks. What we found was, even in the early weeks of the pilot, we started seeing really positive results, and I’d say results we weren’t expecting as well. And when you consider that nearly 3,000 health facilities across sub-Saharan Africa face the same data challenge, what works in Burkina Faso has the potential to change how health teams across the region use data.

Anthropic: What makes frontline health data so hard to work with in the places where the IRC operates?

Crabtree: The ministries of health in different countries are organized in different ways, some more top down, and some more local. What they decide to track could be static, or it could change rapidly depending on who’s in leadership at a local, subnational, or national level. So even within a country, there’s no chance for IRC to change all of the indicators the Ministry of Health is deciding to collect or their means for collecting the data.

Anthropic: Where does that data live before it reaches your team?

Crabtree: Because of electricity issues, connectivity issues, and lack of resourcing, especially in sub-Saharan Africa, a lot of data often goes into a register. A register is just a paper notebook that holds aggregate numbers from that health facility. They might record things like: “We served four children in the zero-to-two age group with malnutrition treatment.” Our staff will then go into the facility and transfer that information to Excel. It’s all a very manual process, and the staff doesn’t have time to develop unique visualizations for each of these sites on a regular, recurring basis.
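
To illustrate why facility-specific sheets are hard to compare, here is a minimal sketch (not the IRC’s actual process) of mapping differently labeled register columns onto shared indicator names. It assumes each Excel sheet has been exported as a well-formed CSV with a “month” column; the alias table, indicator names, facility names, and counts are all hypothetical.

```python
import csv
import io

# Hypothetical aliases: a facility's header wording -> one shared indicator name.
ALIASES = {
    "malnutrition 0-2": "malnutrition_0_2",
    "children 0-2 treated for malnutrition": "malnutrition_0_2",
}


def normalize_register(facility, csv_text):
    """Return (records, unmapped_headers) for one facility's sheet."""
    records, unmapped = [], set()
    for row in csv.DictReader(io.StringIO(csv_text)):
        month = row.pop("month").strip()  # assumes a "month" column exists
        for header, raw in row.items():
            indicator = ALIASES.get(header.strip().lower())
            if indicator is None:
                # Report unknown columns instead of silently dropping them.
                unmapped.add(header)
                continue
            value = (raw or "").strip()
            if value == "":
                continue  # a blank cell means "not recorded", not zero
            records.append((facility, month, indicator, int(value)))
    return records, sorted(unmapped)


# Two hypothetical facilities that label the same count differently.
site_a = normalize_register("Site A", "month,Malnutrition 0-2\nJan,4\n")
site_b = normalize_register(
    "Site B", "month,Children 0-2 treated for malnutrition,New indicator\nJan,7,3\n"
)
```

Returning the unmapped headers matters here because, when the tracked indicators change, a new column shows up for review rather than disappearing from the totals.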

Anthropic: Why did this feel like the right problem for AI?

Crabtree: We really want data to drive our decisions. And yet to utilize this data, there are significant barriers. It’s unique to each facility, it could change at any moment, and the scale of this challenge is significant. It’s close to 23,000 healthcare facilities in sub-Saharan Africa that have the same problem. We want to take action based on data, but the scale of the data problem made that insurmountable until AI was an opportunity.

Anthropic: Walk me through what you actually built.

Crabtree: We wanted to test if we could make a custom visualization template that could be applied at a facility level and modified at a facility level by someone with no coding or engineering experience, just a measurement specialist. How can we just change the visualization as one variable in this process? We asked Burkina Faso to come up with indicators that they are commonly tracking.

We worked on a visualization template with the team, which became just an HTML dashboard. For us to create an HTML dashboard would normally have required engineers involved in the process. It would have been costly. We just wouldn’t have gone down that road. And we don’t have connectivity in a lot of these settings, so we can’t build a fancy dashboard that requires the internet. The beautiful thing about the HTML is it’s a super light file that I can send to a facility manager. Then they can take their Excel file from that local facility and just drag and drop it in there. No connectivity needed.

And we just did it in the chat. We didn’t even need Claude Code, that’s the amazing thing. Once you have the base HTML file, making changes is a quick process you can just do with natural language.
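
For readers curious how a single HTML file can work without a connection, here is a minimal sketch, not the dashboard the team built. It generates a page with all styling and scripting inline, so the browser reads a dropped file locally. To stay short, it swaps Excel for a simple two-column CSV (label, count, with a header row and no quoted commas); the function names, element IDs, and layout are hypothetical.

```python
import html
from pathlib import Path

# Hypothetical template: CSS and JavaScript are inline, so nothing is fetched.
TEMPLATE = r"""<!DOCTYPE html>
<html lang="en">
<head>
<meta charset="utf-8">
<title>__TITLE__</title>
<style>
  #drop { border: 2px dashed #888; padding: 2em; text-align: center; }
  .bar { background: #7ab; margin: 4px 0; padding: 4px; white-space: nowrap; }
</style>
</head>
<body>
<h1>__TITLE__</h1>
<div id="drop">Drop a CSV file here</div>
<div id="chart"></div>
<script>
const zone = document.getElementById("drop");
// Cancelling dragover marks the element as a valid drop target.
zone.addEventListener("dragover", e => e.preventDefault());
zone.addEventListener("drop", async e => {
  e.preventDefault();
  const file = e.dataTransfer.files[0];
  if (!file) return;
  // The file is read on the device; nothing is uploaded.
  const text = await file.text();
  // Assumes a header row, then "label,count" lines without quoted commas.
  const rows = text.trim().split(/\r?\n/).slice(1).map(l => l.split(","));
  const max = Math.max(1, ...rows.map(r => Number(r[1]) || 0));
  const chart = document.getElementById("chart");
  chart.replaceChildren();
  for (const [label, value] of rows) {
    const bar = document.createElement("div");
    bar.className = "bar";
    bar.style.width = (100 * (Number(value) || 0) / max) + "%";
    bar.textContent = label + ": " + value;
    chart.appendChild(bar);
  }
});
</script>
</body>
</html>
"""


def build_dashboard(title):
    """Return the page with an HTML-escaped title filled in."""
    return TEMPLATE.replace("__TITLE__", html.escape(title))


def save_dashboard(path, title):
    """Write the page to disk so it can be shared as one small file."""
    Path(path).write_text(build_dashboard(title), encoding="utf-8")
```

Calling save_dashboard("dashboard.html", "Monthly counts") produces a file that opens in a modern browser. Reading .xlsx files directly would also work offline, but the spreadsheet-parsing code would need to be embedded in the page rather than loaded from the internet.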

“We want to take action based on data, but the scale of the data problem made that insurmountable until AI was an opportunity.”
Kristy Crabtree, Global Lead of Technology for Programs, IRC

Anthropic: What surprised you about how the teams responded?

Crabtree: Normally with these kinds of tech projects it would require a lot more coaching. But in this case, they just took this template that myself and the Regional Measurement Advisor made and ran with it because of the ease of use. They said things like: “I want to change this, and I actually just did it myself.” They came up with better ideas because they’re health professionals working with measurement professionals. They started to track things like targets versus actuals, and associated grants, which is not something I would have normally tracked on my own.

The quality of the visualizations also made it easier for non-measurement staff like health professionals to engage with the information, instead of the pivot table. Having these visualizations that they were able to adjust and adapt over time made it so they could have better discussions about the data than they had ever had before.
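
As a rough illustration of a targets-versus-actuals view broken out by grant, the sketch below sums reported counts and compares them with a target. It is an assumption about how such a view might be computed, not the team’s own logic; the grant names, indicator names, and numbers are hypothetical.

```python
from collections import defaultdict


def progress_by_grant(targets, actuals):
    """targets: {(grant, indicator): target}; actuals: [(grant, indicator, count)]."""
    totals = defaultdict(int)
    for grant, indicator, count in actuals:
        totals[(grant, indicator)] += count  # sum across reporting periods

    report = []
    for (grant, indicator), target in sorted(targets.items()):
        actual = totals.get((grant, indicator), 0)
        # A zero target has no meaningful percentage, so leave it empty.
        percent = round(100 * actual / target, 1) if target else None
        report.append((grant, indicator, target, actual, percent))
    return report


# Hypothetical targets and monthly counts.
targets = {("Grant A", "youth_visits"): 200, ("Grant B", "immunizations"): 50}
actuals = [("Grant A", "youth_visits", 60), ("Grant A", "youth_visits", 90)]
report = progress_by_grant(targets, actuals)
```

Looping over the targets rather than the actuals keeps an indicator visible even when nothing has been reported against it yet.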

Anthropic: What results are you seeing so far?

Crabtree: The Burkina Faso team wants to continue using this, and I think might protest if we refused, because they’re already taking action based on the visualizations. For example, the health team was able to see this visualization really quickly and speak with the truly frontline workers about what they were doing. It turns out, the frontline workers had already changed how they communicate about STI prevention and response with youth in health facilities. The dashboard surfaced the spike, and rather than this being a cause for alarm, the team was able to confirm that their modified outreach approach was actually working. More young people were coming in to seek services.

Both the nutrition and economic recovery teams want to do the same thing, just from word of mouth. This is trying to scale on its own.

We have traditionally always been worried about what if something doesn’t work out. Now we have to worry about what if something does work. AI adoption will spread organically, which is what you want, but it also brings up new governance questions. Banny Attiey, the Regional Measurement Advisor for the IRC leading the pilot in Burkina Faso, put it well: “Now that adoption seems to be moving so quickly, we’re focusing on how to better guide its use and ensure its security, reliability, and integrity.” That’s something we’re addressing both centrally and within our local programs.

“We have traditionally always been worried about what if something doesn’t work out. Now we have to worry about what if something does work.”
Kristy Crabtree, Global Lead of Technology for Programs, IRC

Anthropic: Why is data agility so crucial in humanitarian work specifically?

Crabtree: For us to get funding for a program, it takes a lot of advance planning. If we put out a proposal to do a mobile outreach program, we will do a mobile outreach program even if things change on the ground. But if we find out in real time that a community-based model for service provision would actually be more effective—because there was just a flood or a drought in this area that no one could have planned for—it can be difficult to pivot.

Everybody wants the whole industry to do more with less. Now more than any other time, while funding is so tight everywhere, the ability to be more flexible and more responsive to what the community needs is huge. The data allows us to make that decision, instead of a gut feeling.

Anthropic: What would you tell other organizations trying to figure out where to start with AI?

Crabtree: There’s not a perfect place to start. Start with something that’s easy to measure or easy to know if it’s working well or not. We really understood the problem that Burkina Faso was having, and we still spent a majority of our time defining that problem; that actually took a lot more time than developing the dashboard. The dashboard was the easiest part of that process.

The other advice I’d give is where you can get a cross-functional team together, you will build something better than you would have built on your own. People will be bought into the process because they developed their own judgment as part of the process. I would suggest organizations think beyond the immediately shiny thing and think about the thing that’s annoying and painful for staff to do, because then it will allow them to do more of the stuff that they want to do.

Anthropic: How should the sector be talking about AI?

Crabtree: Having these visualizations made for better health outcomes in Burkina Faso—that’s the story that we need to share. The STI prevention and response worked, and the reason we know it worked is because we had better visualizations, and we had better visualizations because we were able to address this really unique challenge that was also really huge at scale, in the data visualization. Instead of “AI did this thing,” it’s “health outcomes changed in this way, and AI was a part of that.”