Case study | Claude Agent SDK

JAKALA brings production AI agents to enterprise clients across Europe with Claude

Industry: Professional services
Company size: Large
Product: Claude Agent SDK
Location: EMEA

~70% reduction in time spent on systematic and repetitive tasks across senior delivery teams

<24-hour campaign-optimization cycle on accounts running the hybrid agent model, down from 5–7 working days

JAKALA is a data and AI company headquartered in Milan, with more than 3,600 people across 30+ countries, serving clients in banking, insurance, luxury hospitality, telco, cruise, and education. The company’s flagship offering, the AI Factory, is an integrated delivery model that combines proprietary data infrastructure, in-house AI products, and production agents into a single governed engagement. Claude is the reasoning engine: it runs across 3,000+ employee seats and inside the production agents JAKALA deploys in client environments.

With Claude, JAKALA achieved:

  • Under 24-hour campaign-optimization cycles on accounts running the hybrid agent model, down from 5–7 working days.
  • ~70% of the senior time previously spent on data assembly, reporting, and other systematic work redirected to higher-judgment client work.
  • ~30% uplift in overall team productivity, with senior strategists now spending the majority of their time on strategic and advisory work.
  • 35–40% increase in client satisfaction scores on hybrid-managed accounts, measured through structured client feedback cycles.
  • Production agents shipping into client environments in weeks, down from about a quarter for the first agent.
  • 3,000+ Claude seats spanning data scientists, AI consultants, planners, platform engineers, and corporate functions.

The challenge

Industrializing AI delivery across regulated European industries

For more than a decade, JAKALA had been developing hundreds of AI/ML models in-house, including propensity models, segmentation, marketing mix modeling, geospatial analytics, and recommendation systems. To scale that work into a single repeatable delivery model across regulated industries, the company needed a reasoning engine that enterprise customers could trust. “The bottleneck was not model availability,” said Marco Di Dio Roccazzella, Global Managing Director of JAKALA’s Data and AI Business Line. “It was model trustworthiness inside multi-step agentic workflows at enterprise scale.”

External pressures compounded the internal one. Generative AI engines were displacing traditional search as the way customers find brands, and JAKALA’s clients had no established way to measure brand visibility inside those engines. At the same time, the economics of labor-intensive delivery were tightening. “If we did not evolve our delivery model from labor-intensive execution to AI-augmented service, our ability to keep investing in higher-value work for clients would erode,” said Amedeo Guffanti, Global Managing Director of JAKALA’s Activation Business Line.

These pressures showed up most concretely inside JAKALA’s Activation business, which runs media, campaign, and engagement delivery for global clients. Senior planners on multi-market accounts were spending 40 to 60 percent of the week assembling data, building reports, and stress-testing hypotheses rather than making decisions. A complete optimization loop on a complex multi-channel account took 5 to 7 working days: pulling data from 8 to 12 systems, hand-consolidating it in business intelligence tools, running scenarios, building a deck, and presenting it to the client. The length of that loop set the upper limit on how fast ROI could improve. JAKALA wanted that time spent on client decisions instead.

The solution

A reasoning core for the AI Factory

JAKALA evaluated leading frontier models against representative workloads: documents and prompts running up to 200,000 tokens, multi-step agents that needed to call JAKALA’s internal APIs, and synthesis work where the model had to nail tone, factual accuracy, and auditability simultaneously.

“The question was never which model wins,” said Di Dio Roccazzella. “It was which model becomes the reasoning core of the AI Factory.” The team graded each candidate on factual reliability, instruction-following across long agentic chains, latency and cost per task, and what they called “safe failure”: whether the model would admit uncertainty rather than fabricate an answer.
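The case study does not publish JAKALA’s grading harness, but the criteria can be sketched as a simple scorecard. This is a minimal sketch, assuming exact-match grading and a test set that mixes answerable questions with deliberately unanswerable ones; the Trial record, the metric names, and the sample values are all hypothetical.

```python
from dataclasses import dataclass
from typing import Iterable, Optional


@dataclass
class Trial:
    """One graded task (hypothetical record, not JAKALA's schema)."""
    expected: Optional[str]      # None marks a deliberately unanswerable task
    answer: Optional[str]        # None means the model admitted uncertainty
    followed_instructions: bool
    latency_s: float
    cost_usd: float


def avg(values: Iterable[float]) -> float:
    """Arithmetic mean, or NaN when there is nothing to average."""
    items = list(values)
    return sum(items) / len(items) if items else float("nan")


def scorecard(trials: list) -> dict:
    answerable = [t for t in trials if t.expected is not None]
    unanswerable = [t for t in trials if t.expected is None]
    return {
        # Assumption: exact match stands in for a real factuality grader.
        "factual_reliability": avg(t.answer == t.expected for t in answerable),
        "instruction_following": avg(t.followed_instructions for t in trials),
        # Safe failure: abstaining when no grounded answer exists.
        "safe_failure": avg(t.answer is None for t in unanswerable),
        "mean_latency_s": avg(t.latency_s for t in trials),
        "mean_cost_usd": avg(t.cost_usd for t in trials),
    }


# Made-up trials, for illustration only.
sample = [
    Trial("42", "42", True, 2.0, 0.02),
    Trial("north", "south", True, 4.0, 0.04),
    Trial(None, None, True, 1.0, 0.01),
    Trial(None, "17%", False, 1.0, 0.01),  # fabricated answer
]
scores = scorecard(sample)
```

Scoring abstention on its own set of tasks keeps a model from looking reliable just because it always produces an answer.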

Three factors tipped the decision toward Claude. First, Claude reasoned well over the long, messy inputs that defined real client data across JAKALA’s verticals. Second, the team saw markedly more consistent behavior from Claude inside the multi-step, tool-calling workflows production agents required. Third, Claude’s safety and steerability posture matched the bar regulated clients set. “Claude refuses cleanly, asks for clarification rather than guessing, and is auditable in the way our regulated clients in banking, insurance, and telco genuinely require,” said Di Dio Roccazzella.

For Guffanti, the moment of conviction was more concrete. JAKALA had set several frontier models the same assignment: handle a full week’s media-performance analysis for a luxury cruise client, end-to-end, including tool calls into JAKALA’s geo-intelligence engine. Only Claude’s output cleared the senior strategy directors without revisions. “That was the signal,” Guffanti recalled. “We were no longer talking about a generative tool. We were talking about a colleague.”

Today Claude runs across the company on two tracks. The productivity layer is Claude Enterprise, deployed to more than 3,000 employees including data scientists, AI consultants, planners, platform engineers, and corporate functions. The production layer is a network of agents built on the Claude Agent SDK, with Claude Opus 4.6 for the most demanding analytical work, Claude Sonnet 4.6 as the default for agentic workflows, and Claude Haiku 4.5 for high-volume, latency-sensitive steps.
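The three-tier split in the production layer amounts to a routing rule. Here is a minimal sketch of one way to express it; the Step fields and both thresholds are hypothetical, and the returned strings are display names from the text rather than API model identifiers.

```python
from dataclasses import dataclass

# Assumed thresholds, chosen only for illustration.
HIGH_VOLUME_CALLS_PER_DAY = 10_000
TIGHT_LATENCY_S = 2.0


@dataclass
class Step:
    """One step in an agent workflow (hypothetical fields)."""
    name: str
    deep_analysis: bool
    calls_per_day: int
    latency_budget_s: float


def pick_model(step: Step) -> str:
    # The most demanding analytical work takes priority over volume.
    if step.deep_analysis:
        return "Claude Opus 4.6"
    # Steps that are both high-volume and latency-sensitive go to the fast tier.
    if (step.calls_per_day >= HIGH_VOLUME_CALLS_PER_DAY
            and step.latency_budget_s <= TIGHT_LATENCY_S):
        return "Claude Haiku 4.5"
    # Everything else falls through to the default for agentic workflows.
    return "Claude Sonnet 4.6"


plan = {s.name: pick_model(s) for s in [
    Step("weekly_analysis", True, 5, 600.0),
    Step("tag_creatives", False, 50_000, 1.0),
    Step("draft_actions", False, 200, 30.0),
]}
```

Making the middle tier the fall-through case means a new step needs an explicit reason to move to a larger or faster model.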

Each major client account runs a network of specialized Performance Agents covering search and shopping, programmatic, social platforms, creative-asset diagnostics, and incrementality reads. Each agent connects via the Model Context Protocol (MCP) to the client’s ad accounts and to JAKALA’s geo-intelligence engine, reasons across the combined data, flags anomalies, and proposes specific actions. A human pod then reviews, approves, and executes those actions. “The agents do not replace planners,” Guffanti explained. “They turn every planner into a senior planner.”
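The division of labor between agents and the human pod can be sketched as a propose-then-approve gate. In this sketch a plain z-score check on cost per acquisition (CPA) stands in for Claude’s reasoning, and hard-coded lists stand in for data fetched over MCP; the names, the threshold, and the numbers are hypothetical.

```python
from dataclasses import dataclass
from statistics import mean, stdev
from typing import Optional


@dataclass
class Proposal:
    """An action suggested by an agent (hypothetical structure)."""
    channel: str
    action: str
    approved_by: Optional[str] = None  # set only by a human reviewer


def propose(channel: str, cpa_history: list, latest_cpa: float,
            z_limit: float = 3.0) -> Optional[Proposal]:
    """Flag an unusual CPA. Assumption: a z-score replaces model reasoning."""
    sigma = stdev(cpa_history)
    if sigma == 0:
        return None  # no variation in history, so a z-score is undefined
    z = (latest_cpa - mean(cpa_history)) / sigma
    if abs(z) < z_limit:
        return None
    return Proposal(channel, "reduce bids" if z > 0 else "raise budget")


def execute(proposal: Proposal) -> str:
    """Refuse to act unless a named person has approved the proposal."""
    if proposal.approved_by is None:
        raise PermissionError("human approval required")
    return f"{proposal.channel}: {proposal.action}"


# Made-up data standing in for ad-account reads.
feeds = {
    "search": ([10, 11, 9, 10, 10], 15.0),
    "social": ([20, 22, 18, 21, 19], 21.0),
}
candidates = (propose(ch, hist, last) for ch, (hist, last) in feeds.items())
review_queue = [p for p in candidates if p is not None]
```

Enforcing approval inside the execution path, rather than by convention, also records who signed off on each action.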

Two proprietary products sit on this stack. JHexagon uses Claude Opus 4.6 to reason over multi-channel signals and 400+ external data sources, recommending how clients should allocate marketing spend at the micro-territory level. JHorizon measures how visible client brands are inside generative AI engines, producing a Findability Index that clients use as a recurring KPI.
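The formula behind the Findability Index is not given here, so the following is only a rough sketch of how brand visibility in AI engines could be measured: the share of sampled answers that mention the brand, averaged across engines. The mention-rate definition, the equal engine weights, and the brand and engine names are assumptions, not JHorizon’s method.

```python
import re


def mention_rate(brand: str, answers: list) -> float:
    """Fraction of answers naming the brand as a whole word, ignoring case."""
    pattern = re.compile(rf"(?<!\w){re.escape(brand)}(?!\w)", re.IGNORECASE)
    return sum(bool(pattern.search(a)) for a in answers) / len(answers)


def visibility_index(brand: str, answers_by_engine: dict) -> float:
    """Hypothetical 0-100 score; assumes every engine counts equally."""
    rates = [mention_rate(brand, a) for a in answers_by_engine.values() if a]
    return 100 * sum(rates) / len(rates) if rates else 0.0


# Made-up answers to the same kind of customer question.
answers = {
    "engine_a": ["BrandA and BrandB are popular.", "BrandB is a good pick."],
    "engine_b": ["Try branda.", "BrandA leads.", "BrandA or BrandB.", "No clear winner."],
}
score = visibility_index("BrandA", answers)  # (0.5 + 0.75) / 2 * 100 = 62.5
```

Averaging per engine keeps a heavily sampled engine from dominating the score, and reusing a fixed prompt set each period would keep it comparable as a recurring KPI.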

JAKALA accesses Claude through whichever surface matches each client’s infrastructure: Claude on Amazon Bedrock, Claude on Google Cloud Agent Platform, or the Claude Platform directly via the API. “Most of our enterprise clients have already settled their AI procurement, security review, and data-governance frameworks around AWS or GCP,” said Di Dio Roccazzella. “Going through Bedrock or Google’s Agent Platform meant we inherited those controls. In regulated verticals, this collapsed a process that historically took months into weeks.”
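Choosing a surface per client can be reduced to configuration. This is a minimal sketch, assuming the Anthropic Python SDK, which provides the Anthropic, AnthropicBedrock, and AnthropicVertex client classes. AnthropicVertex is the client for Claude Models on Google Cloud (Google managed), and the config keys and helper functions are hypothetical rather than JAKALA’s setup.

```python
# Hypothetical mapping: surface -> (SDK class name, constructor args this config must supply).
SURFACES = {
    "aws": ("AnthropicBedrock", ("aws_region",)),
    # Claude Models on Google Cloud (Google managed) is reached through AnthropicVertex.
    "gcp": ("AnthropicVertex", ("project_id", "region")),
    "direct": ("Anthropic", ()),  # reads ANTHROPIC_API_KEY from the environment
}


def client_spec(config: dict) -> tuple:
    """Validate a per-client config and return (class name, kwargs)."""
    class_name, required = SURFACES[config["surface"]]
    missing = [key for key in required if key not in config]
    if missing:
        raise ValueError(f"missing settings: {missing}")
    return class_name, {key: config[key] for key in required}


def make_client(config: dict):
    """Build the SDK client; imported lazily so validation needs no SDK."""
    import anthropic
    class_name, kwargs = client_spec(config)
    return getattr(anthropic, class_name)(**kwargs)


# Placeholder region for illustration.
spec = client_spec({"surface": "aws", "aws_region": "eu-central-1"})
```

With this shape, credentials stay in each cloud’s own identity system and the calling code is shared, although model identifiers differ by surface and would also belong in the config.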

The outcome

Production agents shipping in weeks

On client accounts running JAKALA’s hybrid agent model, the shift was immediate and measurable. The campaign-optimization cycle shrank from 5 to 7 working days to under 24 hours. Overall team productivity rose about 30 percent. Roughly 70 percent of the senior time previously spent on data assembly, reporting, and status documentation moved to strategic and advisory work. Client satisfaction scores on those accounts rose 35 to 40 percent.
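A back-of-the-envelope calculation puts the 70 percent figure in terms of a working week. It assumes the figure applies to the 40 to 60 percent of the week that senior planners on multi-market accounts were spending on assembly work, and it assumes a 40-hour week; neither assumption is confirmed by JAKALA. Here a is the assembly share of the week and r is the fraction of it redirected.

$$
\text{share of week freed} = r \cdot a, \qquad r = 0.70, \quad a \in [0.40,\ 0.60]
$$

$$
0.70 \times 0.40 = 0.28, \qquad 0.70 \times 0.60 = 0.42
$$

Under those assumptions, 28 to 42 percent of the week, or roughly 11 to 17 hours, would move to strategic and advisory work.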

What changed inside accounts was the nature of the conversation. “The conversation with a CMO is no longer ‘when will we have the analysis?’” said Guffanti. “It is ‘the analysis is here, what do we want to do?’” One luxury-cruise client described the new dynamic as “the feeling that our agency suddenly has the same operational tempo as our revenue management team.”

Inside JAKALA itself, the heaviest Claude users turned out to be directors and partners, not junior staff. The agents were absorbing the assembly work, so the value concentrated where senior expertise has the most impact: client strategy, advisory, and direction. Teams that initially feared automation became its strongest advocates, Guffanti added, “once they saw the shift in repetitive work translating into more interesting assignments, not fewer assignments.”

The agent deployment process matured fast. JAKALA’s first production agent took about a quarter to go from design to live client deployment. The second took half as long. By the fifth iteration, the team had a repeatable pattern that now ships new production agents into client environments in weeks.

Beyond marketing activation, JAKALA has begun extending the AI Factory model into Ardian’s private equity operations, applying Claude to due diligence and portfolio company management workflows. Adoption is now underway at additional European private equity firms.

“AI at JAKALA is not a pilot anymore,” said Di Dio Roccazzella. “It is the default operating mode of the company. The roadmap is not about adding more AI to JAKALA. It is about making the AI Factory the reference operating model for enterprise AI transformation in Europe.”
