Case study | Claude Enterprise

How Jamf reached 89% active usage in eight weeks with Claude Enterprise in AWS Marketplace

Industry: Software
Company size: Large
Partner: AWS
Location: North America

89% active usage among licensed employees within eight weeks of company-wide launch

285 use cases documented across all 16 departments, with 98 fully implemented

Jamf manages and secures Apple devices for more than 70,000 customers worldwide. When the company set out to bring AI to its entire workforce, it chose Claude Enterprise as a tool any employee could pick up on day one. It paired the rollout with a governance framework that sorted use cases by risk and complexity, and with a campaign that focused on what employees could reclaim rather than what they could optimize.

With Claude, Jamf achieved:

  • 89% active usage among licensed employees within eight weeks of company-wide launch
  • 285 documented use cases across all 16 departments, with 98 fully implemented
  • An estimated 838 hours saved per month from HR’s 21 implemented use cases alone, with the other 15 departments still completing documentation
  • 208 employees actively creating and sharing reusable Claude Skills, including staff in HR, Legal, and Enterprise Transformation
  • An interactive AI Department Scorecard built with Claude in roughly eight hours, now reviewed weekly by all 16 department leaders
  • Expansion from 1,000 to 2,000 licenses in two months

The challenge

Routine work crowding out what matters

As Jamf grew globally across service desk, infrastructure, and client platform engineering functions, skilled employees were spending significant hours on documentation, communications drafting, information synthesis, and policy navigation. That work was necessary, but it left less time for the analytical depth and creative judgment those same roles demanded. Rather than let AI adoption happen organically and inconsistently across departments, Jamf’s leadership set out to build a deliberate, governed program from day one.

“Not all work is equal,” said Melissa Dunham, Senior Director of Information Technology at Jamf. “Some work requires your full attention, judgment, and creativity. Some just fills your day. Our AI program exists to help every employee find that difference.” The program was built around one central question, she added: “What would our employees work on if the routine took care of itself?”

The solution

Claude Enterprise as a day-one tool, not an engineering project

Jamf evaluated several enterprise AI platforms on model quality, data privacy, administrative controls, cost, and ease of adoption. Building on an API would have required engineering resources and produced a tool accessible mainly to technical users. Claude Enterprise provided a secure, immediately deployable interface that any employee could use on day one, with enterprise-grade controls that fit Jamf’s SOC 2 and ISO-27001 compliance posture. Jamf procured Claude Enterprise through AWS Marketplace to shorten the procurement cycle and consolidate billing, which gave teams access sooner.

For the programmatic half of the strategy, Jamf chose Claude on Amazon Bedrock as the API layer for embedded automation. Amazon Bedrock is a platform for building generative AI applications and agents at production scale. “Bedrock fits naturally into our infrastructure and procurement frameworks: No new vendor relationships, no new procurement overhead, and it maps cleanly to our existing cloud security and compliance controls like SOC 2 and ISO-27001,” Dunham said.

The architecture is split by design: Claude Enterprise handles broad employee knowledge work through a governed interface, and Claude on Amazon Bedrock handles developer-controlled API access for embedded workflows that don’t need a human at every step. Usage-based pricing also suits engineering-driven workloads where per-seat licenses don’t make economic sense.
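To make the programmatic half of that split concrete, here is a minimal sketch of an embedded workflow step that calls Claude through the Amazon Bedrock Converse API with boto3. It is an illustration, not Jamf’s implementation: the ticket-summary task, the prompt, the function names, and the placeholder model ID are all assumptions.

```python
# Assumption: placeholder only; use a model ID enabled in your AWS account.
MODEL_ID = "your-claude-model-id"


def make_client(region: str):
    """Create a Bedrock runtime client using the standard AWS credential chain."""
    import boto3  # imported here so the helpers below work without the SDK

    return boto3.client("bedrock-runtime", region_name=region)


def build_request(ticket_text: str, model_id: str = MODEL_ID) -> dict:
    """Build Converse API arguments for a hypothetical ticket-summary step."""
    return {
        "modelId": model_id,
        "system": [{"text": "Summarize the service desk ticket in two sentences."}],
        "messages": [{"role": "user", "content": [{"text": ticket_text}]}],
        "inferenceConfig": {"maxTokens": 300},
    }


def parse_response(response: dict) -> dict:
    """Extract the reply text and the token counts reported for the call."""
    blocks = response["output"]["message"]["content"]
    usage = response["usage"]
    return {
        "text": "".join(block["text"] for block in blocks if "text" in block),
        "input_tokens": usage["inputTokens"],
        "output_tokens": usage["outputTokens"],
    }


def summarize(client, ticket_text: str) -> dict:
    """Run one automated step: build the request, call the model, parse the reply."""
    return parse_response(client.converse(**build_request(ticket_text)))
```

Keeping the token counts alongside each result is one way to track spend per workflow, since cost under usage-based pricing follows call volume rather than headcount.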

Claude stood out for the quality and nuance of its responses on the tasks Jamf cared about most: complex analytical work, long-form drafting, and situations requiring careful reasoning. The size of its context window also mattered for use cases involving large documents and technical content.

Rather than treating governance as a gate that slows adoption to a crawl, Jamf built a model designed to be self-sorting. Developed by Nick Benyo, Principal Solutions Architect on Jamf’s Enterprise AI and Automation team, the “One Framework, Three Roads” approach applies one consistent set of principles around data security, acceptable use, and documentation, but provides three distinct paths based on use case complexity.

The Express Lane covers approved tools like Claude Enterprise and requires no special approval. The Toll Road handles configured use cases (custom Skills, MCP connectors) that need documentation and department-level review. The Off-Road path covers fully custom API implementations, which require architecture and security sign-off. An HR partner drafting job descriptions picks up the tool and goes. A software engineer embedding Claude into a workflow knows they need architecture sign-off. Nobody has to ask which process applies.
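The self-sorting logic is simple enough to write down as a short decision rule. The sketch below is one possible reading of the three roads, not Jamf’s tooling. The field and function names are hypothetical, and it assumes both that the most demanding road wins when a use case has several traits and that the underlying tool is already approved.

```python
from dataclasses import dataclass
from enum import Enum


class Road(Enum):
    EXPRESS = "Express Lane"
    TOLL = "Toll Road"
    OFF_ROAD = "Off-Road"


# Review steps attached to each road, as described in the framework.
REQUIREMENTS = {
    Road.EXPRESS: [],
    Road.TOLL: ["documentation", "department-level review"],
    Road.OFF_ROAD: ["architecture sign-off", "security sign-off"],
}


@dataclass(frozen=True)
class UseCase:
    """Hypothetical intake record; assumes the underlying tool is approved."""

    name: str
    custom_api: bool = False
    custom_skill: bool = False
    mcp_connector: bool = False


def route(use_case: UseCase) -> Road:
    """Pick a road. Assumption: the most demanding match takes precedence."""
    if use_case.custom_api:
        return Road.OFF_ROAD
    if use_case.custom_skill or use_case.mcp_connector:
        return Road.TOLL
    return Road.EXPRESS


hr_road = route(UseCase("Draft job descriptions"))  # Road.EXPRESS
eng_road = route(UseCase("Embedded workflow", custom_api=True))  # Road.OFF_ROAD
```

Because the answer depends only on facts the employee already knows about their own use case, the road can be determined without a reviewer in the loop.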

Jamf’s internal campaign, “Work on What Matters,” carries the same intentionality through to its language. “We deliberately avoid words like ‘efficiency’ and ‘optimize,’ which feel corporate and cold, in favor of language like ‘focus on what only you can do’ and ‘reclaim your time,’” Dunham explained.

The result: 285 documented use cases across every department without compliance exposure or ungoverned sprawl.

“Bedrock fits naturally into our infrastructure and procurement frameworks: No new vendor relationships, no new procurement overhead.”
Melissa Dunham, Senior Director of Information Technology, Jamf

The outcome

From individual productivity to organizational infrastructure

Claude has become working infrastructure across all 16 departments. HR leads with 21 implemented use cases and a pipeline of 55 more. In practice, automating new hire data ended five years of manual copying and pasting from another software tool. A monthly policy review Skill flags compliance deadlines across regions before they’re missed. The team also built an HR virtual agent that deflects Tier 0 inquiries before they reach the service desk. Non-technical employees created many of the HR use cases, a proof point for the program’s broader democratization thesis.

Marketing’s story is about execution velocity: 62.5% of submitted use cases are in production, one of the highest conversion rates in the organization. Competitive intelligence, SEO, personalized social content at scale, and AI-powered live chat are all live, compressing the cycle from insight to execution across the entire content operation. Perhaps most telling is Enterprise Transformation, a 15-person team of strategic program managers, where 60% of licensed users create Skills. The people whose job is to drive organizational change have made building with Claude part of how they work.

One example captures what changes when AI tools become broadly accessible. Jamf’s AI program team used Claude to build an interactive department scorecard that combines data from four sources (Okta, the company’s learning management system, usage reports, and Jira) into a self-contained HTML dashboard. The alternative would have been an engineering ticket and an estimated two to four weeks of development. Instead, the scorecard was built in roughly eight hours and is now reviewed weekly by all 16 department leaders. It has driven specific decisions: identifying a department with low access despite strong training completion, surfacing a training gap that led to a gamification initiative, and helping redistribute licenses to employees who needed them.
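The core of such a scorecard is a join across exports followed by per-department ratios. The following is a much-reduced, static sketch of that idea, not Jamf’s interactive dashboard: it flags the low-access, high-training pattern and renders a single HTML string with no external assets. The input shapes, thresholds, function names, and sample records are invented for illustration.

```python
from collections import defaultdict
from html import escape

# Assumed thresholds, chosen only for illustration.
LOW_ACCESS, HIGH_TRAINING = 0.5, 0.75


def build_scorecard(directory: dict, licensed: set, trained: set) -> dict:
    """Join employee IDs across sources and compute ratios per department."""
    members = defaultdict(set)
    for employee, department in directory.items():
        members[department].add(employee)

    scores = {}
    for department, people in members.items():
        access = len(people & licensed) / len(people)
        training = len(people & trained) / len(people)
        scores[department] = {
            "access": access,
            "training": training,
            # Trained but under-licensed: a candidate for license redistribution.
            "flag": access < LOW_ACCESS and training >= HIGH_TRAINING,
        }
    return scores


def render_html(scores: dict) -> str:
    """Render one HTML document with no external scripts or stylesheets."""
    rows = "".join(
        f"<tr><td>{escape(name)}</td><td>{s['access']:.0%}</td>"
        f"<td>{s['training']:.0%}</td><td>{'Review' if s['flag'] else ''}</td></tr>"
        for name, s in sorted(scores.items())
    )
    return (
        "<!DOCTYPE html><html><head><title>Scorecard</title></head><body><table>"
        "<tr><th>Department</th><th>Access</th><th>Training</th><th>Flag</th></tr>"
        f"{rows}</table></body></html>"
    )


# Hypothetical sample records, not Jamf data.
directory = {"a1": "A", "a2": "A", "a3": "A", "a4": "A", "b1": "B", "b2": "B"}
scores = build_scorecard(
    directory,
    licensed={"a1", "b1", "b2"},
    trained={"a1", "a2", "a3", "a4", "b1"},
)
page = render_html(scores)
```

In the sample, department A has 25% access and 100% training completion, so it is flagged; department B is not. A single file like this can be shared without hosting a separate service.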

The same kind of time compression shows up on routine drafting, not just bespoke tool-building. “When Jamf changed its hardware refresh cycle policy, the full communications package was drafted, reviewed, and finalized in about four hours,” Dunham said. “Previously, that scope would have required two to three business days. The output quality was high enough that the review cycle dropped from three rounds to one.”

Adoption has also reached employees who were initially skeptical. Jamf’s campaign uses a four-persona framework to meet employees at their readiness level; for skeptics, the message is deliberately low-stakes: “You don’t have to overhaul anything. Just try automating one thing you’d rather not do.” The most common trigger for conversion is communications drafting. Employees who worried Claude would produce generic output changed their minds when they saw a colleague use it to produce a strong first draft that took minutes instead of hours to refine. Heavy document loads are a close second: when employees handling compliance reviews or policy research saw Claude process a 40-page document in seconds, the conversation shifted quickly.

The pattern extends to building with Claude Cowork. Enabled across all Claude Enterprise licenses at Jamf since early 2026, Cowork gives non-technical employees a way to build interactive, reusable tools without engineering involvement. “Bespoke dashboard building for a specific question was impossible before,” Dunham noted. Jamf’s Facilities Director used Claude to create a dashboard that revealed office patterns at each company location, providing context for data-driven facilities decisions. She built it on her own with no technical assistance. It is the kind of one-off analytical tool that would never have cleared an engineering backlog.

Demand has outpaced supply. The first 1,000 Claude Enterprise licenses were assigned within four weeks, and a waitlist of more than 200 employees built up in days. Jamf is now expanding to 2,000 licenses and has already passed its 2026 goal of 60% active usage across the organization. API-based implementations are underway through Claude on Amazon Bedrock for more deeply embedded use cases, and the library of 285 use cases serves as a pipeline for identifying which workflows merit deeper integration.

“It’s a completely different mindset we’re trying to cultivate,” Dunham said. “It’s not just ‘go use a new tool.’ It’s thinking differently about how you work, and what your time is actually for.” The company plans to close the year by asking each team a simple question: what did you free up, and what did you do with it?

“Bespoke dashboard building for a specific question was impossible before.”
Melissa Dunham, Senior Director of Information Technology, Jamf