Q&A | Claude Cowork

How Jamf’s engineering team turns structured workflows into interactive tools with Cowork

Industry: Software
Company size: Large
Product: Claude Cowork
Location: North America

45 minutes to build a conversational UI in Cowork with branching logic, role-based filtering, Jira integration, progress tracking, and structured file export

16 departments using Claude Enterprise

Jamf manages and secures Apple devices for more than 70,000 customers worldwide. The company recently rolled out Claude Enterprise across all 16 departments. Its engineering team then discovered Cowork and started replacing spreadsheets and checklists with guided, reusable workflows. Nick Benyo, Software Engineer on Jamf’s Enterprise AI and Automation team, sat down with Anthropic to discuss how the team is using Cowork, what surprised them about adoption, and where they see the most untapped potential. The following conversation has been edited for length and clarity.

What made Cowork click for your team?

Nick Benyo: It stopped feeling like a chatbot and started feeling like a lightweight app framework. It changed how we thought about what we could build. We saw that a Claude skill could show a visible checklist tracking progress through a multi-step process, then use the ask-question feature to pause and wait for real input. And MCP integrations show up almost like a heads-up display. Each of those pieces on its own is useful, but together they give you structure, interactivity, and live context in one place. And anything you build is reusable by default. You’re not writing a one-off script, you’re building a tool anyone on the team can pick up and run.
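
The three pieces (checklist, pause for input, live context) can be modeled in a few lines of Python. This is a minimal sketch of the pattern, not Cowork’s API: Session, ask, and fetch_context are hypothetical names, with ask standing in for the ask-question feature and fetch_context for an MCP call.

```python
from dataclasses import dataclass, field
from typing import Callable


@dataclass
class Session:
    """Hypothetical model of a guided workflow; not a Cowork API."""

    steps: list[str]
    answers: dict[str, str] = field(default_factory=dict)

    def checklist(self) -> str:
        # Structure: a step is checked off once it has an answer.
        return "\n".join(
            f"[{'x' if step in self.answers else ' '}] {step}" for step in self.steps
        )

    def run(
        self,
        ask: Callable[[str, str], str],  # assumed stand-in for ask-question
        fetch_context: Callable[[str], str],  # assumed stand-in for an MCP call
    ) -> None:
        for step in self.steps:
            if step in self.answers:
                continue  # already answered, so a rerun resumes where it stopped
            context = fetch_context(step)  # live context
            self.answers[step] = ask(step, context)  # interactivity


session = Session(["Confirm scope", "Collect inputs"])
session.run(
    ask=lambda step, context: f"done ({context})",
    fetch_context=lambda step: "stub data",
)
print(session.checklist())
# [x] Confirm scope
# [x] Collect inputs
```

Because the steps and callbacks are passed in rather than hard-coded, the same loop can be reused for a different workflow.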

Has adoption spread beyond engineering?

Nick Benyo: The biggest surprise is that it’s not engineers driving the broadest adoption. People across the org are using Cowork for data blending, analysis, and dashboard building. Bespoke dashboarding has been huge. Tasks that previously required a BI tool or an engineer’s help, people are now doing themselves in minutes. Nobody had to teach them how to write a skill or explain what an MCP server is. The barrier to building isn’t technical skill, it’s just knowing what you want and making sense of what you’re getting back. Once people realized that, adoption took care of itself.

Walk us through a specific skill you’ve built.

Nick Benyo: Our engineering team has a performance review spreadsheet that covers seven areas across levels from Associate to Principal. Depending on your role, some competencies don’t apply. Engineers doing self-evaluations had to navigate all of that on their own with limited guidance on what a good answer looks like. Many people found it intimidating.

We built a skill that turns that spreadsheet into a guided conversation. It asks your name, level, and role type, then builds a personalized checklist of competencies to cover. From there it works through each one: asks about a specific behavior, listens to your answer, then pushes for a concrete example. In the old process, someone might write “I do thorough code reviews” and call it done. The skill won’t let you off the hook: what review, what feedback did you give, what changed because of it? If you get stuck, it can pull up your recently closed Jira tickets to jog your memory.
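
That flow can be sketched in Python to make the branching explicit. The competencies, role names, follow-up prompts, and ticket key are hypothetical, recent_tickets stands in for the Jira lookup, and the sketch filters on role only. It also assumes an empty reply means “stuck,” a simplification of what a conversational skill would judge from context.

```python
from dataclasses import dataclass
from typing import Callable


@dataclass(frozen=True)
class Competency:
    name: str
    roles: frozenset[str]  # roles this competency applies to


# Hypothetical data; not Jamf's rubric.
COMPETENCIES = [
    Competency("Code review", frozenset({"backend", "qa"})),
    Competency("Test strategy", frozenset({"qa"})),
]
FOLLOW_UPS = ["Which specific case?", "What did you do?", "What changed because of it?"]


def build_checklist(role: str) -> list[Competency]:
    # Role-based filtering: drop competencies that do not apply.
    return [c for c in COMPETENCIES if role in c.roles]


def interview(
    competency: Competency,
    ask: Callable[[str], str],
    recent_tickets: Callable[[], list[str]],  # assumed stand-in for Jira
) -> list[str]:
    answers = [ask(f"How do you approach {competency.name.lower()}?")]
    for prompt in FOLLOW_UPS:
        reply = ask(prompt)
        if not reply.strip():
            # Assumption: an empty reply means stuck, so offer tickets and re-ask once.
            tickets = ", ".join(recent_tickets())
            reply = ask(f"{prompt} Recently closed: {tickets}")
        answers.append(reply)
    return answers


replies = iter(
    ["I do thorough code reviews", "", "The login fix", "Asked for a retry limit", "The limit shipped"]
)
checklist = build_checklist("backend")
result = interview(checklist[0], lambda prompt: next(replies), lambda: ["DEMO-1"])
print(result)
```

The ticket lookup runs only on the stuck branch, so an engineer who already has an example never waits on it.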

A typical session runs 60 to 90 minutes with a visible checklist tracking progress. At the end it generates a file you can review and paste back into the original spreadsheet and a summary report with a level assessment and development plan.

How long did that take to build?

Nick Benyo: Under 45 minutes. At a previous employer, something comparable was a full team and three months of build time. You’re talking about a conversational UI with branching logic, role-based filtering, Jira integration, progress tracking, and structured file export. Testing was just as fast. I told the skill to sample a few questions from each competency instead of running the full set and it adjusted on the fly. No code change, no redeployment. The test framework was up and running in a single prompt.
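
The skill made that change from a prompt, with no code involved, but the request amounts to stratified sampling, which a short sketch can show. The question bank, the per_competency parameter, and random selection with a fixed seed are all assumptions.

```python
import random


def sample_questions(
    bank: dict[str, list[str]], per_competency: int, seed: int = 0
) -> dict[str, list[str]]:
    """Pick up to per_competency questions from every competency."""
    rng = random.Random(seed)  # assumed fixed seed, so test runs repeat
    return {
        # min() covers competencies with fewer questions than requested.
        name: rng.sample(questions, min(per_competency, len(questions)))
        for name, questions in bank.items()
    }


# Hypothetical question bank.
BANK = {
    "Code review": ["q1", "q2", "q3", "q4"],
    "Mentoring": ["q5"],
}
subset = sample_questions(BANK, per_competency=2)
print({name: len(questions) for name, questions in subset.items()})
# {'Code review': 2, 'Mentoring': 1}
```

Sampling within each competency, rather than from one pooled list, keeps every competency in the shortened run.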

How does the quality compare to the old process?

Nick Benyo: Before this, engineers either rushed through it or were overwhelmed and avoided filling it out entirely. The results were inconsistent and managers had to work with whatever they got. When I went through the evaluation myself, the skill reframed something I said about my own work and I almost typed back “I feel so seen right now.” The engineer walks away feeling like they had a real conversation instead of the painfully awkward self-promotion vibe of a self-evaluation.

Are there other workflows you’ve brought into Cowork?

Nick Benyo: The software vendor review skill is another good example. It’s a structured 12-question review with clear steps, but the startup cost of manually researching a vendor’s capabilities meant reviews were often late. The skill researches the vendor, drafts answers, and walks the reviewer through each one for approval.
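
A minimal sketch of that draft-and-approve loop follows. The draft and review callbacks are hypothetical stand-ins for the research step and the human reviewer, and the redraft-on-feedback behavior, the max_rounds cap, and the sample questions are assumptions.

```python
from typing import Callable, Optional


def review_vendor(
    vendor: str,
    questions: list[str],
    draft: Callable[[str, str, Optional[str]], str],  # assumed: research and draft
    review: Callable[[str, str], Optional[str]],  # assumed: None approves, text is feedback
    max_rounds: int = 3,  # assumed cap on drafts per question
) -> tuple[dict[str, str], list[str]]:
    approved: dict[str, str] = {}
    unresolved: list[str] = []
    for question in questions:
        feedback = None
        for _ in range(max_rounds):
            answer = draft(vendor, question, feedback)
            feedback = review(question, answer)
            if feedback is None:
                approved[question] = answer  # only a human approval records an answer
                break
        else:
            # No draft was approved within the cap; leave it open for follow-up.
            unresolved.append(question)
    return approved, unresolved


# Hypothetical run: the reviewer asks for a source before approving.
approved, unresolved = review_vendor(
    "ExampleVendor",
    ["Supports SSO?"],
    draft=lambda vendor, question, feedback: "Yes, per docs" if feedback else "Yes",
    review=lambda question, answer: None if "docs" in answer else "Cite a source",
)
print(approved, unresolved)
# {'Supports SSO?': 'Yes, per docs'} []
```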

We’re also looking at plugins as a way to put guardrails around how data gets queried. A plugin is a bundle of related skills and configurations that ships as a unit. When a skill needs data, it shouldn’t have to know whether to hit a live API or a warehouse. Plugins can set those rules through the MCPs they include and the logic in their skills. A plugin might route to the data warehouse first for anything historical or aggregated, and only reach out to live sources when the request needs real-time data. That keeps API load down, keeps responses fast, and means the person using the skill never has to think about where the data came from.
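
The warehouse-first rule can be sketched as a small routing function. It assumes each request states how stale its data may be and that the warehouse lags live systems by a known amount; DataRequest, max_age, the 24-hour lag, and the source callables are hypothetical and are not part of any plugin API.

```python
from dataclasses import dataclass
from datetime import timedelta
from typing import Callable, Optional

WAREHOUSE_LAG = timedelta(hours=24)  # assumed freshness of the warehouse


@dataclass(frozen=True)
class DataRequest:
    """Hypothetical request shape."""

    query: str
    max_age: Optional[timedelta] = None  # None means no freshness requirement


def choose_source(request: DataRequest) -> str:
    # Go live only when the warehouse cannot meet the freshness requirement.
    if request.max_age is not None and request.max_age < WAREHOUSE_LAG:
        return "live"
    return "warehouse"


def fetch(request: DataRequest, sources: dict[str, Callable[[str], str]]) -> str:
    # The caller describes the need; the routing rule picks the source.
    return sources[choose_source(request)](request.query)


# Stub sources standing in for MCP servers.
SOURCES = {
    "warehouse": lambda query: f"warehouse:{query}",
    "live": lambda query: f"live:{query}",
}
print(fetch(DataRequest("tickets closed last quarter"), SOURCES))
# warehouse:tickets closed last quarter
print(fetch(DataRequest("open incidents", timedelta(minutes=5)), SOURCES))
# live:open incidents
```

Making the warehouse the default means live APIs see traffic only from requests that explicitly need fresh data.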

The human is still making the decisions. Cowork just makes sure the process doesn’t stall or come back with the wrong data.

Where do you see the most untapped potential?

Nick Benyo: Structured workflows are the big opportunity. I’ve worked with teams that have full React webapps dedicated to provisioning resources and spinning up pipelines. There’s usually an entire team building and maintaining those. That’s a natural fit for Cowork, and a stronger case than the evaluation skill, because those React workflows are rigid. When something goes wrong or a step doesn’t apply, they break. Cowork is adaptive by default.
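
The contrast between rigid and adaptive can be illustrated with two toy runners. This is a rough analogy rather than a description of how Cowork works; Step, should_retry, and the provisioning steps are hypothetical, and the steps are assumed to be independent, so deferring one does not block the rest.

```python
from dataclasses import dataclass
from typing import Callable


@dataclass
class Step:
    """Hypothetical workflow step."""

    name: str
    action: Callable[[], None]
    applies: bool = True


def run_rigid(steps: list[Step]) -> None:
    # Runs every step in order; the first error ends the whole workflow.
    for step in steps:
        step.action()


def run_adaptive(
    steps: list[Step],
    should_retry: Callable[[str, Exception], bool],  # assumed: asks the user
) -> dict[str, str]:
    outcomes: dict[str, str] = {}
    for step in steps:
        if not step.applies:
            outcomes[step.name] = "skipped"
            continue
        while step.name not in outcomes:
            try:
                step.action()
                outcomes[step.name] = "done"
            except RuntimeError as error:
                if not should_retry(step.name, error):
                    # Assumption: later steps do not depend on this one.
                    outcomes[step.name] = "deferred"
    return outcomes


def over_quota() -> None:
    raise RuntimeError("quota exceeded")


STEPS = [
    Step("Create database", over_quota, applies=False),
    Step("Allocate storage", over_quota),
    Step("Create pipeline", lambda: None),
]
outcomes = run_adaptive(STEPS, should_retry=lambda name, error: False)
print(outcomes)
# {'Create database': 'skipped', 'Allocate storage': 'deferred', 'Create pipeline': 'done'}
```

Given the same steps, run_rigid raises on the first one, even though that step does not apply.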

The most exciting piece is shared read/write between users. So far, most of what we’ve done is read-heavy. But we’re exploring a skill that gives engineers a guided template to workshop ideas, walk through feasibility, then write the output to a persistence layer and use similarity search to connect them with others working on something related. Right now, those connections happen by accident. Building discovery into the workflow itself is where we think the real leverage is.
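
A minimal sketch of write-then-discover, assuming an in-memory list in place of the persistence layer and cosine similarity over word counts in place of whatever search method the team might choose. IdeaStore, the 0.3 threshold, and the sample ideas are hypothetical.

```python
import math
import re
from collections import Counter


def vectorize(text: str) -> Counter[str]:
    # Assumed representation: raw word counts.
    return Counter(re.findall(r"[a-z]+", text.lower()))


def cosine(a: Counter[str], b: Counter[str]) -> float:
    dot = sum(count * b[word] for word, count in a.items())
    norm = math.hypot(*a.values()) * math.hypot(*b.values())
    return dot / norm if norm else 0.0


class IdeaStore:
    """Hypothetical in-memory stand-in for a shared persistence layer."""

    def __init__(self, threshold: float = 0.3) -> None:  # assumed cutoff
        self.threshold = threshold
        self.ideas: list[tuple[str, Counter[str]]] = []

    def submit(self, author: str, text: str) -> list[str]:
        """Store an idea and return other authors with similar ideas, best match first."""
        vector = vectorize(text)
        best: dict[str, float] = {}
        for other, stored in self.ideas:
            score = cosine(vector, stored)
            if other != author and score >= self.threshold:
                best[other] = max(score, best.get(other, 0.0))
        self.ideas.append((author, vector))
        return sorted(best, key=lambda name: best[name], reverse=True)


store = IdeaStore()
store.submit("Ana", "cache build artifacts for faster pipelines")
store.submit("Ben", "automate vendor review research")
matches = store.submit("Cy", "faster pipelines with shared build cache")
print(matches)
# ['Ana']
```

Searching inside submit ties discovery to the act of saving an idea. Word counts miss synonyms, so text embeddings would likely match related ideas better.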

What advice would you give another team getting started with Cowork?

Nick Benyo: Lean into the interactive elements: the task list, the ask-question feature, the MCP calls visible on the side. Once you start thinking of Cowork as a canvas with interactive elements you can fill, the use cases become obvious. Look for high-value knowledge work that has structure: a checklist to get through, inputs to collect, data to pull in, outputs to produce.

Don’t overthink the first skill. Pick a workflow that’s annoying, structured, and repeatable, and build it. The engineering evaluation took 45 minutes. Once people saw what came out of that, they started finding their own use cases without being asked.
