Case Study
Frontier intelligence a trading firm can trust
Results
- +32%: Claude Fable 5.1 score improvement over Fable 5 on Jane Street’s internal agentic coding evaluation
- ~1 week: Time to migrate a large codebase with Claude Fable, down from the months a team would normally need
Background
Jane Street is a global trading firm whose edge depends on the quality and speed of its quantitative research. It builds the models, strategies, and systems that price and trade a wide range of financial instruments. For years, its developers struggled to build AI agents that could complete research tasks on their own across large datasets. Early attempts were frustrating and inconsistent.
Impact
That changed as models became more capable and reliable. When Jane Street adopted Claude 3.7 Sonnet, it saw a step change in how its agents performed on long, multi-step tasks. Agents could carry a task from start to finish without stopping partway through or needing rework. With each successive model generation, adoption accelerated across the firm, and teams built AI into their daily work in research, engineering, and design. Claude is now deployed across nearly the entire organization.
The payoff is higher research throughput. Researchers now supervise teams of agents that analyze code, monitor training runs, and process results. Experiments that once needed constant supervision now run on their own over a weekend. One researcher estimates that they complete about 50% more analysis than they did a year ago, which means more studies, tested faster.
Claude Fable enables agents to take on longer, multi-step tasks. One researcher used it to refactor a large Python application he had built, organizing the sprawling code into a clean structure. He then migrated the codebase to a more robust language in about a week, work that would normally have taken a team months. For a firm whose edge depends on research speed, Fable has cut the time it takes to run experiments and test new financial tools.
For Jane Street, what sets Fable apart is “research taste”: the judgment to pursue reasonable strategies and produce thoughtful work. Agents running on Fable check their own work, take on more complex projects, and stay focused on long-term goals. As their results become more reliable, Jane Street is bringing agents deeper into its research. Use has also spread well beyond the research teams. Designers now often write production-ready code for features and hand it directly to developers to merge.
Jane Street has watched model capability climb quickly on its internal evaluations, which compare an agent’s output with work the firm’s own engineers have already done and grade it on quality, accuracy, and trustworthiness. Models once passed just 1% of those tests but eventually outgrew them, so Jane Street built a harder agentic coding evaluation. On it, Claude Fable 5.1 improved on Fable 5’s score by 32%. “In internal benchmarks, Claude Fable 5.1 solves more of our coding problems than Fable 5 or Opus 5, and achieves state of the art on trading intuition,” said Craig Falls, Head of Quantitative Research at Jane Street. “While prior models became hard to follow the longer they worked, Fable 5.1 remains readable over long, multi-step tasks.”
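As a minimal sketch of how an evaluation like this might be scored, the example below turns per-task grades on quality, accuracy, and trustworthiness into a pass rate, then compares two scores. It is not Jane Street’s grading method: the 0-to-1 scale, the 0.7 threshold, the rule that every dimension must pass, all names, and the sample scores are hypothetical. It also assumes the 32% figure is a relative gain over the earlier score.

```python
from dataclasses import dataclass

# Assumption: hypothetical cutoff on a hypothetical 0-to-1 grading scale.
PASS_THRESHOLD = 0.7


@dataclass(frozen=True)
class Grade:
    """Hypothetical grades for one task, judged against an engineer's prior work."""

    quality: float
    accuracy: float
    trustworthiness: float

    def passed(self) -> bool:
        # Assumption: a task passes only if its weakest dimension clears the bar.
        weakest = min(self.quality, self.accuracy, self.trustworthiness)
        return weakest >= PASS_THRESHOLD


def pass_rate(grades: list[Grade]) -> float:
    """Fraction of tasks that passed."""
    if not grades:
        raise ValueError("at least one graded task is required")
    return sum(grade.passed() for grade in grades) / len(grades)


def relative_improvement(old_score: float, new_score: float) -> float:
    """Change in score as a fraction of the old score."""
    if old_score <= 0:
        raise ValueError("old_score must be positive")
    return (new_score - old_score) / old_score


if __name__ == "__main__":
    # Placeholder values for illustration only, not real evaluation results.
    sample = [Grade(0.9, 0.8, 0.75), Grade(0.9, 0.9, 0.4)]
    print(f"pass rate: {pass_rate(sample):.0%}")  # pass rate: 50%

    old_score, new_score = 0.50, 0.66
    gain = relative_improvement(old_score, new_score)
    print(f"relative gain: {gain:.0%}")  # relative gain: 32%
```

With these placeholder scores, moving from 0.50 to 0.66 is a 32% relative gain but a rise of 16 percentage points, so the two measures are worth keeping distinct. Requiring every dimension to pass means polished but untrustworthy work cannot average its way to a passing grade.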
“We’ve always had more ideas than we’ve had the bandwidth to execute on. Agents like Claude have dramatically improved our velocity, multiplying the impact each person can have.”
