Case study | Claude Platform

JetBrains builds developer tools with Claude in Amazon Bedrock

Industry: Software
Company size: Medium
Product: Claude Platform
Partner: AWS
Location: Europe

19% improvement in documentation generation

59% increase in refactoring success rate

JetBrains, a leader in integrated development environments (IDEs), uses Claude in Amazon Bedrock for their AI-enhanced development tools, including Junie, their AI coding agent, helping programmers code faster, more accurately, and with greater enjoyment.

According to JetBrains’ internal benchmarks, Claude outperforms a popular frontier LLM with:

  • 19% better documentation generation (measured by chrF score, which compares character n-gram overlap between generated and reference text)
  • 59% increase in user-driven refactoring success (measured by the ratio of syntactically correct code)
  • 53%+ task completion success, placing it among top-tier AI coding agents
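To make the documentation metric concrete, here is a minimal sketch of a sentence-level chrF score: an F-score over character n-gram precision and recall. It assumes the commonly used settings (n-grams up to length 6, beta of 2, whitespace ignored); JetBrains’ actual benchmark configuration is not described here, and the function names are hypothetical.

```python
from collections import Counter


def char_ngrams(text, n):
    """Count character n-grams, ignoring whitespace (hypothetical helper)."""
    chars = "".join(text.split())
    return Counter(chars[i:i + n] for i in range(len(chars) - n + 1))


def chrf(hypothesis, reference, max_n=6, beta=2.0):
    """Return a chrF score in [0, 1]. max_n and beta are assumed defaults."""
    precisions, recalls = [], []
    for n in range(1, max_n + 1):
        hyp, ref = char_ngrams(hypothesis, n), char_ngrams(reference, n)
        if not hyp or not ref:
            continue  # one text is too short for this n-gram length
        overlap = sum((hyp & ref).values())  # clipped n-gram matches
        precisions.append(overlap / sum(hyp.values()))
        recalls.append(overlap / sum(ref.values()))
    if not precisions:
        return 0.0
    # Average precision and recall over the n-gram lengths, then combine.
    p = sum(precisions) / len(precisions)
    r = sum(recalls) / len(recalls)
    if p + r == 0:
        return 0.0
    return (1 + beta ** 2) * p * r / (beta ** 2 * p + r)
```

A beta above 1 weights recall more heavily than precision, so documentation that omits content found in the reference loses more than documentation that adds a little extra.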

Making development more productive and enjoyable

JetBrains has helped developers work efficiently since 2000. The company’s mission is to make the development process more productive and enjoyable by creating tools that understand developers’ work and how they write code.

With the emergence of large language models and generative AI, JetBrains saw an opportunity to transform their approach.

Why JetBrains chose Claude in Amazon Bedrock

After evaluating multiple AI models, JetBrains selected Claude in Amazon Bedrock for its exceptional performance in code-related tasks and for the benefits of running it on AWS’s fully managed service.

“Claude consistently outperformed other models in our coding applications,” said Vladislav Tankov, AI Director at JetBrains. “When we implemented it for in-editor code generation, we achieved 100% syntactically correct code on multiple datasets—something we hadn’t seen with any previous model.”
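One simple way to measure syntactic correctness is to parse each generated snippet and report the share that parses cleanly. The sketch below assumes Python snippets and uses the standard library parser as a stand-in; JetBrains’ own datasets and tooling are not described here, and the function names are hypothetical.

```python
import ast


def parses(source):
    """Return True if the snippet is syntactically valid Python."""
    try:
        ast.parse(source)
    except (SyntaxError, ValueError):  # ValueError: null bytes on some versions
        return False
    return True


def syntactic_correctness(snippets):
    """Fraction of snippets that parse (assumed definition of the metric)."""
    if not snippets:
        return 0.0
    return sum(parses(s) for s in snippets) / len(snippets)
```

A check like this confirms only that code is well-formed, not that it behaves correctly, which is why it pairs naturally with running tests.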

Beyond Claude’s capabilities, Amazon Bedrock delivered advantages of its own. Its Converse API offers a consistent interface across supported models and required minimal customization, saving JetBrains substantial development effort.
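For a sense of what a Converse API call involves, here is a minimal sketch using the AWS SDK for Python (boto3). It is not JetBrains’ integration: the helper names, the prompt, the token limit, and the documentation use case are assumptions, and the model ID and region are left for the caller to supply.

```python
def make_client(region):
    """Create a Bedrock runtime client (requires boto3 and AWS credentials)."""
    import boto3  # imported here so the rest of the sketch loads without it

    return boto3.client("bedrock-runtime", region_name=region)


def document_code(client, model_id, source):
    """Hypothetical helper: ask a model to write documentation for code."""
    response = client.converse(
        modelId=model_id,
        # The system prompt and token limit are illustrative assumptions.
        system=[{"text": "Write concise documentation for the given code."}],
        messages=[{"role": "user", "content": [{"text": source}]}],
        inferenceConfig={"maxTokens": 512},
    )
    # The reply is a list of content blocks; keep only the text blocks.
    blocks = response["output"]["message"]["content"]
    return "".join(block["text"] for block in blocks if "text" in block)
```

Because the message format stays the same across supported models, trying a different model is largely a matter of passing a different model ID.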

Customer demand also validated their decision. Tankov shared, “Our customers actively requested Claude integration in our AI assistant—some contacted our technical leads directly through LinkedIn.”

Through Amazon Bedrock, JetBrains can maximize Claude’s capabilities while benefiting from Amazon Web Services’ (AWS) robust and secure infrastructure, creating a foundation for their AI-enhanced development tools and Junie coding agent.

How Claude enhances traditional development tools

JetBrains integrated Claude into their suite of development tools to power AI-enhanced coding features that deliver significant improvements:

  • Documentation generation (19% improvement): Claude creates comprehensive, accurate documentation for code.
  • User-driven refactoring (59% higher success): Claude produces syntactically correct code more often, handling developer-requested improvements more reliably.
  • Agentic workflows: Claude excels in demanding scenarios, such as the notoriously complex task of applying GraalVM to a Gradle project.

How Claude powers Junie’s agentic capabilities

In January 2025, JetBrains launched Junie, a coding agent designed to handle development tasks of any complexity. With Junie, JetBrains introduced a new way of working with AI tools in JetBrains IDEs, in which an agent acts as a collaborator on a project.

While Junie uses multiple AI models, JetBrains depends on Claude for complex coding challenges, which is already saving developers hours of work. Coupled with the power of JetBrains IDEs, a coding agent backed by trusted LLMs can not only propose solutions to a task, but also explore the entire project and run and test the code.

Andrew Zakonov, a product leader for Junie at JetBrains, explains, “Our philosophy is simple: it’s our job, not developers’, to determine which model performs better for a task. The data-driven approach and constant testing and benchmarking ensures Junie’s model choices consistently remain one of top-tier coding agents.”
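In its simplest form, data-driven model selection means picking the model with the best benchmark record for each kind of task. The sketch below illustrates that idea under assumptions of its own (pass/fail results grouped by task type, highest pass rate wins); it is not how Junie is known to choose models, and the function name and input format are hypothetical.

```python
from collections import defaultdict


def best_model_per_task(results):
    """Map each task type to the model with the highest pass rate.

    results: iterable of (task_type, model, passed) tuples (assumed format).
    """
    totals = defaultdict(lambda: [0, 0])  # (task, model) -> [passes, runs]
    for task, model, passed in results:
        totals[(task, model)][0] += int(passed)
        totals[(task, model)][1] += 1

    best = {}  # task -> (model, pass rate); ties keep the first model seen
    for (task, model), (passes, runs) in totals.items():
        rate = passes / runs
        if task not in best or rate > best[task][1]:
            best[task] = (model, rate)
    return {task: model for task, (model, _) in best.items()}
```

Re-running the selection whenever new benchmark results arrive keeps the choice current without asking developers to compare models themselves.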

Junie follows a four-step workflow that balances agent autonomy with developer control:

  1. Task assignment: Developers delegate coding tasks ranging from simple changes to complex features
  2. Project exploration: Junie analyzes the codebase to understand project context
  3. Solution proposal: Junie presents a plan for developer review before making changes
  4. Task execution and testing: Junie implements, tests, and adjusts the code if needed
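The four steps above can be sketched as a short control loop. This is an illustration of the workflow’s shape, not Junie’s implementation: the Agent type, its callables, the status strings, and the retry limit are all hypothetical.

```python
from dataclasses import dataclass
from typing import Callable, Tuple


@dataclass
class Agent:
    """Hypothetical agent interface; each field is a pluggable step."""
    explore: Callable[[str], str]              # task -> project context
    propose: Callable[[str, str], str]         # task, context -> plan
    implement: Callable[[str, str], None]      # plan, test feedback -> edits
    run_tests: Callable[[], Tuple[bool, str]]  # -> (passed, test output)


def run_task(agent, task, approve, max_attempts=3):
    """Step 1 is the call itself: the developer assigns `task`."""
    context = agent.explore(task)        # step 2: project exploration
    plan = agent.propose(task, context)  # step 3: solution proposal
    if not approve(plan):
        return "rejected"                # nothing has been changed yet

    feedback = ""
    for _ in range(max_attempts):        # step 4: implement, test, adjust
        agent.implement(plan, feedback)
        passed, feedback = agent.run_tests()
        if passed:
            return "done"
    return "needs_review"                # assumed fallback: hand back control
```

The approval check sits before any edit, which is where developer control comes in; the retry loop after it is where the agent works autonomously.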

Making coding agents a reality for developers and teams

Integrated into JetBrains IDEs, Junie makes coding agents a reality for millions of developers, bringing several advantages to daily development work:

  • For new projects, Junie can help minimize “blank page syndrome” by generating initial scaffolding, so developers get started faster even when they are unsure where to begin.
  • For routine tasks, Junie automates repetitive work across multiple files while developers focus on more creative aspects of development.
  • For testing, Junie automatically writes, runs, and corrects tests, streamlining one of the most tedious parts of development.
  • Most importantly, Junie enhances creativity by freeing up time and proposing unexpected solutions. Andrew Zakonov explains, “Developers that used Junie before were surprised by Junie’s approaches to tasks. These unexpected solutions encourage more experimental thinking in development.”

Reimagining the future of software development

JetBrains sees autonomous coding agents as a new class of AI tool that complements the traditional IDE and can increase end-to-end developer productivity. “We believe coding agents will open two doors,” says Zakonov. “First, they multiply development speed and improve code quality. Second, they make coding more pleasant and fun by helping developers find better creative solutions.”

Through their collaboration with Anthropic and AWS, JetBrains continues their mission of making development more productive and enjoyable. By deploying Claude within both their IDE features and their groundbreaking Junie agent, JetBrains is helping shape a future where AI and human creativity combine to transform how software is built.
