Case study | Claude Code

JetBrains pioneers multi-agent IDE experience with Claude Agent

Millions of developers can now use the Claude Agent SDK, the same technology that powers Claude Code, natively inside JetBrains IDEs

JetBrains, the company behind IntelliJ IDEA, PyCharm, and other IDEs trusted by more than 15 million developers worldwide, has integrated Claude Agent as its first third-party coding agent. It is available directly inside the IDE, with no additional plugins or subscriptions required.

Using Anthropic’s Claude Agent SDK, the same technology that powers Claude Code, JetBrains is pioneering an open, multi-agent approach to developer tooling. Claude Agent gives developers frontier agentic coding capabilities within the workflows they already know and love.

The Strategic Move Toward Multi-Agent Choice

Since launching Junie, its first-party coding agent powered by Claude, in April 2025, JetBrains has seen strong developer demand for an open AI ecosystem. Internal benchmarks consistently showed Claude’s superior performance in code generation, documentation, and refactoring tasks. As Claude Code gained traction as a leading standalone agent, the case for bringing the same capabilities into the IDE became clear.

“Claude Code has earned broad recognition among professional developers,” said Denis Shiryaev, Group Product Manager at JetBrains. “We’re excited to build off Anthropic’s Agent SDK to power our Claude Agent, and to make this natively available to our developers. Developers can now use the power of Claude’s agentic capabilities, the same ones that make Claude Code so effective, to accomplish high-value tasks directly inside JetBrains. This brings the power of JetBrains and Claude to the next level together.”

The integration reflects JetBrains’ philosophy of adopting the best innovations, whether developed internally or with Anthropic, so that developers have best-in-class tools and the freedom to choose among them.

Seamless Integration

Claude Agent is included in the JetBrains AI subscription alongside Junie, at no extra cost. A single subscription keeps setup simple while leaving developers free to choose which agent to use for their work.

Key advantages:

  • Native IDE access: Claude Agent operates directly within JetBrains’ AI Chat interface, accessing IDE functionality through the JetBrains MCP server. Developers can navigate codebases, execute searches, and apply refactorings without switching contexts
  • No deployment overhead: No separate plugins to install, no extra authentication flows to complete, and no standalone tools to manage
  • Unified experience: All AI assistance appears in a single chat interface via JetBrains AI Assistant, streamlining workflows
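
To make the native IDE access point more concrete, here is a minimal sketch of how an agent might ask an MCP server to run a search. MCP (Model Context Protocol) messages are JSON-RPC 2.0, and a tool is invoked with a `tools/call` request. The tool name `search_text`, its `query` argument, the `handle` function, and the in-memory `PROJECT` are hypothetical; they are not the JetBrains MCP server’s actual tools, and the transport and session handshake are omitted.

```python
import json

# Hypothetical in-memory project standing in for the code open in the IDE.
PROJECT = {
    "app.py": "from util import total\nprint(total([1, 2]))\n",
    "util.py": "def total(xs):\n    return sum(xs)\n",
}


def search_text(query: str) -> list:
    """Hypothetical tool: return the sorted paths of files containing `query`."""
    return sorted(path for path, source in PROJECT.items() if query in source)


# Tool registry the stand-in server exposes (names are assumptions).
TOOLS = {"search_text": search_text}


def handle(raw: str) -> str:
    """Stand-in server: answer one JSON-RPC 2.0 request string."""
    request = json.loads(raw)
    reply = {"jsonrpc": "2.0", "id": request["id"]}
    if request["method"] != "tools/call":
        # -32601 is the JSON-RPC code for an unknown method.
        reply["error"] = {"code": -32601, "message": "Method not found"}
        return json.dumps(reply)
    params = request["params"]
    tool = TOOLS.get(params["name"])
    if tool is None:
        # -32602 is the JSON-RPC code for invalid parameters.
        reply["error"] = {"code": -32602, "message": "Unknown tool"}
        return json.dumps(reply)
    matches = tool(**params.get("arguments", {}))
    # Wrap the tool output as a single text content block.
    reply["result"] = {"content": [{"type": "text", "text": "\n".join(matches)}]}
    return json.dumps(reply)


# The agent side only needs to build a request and read the reply.
call = {
    "jsonrpc": "2.0",
    "id": 1,
    "method": "tools/call",
    "params": {"name": "search_text", "arguments": {"query": "def total"}},
}
response = json.loads(handle(json.dumps(call)))
print(response["result"]["content"][0]["text"])  # prints "util.py"
```

In a design like this, the agent depends only on the message format, so the IDE side decides how each search or refactoring is actually carried out.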

An Open Ecosystem Vision

The Claude Agent integration is JetBrains’ first step toward an open AI ecosystem within its IDEs, one that gives developers a real choice of agents.

“This is just the beginning of opening up our AI ecosystem,” Melnikov explained. “Developers will have the freedom to work with various agents, all seamlessly integrated into their IDE. No extra plugins to install. No extra subscriptions to manage.”

This approach acknowledges that developers have different preferences and that different tasks may call for different AI capabilities. By supporting multiple agents within a consistent interface, JetBrains lets developers tailor their workflows without sacrificing the integrated experience its IDEs are known for.
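
One common way to put several agents behind a consistent interface is to have each agent implement the same small contract and let the chat route messages by name. The sketch below illustrates that pattern only; `Agent`, `StubAgent`, `Chat`, and their methods are hypothetical and do not describe how JetBrains builds AI Chat.

```python
from dataclasses import dataclass, field
from typing import Protocol


class Agent(Protocol):
    """Hypothetical contract every agent must satisfy."""

    name: str

    def respond(self, prompt: str) -> str: ...


@dataclass
class StubAgent:
    """Hypothetical placeholder that echoes the prompt instead of calling a model."""

    name: str

    def respond(self, prompt: str) -> str:
        return f"[{self.name}] {prompt}"


@dataclass
class Chat:
    """Hypothetical single chat surface that routes to whichever agent is chosen."""

    agents: dict = field(default_factory=dict)
    history: list = field(default_factory=list)

    def register(self, agent: Agent) -> None:
        # Adding an agent does not change how the chat is used.
        self.agents[agent.name] = agent

    def send(self, agent_name: str, prompt: str) -> str:
        if agent_name not in self.agents:
            raise KeyError(f"unknown agent: {agent_name}")
        reply = self.agents[agent_name].respond(prompt)
        # Replies from all agents are recorded in one shared history.
        self.history.append((agent_name, reply))
        return reply


chat = Chat()
chat.register(StubAgent("Junie"))
chat.register(StubAgent("Claude Agent"))
print(chat.send("Junie", "add a test"))          # prints "[Junie] add a test"
print(chat.send("Claude Agent", "rename total"))  # prints "[Claude Agent] rename total"
```

Because the chat depends only on the shared contract, switching agents is a per-message choice rather than a change of tools.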

Building on Claude Code’s Foundation

By building on the Claude Agent SDK, JetBrains uses the same foundations that make Claude Code effective: context management, file operations, tool calls, and code execution. All of them are now native to the JetBrains IDEs that developers love.
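
A rough sketch of how those four pieces can fit together in a generic agent loop follows. It is not the Claude Agent SDK’s API: every name (`read_file`, `write_file`, `run_file`, `trim`, `run_agent`, `scripted_model`) is hypothetical, a scripted function stands in for the model, files live in memory, and context management is reduced to simple truncation.

```python
import contextlib
import io

# Hypothetical in-memory workspace containing a typo to fix.
files = {"hello.py": "print('helo')\n"}


def read_file(path: str) -> str:
    """File operation: return a file's contents."""
    return files[path]


def write_file(path: str, content: str) -> str:
    """File operation: overwrite a file and report what was written."""
    files[path] = content
    return f"wrote {path}"


def run_file(path: str) -> str:
    """Code execution: run a file and capture stdout (not sandboxed; demo only)."""
    out = io.StringIO()
    with contextlib.redirect_stdout(out):
        exec(files[path], {})
    return out.getvalue()


# Hypothetical tool registry the loop dispatches to.
TOOLS = {"read_file": read_file, "write_file": write_file, "run_file": run_file}


def trim(messages: list, limit: int) -> list:
    """Context management: keep the task plus the newest messages (limit >= 2)."""
    if len(messages) <= limit:
        return list(messages)
    return messages[:1] + messages[-(limit - 1):]


def run_agent(model, task: str, max_steps: int = 10, context_limit: int = 3) -> str:
    """Alternate model decisions and tool calls until the model answers."""
    messages = [{"role": "user", "content": task}]
    for _ in range(max_steps):
        action = model(trim(messages, context_limit))
        if "answer" in action:
            return action["answer"]
        # Tool call: dispatch by name and feed the result back as context.
        result = TOOLS[action["tool"]](**action["args"])
        messages.append({"role": "tool", "name": action["tool"], "content": result})
    raise RuntimeError("step limit reached")


def scripted_model(context: list) -> dict:
    """Hypothetical stand-in for a model: read, fix, run, then report."""
    last = context[-1]
    if last["role"] == "user":
        return {"tool": "read_file", "args": {"path": "hello.py"}}
    if last["name"] == "read_file":
        fixed = last["content"].replace("helo", "hello")
        return {"tool": "write_file", "args": {"path": "hello.py", "content": fixed}}
    if last["name"] == "write_file":
        return {"tool": "run_file", "args": {"path": "hello.py"}}
    return {"answer": "Program now prints: " + last["content"].strip()}


answer = run_agent(scripted_model, "Fix the typo in hello.py")
print(answer)  # prints "Program now prints: hello"
```

The step limit keeps a confused model from looping forever, and running the edited file lets the agent check its own change before reporting back.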

JetBrains’ launch of Claude Agent is more than a product integration. It shows how Claude Code’s success can extend into open, multi-agent developer ecosystems. As JetBrains continues to expand its AI ecosystem, it is taking a leading role in defining the future of AI-powered software development.

“Developers will have the freedom to work with various agents, all seamlessly integrated into their IDE.”
Denis Shiryaev, Group Product Manager, JetBrains