Case study | Claude Platform

Jumpcut helps Hollywood find the next big script with Claude

Industry: Entertainment
Company size: Small
Product: Claude Platform
Location: North America

35,000+ hours saved in script reading time
200+ companies using ScriptSense

Jumpcut uses Claude 3 Opus to save Hollywood studios, agencies, and production companies hundreds of hours on script reviews. Its comprehensive reports help entertainment teams review more scripts and help more writers catch their big break.

Finding the right script

Each year, hundreds of thousands of screenplays compete for attention from creative executives, agents, managers, and talent. But meticulously analyzing a single script takes hours, so many decision makers prioritize projects from established writers. Most scripts go unread, which makes it harder for novel ideas from new writers to reach production.

Jumpcut offers a radically different approach using generative AI. Its founders have built a product, ScriptSense, to reduce the hours spent analyzing each script so entertainment teams can deeply consider a more diverse array of projects.

Teams upload scripts to ScriptSense, which produces comprehensive script coverage in seconds, spanning everything from scene summaries to character breakdowns to similar titles. To capture the rich story and unique subtext of each script, the Jumpcut team chose to power ScriptSense with Claude.

[Image: App screen from the Jumpcut platform]

“In storytelling, subtext matters. Other foundation models required significant prompt engineering and still weren’t able to capture the nuances of what made a script unique. Claude analyzes scripts more effectively and produces work that sounds more human, all with significantly less prompt work.”

- Kartik Hosanagar, Chairman and Founder of Jumpcut

Evaluating scripts in seconds

Over the course of a 100+ page screenplay, a reader will often encounter multiple storylines, flashbacks, and changing points of view. The story is woven together by lines of dialogue, scene and action descriptions, and transitions. Standard LLM summaries fall short of capturing the nuance and subtext in these documents, and it’s these small details that elevate an award-winning screenplay above the rest of the pack.

With ScriptSense, the Jumpcut team built a multi-step, agentic architecture to break a script down into its core components and understand the plot, character, and thematic devices that form the story.
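To give a sense of what a multi-step breakdown can look like, here is a minimal sketch, not Jumpcut’s actual design. It is a fixed prompt chain rather than a full agentic system: it splits a script into scenes, summarizes each one, then analyzes plot, characters, and themes in turn. The slugline rule, the prompts, and all names (split_scenes, build_coverage, Coverage, ask) are assumptions for illustration, and ask stands in for a call to a language model.

```python
import re
from dataclasses import dataclass
from typing import Callable

# Assumption: every scene opens with a slugline such as "INT. KITCHEN - NIGHT".
SLUGLINE = re.compile(r"^(?:INT\.|EXT\.)", re.MULTILINE)


@dataclass
class Coverage:
    """Hypothetical coverage report; the fields are illustrative."""
    scene_summaries: list[str]
    plot: str
    characters: str
    themes: str


def split_scenes(script: str) -> list[str]:
    """Cut the script at each slugline; text before the first one is dropped."""
    starts = [match.start() for match in SLUGLINE.finditer(script)]
    ends = starts[1:] + [len(script)]
    return [script[start:end].strip() for start, end in zip(starts, ends)]


def build_coverage(script: str, ask: Callable[[str], str]) -> Coverage:
    """Run the prompt chain. `ask` is a hypothetical prompt-to-text model call."""
    # Step 1: summarize each scene on its own so small details get attention.
    summaries = [
        ask(f"Summarize this scene, noting any subtext:\n{scene}")
        for scene in split_scenes(script)
    ]
    outline = "\n".join(f"{i}. {text}" for i, text in enumerate(summaries, 1))

    # Step 2: analyze plot and characters from the numbered scene outline.
    plot = ask(f"Describe the plot, including flashbacks:\n{outline}")
    characters = ask(f"Describe the characters and their motives:\n{outline}")

    # Step 3: infer themes from the results of step 2.
    themes = ask(f"Identify the themes:\n{plot}\n{characters}")
    return Coverage(summaries, plot, characters, themes)


def echo_model(prompt: str) -> str:
    """Offline stand-in for a model: returns the prompt's second line."""
    return prompt.splitlines()[1]


sample = "INT. KITCHEN - NIGHT\nAda waits.\n\nEXT. STREET - DAY\nAda runs.\n"
print(build_coverage(sample, echo_model).scene_summaries)
# ['INT. KITCHEN - NIGHT', 'EXT. STREET - DAY']
```

Keeping each step narrow means each prompt can be tested and tuned separately, and passing ask in as a parameter makes it easy to run the same subtasks against different models.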

[Image: App screen from the Jumpcut platform]

“We ran tests and evaluations across all major foundation models, which revealed that Claude performed best at the summarization and creative analysis subtasks involved in the multi-step script breakdown process. The end result was more context-rich results that help entertainment teams make informed decisions faster.”

- Dilip Rajan, Co-Founder and Head of Product of Jumpcut

In addition to providing high-quality, unbiased script coverage, ScriptSense breaks down silos across large teams by indexing all uploaded material and making it searchable in a centralized database. When a studio or agent needs to meet a very specific content mandate, they can search the thousands of scripts their teams have collected by details such as subgenre, setting, theme, character type, or storyline.
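One simple way to support this kind of search is a faceted inverted index, sketched here under the assumption that each script has already been tagged with attributes like subgenre and setting. This is an illustration rather than a description of how ScriptSense stores its data; the ScriptIndex class, the facet names, and the sample titles are all hypothetical.

```python
from collections import defaultdict


class ScriptIndex:
    """Hypothetical in-memory index from (facet, value) pairs to script titles."""

    def __init__(self) -> None:
        self._postings: dict[tuple[str, str], set[str]] = defaultdict(set)

    def add(self, title: str, facets: dict[str, list[str]]) -> None:
        """Record the title under every facet value, lowercased for matching."""
        for facet, values in facets.items():
            for value in values:
                self._postings[(facet, value.lower())].add(title)

    def search(self, **criteria: str) -> list[str]:
        """Return sorted titles matching all criteria (none if no criteria)."""
        matches = [
            self._postings.get((facet, value.lower()), set())
            for facet, value in criteria.items()
        ]
        return sorted(set.intersection(*matches)) if matches else []


# Assumption: titles and tags below are made up for illustration.
index = ScriptIndex()
index.add("Script A", {"subgenre": ["Heist"], "setting": ["Las Vegas"]})
index.add("Script B", {"subgenre": ["Heist", "Comedy"], "setting": ["Space"]})
index.add("Script C", {"subgenre": ["Horror"], "setting": ["Space"]})

print(index.search(subgenre="heist", setting="space"))  # ['Script B']
```

Each added criterion intersects one more set of titles, so a narrow mandate quickly reduces a large library to a short list.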

Results with Claude

After integrating Claude, Jumpcut observed a dramatic increase in both the quality of generated script coverage and reported user satisfaction. The coverage began to capture previously missed nuances in complex screenplays, such as certain types of humor or implied character motivations.

With higher-quality script coverage, Jumpcut closed several key enterprise deals. To date, users at 200+ companies rely on ScriptSense and have saved 35,000+ hours of script reading in the search for their next big hit. As a creative executive at a leading production company put it, “ScriptSense gives me a superpower: it helps me kiss all the toads to find the diamond in the rough.”

Even better, building Claude into ScriptSense was a smooth and straightforward process for Jumpcut. “The workbench in the Anthropic Console made it easy for the team to collaborate, iterate, and test the various prompts involved in the script breakdown process,” says Rajan. “The prompt engineering process was faster than with other LLMs that Jumpcut had previously tested—and the team found Claude to be more responsive to detailed instructions and easier to steer.”
