Case study | Claude Platform
Juno helps people with chronic illness find patterns in their symptoms with Claude
Juno is an AI health assistant for people living with chronic illness. People talk to it by voice or text about how they’re feeling each day, and it draws on the medical history and biometrics they bring in to turn those conversations into symptom patterns and doctor-ready summaries. Its voice and text agents run on Claude. The product took shape during Y Combinator’s Spring 2026 batch, when a two-person team had to ship fast.
With Claude, Juno:
- Increased next-day retention by 10% across 4,000 users after using Claude’s large context window to process its onboarding flow.
- Lifted first-conversation conversion by 3-4% after moving from Claude Sonnet to Claude Opus.
- Built automatic symptom tracking with Claude Haiku that infers severity from how users describe their day.
- Created voice and text agents with access to roughly 50 tools, for tasks like medication tracking and calendar management.
- Onboarded more than 100,000 patients since launching in October, with the app built and maintained by a two-person team using Claude Code.
The challenge
Building for a community many tools overlook
Apps built for people with chronic illness are often thin and fragmented, aimed at what many treat as a niche. “A lot of people treat this as a minority community, when in fact one in three adults live with a chronic condition,” said Marshall Gould, co-founder and CEO of Juno.
People with chronic illness often manage several symptoms a day, many of them correlated with environmental factors. Finding what drives a flare-up means tracking everything, and most people won’t keep a manual log. They also tend to be less than fully candid with the professionals meant to help them, leaving out what feels embarrassing or beside the point. The people with the most to gain from pattern detection are often the least likely to produce the data that makes it possible.
Gould and his co-founder both live with chronic conditions, and while earning a master’s in genomic medicine at Oxford, Gould researched how people with chronic illness use social media. “When people think about chronic illness, they think about someone looking obviously ill,” he said. “The reality is many people with a chronic condition look fine on the outside, but it’s just a mask for trying to live a normal life.”

The solution
Reading symptoms in how people talk
To pick a model, Juno’s founders ran a head-to-head usability test with 100 people living with chronic illness. Each user asked a real health question, like describing a symptom and asking what to do, then scored how useful each model’s answer was. Claude Opus scored highest of the models they tried. Early on, the team relied on a fine-tuned model, but found that prompting Claude and moving to each newer release gave better results than fine-tuning. They shifted to a system prompt and refined it over three to four months, to roughly 4,000 lines, until it performed consistently well for their users.
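
A head-to-head test like this comes down to collecting one score per user per model and comparing the averages. The sketch below is a minimal illustration, not Juno’s actual analysis: the 1 to 5 scale, the `rank_models` helper, the user and model labels, and the sample scores are all hypothetical.

```python
from collections import defaultdict
from statistics import mean


def rank_models(ratings: list[tuple[str, str, int]]) -> list[tuple[str, float]]:
    """Hypothetical helper: rank models by mean usefulness score, best first."""
    by_model: dict[str, list[int]] = defaultdict(list)
    for _user, model, score in ratings:
        by_model[model].append(score)
    averages = [(model, mean(scores)) for model, scores in by_model.items()]
    return sorted(averages, key=lambda pair: pair[1], reverse=True)


# Made-up (user, model, score) rows on an assumed 1 to 5 scale.
ratings = [
    ("u1", "model_a", 4), ("u1", "model_b", 5),
    ("u2", "model_a", 3), ("u2", "model_b", 4),
    ("u3", "model_a", 5), ("u3", "model_b", 4),
]
ranking = rank_models(ratings)
print(ranking[0][0])  # model_b
```

Because every user scores every model, a harsh or generous rater shifts all the averages together and does not favor one model.
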
The product runs on a mix of Claude models, each doing a different job. Claude Sonnet carries the everyday conversation, the daily check-ins where someone describes how they’re feeling. Claude Opus takes the tool calls where accuracy matters most, drawing on the roughly 50 tools the voice and text agents share: a user can tell Juno they have taken their morning medications and have it update the log, ask what they have missed, or, on a low-energy day, have it reshape the calendar around the most important tasks and push the rest to later in the week.
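
One way to picture that split is a small router plus a single tool registry that the voice and text agents both call into. This is a minimal sketch under assumptions: the tool names, their parameters, the `State` fields, and the model labels are hypothetical, and no real model call is made.

```python
from dataclasses import dataclass, field


@dataclass
class State:
    """Hypothetical per-user state that the tools read and update."""
    schedule: dict[str, list[str]]   # time slot -> medications due
    tasks: list[tuple[str, int]]     # (task, priority), where 1 is most important
    taken: set[tuple[str, str]] = field(default_factory=set)  # (slot, medication)


def log_medications(state: State, slot: str) -> list[str]:
    """Mark every medication in a slot as taken."""
    state.taken.update((slot, med) for med in state.schedule[slot])
    return list(state.schedule[slot])


def missed_medications(state: State, slots: list[str]) -> list[str]:
    """List medications due in the given slots that were never logged."""
    return [med for slot in slots for med in state.schedule[slot]
            if (slot, med) not in state.taken]


def reshape_day(state: State, keep: int) -> dict[str, list[str]]:
    """Keep the top-priority tasks for today and defer the rest."""
    ranked = [name for name, _ in sorted(state.tasks, key=lambda task: task[1])]
    return {"today": ranked[:keep], "later": ranked[keep:]}


# One registry shared by the voice and text agents (tool names are assumed).
TOOLS = {tool.__name__: tool
         for tool in (log_medications, missed_medications, reshape_day)}


def choose_model(needs_tool: bool) -> str:
    """Return an illustrative label, not a real model ID."""
    return "opus" if needs_tool else "sonnet"


def dispatch(state: State, name: str, args: dict):
    """Run a tool the model asked for, rejecting names outside the registry."""
    if name not in TOOLS:
        raise ValueError(f"unknown tool: {name}")
    return TOOLS[name](state, **args)


state = State(
    schedule={"morning": ["med_a", "med_b"], "noon": ["med_c"]},
    tasks=[("laundry", 3), ("doctor call", 1), ("groceries", 2)],
)
dispatch(state, "log_medications", {"slot": "morning"})
missed = dispatch(state, "missed_medications", {"slots": ["morning", "noon"]})
print(missed)  # ['med_c']
```

Tracking doses by slot and medication together keeps a morning dose from hiding a missed evening dose of the same drug.
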
The agents work from the health data each person chooses to share. Users upload their medical history, records, diagnoses, and medications directly into Juno, and the app pulls in data from connected devices and wearables where available. A newly available Gmail connection lets users import the test results and referral letters buried in their inboxes, and direct integrations with health systems’ electronic records are in development.
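
Data from uploads, wearables, and email could be merged into one timeline, limited to what the person agreed to share. A minimal sketch of that merge follows, assuming a hypothetical `Record` shape, hypothetical source labels, and a simple rule that treats records with the same day, kind, and text as duplicates. The sample records are made up.

```python
from dataclasses import dataclass
from datetime import date


@dataclass(frozen=True)
class Record:
    """Hypothetical normalized health record."""
    source: str  # assumed labels: "upload", "wearable", "email"
    day: date
    kind: str
    text: str


def build_timeline(records: list[Record], shared: set[str]) -> list[Record]:
    """Keep only shared sources, sort by day, and drop duplicate entries."""
    seen: set[tuple[date, str, str]] = set()
    timeline = []
    for record in sorted(records, key=lambda r: (r.day, r.source)):
        if record.source not in shared:
            continue  # the user has not shared this source
        key = (record.day, record.kind, record.text.strip().lower())
        if key not in seen:
            seen.add(key)
            timeline.append(record)
    return timeline


records = [
    Record("upload", date(2025, 3, 2), "lab", "Blood panel"),
    Record("email", date(2025, 3, 2), "lab", "blood panel "),
    Record("wearable", date(2025, 3, 1), "sleep", "5h 40m"),
    Record("upload", date(2025, 1, 15), "diagnosis", "Example diagnosis"),
]
timeline = build_timeline(records, shared={"upload", "email"})
print([record.kind for record in timeline])  # ['diagnosis', 'lab']
```

The sharing check runs before deduplication, so an unshared record can never displace a shared copy of the same result.
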
Underneath each conversation, Claude Haiku reads the transcript and extracts symptoms and patterns, scoring them on Juno’s own severity scale. Someone who mentions their head hurts and wonders whether it’s the coffee gets a headache logged with the time and a likely trigger, no form required. Logging a symptom as a five out of ten, with the time and a probable cause, is the kind of structured chore patients tend to abandon. Juno reads it from the conversation instead, learning each person’s baseline way of speaking and inferring how bad a day is from the words they use.
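
Juno’s severity scale isn’t described in detail, so the sketch below swaps in a plain z-score to show the idea of scoring against a personal baseline. It assumes the extraction model returns JSON with hypothetical `symptom`, `time`, `trigger`, and `intensity` fields, where `intensity` is a 0 to 100 rating of how strong the wording was. The constants and sample values are illustrative only.

```python
import json
from statistics import mean, pstdev


def personal_severity(intensity: int, history: list[int]) -> int:
    """Map wording intensity to 0-10 relative to this person's usual wording."""
    if len(history) < 3:
        return round(intensity / 10)    # too little history: use the raw rating
    spread = max(pstdev(history), 5.0)  # assumed floor avoids dividing by zero
    z = (intensity - mean(history)) / spread
    return max(0, min(10, round(5 + 2 * z)))  # a typical day lands on 5


def to_log_entry(model_reply: str, history: list[int]) -> dict:
    """Turn the model's JSON (assumed schema) into a structured log entry."""
    data = json.loads(model_reply)
    return {
        "symptom": data["symptom"],
        "time": data["time"],
        "trigger": data.get("trigger"),  # None when no cause was mentioned
        "severity": personal_severity(data["intensity"], history),
    }


# Stand-in for an extraction result; no model is called here.
reply = '{"symptom": "headache", "time": "09:30", "trigger": "coffee", "intensity": 30}'
understated = to_log_entry(reply, history=[10, 20, 30])
typical = to_log_entry(reply, history=[20, 30, 40])
print(understated["severity"], typical["severity"])  # 7 5
```

In this sketch, the same words score higher for someone who usually plays symptoms down.
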
The tone is a deliberate choice, too. Because Juno stays non-judgmental, people tell it things they might hold back in a live conversation, surfacing patterns a clinical intake might miss. The same closeness creates a risk, though. A model that agrees with whatever a user says can keep people coming back while quietly harming them. “It creates a cascade that’s almost limitless,” Gould explained.
Juno’s prompts draw on motivational theory, guiding people toward their own realizations rather than naming what’s wrong. The prompts also rely on Gould’s Oxford research showing that people with chronic illness engage roughly eight times more with encouragement and small wins than with negative content. “Our aim isn’t to be the nicest chatbot in the world,” he said. “It’s to create something more actionable, to make people healthier.” Juno’s semantic analysis shows the pattern: mood often dips over the first few sessions, when Juno isn’t simply telling people what they want to hear, then climbs over time.
Building and testing the app as a team of two
The founders lean on Claude Code and Claude Cowork to move fast. “Being a team of two, you have to be extremely efficient,” Gould said. Cowork can take a task like building a pitch deck most of the way to done on its own, and for heavier work the team kicks off large batches of agents, sometimes around 100 at once, to work on a complex build in parallel.
The front end started in Claude Design, where the team wrote a design.md spec covering fonts, structure, and colors that Claude follows when generating new screens. “We like to give Claude some free rein to experiment with what would be good UX and UI,” Gould said, “and then, using our own taste, we make it better.” In practice, that means letting Claude draft ten layouts before they pick one and refine it by hand.
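
Running around 100 agents at once follows a familiar fan-out pattern: queue many independent tasks and cap how many are in flight. Here is a minimal sketch using a semaphore, where `run_agent` is a hypothetical stand-in for launching an agent and is not a Claude Code or Cowork API.

```python
import asyncio


async def run_agent(task: str) -> str:
    """Hypothetical stand-in: simulates an agent working on one task."""
    await asyncio.sleep(0.01)
    if not task:
        raise ValueError("empty task")
    return f"done: {task}"


async def run_batch(tasks: list[str], limit: int = 100) -> list:
    """Run every task with at most `limit` agents active at a time."""
    gate = asyncio.Semaphore(limit)

    async def guarded(task: str) -> str:
        async with gate:
            return await run_agent(task)

    # Exceptions are returned in place, so one failure does not abort the batch.
    return await asyncio.gather(*(guarded(task) for task in tasks),
                                return_exceptions=True)


tasks = [f"screen-{i}" for i in range(250)] + [""]
results = asyncio.run(run_batch(tasks))
failures = [result for result in results if isinstance(result, Exception)]
print(len(results), len(failures))  # 251 1
```

Results come back in the same order as the tasks, so a failed item can be matched to its input and retried.
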
Mobile testing is the hardest part for a two-person team, with a long list of devices and screen sizes to cover. Juno connects Claude Code through the Model Context Protocol (MCP) to mobile simulators that run in the cloud around the clock. When a bug appears, Claude Code reproduces it across devices, applies a fix, runs CI/CD checks with a Claude Code review, and confirms the fix before it ships.
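
That reproduce, fix, check, and confirm cycle can be sketched as a gated loop. The four callables below are hypothetical placeholders for the simulator, coding agent, CI/CD, and review steps rather than real MCP or Claude Code calls, and the three-attempt cap is an assumption.

```python
from typing import Callable


def fix_until_verified(
    devices: list[str],
    reproduces: Callable[[str], bool],       # hypothetical: run the bug on a simulator
    apply_fix: Callable[[list[str]], None],  # hypothetical: patch for failing devices
    ci_passes: Callable[[], bool],           # hypothetical: CI/CD checks
    review_passes: Callable[[], bool],       # hypothetical: code review
    max_attempts: int = 3,                   # assumed cap before escalating
) -> str:
    failing = [device for device in devices if reproduces(device)]
    if not failing:
        return "not reproduced"
    for _ in range(max_attempts):
        apply_fix(failing)
        if ci_passes() and review_passes():
            # Re-test every device so a regression elsewhere is also caught.
            failing = [device for device in devices if reproduces(device)]
            if not failing:
                return "ready to ship"
    return "needs human review"


# Toy scenario: each attempt repairs one of the two affected devices.
broken = {"small_phone", "tablet"}
status = fix_until_verified(
    devices=["small_phone", "large_phone", "tablet"],
    reproduces=lambda device: device in broken,
    apply_fix=lambda failing: broken.discard(failing[0]),
    ci_passes=lambda: True,
    review_passes=lambda: True,
)
print(status)  # ready to ship
```
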

The outcome
Higher usability, and users who stay
Since launching in October, Juno has grown to more than 100,000 users, and the founders run five to ten user calls a day to shape what comes next. Half of its users manage more than three conditions at once.
Moving from Claude Sonnet to Claude Opus lifted first-conversation conversion by 3 to 4%, as new users reached a moment of value sooner. The same move helped retention: once Opus’s large context window could take in Juno’s full onboarding, about 50 slides of personal history, in one pass, next-day retention rose by 10%.
A generalist app can only stretch so far. “The more that you do, the less useful the app becomes,” Gould said. That is why Juno is moving toward generative UI that reshapes itself per condition: a period-tracking section for endometriosis, or live blood pressure tied to energy for postural orthostatic tachycardia syndrome (POTS).
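
One common way to keep generative UI predictable is to let a model propose sections and have the app accept only those from a known catalog. The sketch below shows that allowlist approach as an assumption, not as Juno’s design, and the section names, condition keys, and sample proposal are hypothetical.

```python
# Hypothetical catalog: section -> conditions it applies to (empty means everyone).
CATALOG: dict[str, set[str]] = {
    "daily_check_in": set(),
    "period_tracking": {"endometriosis"},
    "blood_pressure_vs_energy": {"pots"},
}


def build_layout(proposed: list[str], conditions: set[str]) -> list[str]:
    """Keep proposed sections that exist and fit the user's conditions."""
    layout = ["daily_check_in"]  # assumed to always come first
    for section in proposed:
        if section not in CATALOG or section in layout:
            continue  # skip unknown and repeated sections
        applies_to = CATALOG[section]
        if not applies_to or applies_to & conditions:
            layout.append(section)
    return layout


# Stand-in for a model's proposal, including one section the app cannot render.
proposal = ["blood_pressure_vs_energy", "period_tracking", "unknown_widget"]
layout = build_layout(proposal, conditions={"pots"})
print(layout)  # ['daily_check_in', 'blood_pressure_vs_energy']
```

The model decides ordering and emphasis, while the catalog ensures each screen is built from components the app already knows how to render.
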
The larger goal is diagnosis. “The one thing every person with a chronic illness has in common is that they were once undiagnosed,” Gould said. By Juno’s own figures, getting that diagnosis in the U.S. is often slow and expensive, on the order of $30,000 per patient. For rare conditions, the path is longest: studies have found it takes an average of 7.6 years in the U.S. to reach a correct diagnosis, with visits to as many as eight physicians and two to three misdiagnoses along the way. Juno wants to shorten that path by structuring a long medical history, lab results, and daily conversation into a single page a doctor can read. “We want to take the average time to diagnosis from 7.6 years down to just a couple of months,” Gould said, “if not days.”
