Case study | Claude Platform

Kai delivers preemptive exposure management with Claude

Industry: Cybersecurity
Company size: Startup
Product: Claude Platform
Partner: AWS
Location: North America

99.5% of 2.5 million software composition analysis findings eliminated as false positives, with true findings auto-remediated

Investigated and triaged 250 million vulnerabilities surfaced by enterprise scanners in 20 hours, eliminating 83% as benign and triggering auto-remediation for the exploitable findings

AI has made attackers fast: the window between a vulnerability’s discovery and its exploitation has shrunk from weeks to hours, and sometimes minutes. Defenders, meanwhile, face more findings than any human team can investigate. Kai is a cybersecurity company with an AI-native platform for autonomous defense. Using Claude as the analysis layer, the platform autonomously investigates, triages, and remediates security findings across application, enterprise, and infrastructure security.

With Claude, Kai:

  • Investigated and triaged 250 million vulnerabilities surfaced by enterprise scanners in 20 hours, eliminating 83% as benign and triggering auto-remediation for the exploitable findings
  • Eliminated 99.5% of false positives across 2.5 million findings from Software Composition Analysis (SCA) of 5,000 container images within one hour, saving 3 million hours annually
  • Reduced zero-day and supply-chain attack response from days or weeks to a few minutes, with all affected assets identified, mitigation steps generated, and threat hunting launched autonomously

The challenge

A human-led process built for a threat environment that no longer exists

Inside a large enterprise, security scanners never stop producing findings, and every finding waits on a human security team to investigate it. “A skilled security analyst can thoroughly investigate 10 to 20 vulnerabilities per day,” said Damiano Bolzoni, Kai’s co-founder and CTO. “Our customers were sitting on millions of findings.” AI-enabled attackers are moving faster than human defenders can resolve their backlog, creating an exploitable time gap that is structurally impossible to close with human-led workflows alone.
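A back-of-the-envelope calculation shows the size of that gap. The rates of 10 and 20 findings per day come from Bolzoni’s quote; the backlog of 1 million findings and the 250-day working year are illustrative assumptions.

```python
import math


def analyst_days(findings: int, per_day: int) -> int:
    """Analyst-days needed to investigate every finding once."""
    return math.ceil(findings / per_day)


BACKLOG = 1_000_000      # assumption: a low stand-in for "millions of findings"
WORKDAYS_PER_YEAR = 250  # assumption: a typical working year

for rate in (10, 20):    # per-analyst daily rates from the quote
    days = analyst_days(BACKLOG, rate)
    years = days / WORKDAYS_PER_YEAR
    print(f"{rate}/day: {days:,} analyst-days, {years:,.0f} analyst-years")
```

Under those assumptions the backlog takes 200 to 400 analyst-years to clear, before counting any new findings that arrive in the meantime.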

The industry’s answer to that backlog is Continuous Threat Exposure Management, or CTEM, a process of identifying, prioritizing, validating, and remediating exposures. CTEM was designed to close the gap, but it assumes humans carry out the work, so every phase that depends on human investigation or coordination becomes a bottleneck. A vulnerability stays exploitable for as long as the cycle is stalled, and a process measured in weeks never catches up to attackers who move in hours.
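A minimal sketch of the bottleneck, assuming the four phases run one after another. Every duration here, including the six-hour time to exploit, is a hypothetical value chosen for illustration, not a measurement.

```python
def exploitable_gap(phase_hours: dict, time_to_exploit: float) -> float:
    """Hours between an exploit becoming available and the fix landing."""
    # Assumption: phases are sequential, so their durations add up.
    return max(0.0, sum(phase_hours.values()) - time_to_exploit)


TIME_TO_EXPLOIT = 6.0  # hypothetical: attackers who move in hours

# Hypothetical durations in hours; the human-led cycle totals two weeks.
human_led = {"identify": 24.0, "prioritize": 48.0, "validate": 72.0, "remediate": 192.0}
partly_automated = {**human_led, "identify": 0.5, "prioritize": 0.5}
fully_automated = {phase: 0.5 for phase in human_led}

for name, cycle in [("human-led", human_led),
                    ("partly automated", partly_automated),
                    ("fully automated", fully_automated)]:
    print(f"{name}: {exploitable_gap(cycle, TIME_TO_EXPLOIT):.0f} hours exposed")
```

With these inputs, automating only the first two phases trims the gap from 330 to 259 hours; it reaches zero only when no slow phase remains.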

Kai’s goal was to run every phase of that cycle autonomously, as fast as attackers move and as accurately as a senior analyst. The obstacle was distilling intelligence from unstructured data at scale. That intelligence informs how inputs are selected and enriched, how context is gathered and applied across millions of findings, and how outputs translate directly into remediation plans and mitigating detection rules. Kai needed a model that could produce analyst-grade intelligence from that data, across millions of signals, without sacrificing the accuracy that makes the output actionable.

The solution

Selecting Claude as the analysis layer

Kai’s founding bet was that defending against AI-enabled attacks required collapsing and replacing the fragmented stack of security tools rather than adding AI on top of it. “When the foundation is fragmented, AI makes fragments faster,” Bolzoni explained. “It does not close the gaps between them.”

Many security platforms carry the weight of architecture decisions made before the AI era. “For us, there was no before,” Bolzoni said. “Kai was conceived and built at a moment when Claude and frontier models already existed.”

That put the weight on model selection. At Kai’s scale, a single model error does not stay contained; it propagates through the pipeline, leaving a real vulnerability unremediated or an asset misattributed. The bar, Bolzoni added, was commercial as much as technical: “The CISOs we spoke with were not going to act autonomously on findings from a system that could not function at the level of their best analysts.”
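A short sketch shows how small error rates compound at this volume. It assumes three model-driven stages that fail independently, each at a hypothetical 0.1% rate; neither figure describes Kai’s pipeline. The 2.5 million findings come from the SCA run in this case study.

```python
import math


def pipeline_error_rate(stage_rates: list) -> float:
    """Probability that at least one stage mishandles a finding."""
    # Assumption: stage errors are independent and never corrected downstream.
    return 1.0 - math.prod(1.0 - rate for rate in stage_rates)


FINDINGS = 2_500_000
stage_rates = [0.001, 0.001, 0.001]  # hypothetical per-stage error rates

combined = pipeline_error_rate(stage_rates)
print(f"combined rate: {combined:.4%}")
print(f"findings affected: {FINDINGS * combined:,.0f}")
```

Under those assumptions, stages that are each 99.9% accurate still mishandle roughly 7,500 findings.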

To find the right model, the team ran side-by-side tests against representative CTEM tasks, measuring extraction accuracy, schema compliance, hallucination rate, latency, cost, and how much human cleanup each result required. “What stood out about Claude was its consistency,” Bolzoni said. “The combination of analysis, depth, and instruction-following held up across the volume and variety of inputs our customers bring to the platform every day.”
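One way such a comparison could be scored is sketched here. The six metrics are the ones the team measured, but their definitions, the schema, and the sample records are all assumptions. In particular, the sketch counts any value absent from the source text as a hallucination and uses a count of field fixes as a proxy for human cleanup.

```python
from dataclasses import dataclass
from statistics import mean

SCHEMA = {"vuln_id", "package", "version"}  # hypothetical extraction schema


@dataclass
class Trial:
    source: str       # raw text given to the model
    expected: dict    # analyst-labeled answer
    output: dict      # fields the model extracted
    latency_s: float
    cost_usd: float


def score(trials: list) -> dict:
    """Aggregate one model's results over a set of representative tasks."""
    correct = labeled = invented = emitted = compliant = fixes = 0
    for t in trials:
        matches = sum(t.output.get(k) == v for k, v in t.expected.items())
        correct += matches
        labeled += len(t.expected)
        compliant += set(t.output) == SCHEMA
        # Assumption: a value not found in the source counts as hallucinated.
        invented += sum(v not in t.source for v in t.output.values())
        emitted += len(t.output)
        # Assumption: cleanup = wrong or missing fields plus extra fields.
        fixes += len(t.expected) - matches + len(set(t.output) - set(t.expected))
    return {
        "accuracy": correct / labeled,
        "schema_compliance": compliant / len(trials),
        "hallucination_rate": invented / emitted,
        "latency_s": mean(t.latency_s for t in trials),
        "cost_usd": sum(t.cost_usd for t in trials),
        "fixes_per_result": fixes / len(trials),
    }


# Hypothetical trials: the second output invents a version number.
trials = [
    Trial("VULN-1 affects libfoo 1.2",
          {"vuln_id": "VULN-1", "package": "libfoo", "version": "1.2"},
          {"vuln_id": "VULN-1", "package": "libfoo", "version": "1.2"}, 1.0, 0.01),
    Trial("VULN-2 affects libbar 3.0",
          {"vuln_id": "VULN-2", "package": "libbar", "version": "3.0"},
          {"vuln_id": "VULN-2", "package": "libbar", "version": "3.1"}, 2.0, 0.01),
]
print(score(trials))
```

Running the same labeled tasks through each candidate model keeps the resulting scores comparable.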

Trust shaped the access path as much as the model choice. Kai builds for Fortune 500 and Global 2000 enterprises, and the vulnerability data, asset metadata, and environment context those customers put into the platform come with hard requirements about where it goes and who can access it. “For a security platform handling sensitive data at the scale Kai handles it, the access path to the model is not an implementation detail,” Bolzoni noted. “It is a security decision in its own right.” Kai’s decision was Amazon Bedrock.

“Bedrock gave us the access controls, monitoring, and compliance framework that made autonomous execution at enterprise scale something our customers could approve, not just evaluate,” Bolzoni said. The setup paid off in the evaluation itself: with identity, access control, and logging patterns already in place, the team spent its time testing model quality against real workflows rather than working through procurement and security setup. Consolidation mattered too. “Using fewer vendors means leaner infrastructure and tighter control over how customer data is handled,” he added.
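A minimal sketch of a controlled access path, not Kai’s integration. The request and response shapes follow the Bedrock Converse API; the model allowlist, the audit record, the placeholder model ID, and the stub client are hypothetical additions so the example runs without AWS credentials.

```python
import hashlib
import json
import logging

audit = logging.getLogger("model_audit")
ALLOWED_MODELS = {"example-model-id"}  # hypothetical placeholder, not a real ID


def analyze(client, model_id: str, caller: str, finding: str) -> str:
    """Send one finding to an approved model and record who asked."""
    if model_id not in ALLOWED_MODELS:
        raise PermissionError(f"model not approved: {model_id}")
    # Log a digest instead of the text so customer data stays out of the log.
    digest = hashlib.sha256(finding.encode("utf-8")).hexdigest()
    audit.info(json.dumps({"caller": caller, "model": model_id, "sha256": digest}))
    response = client.converse(
        modelId=model_id,
        messages=[{"role": "user", "content": [{"text": finding}]}],
        inferenceConfig={"maxTokens": 1024},
    )
    blocks = response["output"]["message"]["content"]
    return "".join(block["text"] for block in blocks if "text" in block)


class StubClient:
    """Hypothetical offline stand-in that returns a Converse-shaped response."""

    def converse(self, **request):
        return {"output": {"message": {"content": [{"text": "stub analysis"}]}}}


print(analyze(StubClient(), "example-model-id", "triage-agent", "VULN-1 on web-1"))
```

Against real AWS, the stub would be replaced by boto3.client("bedrock-runtime"), with IAM policies deciding which identities may invoke which models.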

An AI-native platform for autonomous defense

Kai built an AI-native platform to run the entire exposure management cycle. The platform autonomously pulls from scanners, logs, asset inventories, and threat feeds, and multiple investigative agents correlate that data, separating true exposures from noise. Kai then scores severity in the context of the environment, assessing network reachability, vulnerability chaining, and real-world exploitability so the issues that matter surface first. Validated exposures get remediation plans routed to the responsible owner, with ticketing and verification built into the pipeline.
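The scoring step can be illustrated with a simple multiplier model. The three context factors are the ones named above; the weights, the 0 to 10 scale, and the sample findings are hypothetical and do not represent Kai’s scoring method.

```python
from dataclasses import dataclass


@dataclass
class Finding:
    name: str
    base_severity: float  # scanner-reported severity, assumed 0 to 10
    reachable: bool       # network reachability
    chainable: bool       # usable as a step in a vulnerability chain
    exploited: bool       # real-world exploitability


def contextual_score(f: Finding) -> float:
    """Adjust base severity using environment context (hypothetical weights)."""
    score = f.base_severity
    if not f.reachable:
        score *= 0.25
    if f.chainable:
        score *= 1.25
    if f.exploited:
        score *= 1.5
    return min(score, 10.0)  # keep the result on the original scale


# Hypothetical findings.
findings = [
    Finding("A", 9.8, reachable=False, chainable=False, exploited=False),
    Finding("B", 6.0, reachable=True, chainable=False, exploited=True),
    Finding("C", 6.0, reachable=True, chainable=True, exploited=False),
]
ranked = sorted(findings, key=contextual_score, reverse=True)
print([f.name for f in ranked])  # ['B', 'C', 'A']
```

The finding with the highest scanner severity drops to last place because nothing can reach it, while a moderate one under active exploitation surfaces first.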

At the core of the architecture is a harness: a layer of deterministic algorithms that ingests, cleanses, deduplicates, validates, and chunks raw security data before any of it reaches the model. Claude then analyzes inconsistent findings and extracts insights from unstructured data. Kai routes that work across Claude Sonnet and Opus models, applying the one best suited to each task. “We implemented Claude, and LLMs in general, as a fully autonomous system rather than as a chatbot,” Bolzoni said. “That allowed us to use LLMs in sensitive and complex workflows while keeping control, auditability, and reliability.”
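The harness pattern can be sketched in a few deterministic steps. The field names, the validation rule, and the routing rule (chunks with conflicting severities go to Opus, the rest to Sonnet) are assumptions for illustration; the case study does not say how Kai assigns tasks to models.

```python
from collections import defaultdict

FIELDS = ("asset", "vuln_id", "severity")  # hypothetical record schema


def prepare(raw: list, chunk_size: int):
    """Cleanse, validate, deduplicate, and chunk raw scanner records."""
    groups = defaultdict(set)
    rejected = []
    for record in raw:
        # Cleanse: normalize whitespace and case.
        asset, vuln, severity = (
            str(record.get(f) or "").strip().lower() for f in FIELDS
        )
        # Validate: keep incomplete records aside so they remain auditable.
        if not (asset and vuln and severity):
            rejected.append(record)
            continue
        # Deduplicate: one entry per asset and vulnerability pair.
        groups[(asset, vuln)].add(severity)
    items = [
        {"asset": a, "vuln_id": v, "severities": sorted(s)}
        for (a, v), s in sorted(groups.items())
    ]
    chunks = [items[i:i + chunk_size] for i in range(0, len(items), chunk_size)]
    return chunks, rejected


def route(chunk: list) -> str:
    """Hypothetical rule: conflicting scanner reports go to Opus."""
    conflicting = any(len(item["severities"]) > 1 for item in chunk)
    return "opus" if conflicting else "sonnet"


# Hypothetical input: one duplicate, one conflict, one incomplete record.
raw = [
    {"asset": "web-1", "vuln_id": "VULN-1", "severity": "high"},
    {"asset": " WEB-1", "vuln_id": "vuln-1", "severity": "High"},
    {"asset": "db-1", "vuln_id": "VULN-2", "severity": "low"},
    {"asset": "db-1", "vuln_id": "VULN-2", "severity": "critical"},
    {"vuln_id": "VULN-3", "severity": "high"},
]
chunks, rejected = prepare(raw, chunk_size=1)
print([route(c) for c in chunks], len(rejected))  # ['opus', 'sonnet'] 1
```

Because these steps are deterministic, the same raw input always yields the same chunks, which makes the model’s input reproducible for an audit.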

“Amazon Bedrock gave us the access controls, monitoring, and compliance framework.”
Damiano Bolzoni, Co-founder and CTO, Kai

The outcome

Preemptive exposure management

For one Global 1000 company, Kai processed 2.5 million Software Composition Analysis (SCA) findings from 5,000 container images in under an hour, eliminating 99.5% as false positives. The triage work Kai absorbed saved roughly 3 million engineering and security hours annually. When threat intelligence identified a new supply-chain attack, Kai delivered a remediation within minutes.
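The reported figures imply a residual workload and a processing rate, worked out here for the SCA run and for the 250 million scanner findings cited in the summary. The sketch assumes a steady average rate and treats “under an hour” as exactly one hour, so the SCA rate is a lower bound.

```python
def remaining(total: int, eliminated_pct: float) -> int:
    """Findings left after triage removes the given percentage."""
    return round(total * (100 - eliminated_pct) / 100)


def per_second(total: int, hours: float) -> float:
    """Average throughput, assuming a steady rate over the whole run."""
    return total / (hours * 3600)


# (total findings, percent eliminated, hours), as reported in the case study.
runs = {
    "SCA": (2_500_000, 99.5, 1),  # assumption: "under an hour" taken as 1 hour
    "enterprise scanners": (250_000_000, 83, 20),
}
for name, (total, pct, hours) in runs.items():
    print(f"{name}: {remaining(total, pct):,} left, {per_second(total, hours):,.0f}/s")
```

That leaves 12,500 SCA findings at about 694 per second or faster, and 42.5 million scanner findings at about 3,472 per second.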

Remediation is where Kai’s ability to preempt attacks becomes concrete for engineers. For validated findings, Kai automatically generates the least invasive fix, resolving dependencies upstream and downstream so that the fix does not introduce a breaking change. “Engineers do not receive a vulnerability report and a problem to solve,” Bolzoni said. “For AppSec findings, they receive commit-ready fixes with the dependency analysis already done. What remained was the work that actually requires human judgment.”
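A minimal sketch of that dependency check, assuming “least invasive” means the lowest patched version that every dependent accepts and that needs no other package upgraded. The package names, versions, and ranges are hypothetical, and this is not Kai’s resolver.

```python
from typing import Optional


def in_range(version: tuple, bounds: tuple) -> bool:
    """True if low <= version < high, with versions as integer tuples."""
    low, high = bounds
    return low <= version < high


def least_invasive_fix(first_fixed: tuple, releases: dict,
                       dependent_ranges: list, installed: dict) -> Optional[tuple]:
    """Lowest patched release compatible in both directions, else None."""
    # Assumption: every release from first_fixed onward contains the patch.
    for version in sorted(v for v in releases if v >= first_fixed):
        # Downstream: every package that depends on this one must accept it.
        if not all(in_range(version, r) for r in dependent_ranges):
            continue
        # Upstream: its own requirements must match what is already installed.
        needs = releases[version]
        if all(dep in installed and in_range(installed[dep], r)
               for dep, r in needs.items()):
            return version
    return None  # no safe upgrade: escalate to an engineer


# Hypothetical releases of a vulnerable package and what each one requires.
releases = {
    (1, 4, 0): {"libbar": ((2, 0, 0), (3, 0, 0))},
    (1, 4, 2): {"libbar": ((2, 5, 0), (3, 0, 0))},
    (1, 5, 0): {"libbar": ((2, 0, 0), (3, 0, 0))},
    (2, 0, 0): {"libbar": ((2, 0, 0), (3, 0, 0))},
}
dependents = [((1, 0, 0), (2, 0, 0))]  # the application accepts 1.x only
installed = {"libbar": (2, 1, 0)}

print(least_invasive_fix((1, 4, 2), releases, dependents, installed))  # (1, 5, 0)
```

Version 1.4.2 is patched but would force a libbar upgrade, so the sketch picks 1.5.0. When no release passes both checks, it returns None and leaves the decision to an engineer.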

Looking ahead

Kai’s architecture is designed so that as frontier models advance, its capabilities advance with them. “Kai’s roadmap expands autonomous defense beyond the CTEM cycle, into domains where the intelligence Kai has already built creates a direct path to deeper, more specialized coverage,” said Galina Antova, co-founder and CEO. “Frontier model advances are accelerating what is possible faster than we anticipated when we started building.”

“What stood out about Claude was its consistency. The combination of analysis, depth, and instruction-following held up.”
Damiano Bolzoni, Co-founder and CTO, Kai