Case study | Claude Code

How a philanthropy veteran built an AI fundraising tool for nonprofits with Claude Code

Industry: Beneficial Deployments
Company size: Small
Location: North America

328 nonprofits on the platform within months of beta launch

Prototype approach raised $100,000 in year one: 8 grants from mostly cold outreach for co-founder’s nonprofit

The first challenge for a small nonprofit raising money is figuring out which funders to approach. The tools that exist are often expensive and blunt, returning thousands of potential matches that a small team has no capacity to evaluate. Kindora, co-founded by Justin Steele, uses Claude to build AI-powered prospecting that evaluates funder fit the way a program officer would, filtering thousands of matches down to the few worth pursuing. Kindora’s MCP connector lets nonprofits access its prospecting tools directly within Claude.

With Claude, Kindora:

  • Attracted 328 nonprofits within months of beta launch
  • 2x in monthly signup growth from January through March 2026
  • Moved from working prototype to launched beta in weeks after adopting Claude Code, pushing 10x the code output
  • Grew out of a prospecting approach that raised $100,000 for co-founder Steele’s own nonprofit, landing eight grants through mostly cold outreach

The challenge

Small nonprofits can’t find the right funders

Steele spent a decade at a major tech company leading one of its largest philanthropy teams, overseeing nearly $700M in total giving across the Americas. He knows the funder side of the equation well: program officers have specific priorities, and as Steele described it, they only “want to talk to you if you’re in my area of interest.” Broad outreach rarely leads anywhere.

In 2024, when Steele co-founded Outdoorithm Collective, a nonprofit connecting urban families with nature experiences, he found himself on the other side of the table, with $30,000 in the bank that was dwindling fast and hundreds of families waiting to go on trips. He went looking for prospecting tools and found them either prohibitively expensive or unhelpful. One platform, which cost him $4,000, returned 3,000 matches with no meaningful filtering. “Structuring unstructured information is AI’s superpower,” Steele said. “How are you not using these models to make these matches?”

The solution

From personal script to product with Claude Code

Steele decided to build his own solution. Using Claude Sonnet to write the code, he built a Python prototype that eliminated 90% of the 3,000 funder matches as poor fits and ultimately narrowed the list to about 75 worth pursuing. He and Sally, his wife and the nonprofit’s co-founder, applied to every one. In the first year they landed eight grants totaling $100,000, most through cold outreach, which funded the trips families were already waiting for.
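
A minimal sketch of a filter that narrows a long list of funder matches (drop poor fits, then rank what remains and cap the list) might look like the following. It is not Steele’s prototype: the `Funder` record, the function names, the 0.5 threshold, and the sample funders are all hypothetical, and a simple word-overlap score stands in for whatever fit judgment the real script made.

```python
from dataclasses import dataclass
from typing import Callable


@dataclass(frozen=True)
class Funder:
    """Hypothetical record; the fields are assumptions, not Kindora's schema."""
    name: str
    priorities: str  # unstructured text describing what the funder supports


def overlap_score(mission: str, funder: Funder) -> float:
    """Stand-in scorer: share of mission words found in the funder's priorities."""
    mission_words = set(mission.lower().split())
    if not mission_words:
        return 0.0
    funder_words = set(funder.priorities.lower().split())
    return len(mission_words & funder_words) / len(mission_words)


def shortlist(
    mission: str,
    funders: list[Funder],
    score: Callable[[str, Funder], float] = overlap_score,
    min_fit: float = 0.5,  # assumed threshold
    limit: int = 75,
) -> list[Funder]:
    scored = [(score(mission, f), f) for f in funders]
    # Stage 1: discard poor fits outright.
    viable = [(s, f) for s, f in scored if s >= min_fit]
    # Stage 2: rank the rest and keep only what a small team can pursue.
    viable.sort(key=lambda pair: pair[0], reverse=True)
    return [f for _, f in viable[:limit]]


# Made-up funders, for illustration only.
candidates = [
    Funder("Funder A", "urban nature parks"),
    Funder("Funder B", "medical research"),
    Funder("Funder C", "nature access for urban families"),
]
picks = shortlist("urban families nature", candidates)
print([f.name for f in picks])  # ['Funder C', 'Funder A']
```

Because the scorer is passed in as a parameter, the word-overlap stand-in could be swapped for a model call that reads a funder’s priorities, without changing the filtering logic.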

The prospecting approach worked well enough that other nonprofit leaders started asking Steele to run matches for them. He realized this could be a product for the thousands of small and mid-sized nonprofits that can’t afford enterprise prospecting tools or the staff to run them.

Steele and his co-founder Karibu Nyaggah, a business school classmate he has known for 25 years, started building Kindora in April 2025. They hired a developer to help move the prototype toward a real product. In July 2025, Steele tried Claude Code, and the pace changed.

“It just changed everything,” Steele said. “We pushed 10 times more code than before, with fewer errors.” Kindora launched its beta in August, and 50 nonprofits signed up in the first week. By the end of the beta period that fall, 200 had joined the platform.

Shipping features as fast as users can request them

Kindora runs three Claude models inside the live product, each matched to a different job. Claude Sonnet 4.6 powers the AI assistant, writes funder outreach, generates deep-research briefs on prospective funders, and drives the agentic deep-search feature that autonomously scores new funder matches. Claude Haiku 4.5 handles the behind-the-scenes batch processing where speed and cost matter: classifying user intent, scoring thousands of matches during discovery, and powering the free-tier public grant critique tool. Claude Opus 4.6 generates newsletter content, where narrative quality is the priority.
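
One simple way to picture this division of labor is as a lookup table from job to model. The sketch below takes its job-to-model pairings from the description above; the task keys and the `pick_model` helper are hypothetical, the model strings are display labels rather than API identifiers, and Kindora’s own routing may work differently.

```python
# Display labels only; these are not API model identifiers.
SONNET = "Claude Sonnet 4.6"
HAIKU = "Claude Haiku 4.5"
OPUS = "Claude Opus 4.6"

# Hypothetical task keys, paired with the model described for each job.
ROUTES = {
    # User-facing and agentic work.
    "assistant": SONNET,
    "funder_outreach": SONNET,
    "research_brief": SONNET,
    "deep_search": SONNET,
    # High-volume work where speed and cost matter.
    "classify_intent": HAIKU,
    "discovery_scoring": HAIKU,
    "grant_critique": HAIKU,
    # Work where narrative quality is the priority.
    "newsletter": OPUS,
}


def pick_model(task: str) -> str:
    """Return the model label for a task, failing loudly on unknown tasks."""
    try:
        return ROUTES[task]
    except KeyError:
        raise ValueError(f"no model assigned to task: {task}") from None


print(pick_model("discovery_scoring"))  # Claude Haiku 4.5
```

Keeping the mapping in one place means a job can move to a different model with a one-line change.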

Steele’s background is in chemical engineering and philanthropy, not software development. Claude Code closed that gap. Since December, he has handled all of Kindora’s development himself through Claude Code, shipping features based directly on what users ask for. One of those requests came from Briana Baker, a founder in one of Kindora’s accelerator cohorts, who wanted to teach young people how to deliver fundraising pitches. Steele sat down with Claude Code at 9 PM the same evening. By 1:30 AM, he had a working interactive voice tool that acts as a program officer, asks challenging questions, and then uses Claude to analyze the transcript against a nonprofit sales training curriculum.

“I couldn’t sleep because I was so excited,” Steele said. He tested it himself, practicing a pitch to a real foundation. The voice tool pushed back on his nonprofit being early-stage, asked about impact measurement, and flagged where he had waited too long to lean into storytelling. The next morning, he showed it to the accelerator cohort and it was ready to use.
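
The tool’s two phases, role-playing a program officer and then reviewing the transcript, can be sketched in text-only form. This is a rough outline under several assumptions: a fixed question list stands in for the interactive voice conversation, the questions and criteria are invented wording loosely based on Steele’s test run rather than the actual curriculum, the function names are hypothetical, and the code stops at assembling the review prompt instead of calling a model.

```python
from typing import Callable

Transcript = list[tuple[str, str]]  # (speaker, utterance) pairs

# Invented wording, for illustration only.
QUESTIONS = [
    "You are early-stage. Why should we fund you now?",
    "How do you measure impact?",
]
CRITERIA = [
    "Addresses concerns about being early-stage",
    "Explains how impact is measured",
    "Uses storytelling early in the pitch",
]


def run_practice(questions: list[str], answer: Callable[[str], str]) -> Transcript:
    """Phase 1: ask each question and record both sides of the exchange."""
    transcript: Transcript = []
    for question in questions:
        transcript.append(("Program officer", question))
        transcript.append(("Founder", answer(question)))
    return transcript


def build_review_prompt(transcript: Transcript, criteria: list[str]) -> str:
    """Phase 2: combine the criteria and transcript into one prompt for review."""
    rubric = "\n".join(f"- {criterion}" for criterion in criteria)
    dialogue = "\n".join(f"{speaker}: {text}" for speaker, text in transcript)
    return (
        "Review this practice pitch against each criterion.\n\n"
        f"Criteria:\n{rubric}\n\nTranscript:\n{dialogue}"
    )


# A canned reply stands in for the founder's transcribed speech.
transcript = run_practice(QUESTIONS, lambda question: "Sample answer.")
prompt = build_review_prompt(transcript, CRITERIA)
print(prompt)
```

Reviewing the full transcript after the conversation ends makes it possible to give feedback on timing, such as a story that arrived too late in the pitch.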

The outcome

328 nonprofits and a growing roadmap

Kindora now has 328 nonprofits on its platform, with monthly signups roughly doubling from January through March 2026. The company has been accepted into three accelerators: the AWS/Deloitte Social Entrepreneur Accelerator, the Blackbaud Social Good Startup Program, and Camelback Ventures, which provided a $50,000 SAFE note investment.

Steele has also started expanding the platform beyond grant prospecting. In March, Kindora piloted an individual donor engagement feature with Outdoorithm Collective. The tool assessed whom in the founders’ network to target, Claude generated the outreach, and the campaign raised $101,000 in a single month.

For Steele, the broader significance is about who gets to build technology. He has a chemical engineering degree, but he had never built web applications before starting to code with AI tools a few years ago. Claude Code made it possible for someone with deep domain expertise in philanthropy to build a product that serves that community directly. “If you have a little bit of computational thinking mindset, you can do this,” he said.

The social impact sector, Steele argues, has the most to gain from AI but has been the slowest to engage. Kindora’s roadmap keeps expanding based on what nonprofit users ask for, and Steele sees the current moment as urgent. “There’s such a unique opportunity right now for people who understand their problem space, who understand their communities,” he said. “The people who are closest to the problem have the best solutions. This window won’t be open forever.”
