Case study | Claude Platform

Kodif transforms customer support into a revenue center with Claude in Amazon Bedrock

Industry: Software
Company size: Small
Product: Claude Platform
Partner: AWS
Location: Europe

90% automation for Trust Wallet crypto support
65-75% automation across diverse client implementations

Kodif, a customer support automation platform founded by a former Uber engineering leader, uses Claude in Amazon Bedrock to power AI agents that automate up to 90% of support tickets and turn a traditional cost center into a source of revenue and business intelligence.

With Claude, Kodif:

  • Automates 65% of Dollar Shave Club’s support tickets
  • Achieves 90% automation for Trust Wallet’s crypto support
  • Automates 75% of tickets for Halo Collar
  • Drives increased revenue through intelligent cancellation flows

From cost center to strategic asset

Kodif’s founders recognized that companies viewed customer support primarily as a cost burden and defaulted to hiring more agents instead of investing in technology. Drawing on their experience building Uber’s customer service automation platform, which saved the company an estimated $5-6 billion annually, they saw an opportunity to use AI to turn support from a necessary expense into a strategic asset. “Most companies consider customer support a necessary evil and try to solve challenges by throwing more people at the problem rather than investing in technology,” said Chyngyz Dzhumanazarov, co-founder and CEO at Kodif.

Why Kodif chose Claude in Amazon Bedrock

After evaluating multiple AI models with mixed results, Kodif selected Claude for its superior accuracy and the deployment flexibility of Amazon Bedrock. The team’s early experiments exposed the limits of traditional machine learning approaches. In one case, two PhD data scientists spent a month building a ticket classification system whose results Claude could match or exceed with minimal engineering effort.
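
To illustrate why prompting can take less effort than training a dedicated model, here is a minimal sketch of prompt-based ticket classification. It is not Kodif’s implementation: the label set, the prompt wording, and the ask_model callable (any function that sends a prompt to a model and returns its text) are all hypothetical.

```python
from typing import Callable

# Hypothetical label set; the real categories are not stated in this case study.
LABELS = ("refund", "cancellation", "shipping", "account", "other")


def build_prompt(ticket: str) -> str:
    """Ask the model to choose exactly one label from the allowed set."""
    return (
        "Classify the support ticket into exactly one category: "
        + ", ".join(LABELS)
        + ". Reply with the category name only.\n\nTicket:\n"
        + ticket
    )


def classify(ticket: str, ask_model: Callable[[str], str]) -> str:
    """Return a known label, falling back to "other" on unexpected replies."""
    # Normalize whitespace, case, and a trailing period before matching.
    reply = ask_model(build_prompt(ticket)).strip().lower().rstrip(".")
    return reply if reply in LABELS else "other"


# A canned reply stands in for a real model call (assumption for the demo).
print(classify("I was charged twice.", lambda prompt: "Refund."))  # refund
```

Under this design, adding a category means editing a tuple rather than relabeling data and retraining.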

“Claude 3.5 Sonnet delivers the best accuracy, which is crucial for our highly sensitive use cases like refunds and cancellations,” said Dzhumanazarov. The implementation in Amazon Bedrock proved straightforward, requiring minimal engineering resources. “It’s just as easy as hitting the API,” noted Dzhumanazarov.
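
For a sense of what “hitting the API” can involve, the sketch below sends one message through the Amazon Bedrock Converse API using boto3. Whether Kodif uses Converse or another Bedrock endpoint is not stated, so that choice is an assumption. The helper names, the token limit, the placeholder model ID, and the fake client used for an offline run are hypothetical.

```python
def make_client(region: str):
    """Create a real Bedrock runtime client (needs boto3 and AWS credentials)."""
    import boto3  # imported here so the offline demo runs without boto3

    return boto3.client("bedrock-runtime", region_name=region)


def ask_claude(client, model_id: str, text: str, max_tokens: int = 512) -> str:
    """Send a single user message and return the concatenated text blocks."""
    response = client.converse(
        modelId=model_id,
        messages=[{"role": "user", "content": [{"text": text}]}],
        inferenceConfig={"maxTokens": max_tokens},
    )
    blocks = response["output"]["message"]["content"]
    return "".join(block["text"] for block in blocks if "text" in block)


class FakeBedrockClient:
    """Hypothetical stand-in that mimics the Converse response shape."""

    def converse(self, **kwargs):
        text = kwargs["messages"][0]["content"][0]["text"]
        return {"output": {"message": {"content": [{"text": "Echo: " + text}]}}}


# "example-model-id" is a placeholder, not a real Bedrock model ID.
print(ask_claude(FakeBedrockClient(), "example-model-id", "Hi"))  # Echo: Hi
```

Against a live account, the fake client would be replaced by the result of make_client and the placeholder by a Claude model ID enabled in that region.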

Engineers particularly valued Claude’s prompt improvement capabilities, which help optimize and refine prompts automatically. As their engineering team noted, Claude can even recommend improvements to prompts, pushing quality to the next level. Beyond accuracy, Claude’s ability to understand and maintain brand voice through customizable personas set it apart. Instead of using simple presets like “friendly” or “supportive,” companies can provide detailed brand instructions to ensure consistent communication.
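
One plausible way to express such a persona is as structured data rendered into a system prompt, with a simple check on the drafted reply. This is a sketch under that assumption; the BrandPersona class, its fields, and the sample brand are hypothetical rather than Kodif’s format.

```python
from dataclasses import dataclass


@dataclass
class BrandPersona:
    """Hypothetical container for detailed brand instructions."""

    name: str
    tone: str
    preferred_terms: dict[str, str]  # maps a term to avoid to its replacement
    never_say: list[str]

    def system_prompt(self) -> str:
        """Render the persona as one instruction per line."""
        lines = [
            f"You are the support assistant for {self.name}.",
            f"Tone: {self.tone}",
        ]
        lines += [
            f'Say "{use}" instead of "{avoid}".'
            for avoid, use in self.preferred_terms.items()
        ]
        lines += [f'Never say "{phrase}".' for phrase in self.never_say]
        return "\n".join(lines)

    def violations(self, reply: str) -> list[str]:
        """List off-brand phrases found by case-insensitive substring match."""
        banned = list(self.preferred_terms) + self.never_say
        lowered = reply.lower()
        return [phrase for phrase in banned if phrase.lower() in lowered]


# Invented brand used only for illustration.
persona = BrandPersona(
    name="Example Co",
    tone="Warm, concise, lightly humorous; two short paragraphs at most.",
    preferred_terms={"customer": "member"},
    never_say=["unfortunately"],
)
print(persona.system_prompt())
```

Keeping the rules as data lets the same persona both steer the model and flag replies that drift off-brand.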

The security and reliability of Claude in Amazon Bedrock proved essential for serving clients in industries where data protection is paramount. Amazon Bedrock’s infrastructure also lets Kodif test and deploy new Claude models soon after release, keeping its platform on the latest AI capabilities.
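
Testing a new model before switching to it can be as simple as replaying labeled tickets against both versions. The following is a minimal sketch assuming exact-match accuracy as the metric; the ask callable, the model names, the test cases, and the promotion rule are hypothetical and not drawn from Kodif’s process.

```python
from typing import Callable

Ask = Callable[[str, str], str]  # (model_id, ticket) -> predicted label
Cases = list[tuple[str, str]]  # (ticket, expected label)


def accuracy(ask: Ask, model_id: str, cases: Cases) -> float:
    """Fraction of cases where the normalized prediction equals the label."""
    hits = sum(
        ask(model_id, ticket).strip().lower() == expected
        for ticket, expected in cases
    )
    return hits / len(cases)


def pick_model(ask: Ask, current: str, candidate: str, cases: Cases) -> str:
    """Assumed rule: promote the candidate only if it scores at least as well."""
    if accuracy(ask, candidate, cases) >= accuracy(ask, current, cases):
        return candidate
    return current


cases = [("Charged twice", "refund"), ("Stop my plan", "cancellation")]

# Canned predictions stand in for live model calls (hypothetical values).
canned = {
    ("model-a", "Charged twice"): "refund",
    ("model-a", "Stop my plan"): "refund",
    ("model-b", "Charged twice"): "refund",
    ("model-b", "Stop my plan"): "cancellation",
}


def fake_ask(model_id: str, ticket: str) -> str:
    return canned[(model_id, ticket)]


print(pick_model(fake_ask, "model-a", "model-b", cases))  # model-b
```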

How Claude powers intelligent customer service

Kodif uses Claude in three key ways:

To start, Claude powers autonomous customer service agents that handle complex workflows like refunds and cancellations. Support teams describe automations in natural language, and those automations interact with tools such as Shopify while maintaining a consistent brand voice. Each automation records detailed reasoning for its decisions, making AI actions transparent and debuggable.
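
A single step of such an agent might look like the sketch below, which assumes the model replies with JSON naming a tool, its arguments, and its reasoning. The JSON shape, the tool functions, and the refund limit are hypothetical; they are not the Shopify API or Kodif’s design.

```python
import json
from dataclasses import dataclass

AUTO_REFUND_LIMIT = 50.0  # hypothetical policy threshold


@dataclass
class TraceEntry:
    """One auditable record: what was attempted, why, and what happened."""

    tool: str
    args: dict
    reasoning: str
    outcome: str


def issue_refund(order_id: str, amount: float) -> str:
    """Hypothetical tool; a real one would call a commerce platform."""
    if amount > AUTO_REFUND_LIMIT:
        return "escalated: amount exceeds auto-refund limit"
    return f"refunded {amount:.2f} on {order_id}"


def cancel_order(order_id: str) -> str:
    """Hypothetical tool; a real one would call a commerce platform."""
    return f"canceled {order_id}"


TOOLS = {"issue_refund": issue_refund, "cancel_order": cancel_order}


def run_step(model_reply: str, trace: list[TraceEntry]) -> str:
    """Execute the requested tool and always log the attempt."""
    tool, args, reasoning = "none", {}, "(no reasoning returned)"
    try:
        step = json.loads(model_reply)
        tool, args, reasoning = step["tool"], step["args"], step["reasoning"]
        outcome = TOOLS[tool](**args)
    except (ValueError, KeyError, TypeError) as err:
        # Bad JSON, unknown tools, or wrong arguments are marked for a human.
        outcome = f"escalated: {type(err).__name__}"
    trace.append(TraceEntry(tool, args, reasoning, outcome))
    return outcome


trace: list[TraceEntry] = []
reply = json.dumps({
    "tool": "issue_refund",
    "args": {"order_id": "A1", "amount": 19.5},
    "reasoning": "Item arrived damaged and the amount is under the limit.",
})
print(run_step(reply, trace))  # refunded 19.50 on A1
```

Enforcing the limit inside the tool, not only in the prompt, means a mistaken model decision still ends in escalation, and the trace preserves the reasoning for review.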

In addition, Claude makes human agents more productive by analyzing incoming tickets, identifying customer intent, and drawing on knowledge base articles to generate responses. The system also pulls in context from previous tickets and relevant documentation so that answers are complete.
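
The context-gathering step can be sketched as retrieval followed by prompt assembly. For brevity, this example ranks documents by keyword overlap, a deliberate simplification; the retrieval method Kodif uses is not stated. The stopword list, function names, and prompt layout are hypothetical.

```python
import re

# Tiny illustrative stopword list (assumption).
STOPWORDS = {"a", "and", "do", "how", "i", "is", "my", "of", "the", "to"}


def keywords(text: str) -> set[str]:
    """Lowercase alphanumeric tokens with stopwords removed."""
    return set(re.findall(r"[a-z0-9]+", text.lower())) - STOPWORDS


def top_matches(query: str, docs: list[str], k: int = 2) -> list[str]:
    """Return up to k documents that share the most keywords with the query."""
    wanted = keywords(query)
    scored = [(len(wanted & keywords(doc)), doc) for doc in docs]
    scored = [pair for pair in scored if pair[0] > 0]  # drop non-matches
    scored.sort(key=lambda pair: pair[0], reverse=True)
    return [doc for _, doc in scored[:k]]


def draft_prompt(ticket: str, articles: list[str], history: list[str]) -> str:
    """Combine retrieved articles and past tickets into one drafting prompt."""
    sections = [
        "Draft a reply using only the context below.",
        "Articles:\n" + "\n".join(top_matches(ticket, articles)),
        "Previous tickets:\n" + "\n".join(top_matches(ticket, history)),
        "Ticket:\n" + ticket,
    ]
    return "\n\n".join(sections)


articles = ["To reset a password, open Settings.", "Shipping takes five days."]
history = ["Customer asked about a password email last week."]
print(draft_prompt("How do I reset my password?", articles, history))
```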

Finally, Claude turns unstructured support data into actionable business intelligence by analyzing ticket content to identify trends, group similar issues into buckets, and surface emerging problems. Support leaders can see patterns in real time and share them with other departments, connecting customer issues to broader business decisions. Support tickets become a window into the operational, product, and business challenges that need attention.
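
Once a model has assigned each ticket to a bucket, surfacing emerging problems can reduce to comparing bucket counts between two periods. This is a minimal sketch under that assumption; the thresholds, bucket names, and counts are hypothetical illustrations, not Kodif data.

```python
from collections import Counter


def emerging(
    previous: list[str],
    current: list[str],
    min_count: int = 5,  # assumed floor that filters out low-volume noise
    min_ratio: float = 2.0,  # assumed growth factor required to flag a bucket
) -> list[tuple[str, int, int]]:
    """Return (bucket, previous count, current count), largest increase first."""
    before, now = Counter(previous), Counter(current)
    flagged = [
        (bucket, before[bucket], count)
        for bucket, count in now.items()
        # max(..., 1) gives a brand-new bucket a baseline of one ticket.
        if count >= min_count and count >= min_ratio * max(before[bucket], 1)
    ]
    return sorted(flagged, key=lambda row: row[2] - row[1], reverse=True)


# Invented bucket labels, one per ticket.
last_week = ["billing"] * 10 + ["login"] * 2
this_week = ["billing"] * 11 + ["login"] * 9 + ["shipping"] * 3
print(emerging(last_week, this_week))  # [('login', 2, 9)]
```

Here billing is the largest bucket but barely moves, while login more than quadruples, which is the kind of signal worth passing to another team.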

Transforming support into a strategic advantage

Kodif’s platform has delivered exceptional results across industries. Trust Wallet automated 90% of their crypto support tickets, while Dollar Shave Club achieved 75% automation.

The platform goes beyond automation by turning support interactions into revenue opportunities. When Fellow implemented Kodif’s AI-powered cancellation flow, for example, the streamlined process increased revenue. Customers who started a cancellation often realized they had forgotten to add items to their order, and because modifying the order was easy, they added products instead of canceling, which raised overall order values.

“There’s no such thing as customer service data. Customer service data is a mirror reflecting the state of your whole business. Support ticket data contains invaluable insights into what’s happening across the business. We’re changing the narrative that customer support can be more than a cost center—it can be a source of insights and revenue,” said Dzhumanazarov.

Building the future of AI-enhanced customer service

Kodif sees AI fundamentally transforming how customer service teams operate. Dzhumanazarov noted, “In the next few years, AI agents will handle most support work, with humans shifting to an oversight role managing these systems.”

The company emphasizes explainable interfaces that let human operators understand and monitor AI decisions. Kodif shows detailed reasoning for every AI action, so support teams can debug issues and improve their knowledge base in real time. This transparency shifts support agents from repetitive tasks to a strategic role: improving the AI systems and focusing on complex customer needs.

“Every company is a customer experience company,” said Dzhumanazarov. “We’re building for the best companies to have personalized conversations with their customers, with an interface that makes it easy for humans to manage these AI agents. We don’t want to eliminate customer service jobs—we want to elevate them.” With Anthropic and AWS, Kodif aims to transform customer support from a cost center into a strategic driver of business value, empowering teams to deliver exceptional experiences at scale.