Case study | Claude Platform

Law&Company transforms legal services in South Korea with Claude

Industry: Legal
Company size: Small
Product: Claude Platform
Location: Asia Pacific

6,000 users: 20% of South Korean practicing lawyers

60.2% free-to-paid conversion rate

Law&Company uses Claude to power SuperLawyer, South Korea’s first AI legal assistant that helps lawyers reduce time spent on legal research and document preparation while maintaining high accuracy for sensitive legal work.

With Claude, Law&Company:

  • Attracted 6,000 users (20% of South Korea’s practicing lawyers) within 180 days
  • Achieved a 60.2% free-to-paid conversion rate and a 79.1% second-month retention rate
  • Helped lawyers increase efficiency 1.7x, saving 25 minutes per hour of work
  • Enabled legal teams to save over 2.3 million collective work hours in the first 180 days
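The 1.7x efficiency figure is consistent with the 25 minutes saved per hour. As a rough check, assume (our reading, not a stated definition) that efficiency means the original task time divided by the new task time, so work that once took 60 minutes now takes 60 minus 25 minutes:

$$
\text{efficiency gain} = \frac{60}{60 - 25} = \frac{60}{35} \approx 1.7
$$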

The legal industry faces the challenge of handling complex cases while managing routine document preparation and research. In South Korea’s legal sector, lawyers struggle to balance client meetings and court appearances with time-consuming documentation tasks. For many firms, a single case requires hours of research and document preparation, creating bottlenecks that limit their ability to serve more clients.

Law&Company recognized that AI could transform these workflows without lowering the standards of accuracy that legal work demands. Their goal was to automate routine document work so legal professionals could focus on high-value tasks.

Why Law&Company chose Claude

After evaluating multiple AI models, Law&Company selected Claude for its superior performance in Korean legal documentation and its robust technical capabilities. “Claude demonstrates exceptional capabilities in generating Korean legal documents. Its advanced knowledge and understanding of legal matters, combined with extensive training in Korean, enables it to outperform other models in producing high-quality legal writing,” said Bon-hwan Kim, CEO of Law&Company.

Claude’s ability to minimize hallucination was crucial for work that affects citizens’ fundamental rights. Law&Company implemented a Retrieval-Augmented Generation (RAG) system that lets Claude reference relevant legal data before responding. Claude’s function-calling capabilities then help organize that information in the sequence each user request requires.
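A minimal sketch of how retrieval and function calling can work together, not SuperLawyer’s actual design. The corpus, tool names, and message format are hypothetical, keyword overlap stands in for a real search index, and a scripted stub stands in for Claude so the example runs offline.

```python
import re

# Hypothetical placeholder corpus; these are not real legal sources.
CORPUS = {
    "doc-1": "A lease deposit must be returned when the lease ends.",
    "doc-2": "An employer must give notice before dismissal.",
    "doc-3": "A tenant may claim interest on a late deposit refund.",
}


def tokens(text):
    """Return the set of lowercase words in the text."""
    return set(re.findall(r"[a-z]+", text.lower()))


def search_documents(query, k=2):
    """Hypothetical tool: IDs of up to k documents sharing words with the query."""
    words = tokens(query)
    scored = [(len(words & tokens(t)), doc_id) for doc_id, t in CORPUS.items()]
    ranked = sorted(scored, key=lambda s: (-s[0], s[1]))
    return [doc_id for score, doc_id in ranked[:k] if score > 0]


def fetch_document(doc_id):
    """Hypothetical tool: full text of one document."""
    return CORPUS[doc_id]


TOOLS = {"search_documents": search_documents, "fetch_document": fetch_document}


def run(model, question, max_steps=5):
    """Execute the tools the model requests until it produces an answer."""
    history = [{"role": "user", "content": question}]
    for _ in range(max_steps):
        step = model(history)
        if step["type"] == "answer":
            return step["text"]
        result = TOOLS[step["tool"]](**step["args"])
        history.append({"role": "tool", "tool": step["tool"],
                        "args": step["args"], "content": result})
    raise RuntimeError("no answer within the step limit")


def stub_model(history):
    """Scripted stand-in for the LLM: search, fetch the top hit, then cite it."""
    last = history[-1]
    if last["role"] == "user":
        return {"type": "tool_call", "tool": "search_documents",
                "args": {"query": last["content"]}}
    if last["tool"] == "search_documents" and last["content"]:
        return {"type": "tool_call", "tool": "fetch_document",
                "args": {"doc_id": last["content"][0]}}
    if last["tool"] == "fetch_document":
        text = f"{last['content']} [{last['args']['doc_id']}]"
        return {"type": "answer", "text": text}
    return {"type": "answer", "text": "No supporting source found."}


print(run(stub_model, "lease deposit"))
```

In this pattern the model chooses the order of tool calls, while the application executes them and returns the results. When retrieval finds nothing, the stub declines to answer rather than guessing.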

How Claude powers SuperLawyer

Law&Company built a flexible architecture for SuperLawyer that accommodates different AI models and makes it easy to update system prompts and experiment with different ways of supplying data. While the initial architecture required significant development effort, implementing Claude within it proved straightforward. The team continues to refine Claude’s system prompts to meet their performance standards.
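One way to get this kind of flexibility is to keep models, system prompts, and data sources in separate registries and select them by configuration. The sketch below is an assumption about the general pattern, not Law&Company’s architecture; every name, prompt, and stub model in it is hypothetical.

```python
from dataclasses import dataclass, replace

# Hypothetical model adapters sharing one signature: (system, user) -> text.
# These stubs echo their input; real adapters would call a provider's API.
MODELS = {
    "model-a": lambda system, user: f"A({system} | {user})",
    "model-b": lambda system, user: f"B({system} | {user})",
}

# Hypothetical versioned system prompts.
PROMPTS = {
    "v1": "Answer briefly.",
    "v2": "Answer briefly and cite sources.",
}

# Hypothetical data sources: each maps a question to context passages.
SOURCES = {
    "none": lambda question: [],
    "cases": lambda question: ["Case summary."],
}


@dataclass(frozen=True)
class Config:
    model: str
    prompt: str
    source: str


def answer(config, question):
    """Prepend retrieved context to the question and call the selected model."""
    context = SOURCES[config.source](question)
    user = " ".join(context + [question])
    return MODELS[config.model](PROMPTS[config.prompt], user)


baseline = Config(model="model-a", prompt="v1", source="none")
# An experiment changes configuration only; answer() stays untouched.
experiment = replace(baseline, prompt="v2", source="cases")

print(answer(baseline, "Question?"))
print(answer(experiment, "Question?"))
```

With this separation, adopting a new model means registering one more adapter, and a prompt revision can be compared against the baseline by changing a single field.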

SuperLawyer uses Claude to streamline key aspects of legal work:

  • Legal research and precedent analysis
  • Document drafting and creation
  • Case law summarization
  • Document-based conversation
  • Regulatory compliance checking

The platform initially faced scaling challenges as user numbers surged, requiring higher API usage limits. With support from Anthropic’s customer service team, Law&Company quickly resolved these issues and maintained service reliability.

Delivering measurable impact

The success of SuperLawyer demonstrates AI’s potential in legal services. Survey results show 92.5% of users saved time, with 46.8% saving over 30 minutes per hour of work. Additionally, 70% reported cost savings, with 30% noting a “meaningful reduction in costs.”

The impact extends far beyond simple time savings. A partner attorney with 15 years of experience said, “Tasks that used to take 3 hours to 2 days now take minutes, allowing me to devote more time to high-priority tasks.” For independent lawyers, the impact is even more dramatic. One solo practitioner explained, “SuperLawyer enables the modularization of case handling—it’s like how a single developer using Claude can be as effective as a team of 10 junior developers.”

Recent improvements, including the adoption of Claude 3.5 Sonnet, have reduced response times by over 40% while maintaining high accuracy. This upgrade allows Law&Company to better serve their rapidly growing user base.

Law&Company sees AI as key to democratizing legal services in South Korea. Building on SuperLawyer’s success, they plan to extend Claude’s capabilities across their product suite, including LawTalk, their premier legal portal with 1.3 million monthly visitors, and Big Case, their comprehensive legal information service.

To enhance their AI capabilities, Law&Company secured an exclusive supply contract with Park Young Sa, South Korea’s leading legal publishing house. This partnership will improve response quality and reliability by drawing on expert legal content. Law&Company is also working to further reduce AI hallucination, and recently implemented a citation appropriateness evaluation feature for that purpose.
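A simplified sketch of what a citation check might look like, assuming citations appear as bracketed IDs after each claim. It asks two questions: was the cited source actually retrieved, and does it share enough wording with the claim? The function names, labels, sample text, and 0.5 threshold are hypothetical, and word overlap is a stand-in for whatever method Law&Company uses.

```python
import re


def content_words(text):
    """Lowercase words of four or more letters, a crude stop-word filter."""
    return set(re.findall(r"[a-z]{4,}", text.lower()))


def check_citations(answer, sources, min_overlap=0.5):  # hypothetical threshold
    """Label each 'claim [id]' pair as supported, weak, or unknown_source."""
    results = []
    for claim, source_id in re.findall(r"([^\[\]]+?)\s*\[([\w-]+)\]", answer):
        claim = claim.lstrip(". ")  # drop punctuation left by the prior sentence
        if source_id not in sources:
            results.append((claim, source_id, "unknown_source"))
            continue
        words = content_words(claim)
        shared = words & content_words(sources[source_id])
        ratio = len(shared) / len(words) if words else 0.0
        label = "supported" if ratio >= min_overlap else "weak"
        results.append((claim, source_id, label))
    return results


# Hypothetical placeholder text; not real legal sources.
SOURCES = {"s1": "A lease deposit must be returned when the lease ends."}
DRAFT = ("The deposit is returned when the lease ends [s1]. "
         "Dismissal needs no notice [s1]. "
         "Interest accrues daily [s9].")

for claim, source_id, label in check_citations(DRAFT, SOURCES):
    print(f"{label}: {claim} [{source_id}]")
```

Word overlap cannot detect negation or paraphrase, so a check like this is better suited to flagging citations for review than to approving them.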

“We believe that introducing generative AI technology to provide essential and valuable solutions within the actual workflows of legal professionals will naturally enhance consumer convenience,” said Kim. Through their expanding partnership with Anthropic, Law&Company aims to innovate in legal technology while maintaining their commitment to accuracy and efficiency in legal services.