Case study | Claude Platform

With Claude, Lazy AI speeds up internal software development for businesses adopting AI software

Industry: Software
Company size: Small
Product: Claude Platform
Location: North America

51% reduction in code requiring multiple fixes

73% success rate for first-attempt implementation

Lazy AI uses Claude to lower the barrier to entry for web development by automating tasks like cloud deployment, enabling users to build apps through conversational prompts.

With Claude, Lazy AI sees the following improvements:

  • 51% reduction in code requiring multiple fixes
  • 73% success rate for first-attempt feature implementation
  • 64% accuracy in generating syntactically correct JavaScript code

Making software development more accessible

Professional web development has traditionally required formal training and coding experience. Lazy AI saw an opportunity to make app creation accessible to a broader audience, including people with limited technical skills. As Peter Szalontay, Co-Founder & CEO at Lazy AI, says, “We wanted to create a global community where building software is fun and accessible. Whether users want to experiment, create for fun, learn, or, as we ourselves do, use these skills for business, Lazy AI is the perfect playground.”

The challenge was to build a platform that automates complex tasks like cloud deployment and code generation, so users can create functional web applications through simple conversational prompts. Such a platform would open up development to new audiences and free experienced developers to focus on higher-value work.

Better code generation with Claude

Lazy AI integrated Claude into its platform, using Claude 3.5 Sonnet for coding tasks. The integration allowed Lazy AI to:

  • Generate full-stack web apps from user prompts
  • Automate cloud deployment processes
  • Improve code quality and reduce errors
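One way these three capabilities could fit together is a generate, check, and retry loop that deploys only code that passes a check. The sketch below illustrates that pattern and is not Lazy AI’s implementation. The names `buildAndDeploy`, `generate`, `deploy`, and `syntaxError`, the three-attempt limit, and the parse-only check are all assumptions, and the model and deployment steps are replaced with stubs.

```javascript
// Hypothetical check: returns a parse error message, or null if the code parses.
// new Function() compiles the text as a function body without running it.
function syntaxError(source) {
  try {
    new Function(source);
    return null;
  } catch (err) {
    if (err instanceof SyntaxError) return err.message;
    throw err;
  }
}

// Hypothetical loop: ask for code, check it, and feed errors back on failure.
// `generate` stands in for a model call and `deploy` for a cloud deployment step.
function buildAndDeploy(request, generate, deploy, maxAttempts = 3) {
  let prompt = request;
  for (let attempt = 1; attempt <= maxAttempts; attempt++) {
    const code = generate(prompt);
    const error = syntaxError(code);
    if (error === null) {
      return { attempts: attempt, deployment: deploy(code) };
    }
    // Include the failing code and its error so the next attempt can fix it.
    prompt = `${request}\n\nThis code failed to parse (${error}):\n${code}`;
  }
  return { attempts: maxAttempts, deployment: null }; // give up, deploy nothing
}

// Stubs: the first reply is missing a closing parenthesis, the second is valid.
const replies = ["const sum = (1 + 2;", "const sum = (1 + 2);"];
const stubGenerate = () => replies.shift();
const stubDeploy = (code) => ({ status: "deployed", code });

const result = buildAndDeploy("Add two numbers", stubGenerate, stubDeploy);
console.log(result.attempts); // 2
```

Every extra pass through a loop like this costs the user time, which is why a model that gets code right on the first attempt matters. A real system would likely make these calls asynchronously and run tests in addition to a syntax check.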

Szalontay says, “We believe that the best way to learn is through fun passion projects. What we think of as fun or as a personal project can often lead to innovation, and many fun projects can turn into successful businesses.”

[Image: Lazy AI screenshot]

Transforming the development landscape

Integrating Claude into Lazy AI’s platform has produced measurable results. Lazy AI has cut the generated code that requires multiple rounds of fixes by 51%, streamlining development workflows. The platform now has a 73% success rate for first-attempt feature implementation, so users turn ideas into working features in fewer iterations. Accuracy in generating syntactically correct JavaScript code has risen to 64%, providing a more reliable foundation for web applications.
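The case study does not define these metrics, so the sketch below shows one plausible way to compute numbers of this kind. It assumes “multiple fixes” means two or more fix rounds, “first-attempt success” means zero fix rounds, the reduction is relative to an earlier baseline, and “syntactically correct” means the code parses. The function names are hypothetical and the data is made up for illustration; none of it is Lazy AI’s data.

```javascript
// Fraction of items for which the predicate holds.
const rate = (items, predicate) => items.filter(predicate).length / items.length;

// Assumed definitions, based on the number of fix rounds per feature request.
const firstAttemptRate = (fixRounds) => rate(fixRounds, (n) => n === 0);
const multiFixRate = (fixRounds) => rate(fixRounds, (n) => n >= 2);

// Assumed: the reduction is relative to the baseline, not in percentage points.
const relativeReduction = (before, after) => (before - after) / before;

// Assumed: code counts as syntactically correct if it parses as a function body.
// The code is compiled but never run; ES module import/export would be rejected.
function parses(source) {
  try {
    new Function(source);
    return true;
  } catch (err) {
    if (err instanceof SyntaxError) return false;
    throw err;
  }
}

// Made-up sample data, for illustration only.
const baselineRounds = [2, 3, 2, 4, 0];
const currentRounds = [0, 0, 1, 2, 0];
const drafts = ["let a = 1;", "const b = ;", "if (x) { y(); }", "function ("];

const reduction = relativeReduction(
  multiFixRate(baselineRounds), // 4 of 5
  multiFixRate(currentRounds),  // 1 of 5
);

console.log(reduction.toFixed(2));            // 0.75
console.log(firstAttemptRate(currentRounds)); // 0.6
console.log(rate(drafts, parses));            // 0.5
```

The syntax rate uses its own sample here because the case study does not say whether all three figures come from the same set of requests.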

Szalontay explains, “Today, we’ve made it possible for anyone to create and deploy full-stack web applications.” This wider access has produced a diverse range of applications, from WhatsApp reminder bots to AI image generators and custom search engines. Lazy AI has also used the platform to build and maintain its own website and internal tools, demonstrating the versatility of its AI-driven development approach.

The impact extends beyond individual developers to entire organizations. With Lazy AI, business teams can modify and tailor systems to their needs without relying heavily on engineering resources. Szalontay notes, “As a product manager, I didn’t have time to relearn how to code. Now I’m able to independently prototype my software projects without bugging our engineers. I’ve built personal projects and even a large part of Lazy AI was built on Lazy AI!”

Expanding AI-assisted coding

As Lazy AI looks to the future, its vision extends beyond making coding accessible. The company is pioneering an approach to software development in which AI collaborates with people of all skill levels. “We’re leading the way towards more creative coding experiences, more powerful LLM abilities and community features that make building software fun for all,” Szalontay explains. “With Claude, the future of Lazy AI is brighter!”

Lazy AI is poised to unlock new levels of creativity and innovation. The goal isn’t just to lower barriers, but to eliminate them, fostering a global community where anyone can bring their digital ideas to life. Szalontay says, “With Claude powering our code generation, we’re opening up a new world of possibilities in software creation.”