Case study | Claude Enterprise

League cuts product development cycle times in half with Claude

Industry: Healthcare
Company size: Medium
Location: North America

Cycle times cut in half, from idea through pull request, across League's product organization
98% Claude adoption, up from ~80% when League's company-wide rollout began

League builds the consumer health experiences that health plans and providers put in front of their members. Over the past six months, the company has rebuilt itself around Claude: development cycle times are down by half, adoption of AI tools has reached 98%, and processes from engineering to finance run on agents.

With Claude, League:

  • Cut product development cycle times in half, from idea through pull request
  • Reached 98% adoption of Claude, up from ~80% when the company-wide rollout began in March 2026
  • Reduced vendor security risk assessments from multiple weeks to 15 minutes, with 49 of the last 53 validated as safe by Claude and then signed off by a human
  • Runs overnight autonomous coding sessions through Swarm, League's internal orchestration tool built on Claude Code
  • Delivered a customer implementation two months ahead of schedule
  • Automated more than 60 finance processes, built largely by the finance team itself
  • Stood up the security foundation for company-wide AI access in under a quarter

The challenge

Claude for Healthcare

Claude helps healthcare organizations move faster without sacrificing accuracy, safety, or compliance. Less administrative work, more time with the people you serve.

Finding efficiency in a regulated industry

League has spent almost 12 years building digital health experiences for organizations that answer to regulators: benefits navigation, care programs, and member apps that run on protected health information. Every new tool clears a high compliance bar before touching real work, which kept AI adoption cautious even as employees gained access to AI assistants. "We had those tools, and it was creating tiny little pockets of efficiency for people in their day-to-day," said Signy Roland, AVP of AI Transformation at League. "But it wasn't transformational by any means."

Security reviews carried a backlog of about three weeks. Customer implementations ran on traditional healthcare timelines. League saw that the market was heading toward agentic member experiences and knew that traditional software approaches would no longer be viable.

The solution

15 minutes for a Claude skill to complete vendor security risk assessments, down from weeks

A company-wide commitment instead of a formal evaluation

That changed in December, when a new generation of Claude models arrived. Teams already experimenting saw a step change in what agents could carry, and leadership made a call that cut against enterprise habit. The usual enterprise move is a formal head-to-head evaluation, weeks of pitting tools against each other before committing. League decided to skip it. "The pace of change is so fast that your bake-off is going to be wrong as soon as you finish the bake-off," explained Jordan Christensen, SVP, Data and AI Engineering. "We'd rather pick the direction we believe in and go deep."

New releases keep proving the point. "I went into Fable the day it came out and started using it, and I was unlocked even further," Christensen said of Claude Fable 5. "Anthropic keeps delivering and keeps opening up these new things. It was really changing the way that I was working."

League signed its Claude Enterprise agreement on a Friday and had the whole company live by Monday. The security work took longer, about a quarter. Patient data is kept in a separate environment that Claude does not have access to, and League placed strict limits on what agents could do as controls were put in place. "We're a company that's been around for almost 12 years, and it took us less than a quarter to stand up all of the security things we needed to become AI-native," Roland said.
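
One common way to put strict limits on agents is a deny-by-default allowlist that widens as controls come online. The sketch below is a minimal illustration of that idea, not League's setup: the environment names, action names, and the policy table are all hypothetical.

```python
# Hypothetical policy: environment -> actions an agent may take there.
# Anything not listed is denied.
AGENT_POLICY = {
    "dev": {"read_code", "edit_code", "run_tests"},
    "staging": {"read_code", "run_tests"},
}

# Hypothetical name for the separate environment that holds patient data.
OFF_LIMITS = frozenset({"patient-data"})


def is_allowed(environment: str, action: str) -> bool:
    """Return True only if the action is explicitly granted in the environment."""
    if environment in OFF_LIMITS:
        return False
    return action in AGENT_POLICY.get(environment, set())


def grant(environment: str, action: str) -> None:
    """Widen the policy once a new control is in place, never for off-limits data."""
    if environment in OFF_LIMITS:
        raise PermissionError(f"agents cannot be granted access to {environment}")
    AGENT_POLICY.setdefault(environment, set()).add(action)


if __name__ == "__main__":
    print(is_allowed("dev", "edit_code"))           # True
    print(is_allowed("patient-data", "read_code"))  # False
```

A check like this only complements real separation: keeping patient data out of reach depends on the agent having no credentials or network path to that environment in the first place.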

Shipping to production in 48 hours

The forcing function came in March: a 48-hour company event League named the Accelatron. "It was not a hackathon," said Dan Galperin, CTO and co-founder. "The brief was: go into your backlogs, take real problems, and see if you can get from the backlog to production in 48 hours." Teams shipped real fixes and features that week, and the event set the expectation: this is the new normal speed.

Two-week sprints gave way to micro-sprints: pods of three or four people scoping, building, and landing production-ready code behind a feature flag in a single sitting. "What we would have called two weeks of scope, we now practice doing in three hours," Galperin added. For larger builds, engineers turn to Swarm, League's internal orchestration tool built on the Claude Platform. A lead agent breaks the work down and spawns a team of agents that execute it in parallel overnight, and an engineer reviews the results the next morning. To keep review from becoming the bottleneck, a principal engineer built a Claude-based bot that triages every pull request by the scale and risk of the change.
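
The plan, fan-out, and triage pattern can be sketched in a few lines. This is a rough illustration rather than how Swarm or the triage bot is built: the lead agent is replaced by a simple string split, the worker agents return canned results, and fixed rules stand in for the Claude-based triage. All function names, paths, thresholds, and queue names are hypothetical.

```python
import asyncio
from dataclasses import dataclass


@dataclass(frozen=True)
class Change:
    task: str
    lines_changed: int
    paths: tuple[str, ...]


# Hypothetical triage rules: risky path prefixes and size thresholds.
HIGH_RISK_PREFIXES = ("auth/", "migrations/")
SMALL, LARGE = 50, 400

# Hypothetical canned output standing in for real agent work.
CANNED = {
    "fix button label": (8, ("ui/button.tsx",)),
    "add search filter": (180, ("api/search.py", "ui/search.tsx")),
    "rotate session tokens": (30, ("auth/session.py",)),
}


def plan(goal: str) -> list[str]:
    """Stand-in for the lead agent: split a goal into independent tasks."""
    return [part.strip() for part in goal.split(";") if part.strip()]


async def fake_agent(task: str) -> Change:
    """Stand-in for a worker agent: yield once, then return a canned change."""
    await asyncio.sleep(0)
    lines, paths = CANNED[task]
    return Change(task, lines, paths)


async def fan_out(tasks: list[str], max_parallel: int = 4) -> list[Change]:
    """Run tasks concurrently, at most max_parallel at a time, keeping input order."""
    limit = asyncio.Semaphore(max_parallel)

    async def run(task: str) -> Change:
        async with limit:
            return await fake_agent(task)

    return list(await asyncio.gather(*(run(task) for task in tasks)))


def triage(change: Change) -> str:
    """Pick a review queue from the risk and size of the change."""
    risky = any(path.startswith(HIGH_RISK_PREFIXES) for path in change.paths)
    if risky or change.lines_changed >= LARGE:
        return "senior-review"
    if change.lines_changed <= SMALL:
        return "quick-review"
    return "standard-review"


if __name__ == "__main__":
    goal = "fix button label; add search filter; rotate session tokens"
    for change in asyncio.run(fan_out(plan(goal))):
        print(f"{change.task}: {triage(change)}")
```

Risk is checked before size, so a 30-line change to authentication code still lands in the most careful queue while a small UI fix takes the fast path.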

"I went into Fable the day it came out and started using it, and I was unlocked even further."
Jordan Christensen
SVP, Data and AI Engineering, League

Claude Code

Anthropic's agentic coding tool. Claude Code understands your codebase, edits files, runs commands, and helps you ship faster.

The outcome

Everyone becomes a product developer

Adoption outside engineering didn't need a mandate. League's chief operating officer scheduled Claude to run tasks overnight, and when the results started appearing in Slack, the most common reply was a request for access. The finance team has since automated more than 60 of its own processes. A designer who kept spotting UI bugs mentioned never having opened a pull request; the answer was to ask Claude to open one, and designers now ship fixes directly. "The walls between the functions are coming down," Galperin explained. "Everyone is becoming a product developer."

The same shift cleared operational backlogs. A Claude skill now takes 15 minutes to complete vendor security risk assessments that used to take multiple weeks, with 49 of the last 53 assessments validated as safe by Claude and then signed off by a human. The security team's response times dropped from more than three weeks to a few hours. "Nothing is intimidating anymore," said Roland, who has led the rollout without a technical background. "I actually love every aspect of my job now."
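
The two-step approval, a model verdict followed by a human sign-off, amounts to a simple gate. A minimal sketch follows, reusing the 49-of-53 figure; the class, field, vendor, and reviewer names are hypothetical.

```python
from dataclasses import dataclass
from typing import Optional


@dataclass
class Assessment:
    # Hypothetical record with hypothetical field names.
    vendor: str
    model_verdict: Optional[str]  # "safe", or None if not validated as safe
    signed_off_by: Optional[str] = None


def sign_off(assessment: Assessment, reviewer: str) -> None:
    """Record human sign-off, only for assessments the model marked safe."""
    if assessment.model_verdict != "safe":
        raise ValueError(f"{assessment.vendor} was not validated as safe")
    assessment.signed_off_by = reviewer


def is_approved(assessment: Assessment) -> bool:
    """Approval requires both the model verdict and a human signature."""
    return assessment.model_verdict == "safe" and assessment.signed_off_by is not None


# 49 of 53 marked safe.
batch = [
    Assessment(f"vendor-{i}", "safe" if i < 49 else None)
    for i in range(53)
]
for item in batch:
    if item.model_verdict == "safe":
        sign_off(item, "security-reviewer")  # hypothetical reviewer name

approved = sum(is_approved(item) for item in batch)
print(f"{approved}/{len(batch)} = {approved / len(batch):.1%}")  # 49/53 = 92.5%
```

In this shape, a "safe" verdict alone never approves a vendor: the model shortens the analysis, and accountability stays with a person.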

Half the cycle time and 98% AI-authored code

In the four months since the Accelatron, cycle times from idea through pull request have fallen by half, and the share of code that is AI-authored has climbed from roughly 70% to 98%, tracked on the company's engineering metrics platform. Engineers merge roughly two to three times as many pull requests per week as before the rollout.

Customers feel the speed directly. One customer implementation landed two months ahead of schedule, and when a health plan needed a more streamlined way to coordinate non-emergency medical transportation across tens of thousands of member requests, League designed and built a working demo agent in days. "Before, we would show up with a PowerPoint or a Figma prototype," Galperin noted. "Now we're showing up with the working prototype."

That capacity is changing what League considers a reasonable bet. "How ambitious can we be?" Christensen said. "Let's take the constraints off, while still maintaining the level of safety our industry requires."

"We're a company that's been around for almost 12 years, and it took us less than a quarter to stand up all of the security things we needed to become AI-native."
Signy Roland
AVP of AI Transformation, League