Q&A | Claude Enterprise

How League went all in on Claude in a regulated industry

Industry: Healthcare
Company size: Medium
Location: North America

98% Claude adoption, up from 80% when League’s company-wide rollout began

Under a quarter for a 12-year-old regulated healthcare company to go company-wide on Claude Enterprise

Case Study: League

League cuts product development cycle times in half with Claude

League has spent almost 12 years building software for health plans and providers. The company works in an industry where new tools typically wait weeks to get off the ground, yet roughly 98% of its code is AI-authored. We asked CEO and Co-founder Dan Galperin, SVP of Data and AI Engineering Jordan Christensen, and AVP of AI Transformation Signy Roland how they move this fast in a highly regulated industry.

Anthropic: Why did you choose Claude, and what stands out to you about its frontier capabilities?

Dan Galperin, League: What Anthropic has built covers the whole arc of the work in healthcare tech: research, brainstorming, execution, validation, design, security, and more, all in one place, end to end. And it’s connected to the dozens of other tools we already use every day using MCP. Claude also keeps shipping features before we even know we want them. Our engineers, and everyone else, spend their time on harder problems now because we trust Claude with the execution. That has taken us further and faster than we expected.

“Our engineers spend their time on harder problems now because we trust Claude with the execution. That has taken us further and faster than we expected.”
Dan Galperin, CEO and Co-founder, League

Anthropic: What’s the hardest problem your engineering team has handed Claude, and what was the outcome?

Galperin: We build AI agents into the member experiences we ship, and an internal system scores how well each one performs. When one agent scores badly, though, improving it means an engineer rewriting the prompt by hand and guessing. The score tells you if something is off, but it doesn’t tell you how to fix it. Our team set out to close that loop and build something with Claude that reads the scores and rewrites the prompt itself. That is not a feature. It is a small machine-learning system: it has to turn a critique of a bad answer into an actual edit, it has to be stopped from writing a prompt that aces the test cases but fails on real work, and it spans four codebases in two languages.
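
One way to picture that loop is the minimal sketch below. It is not League’s system: it assumes failing cases are critiqued, the critiques drive a rewrite, and a held-out set (a standard guard against overfitting, swapped in here) decides whether the rewrite is kept. All names, cases, and the toy scorer are hypothetical stand-ins for what would be model calls.

```python
from statistics import mean


def improve_prompt(prompt, train, holdout, score, critique, rewrite, rounds=3):
    """Hypothetical loop: keep a rewrite only if unseen cases score higher."""
    best = prompt
    best_holdout = mean(score(best, case) for case in holdout)
    for _ in range(rounds):
        failures = [case for case in train if score(best, case) < 1.0]
        if not failures:
            break
        # The rewriter sees critiques of training failures, never the holdout.
        candidate = rewrite(best, [critique(case) for case in failures])
        candidate_holdout = mean(score(candidate, case) for case in holdout)
        if candidate_holdout > best_holdout:
            best, best_holdout = candidate, candidate_holdout
    return best


# Assumed toy data: (question, topic) pairs.
train = [("What is my copay?", "costs")]
holdout = [("How much is an MRI?", "costs")]


def score(prompt, case):
    # Toy scorer: passes if the prompt names the topic or quotes the question.
    question, topic = case
    return float(topic in prompt or question in prompt)


def critique(case):
    question, topic = case
    return {"question": question, "topic": topic}


def generalize(prompt, notes):
    # Adds the missed topic, which also helps on unseen questions.
    return prompt + " Cover: " + ", ".join(n["topic"] for n in notes)


def memorize(prompt, notes):
    # Pastes in the test question, which only helps on that exact case.
    return prompt + " " + " ".join(n["question"] for n in notes)


base = "Answer member questions."
kept = improve_prompt(base, train, holdout, score, critique, generalize)
rejected = improve_prompt(base, train, holdout, score, critique, memorize)
print(kept)      # Answer member questions. Cover: costs
print(rejected)  # Answer member questions.
```

The memorizing rewrite passes the training case but gains nothing on the held-out one, so the original prompt stays in place.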

First came an exploratory session with Fable running parallel agents to work out what to build. That session produced the biggest transcript anyone at League has on disk. Then came the implementation, deliberately broken into eight stacked pull requests so each layer could be reviewed on its own instead of landing as one unreviewable blob. All eight merged, roughly 48,000 lines across 271 files. The manual guesswork was gone: a failing agent now gets its prompt rewritten automatically. And in that early exploration, Claude arrived at an approach matching GEPA, a published prompt-evolution technique nobody had pointed it to, then ran the check that confirmed the two were the same.
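
For a sense of what prompt evolution in the style of GEPA involves, here is a simplified sketch of one step: choosing which prompt to mutate next. Rather than always taking the best average, it keeps every candidate that is best on at least one test case and samples in proportion to those wins. This is a rough illustration, not GEPA’s full algorithm or League’s code, and the candidate names and scores are made up.

```python
import random
from collections import Counter


def case_wins(scores):
    """Count how many test cases each candidate prompt leads (ties count)."""
    wins = Counter()
    num_cases = len(next(iter(scores.values())))
    for i in range(num_cases):
        top = max(row[i] for row in scores.values())
        wins.update(name for name, row in scores.items() if row[i] == top)
    return wins


def pick_parent(scores, rng):
    """Sample the next prompt to mutate, weighted by per-case wins."""
    wins = case_wins(scores)
    return rng.choices(list(wins), weights=list(wins.values()))[0]


# Assumed scores: one row per candidate prompt, one column per test case.
scores = {
    "A": [0.9, 0.2, 0.8],
    "B": [0.3, 0.9, 0.4],
    "C": [0.5, 0.1, 0.6],
}
print(dict(case_wins(scores)))  # {'A': 2, 'B': 1}
parent = pick_parent(scores, random.Random(0))
```

Picking by average alone would always choose A. Keeping B in the pool preserves whatever it does well on the one case where A is weak.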

Anthropic: One of your engineers recently shared a picture of a workflow running 50 parallel agents. What keeps that work on Claude?

Jordan Christensen, League: I use other agentic coding systems and platforms as well, and I always just keep coming back to the trust. With Claude, I know it’s going to do the thing that I need done. As I give it harder problems, it keeps handling them. That’s the whole reason you can run fifty agents at once on one problem. Our engineers do that through Swarm, our own orchestration layer built on Claude Code. Each agent takes a real piece of the build, writes the code, runs the tests, and opens a pull request. Nobody is watching them work, and nobody needs to, because none of it ships until an engineer reviews it and signs off.
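
The shape of that workflow (fan out unattended, then gate on human review) can be sketched as follows. Swarm’s internals are not described here, so the thread pool, `run_agent`, `PullRequest`, and the reviewer name are all assumptions; the agent is a stub rather than a real Claude Code call.

```python
from concurrent.futures import ThreadPoolExecutor
from dataclasses import dataclass
from typing import Optional


@dataclass
class PullRequest:
    task: str
    tests_passed: bool
    approved_by: Optional[str] = None  # set only by a human reviewer


def run_agent(task):
    # Hypothetical stub for "write code, run tests, open a pull request".
    # One task is hard-coded to fail its tests for illustration.
    return PullRequest(task=task, tests_passed=(task != "piece-7"))


def can_ship(pr):
    # Assumed gate: passing tests and an engineer's sign-off are both required.
    return pr.tests_passed and pr.approved_by is not None


tasks = [f"piece-{i}" for i in range(50)]
with ThreadPoolExecutor(max_workers=50) as pool:
    prs = list(pool.map(run_agent, tasks))  # results keep the task order

before_review = [pr.task for pr in prs if can_ship(pr)]
prs[3].approved_by = "reviewer-1"  # hypothetical reviewer
prs[7].approved_by = "reviewer-1"
after_review = [pr.task for pr in prs if can_ship(pr)]
print(before_review, after_review)  # [] ['piece-3']
```

The control sits at the merge step, which is why the agents themselves can run unsupervised.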

The ceiling also keeps moving. Every release I’ve picked up has let me hand off something I was still doing by hand a month before that. The question we’re asking now is how ambitious we can be, while keeping the level of safety and security our industry requires.

Anthropic: Did you run an evaluation against what you were already using?

Signy Roland, League: There was no eval. After Opus 4.5 came out in December, we just realized we needed to have it, and we were willing to commit to a minimum spend, which we blew through very quickly. It was just a matter of getting it into people’s hands and making sure they were actually using it. This was the one we knew was going to make a huge difference this year.

Galperin: What was released in December was a massive step function in the ability to agentically create and solve problems. I showed up at our company conference in January and said that by mid-year I expected everyone on our team to be a manager of agents. It happened much sooner than that, around March.

Anthropic: What changed for the people who don’t write code?

Roland: For the teams that aren’t coders or engineers, they went from AI telling them how to do something to AI just doing it. Our finance team is the clearest example. They now have more than 60 automated processes for month-end, quarter-end, and payroll, work that all used to be handled manually. The earlier tools we had tried could set up the plan or tell you which formula to use in a spreadsheet. Doing the work itself was the part only Claude unlocked, and it has been a big eye-opener for everyone. I am someone with zero computer engineering background, and even I have opened a pull request.

“Security is the first question on everything we do, and Anthropic clearly treats it the same way. We can set the boundaries we need.”
Dan Galperin, CEO and Co-founder, League

Anthropic: How far does that go across the rest of the company?

Roland: Everyone’s roles are blurring. Infrastructure teams like compliance, legal and finance are now coding, along with our COO. We are also all designing with Claude Design. Getting ready for our all-hands used to mean setting aside hours or days just to make slides. Now the content for our weekly town hall and company conference come out of Claude Design, with our own design system and branding built in, so we are not spending hours polishing decks anymore. That’s just one example. Nothing feels intimidating now. There is a lot of work I used to procrastinate on that today I just get Claude to do a first draft.

Anthropic: How do you square all of that speed with healthcare’s regulators, and where does it go from here?

Galperin: Security is the first question on everything we do, and Anthropic clearly treats it the same way. The controls reflect that: we can tier model access, manage which connectors are available and to whom, and set the boundaries we need. Claude Security itself has been excellent. The spend and usage transparency is the best we have seen in this market. Most importantly, Anthropic already understands what it takes to operate in a regulated industry, and that shows up in how they build. What it adds up to is that our whole R&D process now runs on what we call bets: a small team takes two or three weeks to build out an ambitious idea we would previously have ruled out as taking too long, and comes back with a working prototype we can put in front of the market. The cycle is insanely fast, and our ability to experiment and execute on those bets is phenomenal.
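
To make tiered model access and per-group connectors concrete, here is a minimal sketch of a deny-by-default check. It is not Claude Enterprise’s admin interface or League’s policy; the group names, tier numbers, and connector names are hypothetical.

```python
# Hypothetical policy: highest model tier and allowed connectors per group.
POLICY = {
    "engineering": {"max_tier": 3, "connectors": {"source-control", "tickets"}},
    "finance": {"max_tier": 2, "connectors": {"spreadsheets"}},
}


def allowed(group, model_tier, connector=None):
    """Deny by default: anything not explicitly granted is refused."""
    rules = POLICY.get(group)
    if rules is None or model_tier > rules["max_tier"]:
        return False
    return connector is None or connector in rules["connectors"]


print(allowed("finance", 2, "spreadsheets"))    # True
print(allowed("finance", 2, "source-control"))  # False: connector not granted
print(allowed("finance", 3))                    # False: tier too high
print(allowed("contractors", 1))                # False: unknown group
```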