Legora helps lawyers work more efficiently with Claude

Industry: Legal
Company size: Small
Product: Claude Platform
Location: Europe

18% higher performance on large legal evaluation set
Enterprise-grade reliability and consistency in legal workflows

Legora builds AI-powered legal technology that helps law firms and in-house legal teams work more efficiently. The company uses Claude throughout the platform to power assistant tools, document review, and intelligent workflows.

With Claude, Legora:

  • Offers flexible agentic workflows across their entire legal platform
  • Accelerates development speed using Claude Code
  • Enables lawyers to focus on quality and efficiency rather than routine tasks

Legal teams need AI that keeps pace with their evolving practice

Legal work demands precision that most AI models can't deliver. As law firms race to adopt AI, they often discover that general-purpose models struggle with specialized legal terminology, miss critical nuances in contracts, and fail to adapt when regulations change. For legal technology companies, the challenge is clear: find AI models sophisticated enough to handle the complexity of legal practice.

"AI is becoming fundamental to how legal work gets done and will reshape how law firms and in-house teams operate," said Max Junestrand, CEO of Legora. Building effective legal AI means finding models that meet the exacting standards of legal professionals: understanding context across hundreds of pages, catching the details that determine case outcomes, and staying accurate throughout.

Selecting Claude for superior instruction following and flexibility

When evaluating AI models, Legora prioritized intelligence and adaptability. Their platform required a model that could handle complex legal workflows while staying flexible enough to evolve with changing client needs.

"We have found Claude to be brilliant at instruction following, and at building agents and agentic workflows," said Junestrand. "Claude's exceptional intelligence is what truly sets it apart for us."

Claude Sonnet 4 scored 18% higher on Legora's large proprietary legal evaluation set, which covers big, complex tasks. The largest gains came from staying consistent across large tasks and documents and from accurately following complex instructions.

These gains let Legora build more sophisticated features. Where rigid AI solutions force companies into predefined patterns, Claude is flexible enough for Legora users to create custom workflows tailored to specific legal practices and client requirements.

Claude powers collaborative AI across the Legora platform

Legora has integrated Claude throughout their legal technology stack, creating an AI system that adapts to how lawyers actually work. It includes:

  • Assistant tools that help lawyers quickly find relevant information and draft documents
  • Tabular review capabilities for analyzing structured legal data
  • Agentic workflows that adapt to different practice areas and case types

Legora's expertise in AI meant they could implement Claude quickly. "We are very familiar with AI implementation, so we were up and running with Claude in no time at all," Junestrand noted. Rapid deployment let the team start improving the platform immediately and get new capabilities into lawyers' hands sooner.

Empowering lawyers to focus on what matters most

Integrating Claude has changed how Legora serves their legal clients. Rather than simply automating tasks, Legora uses Claude to build systems that extend lawyers' capabilities while preserving their central role in legal practice.

"We're helping lawyers reduce the workload attached to some specific tasks, enabling them to review and research with precision, draft smarter, and collaborate seamlessly," Junestrand explained. In this approach, AI supports legal professionals not by replacing their judgment but by removing friction from routine tasks, so lawyers can focus on strategy and client advocacy.

The benefits reach beyond individual productivity gains. "Claude gives us the flexibility to build more diverse solutions faster," Junestrand said. That flexibility matters in legal tech, where every practice area and jurisdiction has different requirements.

Building the future of collaborative legal AI

Looking ahead, Legora sees AI transforming legal practice, with humans at the center. "At Legora, we have a strong belief that humans alongside AI will outperform even the very best AI tools alone, and outperform humans without AI," Junestrand said.

This philosophy drives their expanding collaboration with Anthropic. Beyond their current platform, Legora now uses Claude Code to accelerate development. "Technology doesn't stand still—you have to stay at the forefront of innovation to deliver the best services to clients," Junestrand emphasized. "We are a company that continues to innovate and evolve our solutions, and we require partners that enable us to do this."

With Claude as their foundation, Legora is building toward a future of legal technology in which AI enhances rather than replaces the essential human elements of legal work.
