Case study | Claude Platform

Lex streamlines the writing process with Claude

Industry: Entertainment
Company size: Small
Product: Claude Platform
Location: North America

25,000 signups within 24 hours of launch
50% reduction in cost vs. a competitive model

Lex, an AI-powered writing platform, uses Claude to help professionals, academics, and creative writers improve their content and streamline the writing process.

With Claude, Lex saw:

  • 25,000 signups within 24 hours of launch
  • 20-30% decrease in monthly customer churn
  • 50% decrease in cost compared with the model it previously used

Improving creative writing tools

Nathan Baschez, Lex’s founder, saw a gap in the market for high-quality writing tools. He explains, "The tools that writers and editors use in their workflow aren't nearly as good as those used by programmers and designers." Baschez envisioned a platform that could rival industry-standard creative tools like Adobe Photoshop, but for writing.

The Lex team initially focused on improving the user interface for writers, addressing pain points like cumbersome change tracking. They soon realized that generative AI could improve the writing process itself through instant feedback, idea generation, and personalized learning.

Choosing Claude for a more human touch

After experimenting with various large language models, Lex chose Claude as its primary AI model based on tone, cost, and quality of output.

Baschez described Claude's output as more natural and human-like. "Claude is like a sage editor. Its tone and personality give its answers a smarter, more human vibe. It feels less bullet point-y and less robot-generated."

“Cost was another consideration,” notes Baschez. “A 50% reduction in cost from a competitive model we had previously used was helpful to the business!”

Lex's decision to use Claude was also based on qualitative improvements in user experience. Baschez explains, "We focus on how the advice impacts users emotionally. It's like casting the right actor - Claude's 'voice' matched the brand and user experience we wanted to create."

Transforming the writing process with AI assistance

Lex uses Claude in four key ways to enhance the writing experience:

  • AI-powered comments: Users can tag the AI in comments for specific feedback or revisions on highlighted text.
  • High-level document feedback: Claude provides comprehensive feedback, identifying weak arguments and suggesting improvements.
  • Customizable prompts: Users can create and share saved prompts for consistent feedback across teams or projects.
  • Style and brevity checks: Claude helps refine prose by suggesting ways to streamline text and adhere to style guidelines.
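
The following is a minimal sketch of how a request that pairs a saved prompt with either a whole document or a highlighted passage could be assembled, not Lex's actual implementation. The names `SavedPrompt` and `build_request`, the tag names, and the default wording are all hypothetical.

```python
from dataclasses import dataclass
from typing import Optional, Tuple


@dataclass(frozen=True)
class SavedPrompt:
    """Hypothetical reusable prompt that a team could save and share."""
    name: str
    instructions: str


def build_request(prompt: SavedPrompt, document: str,
                  selection: Optional[Tuple[int, int]] = None,
                  comment: str = "") -> dict:
    """Hypothetical helper: combine a saved prompt, a draft, and a comment."""
    # Always include the full draft so the model has context.
    parts = [f"<document>\n{document}\n</document>"]
    if selection is None:
        default = "Give high-level feedback on the whole document."
    else:
        start, end = selection
        if not 0 <= start < end <= len(document):
            raise ValueError("selection is outside the document")
        # Assumed tag name; marks the passage the user highlighted.
        parts.append(f"<highlight>\n{document[start:end]}\n</highlight>")
        default = "Give feedback on the highlighted passage."
    # The user's comment takes priority over the default request.
    parts.append(comment or default)
    return {
        "system": prompt.instructions,
        "messages": [{"role": "user", "content": "\n\n".join(parts)}],
    }


brevity = SavedPrompt("Brevity check", "You are an editor. Suggest tighter phrasing.")
draft = "In order to write well, revise often."
comment_request = build_request(brevity, draft, (0, 11), "Can this be shorter?")
document_request = build_request(brevity, draft)
```

Keeping the saved instructions separate from the draft is one way to give everyone on a team the same kind of feedback, whatever text they submit.
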

Driving impact for Lex and its users

Adopting Claude immediately boosted growth and user satisfaction for Lex. Within 24 hours of launching its AI-powered features, Lex saw 25,000 new signups. After fully implementing Claude, it saw a 20-30% reduction in monthly churn and a 50% decrease in cost.

The impact on individual writers has been equally impressive. Baschez shares, “Lex has helped me build confidence and publish in a way I never could have or would have before. It makes writing feel less agonizing and anxiety-inducing to have real feedback to work against.”

This sentiment resonates across Lex's diverse user base, from business professionals to academics to creative writers. Users consistently report increased confidence, productivity, and willingness to tackle challenging writing projects. Baschez adds, "Before AI, very few people had access to a good editor. Now, anyone can have instant access to high-quality writing assistance."

With Claude, Lex has created a writing environment that feels like collaborating with a knowledgeable, supportive editor rather than a robotic assistant. This human-like interaction has transformed the writing process for thousands of users, helping them overcome writer’s block and produce higher-quality content.

Looking forward

As Lex evolves, Baschez and his team are refining the user experience, building an interface that lets writers compare versions, collaborate with AI, and navigate complex writing projects with ease.

This approach lets Lex play to its strengths while leveraging Anthropic's AI expertise. "We're focused on improving our application layer, while Anthropic is focused on developing even better models for us to use," Baschez notes.

With Claude, Lex aims to set a new standard for digital writing tools, making the writing process more efficient and rewarding while helping writers in every domain be more creative and productive.

"AI can help you agonize less while writing, getting work done faster. But it can also push you to think more deeply about your content. By facilitating fluid revisions and offering diverse perspectives, Claude will ultimately help create better writing for everyone."

Nathan Baschez, Founder and CEO

Author’s note: This case study was written with help from Lex!
