Case study | Claude Code

LG CNS modernizes 20-year-old enterprise systems with Claude

Industry: Professional services
Company size: Large
Product: Claude Code
Partner: AWS
Location: Asia Pacific

99.1% API conversion completion: 2,888 of 2,913 APIs migrated from a 20-year-old legacy system

7-month full migration: delivered at roughly 50% of the cost of a conventional rebuild

LG CNS is the IT services and digital transformation arm of LG Group, with approximately 7,000 employees and $4.2 billion in 2025 revenue. The company has built and operated mission-critical systems for financial institutions, manufacturers, and public-sector organizations for more than 35 years. Claude Code is the engine of its newest offering, LG CNS Build Factory: a turnkey software development service that modernizes decades-old enterprise systems at production scale.

With Claude, LG CNS:

  • Converted 2,888 of 2,913 APIs from a 20-year-old legacy system, a 99.1% completion rate
  • Delivered a multimillion-dollar system migration in seven months, at roughly 50% of the cost of a conventional rebuild
  • Migrated 1,340 screens from a proprietary legacy frontend platform to React, with backend and frontend converted simultaneously on 24/7 parallel tracks
  • Adopted Claude Code as the standard development approach across the 200-engineer Build Center
  • Made a new category of project viable: modernizations that customers had deferred for years because of cost, risk, and specialist shortages

The challenge

The modernization projects that never get started

The migration requests landing at LG CNS follow a pattern. Customers need stored procedures over 10,000 lines long moved to a modern database, or Oracle Forms screens rebuilt in React. Many need to retire MiPlatform, a proprietary UI platform that dominated Korean enterprise IT two decades ago and has now reached end of service.

These systems are mission-critical, but the engineers who understand them are scarce and the documentation is thin. “From the customer’s perspective, modernization is clearly necessary, but cost, timeline, and quality risks make it difficult to initiate,” explained Hyosup Bae, Director and Head of Build Center at LG CNS.

One engagement made the bind concrete. A Korean construction company ran its projects on a 20-year-old project management system covering everything from winning an order through final settlement. The company needed to move onto a modern stack, with a fixed deadline and a tightly constrained budget.

Conventional delivery would have taken at least twice the available time and money, at an estimated cost of several billion Korean won. Offshore development did not change the math: having dozens of developers write in parallel against a poorly documented codebase makes consistency harder to achieve, not easier. Without a different approach, the project was not going to start.

The solution

A software factory built around Claude Code

LG CNS tested multiple models, starting from the position that public benchmarks are useful only as a reference point. The criterion that mattered most was task completion: does the model finish what it was asked to do? The team evaluated planning capability, to-do sequencing, tool-calling behavior, and what happened when a model hit an error. Could it find an alternative path, or did it stall?
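
Two of these criteria, completion and error recovery, are simple to express. The minimal sketch below assumes each attempt is logged with two flags; the Run record, the score function, and the sample values are all hypothetical.

```python
from dataclasses import dataclass
from typing import Optional


@dataclass
class Run:
    """Hypothetical record of one model attempt at one task."""
    completed: bool  # did the model finish what it was asked to do?
    hit_error: bool  # did a command or tool call fail along the way?


def score(runs: list[Run]) -> dict[str, Optional[float]]:
    """Return the overall completion rate and the recovery rate after errors."""
    errored = [r for r in runs if r.hit_error]
    completion = sum(r.completed for r in runs) / len(runs)
    # Recovery is undefined when no run ever hit an error.
    recovery = sum(r.completed for r in errored) / len(errored) if errored else None
    return {"completion": completion, "recovery": recovery}


# Placeholder values for illustration, not evaluation results.
sample = [Run(True, False), Run(True, True), Run(False, True), Run(True, False)]
print(score(sample))  # {'completion': 0.75, 'recovery': 0.5}
```

Reporting recovery separately distinguishes a model that rarely fails from one that fails and then finds another path.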

Claude stood out for understanding intent, not just instructions. “While other models were able to execute given tasks reasonably well, Claude often interpreted what was not explicitly stated and proposed outputs that were more closely aligned with the underlying objective of the problem,” Bae said. The difference was clearest in architecture design for large projects, where Claude behaved “less like a code generator and more like a consultant that could understand the problem and propose a direction for solving it.”

Access mattered as much as capability. LG CNS reaches Claude through Amazon Bedrock, which lets the team run Claude inside the AWS security configurations its enterprise customers already have in place. For clients in regulated industries such as financial services, that changed the nature of the adoption discussion. “The conversation shifts from ‘Can we trust this model?’ to ‘How can we use a technology that is already within our security boundary?’” Bae noted.
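
One way to route Claude Code through Bedrock is with environment variables, so that requests use AWS credentials the customer already governs. This is a rough sketch rather than LG CNS's configuration: the helper names, the region, and the profile name are assumptions, and a real setup also needs model access and IAM permissions granted in the account.

```python
import os
import subprocess
from typing import Optional


def bedrock_env(region: str, profile: str, base: Optional[dict] = None) -> dict:
    """Hypothetical helper: copy an environment and point Claude Code at Bedrock."""
    env = dict(os.environ if base is None else base)
    env["CLAUDE_CODE_USE_BEDROCK"] = "1"  # send model requests through Bedrock
    env["AWS_REGION"] = region            # region that serves the requests
    env["AWS_PROFILE"] = profile          # named AWS credentials profile to use
    return env


def run_claude(prompt: str, workdir: str, env: dict) -> str:
    """Run Claude Code non-interactively (-p) and return what it prints."""
    result = subprocess.run(
        ["claude", "-p", prompt],
        cwd=workdir, env=env, capture_output=True, text=True, check=True,
    )
    return result.stdout


# Assumed region and profile name, for illustration only.
env = bedrock_env("ap-northeast-2", "customer-project")
```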

Selecting the model was only half the equation. Enterprise customers need far more than generated code: they expect security, compliance, testing, and uniform quality across thousands of APIs and screens.

To deliver that, the Build Center, LG CNS’s 200-engineer technology delivery organization, built an engineering orchestration layer around Claude Code. The harness connects legacy analysis, business logic extraction, code generation, testing, verification, and quality management.
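
One plausible way to connect those six stages is as a gated pipeline, where each API or screen advances only if the previous stage passes. The sketch below assumes that structure; the run_pipeline function, the status strings, and the item names are hypothetical, and the stages are stubs.

```python
from typing import Callable

STAGES = [
    "legacy_analysis", "logic_extraction", "code_generation",
    "testing", "verification", "quality_management",
]


def run_pipeline(
    items: list[str], stages: dict[str, Callable[[str], bool]]
) -> dict[str, str]:
    """Hypothetical gate runner: record where each item stops, or 'done'."""
    status = {}
    for item in items:
        status[item] = "done"
        for name in STAGES:
            if not stages[name](item):
                status[item] = f"blocked:{name}"
                break  # later stages never see an item that failed a gate
    return status


# Stub stages: everything passes except one made-up item at the testing gate.
stages = {name: (lambda item: True) for name in STAGES}
stages["testing"] = lambda item: item != "settle_contract"
print(run_pipeline(["create_order", "settle_contract"], stages))
# {'create_order': 'done', 'settle_contract': 'blocked:testing'}
```

Holding every item to the same gates is one way to keep quality uniform across thousands of APIs and screens.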

A typical project runs in pods of five to seven people, covering the Solution Owner, Architect, Engineer, and DevOps roles. Work starts with planning: the team presents the project objective and intent to Claude and asks it to propose an approach.

Once the direction is set, work is decomposed into small, clearly scoped tasks defined in YAML. Context is chained through the local file system, with each stage’s output stored as files and passed to the next. The team relies on Claude Opus 4.6 for core work: architecture design, legacy analysis, complex code generation, and multi-step workflow execution.
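
The chaining idea can be sketched in a few lines. The task schema (id, inputs, output) and the file names are this sketch's own placeholders. To stay self-contained, the tasks are written as the dictionaries a YAML loader would produce, and a stub stands in for the model call.

```python
import tempfile
from pathlib import Path
from typing import Callable

# Hypothetical task definitions. In YAML, the first entry would read:
#   - id: analyze
#     inputs: [legacy.sql]
#     output: analysis.md
TASKS = [
    {"id": "analyze", "inputs": ["legacy.sql"], "output": "analysis.md"},
    {"id": "generate", "inputs": ["analysis.md"], "output": "service.py"},
]


def run_chain(tasks: list[dict], workdir: Path, model: Callable[[str, str], str]) -> None:
    """Run tasks in order; each one sees only the files it declares as inputs."""
    for task in tasks:
        context = "\n".join(
            (workdir / name).read_text(encoding="utf-8") for name in task["inputs"]
        )
        # The output file is the only thing passed on to later tasks.
        (workdir / task["output"]).write_text(model(task["id"], context), encoding="utf-8")


def stub_model(task_id: str, context: str) -> str:
    """Stand-in for a model call: wraps the context in the task id."""
    return f"{task_id}({context})"


with tempfile.TemporaryDirectory() as tmp:
    workdir = Path(tmp)
    (workdir / "legacy.sql").write_text("PROC", encoding="utf-8")
    run_chain(TASKS, workdir, stub_model)
    final = (workdir / "service.py").read_text(encoding="utf-8")

print(final)  # generate(analyze(PROC))
```

Because each task starts from its declared files rather than a running conversation, context does not pile up from one stage to the next, and intermediate outputs can be inspected or regenerated.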

The file-mediated approach began as a workaround. Before the 1M-token context window and memory features arrived, the team’s hardest engineering problem was preventing quality from degrading as context accumulated. The patterns LG CNS designed to solve it (persistent file-based memory and multi-agent coordination through file handoffs) anticipated capabilities Anthropic later shipped natively.

The team still treats decomposition and context chaining as core strategy. At enterprise scale, maintaining a clear context taxonomy and consistent output matters more than raw context length.
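
File handoffs between agents need some way to stop two agents from taking the same task. A common technique, used here as an assumption rather than as LG CNS's design, is to claim a task by renaming its file, relying on rename being atomic within one POSIX file system. The directory layout, the .task extension, and claim_next are hypothetical.

```python
import tempfile
from pathlib import Path
from typing import Optional


def claim_next(root: Path, agent: str) -> Optional[Path]:
    """Hypothetical handoff: move one pending task into this agent's name."""
    claimed = root / "claimed"
    claimed.mkdir(exist_ok=True)
    for task in sorted((root / "pending").glob("*.task")):
        target = claimed / f"{agent}__{task.name}"
        try:
            task.rename(target)
        except FileNotFoundError:
            continue  # another agent renamed it first, so try the next one
        return target
    return None  # nothing left to claim


with tempfile.TemporaryDirectory() as tmp:
    root = Path(tmp)
    (root / "pending").mkdir()
    for name in ("001.task", "002.task"):
        (root / "pending" / name).write_text("placeholder", encoding="utf-8")
    paths = [claim_next(root, agent) for agent in ("a", "b", "c")]
    claims = [p.name if p else None for p in paths]

print(claims)  # ['a__001.task', 'b__002.task', None]
```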

The design philosophy is deliberately restrained. “Trust the model,” Bae advised. “Building an overly thick harness to prevent every possible failure constrains the model’s performance and increases token consumption.” Instead, LG CNS uses a thin, multi-layered harness, with lightweight layers for validation, context scoping, and quality checks that preserve Claude’s ability to reason while providing the stability enterprise projects require.
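
As a minimal sketch of what "thin" might mean in practice, the harness below limits what the model sees, checks what it returns, and feeds failures back, without prescribing how the task is solved. The function names, the two checks, and the single retry are assumptions for illustration, and the model is a stub.

```python
import ast
from typing import Callable


def parses(code: str) -> bool:
    """Validation layer: is the output syntactically valid Python?"""
    try:
        ast.parse(code)
        return True
    except SyntaxError:
        return False


# Hypothetical checks: one for validation, one for quality.
CHECKS = {"parses": parses, "no_todo": lambda code: "TODO" not in code}


def thin_harness(model: Callable[[str], str], task: str,
                 files: dict[str, str], wanted: list[str], retries: int = 1) -> str:
    """Scope the context, call the model, and retry with feedback on failure."""
    # Context scoping layer: include only the files this task needs.
    prompt = "\n".join([task] + [files[name] for name in wanted])
    for _ in range(retries + 1):
        output = model(prompt)
        failed = [name for name, check in CHECKS.items() if not check(output)]
        if not failed:
            return output
        # Report what failed and leave the fix to the model.
        prompt += f"\nPrevious attempt:\n{output}\nFailed checks: {', '.join(failed)}"
    raise RuntimeError(f"checks still failing: {failed}")


def stub_model(prompt: str) -> str:
    """Stand-in model: returns broken code until it sees feedback."""
    return "def f():\n    return 1\n" if "Failed checks" in prompt else "def f(:"


result = thin_harness(stub_model, "Port f", {"a.sql": "A", "b.sql": "B"}, ["a.sql"])
```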

The outcome

Proof on a real customer system

The approach was validated on the construction company’s project management system itself: a multi-billion-won, next-generation rebuild delivered between November 2025 and June 2026, at roughly 50% of the cost of a conventional rebuild. The system went live in June 2026.

The project achieved a 99.1% API mapping completion rate, with 2,888 of 2,913 APIs converted. On the frontend, 1,340 screens moved from MiPlatform to React across a main portal and a partner portal. Backend and frontend conversion ran simultaneously through 24/7 parallel-track operations.
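
The completion figure follows directly from the two counts, and the same calculation can list what remains. This sketch assumes each legacy API has a unique identifier; the coverage function and the generated identifiers are hypothetical, and only the counts come from the project.

```python
def coverage(legacy: set[str], converted: set[str]) -> tuple[float, set[str]]:
    """Hypothetical helper: percentage converted, plus the APIs still unmapped."""
    remaining = legacy - converted
    rate = 100 * (len(legacy) - len(remaining)) / len(legacy)
    return rate, remaining


# Synthetic identifiers sized to match the reported counts.
legacy = {f"api_{i}" for i in range(2913)}
converted = {f"api_{i}" for i in range(2888)}

rate, remaining = coverage(legacy, converted)
print(f"{rate:.1f}% complete, {len(remaining)} remaining")  # 99.1% complete, 25 remaining
```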

“The ROI is not simply that we did it faster,” Bae said. “The ROI is that we made a previously difficult-to-start project possible.”

The work itself has shifted for senior engineers. Their role now centers on setting direction: defining the tasks a large-scale project requires, decomposing them along the right boundaries, and establishing the work sequence and chaining strategy between them. “Once the strategy and direction are set correctly, the details are then refined to fit the on-site situation and the nature of each individual task,” Bae explained.
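
Establishing a work sequence can be viewed as a dependency problem: once the boundaries are drawn, a topological sort shows which tasks can run at the same time. That framing, the task names, and their dependencies are assumptions made for this sketch, not a description of LG CNS's tooling.

```python
from graphlib import TopologicalSorter

# Hypothetical decomposition: each task maps to the tasks it depends on.
DEPENDENCIES = {
    "api_contract": set(),
    "db_schema": set(),
    "order_api": {"api_contract", "db_schema"},
    "order_screen": {"api_contract"},
    "integration_test": {"order_api", "order_screen"},
}


def waves(dependencies: dict[str, set[str]]) -> list[list[str]]:
    """Group tasks into waves whose members have no dependency on each other."""
    sorter = TopologicalSorter(dependencies)
    sorter.prepare()  # raises CycleError if the decomposition is circular
    result = []
    while sorter.is_active():
        ready = sorted(sorter.get_ready())
        result.append(ready)
        sorter.done(*ready)
    return result


print(waves(DEPENDENCIES))
# [['api_contract', 'db_schema'], ['order_api', 'order_screen'], ['integration_test']]
```

In this example the screen depends on the API contract rather than on the finished API, which lets backend and frontend work land in the same wave.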

For customers, the most meaningful change is not speed. Migrations they had deferred for years are now realistic options, discussed not as open-ended risks but as executable transformation roadmaps. “The most memorable customer reaction has been the realization that this is now possible,” Bae said.

LG CNS plans to develop LG CNS Build Factory into a rigorous, verifiable modernization discipline, investing in deterministic validation through decision-making, automated quality measurement against golden datasets, and a harness that improves itself over time. As the team sees it, the two layers compound.

“The model gets more capable, the harness becomes more sophisticated, and as the two evolve together, the quality and scale of modernization outcomes we can deliver to customers will continue to improve,” Bae said.
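
Measurement against golden datasets, one of the planned investments, generally means replaying recorded inputs through the migrated code and comparing the results with known-good outputs. The following is a small sketch of that general technique; the settlement rule, the function names, and the two cases are invented for illustration.

```python
from typing import Callable


def measure(golden: list[tuple[tuple, int]], fn: Callable[..., int]):
    """Hypothetical check: return the pass rate and a list of mismatches."""
    mismatches = []
    for args, expected in golden:
        actual = fn(*args)
        if actual != expected:
            mismatches.append((args, expected, actual))
    return 1 - len(mismatches) / len(golden), mismatches


def migrated_settlement(amount: int, retention_pct: int) -> int:
    """Made-up migrated rule: subtract the retention, rounded down."""
    return amount - amount * retention_pct // 100


# Invented cases. The second assumes the legacy system rounded retention up.
GOLDEN = [((1_000_000, 10), 900_000), ((999, 10), 899)]

pass_rate, mismatches = measure(GOLDEN, migrated_settlement)
print(pass_rate, mismatches)  # 0.5 [((999, 10), 899, 900)]
```

The comparison is deterministic, so a small behavioral difference such as a rounding rule shows up as a concrete failing case.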
