Case study | Claude Platform

Lindy empowers teams to scale with AI Agents powered by Claude

Industry: Software
Company size: Small
Product: Claude Platform
Location: North America

10x customer growth since implementing Claude

72% reduction in time-to-qualified-lead for sales teams

Lindy, an AI-powered automation platform, enables businesses to create AI agents that work alongside human teams, automating repetitive tasks so people can focus on strategic, creative work that drives real business value.

Since implementing Claude Sonnet 3.5 as the default model for their agents, Lindy has achieved 10x customer growth.

With Claude, Lindy AI agents:

  • Book 40+ prospect meetings monthly while sales reps focus on high-value conversations
  • Handle over 70% of routine support tickets, freeing teams for complex problem-solving
  • Reduce time-to-qualified-lead by 72% for sales teams
  • Deliver 3-5x productivity gains across customers’ go-to-market and support workflows
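A percentage reduction in time is easier to picture as a speedup factor. The short sketch below converts one into the other. The 50-hour and 14-hour values are hypothetical numbers chosen only to produce a 72% drop; the case study does not report baseline times or say how the metric was measured.

```python
def reduction(before: float, after: float) -> float:
    """Return the fractional drop from `before` to `after`."""
    return (before - after) / before


def speedup(fractional_reduction: float) -> float:
    """Return how many times faster the process runs after the drop."""
    return 1 / (1 - fractional_reduction)


# Hypothetical durations for illustration, not Lindy data.
before_hours, after_hours = 50.0, 14.0
drop = reduction(before_hours, after_hours)
print(f"{drop:.0%} reduction, {speedup(drop):.1f}x faster")  # 72% reduction, 3.6x faster
```

Under this definition, any 72% reduction leaves 28% of the original time, so leads qualify roughly 3.6 times faster regardless of the baseline.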

Elevating human potential through intelligent automation

Lindy set out with an ambitious vision: to build a platform where businesses could create AI agents that handle repetitive knowledge work, so human teams could focus on the creative problem-solving, relationship building, and strategic thinking they do best.

“The vision has always been to build an AI employee that provides both maximum capability and maximum ease of use,” explained Luiz Scheidegger, Head of Engineering at Lindy. “We wanted to give teams leverage—letting them focus on high-impact work while AI handles the repetitive tasks.”

The challenge was finding an AI model that could power agents sophisticated enough to handle ambiguous tasks, make complex tool calls, and communicate naturally, all while maintaining the reliability enterprise customers demand.

Claude delivers the intelligence and reliability Lindy agents need

After extensive evaluation, Lindy chose Claude as its default model. The decision came down to performance in real-world agent scenarios. Customers can select alternative LLMs, but they rarely switch away from Claude.

“Claude models simply performed better in our evals and use cases,” said Scheidegger. “They were able to better navigate ambiguity in large context windows, and to make better tool calls when dealing with complex workflows such as calendar management, natural language conditions, and other critical Lindy needs.”

The team found Claude particularly strong at handling deeply nested data structures that require nuanced reasoning. Calendar handling and natural language conditions, two areas where other models struggled, were where Claude stood out.
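To give a sense of what a tool call over nested data involves, here is a minimal sketch of a calendar tool and a handler that checks the model's arguments. The outer shapes (name, description, and input_schema; tool_use and tool_result blocks) follow Claude's tool use format. The create_event tool, its fields, and the sample call are hypothetical and are not Lindy's implementation.

```python
import json
from datetime import datetime

# Hypothetical tool definition with nested objects and arrays.
CREATE_EVENT_TOOL = {
    "name": "create_event",
    "description": "Create a calendar event. Times are ISO 8601 strings.",
    "input_schema": {
        "type": "object",
        "properties": {
            "title": {"type": "string"},
            "window": {
                "type": "object",
                "properties": {"start": {"type": "string"}, "end": {"type": "string"}},
                "required": ["start", "end"],
            },
            "attendees": {
                "type": "array",
                "items": {
                    "type": "object",
                    "properties": {
                        "email": {"type": "string"},
                        "optional": {"type": "boolean"},
                    },
                    "required": ["email"],
                },
            },
        },
        "required": ["title", "window", "attendees"],
    },
}


def handle_tool_use(block: dict) -> dict:
    """Check the model's arguments and build a tool_result block (no real booking)."""
    result = {"type": "tool_result", "tool_use_id": block["id"]}
    args = block["input"]
    try:
        title = args["title"]
        start = datetime.fromisoformat(args["window"]["start"])
        end = datetime.fromisoformat(args["window"]["end"])
        required = [a["email"] for a in args["attendees"] if not a.get("optional", False)]
        if end <= start:
            raise ValueError("end must be after start")
    except (AttributeError, KeyError, TypeError, ValueError) as err:
        # Report the problem to the model so it can retry with corrected input.
        return {**result, "content": f"invalid input: {err}", "is_error": True}
    minutes = int((end - start).total_seconds() // 60)
    summary = {"title": title, "minutes": minutes, "required": required}
    return {**result, "content": json.dumps(summary)}


# Hypothetical call, written by hand in place of a real model response.
sample_call = {
    "type": "tool_use",
    "id": "call_1",
    "name": "create_event",
    "input": {
        "title": "Pipeline review",
        "window": {"start": "2025-03-03T10:00:00", "end": "2025-03-03T10:45:00"},
        "attendees": [
            {"email": "rep@example.com"},
            {"email": "lead@example.com", "optional": True},
        ],
    },
}
print(handle_tool_use(sample_call)["content"])
```

Every nested field is a place where a model can omit a key or invert a time range, which is one reason accuracy on structured inputs matters for scheduling agents.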

Once customers experienced the quality of Claude-powered agents, they stayed with the default. “Almost no one overrides the default LLM,” Scheidegger noted. “The vast majority of all model calls on the platform are for Claude.”

AI colleagues that enhance team capabilities

At Lindy, Claude powers intelligent agents that work alongside teams in three main areas: go-to-market workflows, customer support, and executive assistance.

In go-to-market workflows, Lindy agents handle initial outreach and qualification, allowing sales professionals to focus on building relationships and closing deals. One SaaS startup uses a Claude-powered Lindy agent to identify leads and personalize initial outreach, booking 40+ meetings monthly. This frees their sales team to concentrate on high-value conversations and strategic account development.
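One plausible way to build a qualification step is with a rule written in plain English that the model evaluates against each lead. The meets_condition helper, the prompt wording, the lead fields, and the stub standing in for a model call are all hypothetical.

```python
import json
from typing import Callable


def meets_condition(record: dict, condition: str, ask_model: Callable[[str], str]) -> bool:
    """Ask a model whether `record` satisfies a plain-English condition."""
    prompt = (
        f"Condition: {condition}\n"
        f"Record: {json.dumps(record)}\n"
        "Does the record meet the condition? Answer only YES or NO."
    )
    # Anything other than a clear YES is treated as not qualified.
    return ask_model(prompt).strip().rstrip(".").upper() == "YES"


def stub_model(prompt: str) -> str:
    """Hypothetical stand-in for a real model call, so the example runs offline."""
    return "YES" if "VP of Sales" in prompt else "NO"


# Hypothetical leads and condition.
leads = [
    {"name": "Lead A", "title": "VP of Sales"},
    {"name": "Lead B", "title": "Intern"},
]
condition = "the contact is senior enough to approve a software purchase"
qualified = [lead["name"] for lead in leads if meets_condition(lead, condition, stub_model)]
print(qualified)  # ['Lead A']
```

Defaulting to "not qualified" on an unclear answer keeps questionable leads out of automated outreach.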

For customer support, Lindy agents resolve routine queries instantly, enabling human agents to tackle complex issues that require greater empathy and creative problem-solving. A bootstrapped productivity tool uses Lindy to provide 24/7 first-line support. Its AI agent resolves over 70% of routine tickets, so the support team can now focus on product feedback, customer success initiatives, and sensitive situations that need human involvement.
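The split between routine tickets and human escalation can be sketched as a routing rule applied to a model's classification. The categories, the 0.8 confidence threshold, and the sensitive flag are illustrative assumptions; the case study does not describe how Lindy routes tickets.

```python
from dataclasses import dataclass

# Hypothetical categories and threshold, chosen for illustration.
ROUTINE_CATEGORIES = {"password_reset", "how_to", "invoice_copy"}
MIN_CONFIDENCE = 0.8


@dataclass
class Classification:
    """Assumed output of an upstream model that has read the ticket."""
    category: str
    confidence: float
    sensitive: bool


def route(c: Classification) -> str:
    """Send a ticket to the agent only if it is routine, clear-cut, and not sensitive."""
    if c.sensitive or c.confidence < MIN_CONFIDENCE:
        return "human"
    return "agent" if c.category in ROUTINE_CATEGORIES else "human"


print(route(Classification("password_reset", 0.95, False)))  # agent
print(route(Classification("password_reset", 0.95, True)))   # human
```

Checking sensitivity and confidence first means uncertain cases go to a person even when the category looks routine.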

As executive assistants, Lindy agents handle scheduling and information synthesis, giving leaders more time for strategic decision-making. One founder uses Lindy to prep daily briefings and manage calendar conflicts. “It feels like I’m delegating to a real team member,” they shared. Handing off that work lets them spend more time on vision, strategy, and team development.
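Managing calendar conflicts starts with finding them. As a minimal sketch, the helper below sorts events by start time and reports overlapping pairs that an agent could then raise in a briefing. The Event type, find_conflicts, and the sample schedule are hypothetical.

```python
from dataclasses import dataclass
from datetime import datetime


@dataclass
class Event:
    """Hypothetical calendar entry; all times are assumed to share a time zone."""
    title: str
    start: datetime
    end: datetime


def find_conflicts(events: list[Event]) -> list[tuple[str, str]]:
    """Return title pairs for overlapping events; back-to-back events do not conflict."""
    ordered = sorted(events, key=lambda e: e.start)
    conflicts = []
    for i, first in enumerate(ordered):
        for second in ordered[i + 1:]:
            if second.start >= first.end:
                break  # Remaining events start no earlier, so none can overlap `first`.
            conflicts.append((first.title, second.title))
    return conflicts


# Hypothetical schedule for one day.
day = [
    Event("Board prep", datetime(2025, 3, 3, 9, 0), datetime(2025, 3, 3, 10, 0)),
    Event("Investor call", datetime(2025, 3, 3, 9, 30), datetime(2025, 3, 3, 10, 30)),
    Event("Team sync", datetime(2025, 3, 3, 10, 30), datetime(2025, 3, 3, 11, 0)),
]
print(find_conflicts(day))  # [('Board prep', 'Investor call')]
```

Detecting the overlap is mechanical; deciding which meeting should move is the ambiguous part, where a model's judgment would come in.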

Empowering teams to do their best work

Claude has unlocked capabilities that transform how Lindy customers think about human-AI collaboration. Teams using Lindy agents see 3-5x productivity gains by eliminating tedious tasks that previously consumed valuable time.

“Our customers consistently tell us that Lindy doesn’t replace team members—it makes existing teams more effective,” said Everett Butler, Head of Marketing at Lindy. “Sales reps close more deals, support agents solve harder problems, and executives make better decisions when they’re not bogged down by repetitive work.”

The impact extends beyond efficiency. One customer noted that after implementing Lindy, their support team finally had time to contribute to product development discussions, something they had always wanted to do but never had the bandwidth for. Sales teams report higher job satisfaction when they can focus on building relationships rather than drafting cold emails.

“Claude has been pivotal in making our AI agents feel more human, more helpful, and more trustworthy,” Butler explained.

This trust enables teams to confidently delegate routine tasks while maintaining control over strategic decisions.

Building a more fulfilling future of work

Lindy envisions a future where AI enhances rather than replaces human capabilities. The company has launched two new features powered by Claude: Autopilot, a native computer use capability, and Agent Builder, which creates agents from simple prompts. Together, these tools let customers build highly capable agents quickly and with little effort.

“We see a future where every professional has AI colleagues that handle the repetitive parts of their job,” the team explained. “This isn’t about reducing headcount, it’s about letting people do work that’s more creative, strategic, and fulfilling.”

As Claude’s capabilities expand, Lindy plans to create agents that can support entire projects while humans provide direction, creativity, and judgment.

“We believe Claude will be the foundation for a new kind of work, one where humans and AI collaborate to achieve things neither could do alone,” said Butler. “And we’re building Lindy to make that future real, today.”