Case study | Claude Platform

Lokalise improves translation quality with Claude

Industry: Software
Company size: Small
Product: Claude Platform
Location: Europe

82.6% acceptance rate for AI translation suggestions with Claude

80% cost savings compared to traditional translation methods

Lokalise, a localization platform that helps global software teams deliver content in multiple languages, uses Claude to power their AI translation engine, producing higher-quality translations that need less manual editing.

With Claude, Lokalise:

  • Achieves an 82.6% AI suggestion acceptance rate with Claude 3.5 Sonnet, outperforming other frontier models
  • Delivers translations that are ready to publish without post-editing for over 80% of content
  • Provides customers with 80% cost savings compared to traditional translation methods
  • Demonstrates superior performance across key language pairs, including English to Portuguese and Japanese to English

Transforming localization with AI orchestration

Lokalise helps businesses expand globally through their intuitive localization platform that combines automation, AI orchestration, and collaboration. Founded in Europe, they have evolved from serving developers and product managers to supporting enterprises across technology, financial services, and healthcare, as well as startups entering new markets.

As companies expand globally, they need high-quality localized content delivered efficiently. Etgar Bonar, CMO at Lokalise, said, “Our journey with AI started with helping customers get translations faster and more cost-effectively, but we soon realized that quality matters just as much.” This insight led them to build an AI-driven localization process that bridges the gap between machine and human translation without compromising efficiency.

Choosing Claude for superior translation quality

After evaluating multiple AI models, Lokalise selected Claude as one of their five engines based on its exceptional test performance across language pairs (combinations of source and target languages, such as English to Portuguese or Japanese to English). “Claude ranked number one of the models that we tested, consistently delivering the best results across all benchmark metrics,” said Bonar.

In a recent A/B test comparing Claude 3.5 Sonnet with GPT-4o, Claude achieved a higher AI suggestion acceptance rate and consistently outperformed competing models across key language pairs, particularly English to Portuguese and Japanese to English.
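
To make the metric concrete, here is a minimal sketch of how an acceptance rate could be computed per model and language pair. It assumes each suggestion is logged with the translator's action (accept, modify, or reject) and that only unedited accepts count toward the rate. The record layout, model names, and sample events are hypothetical; Lokalise's exact definition of the metric may differ.

```python
from collections import defaultdict
from dataclasses import dataclass


@dataclass(frozen=True)
class SuggestionEvent:
    """Hypothetical log record for one AI suggestion shown to a translator."""
    model: str
    pair: tuple[str, str]  # (source language, target language)
    outcome: str           # "accept", "modify", or "reject"


def acceptance_rates(events):
    """Return accepted / shown for every (model, language pair) combination."""
    accepted = defaultdict(int)
    shown = defaultdict(int)
    for event in events:
        key = (event.model, event.pair)
        shown[key] += 1
        # Assumption: a modified suggestion does not count as accepted.
        if event.outcome == "accept":
            accepted[key] += 1
    return {key: accepted[key] / count for key, count in shown.items()}


# Made-up events for illustration only, not real test results.
events = [
    SuggestionEvent("model_a", ("en", "pt"), "accept"),
    SuggestionEvent("model_a", ("en", "pt"), "accept"),
    SuggestionEvent("model_a", ("en", "pt"), "accept"),
    SuggestionEvent("model_a", ("en", "pt"), "modify"),
    SuggestionEvent("model_b", ("en", "pt"), "accept"),
    SuggestionEvent("model_b", ("en", "pt"), "reject"),
]
rates = acceptance_rates(events)
print(rates[("model_a", ("en", "pt"))])  # 0.75
print(rates[("model_b", ("en", "pt"))])  # 0.5
```

Grouping by language pair matters because a single overall rate can hide a model that leads on one pair and trails on another.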

Beyond raw performance metrics, Lokalise found that Claude delivered more natural and context-aware outputs, leading to higher acceptance rates and less post-editing effort for translators. “When we tested Claude 3.5 Sonnet, the results were clear—it was the most accurate model we’d evaluated, particularly for handling nuanced content and maintaining proper context for several language pairs,” said Bonar.

How Claude powers Lokalise’s intelligent translation platform

Lokalise has integrated Claude 3.5 Sonnet into their AI orchestration platform, which compares translations from multiple large language models and selects the best one based on factors such as language pair, content type, and any additional context provided.
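
The compare-and-select pattern can be sketched in a few lines. This is one possible shape, not Lokalise's implementation: it assumes each engine has a historical quality prior per language pair and content type, and that "additional context" takes the form of a glossary. The engine names, priors, equal weighting, and stubbed translations are all hypothetical.

```python
from dataclasses import dataclass, field


@dataclass
class Request:
    """Hypothetical translation request."""
    text: str
    pair: tuple[str, str]  # (source language, target language)
    content_type: str      # for example "ui" or "marketing"
    glossary: dict[str, str] = field(default_factory=dict)  # source -> target term


# Assumed quality priors in [0, 1], keyed by (engine, pair, content type).
PRIORS = {
    ("engine_a", ("en", "pt"), "ui"): 0.7,
    ("engine_b", ("en", "pt"), "ui"): 0.8,
}


def score(engine, request, translation):
    """Blend the engine's prior with how well it follows the glossary."""
    prior = PRIORS.get((engine, request.pair, request.content_type), 0.5)
    # Only glossary terms that occur in the source text are required.
    required = [
        target.lower()
        for source, target in request.glossary.items()
        if source.lower() in request.text.lower()
    ]
    found = sum(term in translation.lower() for term in required)
    coverage = found / len(required) if required else 1.0
    return 0.5 * prior + 0.5 * coverage  # equal weights are an assumption


def select_best(request, engines):
    """Ask every engine for a candidate and keep the highest-scoring one."""
    candidates = {name: translate(request) for name, translate in engines.items()}
    best = max(candidates, key=lambda name: score(name, request, candidates[name]))
    return best, candidates[best]


# Stub engines stand in for real model calls.
engines = {
    "engine_a": lambda request: "Salvar alterações",
    "engine_b": lambda request: "Guardar mudanças",
}
request = Request("Save changes", ("en", "pt"), "ui", {"changes": "alterações"})
print(select_best(request, engines))  # ('engine_a', 'Salvar alterações')
```

In this toy setup the glossary decides the outcome: without it, the engine with the higher prior would win.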

Claude’s role in this ecosystem includes:

  • Generating AI suggestions in Lokalise’s Expert Editor, which translators can accept, modify, or reject
  • Serving as the default engine for several high-impact language pairs due to its superior performance
  • Processing longer, more nuanced content segments, which is particularly valuable for product UI localization and in-app messaging

Integrating Claude into Lokalise’s existing tools was straightforward thanks to Anthropic’s clear documentation and stable API performance. “Claude integrated seamlessly with our existing model infrastructure, requiring minimal adaptation and allowing us to rapidly deploy and iterate,” noted Bonar. This smooth integration enabled Lokalise to quickly stand up an A/B test framework, evaluate results across numerous language pairs, and begin deployment without major backend rework.
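
One common building block for such a test is stable assignment, so that a given segment always goes to the same model for the length of an experiment. The sketch below uses hash-based bucketing, a general technique chosen here for illustration rather than one Lokalise has confirmed. The arm names, segment IDs, and experiment label are hypothetical.

```python
import hashlib

BUCKETS = 10_000  # assumed resolution: traffic shares in steps of 0.01%


def assign_arm(segment_id, experiment, candidate_share=0.5):
    """Deterministically map a segment to the "candidate" or "baseline" model."""
    # Including the experiment label reshuffles segments between experiments.
    key = f"{experiment}:{segment_id}".encode("utf-8")
    digest = hashlib.sha256(key).digest()
    bucket = int.from_bytes(digest[:8], "big") % BUCKETS
    cutoff = round(candidate_share * BUCKETS)
    return "candidate" if bucket < cutoff else "baseline"


# Hypothetical segment IDs; the split should land close to the requested share.
arms = [assign_arm(f"segment-{i}", "en-pt-trial") for i in range(10_000)]
print(arms.count("candidate") / len(arms))
```

Because the assignment depends only on its inputs, no lookup table is needed, and raising the candidate share moves segments in one direction only.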

Empowering global businesses with faster, higher-quality localization

Lokalise has improved translation quality and efficiency by adding Claude to their suite of AI models. Currently, over 80% of Lokalise AI translations meet human translation quality standards without post-editing, and the reduced need for manual review drives cost savings of over 80%.

For Lokalise’s customers, this means faster time to market for their global content. “Our customers can now enter new markets faster using AI translations because they trust that with proper context provided to our AI engine, they’ll see human-like quality for at least 80% of their translations,” explained Bonar.

Most importantly, for selected language pairs, Lokalise saw up to a 5% increase in translations ready to publish without post-editing, compared to their baseline with other models. That gain translates directly into time and cost savings for their customers.

Building the future of AI-powered localization

Lokalise envisions a future where AI transforms the industry and makes high-quality localization accessible to all. Their next steps include using retrieval-augmented generation (RAG) to tailor translations to each customer’s style and context, making their AI translations more personalized and accurate.
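
As a rough sketch of what RAG can mean for translation, the example below retrieves a customer's most similar approved translations and places them in the prompt as style references. It assumes such approved pairs are available, and it swaps in simple word overlap (Jaccard similarity) where a production system would more likely use embeddings. The function names, prompt wording, and sample pairs are hypothetical, and the model call itself is left out.

```python
import re


def words(text):
    """Lowercase word set used for the overlap comparison."""
    return set(re.findall(r"\w+", text.lower()))


def retrieve(source, memory, k=2):
    """Return up to k approved (source, target) pairs most similar to source."""
    query = words(source)
    scored = []
    for src, tgt in memory:
        union = query | words(src)
        # Jaccard similarity: shared words divided by all distinct words.
        similarity = len(query & words(src)) / len(union) if union else 0.0
        if similarity > 0:
            scored.append((similarity, src, tgt))
    scored.sort(key=lambda item: item[0], reverse=True)
    return [(src, tgt) for _, src, tgt in scored[:k]]


def build_prompt(source, target_language, memory):
    """Assemble a hypothetical prompt that includes the retrieved examples."""
    lines = [f"Translate into {target_language}."]
    examples = retrieve(source, memory)
    if examples:
        lines.append("Match the style of these approved translations:")
        lines.extend(f"{src} => {tgt}" for src, tgt in examples)
    lines.append(f"Text: {source}")
    return "\n".join(lines)


# Made-up translation memory for one customer.
memory = [
    ("Save your changes", "Salve suas alterações"),
    ("Discard your changes", "Descarte suas alterações"),
    ("Log out", "Sair"),
]
print(build_prompt("Review your changes", "Portuguese", memory))
```

Keeping one memory per customer is what personalizes the output: the same source text yields a different prompt for each customer.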

Additionally, Lokalise plans to use Claude to evaluate translation quality through the Multidimensional Quality Metrics (MQM) framework. This will help customers decide which translations need review and which are ready for immediate publication.
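
MQM describes quality in terms of annotated errors, each with a type and a severity. Assuming an evaluator model has already produced those annotations, a review-or-publish decision could look like the sketch below. The severity weights, the threshold of 95, and the rule that any critical error forces review are assumptions for illustration, not Lokalise's settings; real MQM setups calibrate these values.

```python
from dataclasses import dataclass

# Assumed penalty points per severity level.
SEVERITY_WEIGHTS = {"neutral": 0, "minor": 1, "major": 5, "critical": 25}


@dataclass(frozen=True)
class QualityError:
    """Hypothetical annotation returned by an evaluator."""
    error_type: str  # for example "accuracy" or "terminology"
    severity: str    # one of the keys in SEVERITY_WEIGHTS


def quality_score(errors, word_count):
    """Subtract penalty points per 100 words from a perfect score of 100."""
    if word_count <= 0:
        raise ValueError("word_count must be positive")
    penalty = sum(SEVERITY_WEIGHTS[error.severity] for error in errors)
    return 100 - 100 * penalty / word_count


def route(errors, word_count, threshold=95):
    """Return "publish" or "review"; the threshold is an assumption."""
    # Assumption: a critical error needs a human regardless of text length.
    if any(error.severity == "critical" for error in errors):
        return "review"
    return "publish" if quality_score(errors, word_count) >= threshold else "review"


minor = [QualityError("style", "minor")]
major = [QualityError("accuracy", "major")]
print(quality_score(minor, 40), route(minor, 40))  # 97.5 publish
print(quality_score(major, 40), route(major, 40))  # 87.5 review
```

Normalizing by word count makes long and short texts comparable, but it also means a single minor error weighs heavily on a short UI string, so thresholds may need to vary by content type.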

As AI evolves, Lokalise remains committed to advancing localization technology so that global businesses can connect with their audiences in every language and culture. They continue to enhance their AI capabilities through their work with Anthropic, helping customers deliver high-quality multilingual content more efficiently.