Case study | Claude Platform

L’Oréal advances conversational analytics with Claude

Industry: Ecommerce
Company size: Large
Product: Claude Platform
Location: Europe

44,000 monthly users across L’Oréal’s AI platform with 2.5 million messages per month

15+ specialized agents orchestrated by Claude for data insights

L’Oréal is the world’s largest cosmetics and beauty company, operating in over 150 countries with a portfolio of 37+ international brands across skincare, haircare, makeup, and fragrance. The company is positioning itself as a Beauty Tech leader, combining cutting-edge research and innovation with AI, data, and digital capabilities.

With Claude, L’Oréal has:

  • Achieved 99.9% accuracy on conversational analytics applications, compared to 90% with previous GenAI approaches
  • Built a multi-agent system that transforms natural language questions into data insights and visualizations
  • Enabled employees to query data directly rather than building custom dashboards for each question
  • Deployed Claude across its internal AI platform, serving 15,000 daily users and 44,000 monthly users

The problem

After years of developing and deploying traditional AI applications, L’Oréal began its generative AI journey in 2023. The company needed to democratize AI capabilities across its global workforce while maintaining security, governance, and business value. A key challenge was enabling employees to access and analyze data without requiring technical expertise or custom dashboard development for each inquiry.

L’Oréal required sophisticated reasoning for complex analytical and financial tasks involving math, coding, and SQL generation, particularly for conversational analytics, where employees ask questions in natural language and expect accurate insights. The company also sought to boost productivity by eliminating repetitive tasks so employees could focus on higher-value work, and to accelerate time-to-market, gain market share, and speed up formulation research.

Claude orchestrates multiple specialized agents for complex workflows

L’Oréal selected Claude through rigorous testing across its use cases. “Our auto evaluation capabilities, such as LLM as a judge, have proven many times the superiority of Claude models for a various number of use cases, particularly for the most complex ones,” said Thomas Menard, Head of Agentic Platform and LAB at L’Oréal.
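
To make “LLM as a judge” concrete, here is a minimal sketch of how such an evaluation might compare candidate models: each model answers the same questions, and a judge model grades each answer against a reference. The prompt, the PASS/FAIL protocol, the function names, and the test cases are all hypothetical rather than L’Oréal’s actual setup, and a string-matching stub stands in for the judge model so the example runs offline.

```python
from typing import Callable

LLM = Callable[[str], str]  # assumption: any model is a prompt -> text function

# Hypothetical judge prompt.
JUDGE_PROMPT = (
    "Question: {question}\n"
    "Reference: {reference}\n"
    "Candidate: {candidate}\n"
    "Reply PASS if the candidate agrees with the reference, otherwise FAIL."
)


def judge(judge_llm: LLM, question: str, reference: str, candidate: str) -> bool:
    """Ask the judge model for a verdict and parse it into a boolean."""
    prompt = JUDGE_PROMPT.format(
        question=question, reference=reference, candidate=candidate
    )
    return judge_llm(prompt).strip().upper().startswith("PASS")


def score_models(
    models: dict[str, LLM], cases: list[tuple[str, str]], judge_llm: LLM
) -> dict[str, float]:
    """Return the fraction of cases each candidate model passes."""
    return {
        name: sum(judge(judge_llm, q, ref, model(q)) for q, ref in cases) / len(cases)
        for name, model in models.items()
    }


def stub_judge(prompt: str) -> str:
    """Stand-in for a real judge model: passes if the reference text appears."""
    fields = dict(line.split(": ", 1) for line in prompt.splitlines()[:3])
    return "PASS" if fields["Reference"] in fields["Candidate"] else "FAIL"


# Made-up cases and candidate models, for illustration only.
cases = [("What is 2 + 2?", "4"), ("What is 10% of 250?", "25")]
models = {
    "model_a": lambda q: "4" if "2 + 2" in q else "25",
    "model_b": lambda q: "4",
}
scores = score_models(models, cases, stub_judge)
print(scores)  # {'model_a': 1.0, 'model_b': 0.5}
```

A model-based judge is useful here because analytical answers can be correct without matching the reference word for word.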

For conversational analytics specifically, L’Oréal conducted extensive hands-on testing to validate Claude’s performance. Claude’s advanced reasoning proved essential for this and the company’s other demanding applications, where accuracy and reliability are critical to building user trust.

L’Oréal deploys Claude as an intelligent orchestrator

L’Oréal uses Claude in two primary ways: within AI assistants that require high-quality reasoning, and across its software development lifecycle through tools like GitHub Copilot and Claude Code.

For conversational analytics, Claude serves as the main orchestrator of multiple specialized agents that work together to transform user questions into insights and visualizations. When an employee asks a question in natural language, Claude coordinates with semantic API agents, data retrieval systems, and specialized agents for calculations, product master data, and geography master data.

This orchestration approach allows Claude to determine which specialized agents to engage based on the user’s question, coordinate their work, and synthesize results into clear answers with supporting data visualizations. Rather than relying on a single model for all tasks, L’Oréal built specialized agents for specific functions. For calculations, Claude routes to a dedicated calculator agent. For product dimensions, Claude delegates to a product master data agent. Geography queries are handled by a geography master data agent.
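
The plan, delegate, and synthesize pattern can be sketched as follows. This is an illustration under stated assumptions, not L’Oréal’s implementation: the agent functions, the shared context dictionary, and the sales figures are hypothetical, and simple keyword matching replaces the model’s planning step so the example runs on its own.

```python
from typing import Any

Context = dict[str, Any]  # hypothetical state shared between agents

# Made-up master data and sales rows, for illustration only.
PRODUCTS = {"skincare": ["P1", "P2"], "makeup": ["P3"]}
REGIONS = {"europe": ["FR", "DE"]}
SALES = [("P1", "FR", 100.0), ("P2", "DE", 50.0),
         ("P3", "FR", 70.0), ("P1", "US", 200.0)]


def product_agent(ctx: Context) -> None:
    """Resolve category names in the question to product IDs."""
    ctx["products"] = {p for name, ids in PRODUCTS.items()
                       if name in ctx["question"] for p in ids}


def geography_agent(ctx: Context) -> None:
    """Resolve region names in the question to country codes."""
    ctx["countries"] = {c for name, codes in REGIONS.items()
                        if name in ctx["question"] for c in codes}


def retrieval_agent(ctx: Context) -> None:
    """Fetch rows, applying only the filters earlier agents produced."""
    ctx["rows"] = [
        row for row in SALES
        if ("products" not in ctx or row[0] in ctx["products"])
        and ("countries" not in ctx or row[1] in ctx["countries"])
    ]


def calculator_agent(ctx: Context) -> None:
    """Do the arithmetic in code rather than in generated text."""
    ctx["total"] = sum(amount for _, _, amount in ctx["rows"])


AGENTS = {"product": product_agent, "geography": geography_agent,
          "retrieval": retrieval_agent, "calculator": calculator_agent}


def plan(question: str) -> list[str]:
    """Keyword stand-in for the orchestrator model choosing agents."""
    steps = []
    if any(name in question for name in PRODUCTS):
        steps.append("product")
    if any(name in question for name in REGIONS):
        steps.append("geography")
    steps.append("retrieval")
    if "total" in question:
        steps.append("calculator")
    return steps


def orchestrate(question: str) -> str:
    """Plan, run each selected agent in order, then synthesize an answer."""
    ctx: Context = {"question": question.lower()}
    for step in plan(ctx["question"]):
        AGENTS[step](ctx)
    if "total" in ctx:
        return f"Total: {ctx['total']:.1f} across {len(ctx['rows'])} rows"
    return f"Found {len(ctx['rows'])} rows"


answer = orchestrate("What are total skincare sales in Europe?")
print(answer)  # Total: 150.0 across 2 rows
```

In this design the orchestrator decides which agents run, while product IDs, country codes, and sums come from lookups and deterministic code.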

The architecture helps mitigate potential accuracy issues. “Risk of hallucination has been tracked by the team and mitigated,” Menard explained. By routing specific types of queries to purpose-built agents, the system maintains high accuracy across diverse analytical tasks while Claude manages the overall workflow and synthesizes results. The system queries L’Oréal’s Beauty Tech Data Platform in natural language while managing user identity and access controls.
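
One possible way to honor user identity in such a system is to check entitlements in code, after the model has turned a question into a structured request. The sketch below assumes per-country entitlements and a fixed list of metrics; the table, user names, figures, and function name are hypothetical, and SQLite stands in for the real data platform.

```python
import sqlite3

# Hypothetical entitlements: which countries each user may see.
ENTITLEMENTS = {"alice": {"FR", "DE"}, "bob": {"US"}}
# Hypothetical allow-list mapping metric names to SQL expressions.
METRICS = {"revenue": "SUM(revenue)", "units": "SUM(units)"}


def run_query(conn: sqlite3.Connection, user: str,
              metric: str, countries: list[str]) -> dict:
    """Run a model-proposed request only if the user may see all of it."""
    if metric not in METRICS:
        raise ValueError(f"unknown metric: {metric}")
    denied = set(countries) - ENTITLEMENTS.get(user, set())
    if denied:
        raise PermissionError(f"{user} may not view {sorted(denied)}")
    placeholders = ", ".join("?" for _ in countries)
    sql = (f"SELECT country, {METRICS[metric]} FROM sales "
           f"WHERE country IN ({placeholders}) "
           "GROUP BY country ORDER BY country")
    # Country values are bound as parameters, never spliced into the SQL text.
    return dict(conn.execute(sql, countries).fetchall())


# Made-up data, for illustration only.
conn = sqlite3.connect(":memory:")
conn.execute("CREATE TABLE sales (country TEXT, revenue REAL, units INTEGER)")
conn.executemany("INSERT INTO sales VALUES (?, ?, ?)", [
    ("FR", 100.0, 10), ("FR", 20.0, 2), ("DE", 50.0, 5), ("US", 200.0, 20),
])

result = run_query(conn, "alice", "revenue", ["FR", "DE"])
print(result)  # {'DE': 50.0, 'FR': 120.0}
```

Rejecting the request outright, rather than silently dropping restricted rows, avoids presenting a partial figure as a complete answer.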

Testing has validated the architecture’s effectiveness. “Through our tests, it’s been proven that Claude 3.7, then 4 and now 4.5 Sonnet are by far the most capable and advanced models when it comes to drive sub-agents to fulfill the user needs,” said Menard.

The outcome

The impact on accuracy has been substantial. L’Oréal now reaches 99% accuracy scores on conversational analytics applications, compared to 90% with previous GenAI approaches. This improvement is giving employees the trust and confidence to adopt these capabilities at scale.
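
The size of that gain is easier to see as an error rate. As a rough illustration, assume accuracy a is the fraction of questions answered correctly, so the error rate is e = 1 - a (the symbols and this reading of the score are assumptions):

$$
\frac{e_{\text{before}}}{e_{\text{after}}} = \frac{1 - 0.90}{1 - 0.99} = \frac{0.10}{0.01} = 10
$$

Under that reading, wrong answers drop from about 1 in 10 to about 1 in 100.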

The shift in how employees work with data is equally significant. Rather than building a custom dashboard for each ad hoc question, they can now ask in natural language, a fundamental change in how L’Oréal’s workforce accesses and analyzes information.

L’Oréal’s internal AI platform has achieved broad adoption, with 15,000 daily unique users, 33,000 weekly unique users, and 44,000 monthly unique users generating 2.5 million messages per month across multiple models. Early testing of Claude Code with 30 to 50 developers is also showing promising results for engineering productivity.

Looking ahead, L’Oréal sees agentic AI as still in early stages within the company. “The rise of Agentic is starting to be built and we count on Anthropic models to put us at the forefront of Beauty Tech,” said Menard. The company plans to expand its agentic capabilities and deepen its partnership with Anthropic to maintain its position as a Beauty Tech leader in the competitive cosmetics industry.
