Case study | Claude Platform

Lotte Homeshopping improves QA efficiency and partner satisfaction with Claude and Sendbird

Industry: Ecommerce
Company size: Large
Product: Claude Platform
Location: Asia Pacific

53 questions processed daily through Moni

30-40% reduction in partner inquiries to QA staff

Lotte Homeshopping uses Claude to power Moni, its AI assistant for quality assurance (QA). Moni streamlines QA processes and supports partners 24/7, reducing response times and improving satisfaction across the company’s retail network.

With Claude, Lotte Homeshopping:

  • Processes an average of 53 partner questions daily through Moni
  • Reduced partner inquiries to QA staff by 30-40%
  • Expanded Moni from fashion to multiple product categories

Meeting the challenges of complex QA processes

As one of Korea’s top home shopping operators, Lotte Homeshopping specializes in sourcing trendy merchandise quickly and delivering it to customers. However, communication bottlenecks between QA teams and product partners were significantly delaying product launches. Before any product could go live, partners needed to verify test reports, documentation, and regulatory compliance markings, which meant time-consuming back-and-forth across multiple channels.

“The communication between our QA team and partners was delaying our launch timeline,” explained Oh Ju-young from Lotte Homeshopping. “We conducted tests and POCs with several chatbot providers and were quite disappointed. Sendbird’s accuracy and flexibility, paired with Claude, solved the problems others couldn’t.”

Why Lotte Homeshopping chose Claude through Sendbird

After several months of testing platforms and AI providers, Lotte Homeshopping selected a combined solution: Claude, Anthropic’s AI model, deployed through the Sendbird messaging platform. Claude powers the conversations, while Sendbird handles messaging infrastructure, security, and delivery. The combination offered three key strengths:

  • Superior accuracy and judgment: Reviewing documentation and product specifications demands careful judgment and accuracy. Claude consistently delivered the precision Lotte Homeshopping required for its detailed quality assessments.
  • Comprehensive access management: The solution controlled partner access while ensuring complete data validation for each product, a critical requirement of the company’s security framework.
  • Future-proof scalability: The platform offered a clear path to adding AI services as Lotte Homeshopping extended its implementation across departments.

“Unlike other AI services, Sendbird comes with built-in features like two-factor authentication and message filtering by default, allowing us to seamlessly implement the service while meeting the high-security standards required by a large enterprise like ours,” said Oh Ju-young.
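
One way to picture this division of labor is a messaging layer that checks two-factor status, partner access, and message content before anything reaches the model. The code is a minimal sketch, not Sendbird’s API or Lotte Homeshopping’s implementation: Session, PRODUCT_ACCESS, the partner and product IDs, the phone-number filter, and the ask_model callback are all hypothetical.

```python
import re
from dataclasses import dataclass
from typing import Callable


@dataclass
class Session:
    """Hypothetical session state supplied by the messaging layer."""
    partner_id: str
    two_factor_passed: bool


# Assumption: each partner may only discuss its own products (illustrative IDs).
PRODUCT_ACCESS = {"partner-a": {"SKU-1"}, "partner-b": {"SKU-2"}}

# Assumption: the filter masks hyphenated phone numbers; real rules would be broader.
PHONE_PATTERN = re.compile(r"\b\d{2,3}-\d{3,4}-\d{4}\b")


def filter_message(text: str) -> str:
    """Mask anything that matches the phone-number pattern."""
    return PHONE_PATTERN.sub("[redacted]", text)


def handle_message(session: Session, product_id: str, text: str,
                   ask_model: Callable[[str], str]) -> str:
    """Enforce security checks, then pass the filtered text to the model."""
    if not session.two_factor_passed:
        raise PermissionError("two-factor authentication required")
    if product_id not in PRODUCT_ACCESS.get(session.partner_id, set()):
        raise PermissionError("partner cannot access this product")
    # Filter both directions: the incoming question and the outgoing reply.
    reply = ask_model(filter_message(text))
    return filter_message(reply)


if __name__ == "__main__":
    # An echo stub stands in for the real model call.
    print(handle_message(Session("partner-a", True), "SKU-1",
                         "Call me at 010-1234-5678", lambda t: "Received: " + t))
    # prints "Received: Call me at [redacted]"
```

Because the checks run in ordinary code before the model is called, a rejected request never reaches the model, and access rules do not depend on the model following instructions.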

How Claude powers Moni for partner support

Lotte Homeshopping launched Moni in October 2024, focusing first on fashion partners before expanding to other product categories. Moni uses Claude to:

  • Automatically analyze and interpret guidance documents and test reports
  • Deliver consistent QA guidelines and responses across all partner interactions
  • Handle routine inquiries that previously required human specialists
  • Provide 24/7 support, eliminating delays in partner communications
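
These capabilities could fit together roughly as follows: ground every answer in the same category guidance, and hand anything the guidance does not cover to a human specialist. This is a minimal sketch, assuming a simple escalation keyword, not Moni’s actual design. The GUIDANCE text, the ESCALATE keyword, the prompt wording, and the ask_model callback (a stand-in for a call to Claude) are hypothetical.

```python
from typing import Callable

# Assumption: placeholder text; real QA guidance documents would be loaded here.
GUIDANCE = {"fashion": "(fashion QA guidance text)"}

# Hypothetical keyword the model is told to return when it cannot answer.
ESCALATE = "ESCALATE"


def build_prompt(guidance: str, question: str, test_report: str) -> tuple[str, str]:
    """Return (system, user) prompts; the system part is identical for all partners."""
    system = (
        "You answer QA questions from retail partners using only the guidance below. "
        f"If it does not cover the question, reply with exactly {ESCALATE}.\n"
        f"<guidance>{guidance}</guidance>"
    )
    user = f"<test_report>{test_report}</test_report>\n{question}"
    return system, user


def answer(category: str, question: str, test_report: str,
           ask_model: Callable[[str, str], str]) -> dict:
    """Answer routine inquiries and route the rest to QA staff."""
    guidance = GUIDANCE.get(category)
    if guidance is None:
        # No guidance for this category, so skip the model entirely.
        return {"route": "qa_staff", "reply": None}
    reply = ask_model(*build_prompt(guidance, question, test_report)).strip()
    if reply == ESCALATE:
        return {"route": "qa_staff", "reply": None}
    return {"route": "assistant", "reply": reply}


if __name__ == "__main__":
    # A fixed-reply stub stands in for the real model call.
    print(answer("fashion", "Is my report complete?", "(report text)",
                 lambda system, user: "Yes."))
    # prints {'route': 'assistant', 'reply': 'Yes.'}
```

Sharing one system prompt per category helps keep answers consistent across partners, and supporting a new category mostly means adding its guidance.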

Transforming partner experiences and operational efficiency

Deploying Claude through Moni has improved Lotte Homeshopping’s operations and partner relationships. A survey of fashion partners showed shorter product launch timelines and higher partner satisfaction.

“Claude gives us the accuracy and judgment our QA demands, and Sendbird makes it easy to integrate and deploy as an enterprise-ready AI application. Together, they’re an ideal solution,” shared Oh Ju-young.

Automating routine inquiries has freed the QA team to focus on complex cases, while partners receive accurate, consistent information without delay.

Building on these results, Lotte Homeshopping had expanded Moni to additional product categories, including home appliances and discretionary items, as of January 2025. The company is also integrating automated verification for regulatory requirements such as KC (Korea Certification), Korea’s product safety certification.
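
An automated check of this kind might start with deterministic rules applied to fields extracted from a partner’s submission. The code is a minimal sketch under that assumption: the field names, per-category requirements, and expiry rule are hypothetical and do not reflect actual KC requirements or Lotte Homeshopping’s system.

```python
from datetime import date

# Assumption: illustrative requirements only, not real regulatory rules.
REQUIRED_FIELDS = {
    "fashion": ["product_model", "report_model"],
    "home_appliances": ["product_model", "report_model", "kc_certificate_no"],
}


def verify_submission(category: str, fields: dict, today: date) -> list[str]:
    """Return a list of issues; an empty list means these checks passed."""
    if category not in REQUIRED_FIELDS:
        return [f"unsupported category: {category}"]

    # Flag required fields that are absent or empty.
    issues = [f"missing: {name}" for name in REQUIRED_FIELDS[category]
              if not fields.get(name)]

    # The test report should describe the same model that is being listed.
    product, report = fields.get("product_model"), fields.get("report_model")
    if product and report and product != report:
        issues.append("test report covers a different model")

    # Hypothetical optional field: reject reports past their validity date.
    valid_until = fields.get("report_valid_until")
    if valid_until is not None and valid_until < today:
        issues.append("test report expired")
    return issues


if __name__ == "__main__":
    submission = {"product_model": "A-100", "report_model": "A-200"}
    print(verify_submission("home_appliances", submission, date(2025, 1, 15)))
    # prints ['missing: kc_certificate_no', 'test report covers a different model']
```

These rules confirm only that a certificate number is present, not that it is genuine; a production system would also need to validate it against an authoritative source.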

Building the future of AI-enhanced retail operations

Lotte Homeshopping’s vision for AI reaches beyond traditional retail automation. Moni currently handles partner inquiries and test validation, and the company is working toward AI that drives quality processes from beginning to end.

“We’re transforming AI from a support tool to the primary engine of our quality systems,” explained Oh Ju-young. “What begins in QA will soon enhance everything from broadcast production to customer service.”

The expansion builds on Claude’s intelligence and Sendbird’s infrastructure to rethink retail operations across the enterprise. Oh Ju-young concluded, “We’re just beginning to explore the possibilities. The combination of Claude and Sendbird is opening doors we hadn’t even considered before.”