Case study | Claude Platform

Lovable helps anyone create software 20x faster with Claude

Industry: Software
Company size: Startup
Product: Claude Platform
Location: EMEA

$200M ARR within a year of launch

50M+ projects built on the platform, 200,000+ per day

Lovable turns a plain-language description of an app into production-grade software. Users shape it through a back-and-forth conversation, refining until it matches what they had in mind. Since its launch in November 2024, people have built more than 50 million projects on Lovable.

With Claude, Lovable:

  • Reached $200 million in annualized recurring revenue (ARR) 12 months after launch and is now at $400 million ARR
  • Powers more than 50 million projects built on the platform, over 200,000 per day
  • Serves non-technical founders, teams of all sizes, and large enterprises including Microsoft, Uber, HubSpot, and Zendesk

The challenge

“Claude has a strong combination of great coding abilities and conversational abilities.” —Anton Osika, Lovable CEO and co-founder

A capable model for building software

Anton Osika, Lovable’s CEO and co-founder, kept having the same conversation before he started the company. “There’s been so many people coming to me saying, ‘I’d love to build something. I have a great idea that I want to turn into reality, but I can’t code,’” he said.

In early 2023, he built a weekend side project to help developers move faster with AI and posted it to GitHub as an open-source experiment. It went viral, but the people showing up to use it weren’t the developers he had built it for. A few days later, he woke up certain of what that meant. “I realized the world is not going into a future where just us engineers look at code to build software,” he said. “It’s going to be a completely new type of interface.” That morning, he and his co-founder, Fabian Hedin, mapped out what would soon become Lovable.

Osika pictured far more people building software and running whole businesses on it: founders, teams driving change inside companies and government, and domain experts who knew exactly what their work needed. To serve them, the team needed a capable model at the core of its product.

The solution

“Something that I think is very, very rare in AI is a trusted brand that people love and keep coming back to. To have that trusted brand, that’s not something that you magically achieve.”
Anton Osika, Lovable CEO and co-founder

A thought partner, not a code generator

Osika is precise about what Lovable is. “We’re not in the business of code generation,” he said. “We’re in the business of unlocking new economies and empowering every human out there who wants to create something. We take something that’s super complex, and we try to make it seem very, very simple.”

Planning is core to that experience. Lovable’s first version took instructions and carried them out. Then came chat-based planning, where people work through what to build and how to structure it before any code is written. As that layer matured, the product began to feel like a partner. “We start seeing Lovable more as a co-founder than an AI software engineer,” Osika said. Lovable decides how to act on the user’s behalf, sometimes working quickly and sometimes taking longer, then tells the user it’s done and asks what to change.
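
A minimal sketch can make that plan, build, and review cycle concrete. It is not Lovable’s implementation: the Session class, its phases, and the rule that three or more pending items call for a longer build are all assumptions made for illustration.

```python
from dataclasses import dataclass, field
from enum import Enum


class Phase(Enum):
    PLANNING = "planning"
    REVIEW = "review"


@dataclass
class Session:
    """Hypothetical plan-then-build session."""

    plan: list[str] = field(default_factory=list)
    built: list[str] = field(default_factory=list)
    phase: Phase = Phase.PLANNING

    def discuss(self, requirement: str) -> None:
        # Chat only updates the plan; nothing is built at this stage.
        self.plan.append(requirement)
        self.phase = Phase.PLANNING

    def build(self) -> str:
        pending = [item for item in self.plan if item not in self.built]
        if not pending:
            raise ValueError("nothing planned to build")
        # Assumption: the number of pending items decides quick vs. extended.
        mode = "quick" if len(pending) <= 2 else "extended"
        # Stand-in for code generation: mark the planned items as built.
        self.built.extend(pending)
        self.phase = Phase.REVIEW
        return f"Done ({mode} build, items: {len(pending)}). What should change?"


session = Session()
for need in ("sign-up page", "shift calendar", "invoice export"):
    session.discuss(need)
first = session.build()
print(first)  # Done (extended build, items: 3). What should change?

session.discuss("darker header")
second = session.build()
print(second)  # Done (quick build, items: 1). What should change?
```

Keeping discussion separate from building means each round of feedback returns to the plan first, and only the new items get built.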

Alexandre Pesant, who leads product at Lovable, has watched that capability deepen with each model. “We’ve followed each model update because each model is better than the previous one,” he said. “Claude has a strong combination of great coding abilities and conversational abilities.”

Under the surface, Lovable runs on an agentic architecture. “We have a harness around a main agent that can use subagents to orchestrate tasks effectively, with the right models at each step,” said Pesant. The main agent reasons about a build and hands smaller pieces of work to subagents, matching each task to the model best suited to it.
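
The general pattern Pesant describes can be sketched as a main agent that splits a request into tasks and routes each one to a subagent running a chosen model. Lovable’s actual harness is not described here, so the task kinds, routing table, model names, fixed plan, and stubbed model call below are all hypothetical.

```python
from dataclasses import dataclass
from typing import Callable

# A model call takes (model name, prompt) and returns text.
ModelCall = Callable[[str, str], str]


@dataclass(frozen=True)
class Task:
    kind: str
    prompt: str


# Hypothetical routing table: placeholder names, not real model IDs.
ROUTING = {"schema": "large-model", "ui": "medium-model", "copy": "small-model"}
DEFAULT_MODEL = "large-model"


def plan(request: str) -> list[Task]:
    # Assumption: a fixed plan stands in for the main agent's reasoning.
    return [
        Task("schema", f"Design the data model for: {request}"),
        Task("ui", f"Build the screens for: {request}"),
        Task("copy", f"Write the button labels for: {request}"),
    ]


def run_subagent(task: Task, call_model: ModelCall) -> tuple[str, str]:
    # Pick the model matched to this kind of task, with a fallback.
    model = ROUTING.get(task.kind, DEFAULT_MODEL)
    return model, call_model(model, task.prompt)


def main_agent(request: str, call_model: ModelCall) -> dict[str, tuple[str, str]]:
    # Delegate each task and collect (model, output) keyed by task kind.
    return {task.kind: run_subagent(task, call_model) for task in plan(request)}


def stub_model(model: str, prompt: str) -> str:
    # Stand-in for a real API call so the example runs offline.
    return f"[{model}] {prompt}"


results = main_agent("a clinic scheduler", stub_model)
for kind, (model, _output) in results.items():
    print(kind, "->", model)
# schema -> large-model
# ui -> medium-model
# copy -> small-model
```

With model choice isolated in one table, trying a new release on a single kind of task is a one-line change in this sketch.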

Specific Claude releases marked turning points in what users could build. “Claude Sonnet 3.5 was the first model that made agents work,” said Pesant. “Claude Opus 4.5 was the next big step change in reliability on long-horizon tasks, unlocking a new class of projects.”

Every new Claude release goes through the same evaluation Lovable has run from the start, measuring how often the system hits a wall and produces an app that’s broken or isn’t what the user asked for. That gate matters because Lovable’s users often can’t read the code themselves, so they’re trusting the output to work. For Osika, earning that trust is the harder, more durable goal. “Something that I think is very, very rare in AI is a trusted brand that people love and keep coming back to,” he said. “To have that trusted brand, that’s not something that you magically achieve.”
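
One simple way to express that kind of evaluation is a failure rate over a fixed set of build prompts, counting both broken apps and apps that miss the request. This is a sketch under assumptions: the outcome labels, the rule that a candidate must do no worse than the current model, and the sample counts are hypothetical, not Lovable’s criteria or results.

```python
from enum import Enum


class Outcome(Enum):
    OK = "ok"
    BROKEN = "broken"      # the app does not work
    OFF_SPEC = "off_spec"  # the app is not what the user asked for


def failure_rate(outcomes: list[Outcome]) -> float:
    """Return the share of builds that were broken or off spec."""
    if not outcomes:
        raise ValueError("no evaluation results")
    failures = sum(1 for outcome in outcomes if outcome is not Outcome.OK)
    return failures / len(outcomes)


def passes_gate(candidate: list[Outcome], current: list[Outcome]) -> bool:
    # Assumption: accept a release only if it fails no more often than
    # the current model on the same set of prompts.
    if len(candidate) != len(current):
        raise ValueError("both models must run the same prompt set")
    return failure_rate(candidate) <= failure_rate(current)


# Made-up results for 20 prompts, for illustration only.
current = [Outcome.OK] * 16 + [Outcome.BROKEN] * 3 + [Outcome.OFF_SPEC]
candidate = [Outcome.OK] * 18 + [Outcome.BROKEN, Outcome.OFF_SPEC]

print(f"{failure_rate(current):.0%} -> {failure_rate(candidate):.0%}")  # 20% -> 10%
print(passes_gate(candidate, current))  # True
```

Both kinds of failure count equally here because, to a user who can’t read the code, either one means the app didn’t deliver.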

“We’re in the business of unlocking new economies and empowering every human out there who wants to create something.”
Anton Osika, Lovable CEO and co-founder

The outcome

“Claude Opus 4.5 was the next big step change in reliability on long-horizon tasks, unlocking a new class of projects.”
Alexandre Pesant, Lovable product lead

From idea to $200 million in a year

Within a year of launch, Lovable reached $200 million in annualized recurring revenue. More than 50 million projects have been built on the platform, over 200,000 a day, and the apps people build there draw more than 600 million visits a month.

What those numbers represent matters to Osika as much as their size. “Fundamentally, I think software should be about human emotions and the way to create products that really delight,” he said, which is where the company’s name comes from.

That belief shows in what people build. The people closest to a problem can now create the software to solve it. Alan, a non-technical founder, set out to fix healthcare staffing and, in five months, built an AI-powered staffing platform on Lovable that was generating a million dollars in revenue. A team in Portugal stood up a coordination platform to respond quickly to multiple weather emergencies. Doctors Without Borders staff working in the Amazon jungle run scheduling and inventory on software they built themselves and adjust as they use it. Large enterprises build on Lovable too, among them Uber, HubSpot, and Zendesk.

Osika expects that to widen as the friction keeps falling. “There is fundamentally more human agency that’s unlocked when frictions for starting a company and building your product start disappearing,” he said. “We’re entering an era where there are more societal problems that are getting solved. We’re seeing that live with millions of people building on top of our platform.”
