Case study | Claude Platform

Lyft reduces customer support time by 87% with Claude

Industry: Transportation
Company size: Large
Product: Claude Platform
Location: North America

87% faster resolution

Customer support time reduced by over 87%

30% more accurate

Decision-making accuracy improved by over 30%

Lyft, a global mobility platform operating across six continents and thousands of cities, handles customer support interactions that range from simple fare questions to complex issues. Support is one of the few teams at Lyft that interacts directly with customers, which makes its work critical to the company’s mission of serving and connecting riders and drivers.

With Claude, Lyft:

  • Enabled agents to focus on complex issues requiring human care and empathy
  • Built an AI assistant that maintains Lyft’s brand personality while resolving issues in seconds
  • Reduced customer support resolution time by over 87%
  • Improved decision-making accuracy by over 30%

The challenge

In 2023, Lyft faced a critical inflection point. Customer contacts to support were at an all-time high, expectations were rising, and the support experience wasn’t keeping pace.

“We were in a really tough spot,” said Elyse Hovanesian, Product Lead for AI in Support at Lyft. “Our customers were frustrated. We were pouring a lot of time and energy into creating new products, but they weren’t moving the needle.”

The problems compounded on both sides of the interaction. Riders and drivers waited 30 to 40 minutes to connect with an agent. When they finally got through, the agent was sometimes juggling three or four customers at once, buried in volume and unable to give any single person full attention. The experience also felt robotic: customers navigated rigid workflows and received copy-pasted responses that didn’t address their actual situations.

Lyft was beginning to see signs of agent burnout. Agents handled so many contacts that they couldn’t put a face and name to their interactions, and the pressure to respond and close chats quickly left them no time to understand each issue. What got lost was the connection they wanted to build.

Lyft needed a way to both grow the business and improve the customer experience.

Choosing Claude through comprehensive testing

The team ran comprehensive tests across multiple models, evaluating both quantitative performance and the qualitative factors that mattered for customer experience.

“We tested accuracy of the response and the ability of the AI models to have the tone and persona that represented our brand,” Hovanesian said. “In both of those cases, we found that Claude models were best for Lyft’s needs.”

The personality dimension proved decisive. Lyft needed an AI that felt like Lyft: confident and capable, but warm and genuine. The team was determined to avoid creating what Hovanesian called “a dreadful chatbot that no one wants to interact with.”

The team started with drivers, whose needs are complex and varied. Driver onboarding layers region-specific requirements on top of platform-wide policies, exactly the kind of nuanced, educational task where Claude excelled. From there, Lyft expanded to rider support, moving beyond simple Q&A to charge disputes, ride experiences, and other issues that previously required human investigation.

“Claude’s personality is really what stuck out to me,” said Hovanesian. “It felt organic. Our customers were conversing more and opening up about the issues they were having, which then enabled us to solve them better.”

Lyft reinvested its savings in programs like Lyft Silver that give older riders dedicated one-on-one support.

The outcome

Claude now powers Lyft’s AI assistant, handling customer support interactions for both riders and drivers. The assistant greets customers by name, investigates their specific situation, and resolves issues in seconds rather than minutes. When a case requires human judgment, such as a safety concern, a complex dispute, or a situation that calls for empathy, the system routes the customer to a human agent, who gets up to speed faster with an AI-generated summary of the conversation.
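
This handoff pattern can be pictured as a small routing step. The following is a minimal sketch, not Lyft’s implementation: every name in it (Ticket, Decision, route, the category labels) is hypothetical, and the keyword classifier and one-line summarizer are toy stand-ins for work a language model would presumably do.

```python
from dataclasses import dataclass
from typing import Callable, List, Optional

# Assumption: hypothetical labels for the cases that need human judgment.
HUMAN_ONLY = {"safety", "complex_dispute", "needs_empathy"}


@dataclass
class Ticket:  # hypothetical conversation record
    customer_name: str
    messages: List[str]


@dataclass
class Decision:  # hypothetical routing result
    handler: str                   # "assistant" or "human"
    summary: Optional[str] = None  # filled in only on handoff


def route(ticket: Ticket,
          classify: Callable[[Ticket], str],
          summarize: Callable[[Ticket], str]) -> Decision:
    """Escalate sensitive cases with a summary; keep the rest automated."""
    if classify(ticket) in HUMAN_ONLY:
        return Decision("human", summarize(ticket))
    return Decision("assistant")


def toy_classify(ticket: Ticket) -> str:
    # Stand-in for a model call: detects only the "safety" category, by keyword.
    text = " ".join(ticket.messages).lower()
    return "safety" if "unsafe" in text else "routine"


def toy_summarize(ticket: Ticket) -> str:
    # Stand-in for a model call: repeats the customer's most recent message.
    return f"{ticket.customer_name}: {ticket.messages[-1]}"


fare = Ticket("Sam", ["Why was my fare higher today?"])
safety = Ticket("Ana", ["Hello", "I felt unsafe on my last ride."])

print(route(fare, toy_classify, toy_summarize).handler)    # assistant
print(route(safety, toy_classify, toy_summarize).summary)  # Ana: I felt unsafe on my last ride.
```

Attaching the summary to the routing decision means the agent receives the context together with the case, so the customer doesn’t have to explain the problem twice.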

The results transformed how Lyft thinks about customer support. Resolution times dropped by over 87%. What once required a 5-to-10-minute wait followed by extended back-and-forth now happens in seconds. The company has saved millions of dollars, which it has reinvested in its support agents.

“Through using Claude, we’ve saved millions, which we have reinvested in upskilling our customer support agents,” said Hovanesian. “We’ve empowered our agents to focus on those more complex issues that really require human care.”

That shows up in programs like Lyft Silver, a service for older riders that pairs a simplified app experience with dedicated human support. Before Claude, the resources for such a program would have been consumed by routine tickets. Now, trained agents can provide high-touch onboarding and a direct phone line, the kind of service this customer segment needs but that wouldn’t have been possible at the previous volume.

The shift also changed what it means to be a support agent at Lyft. Agents now handle one customer at a time instead of juggling multiple chats. They have room to understand the full context of an issue, think critically about solutions, and anticipate what else a customer might need.

Support agents now say they can see a real career path at Lyft, a meaningful shift away from the burnout that often characterizes support teams.

Looking ahead, Lyft sees Claude handling increasingly complex issues to give customers time back, while human agents stay focused on cases that require empathy and understanding. The goal is a support experience that feels personal whether the customer is interacting with AI or a human. That means being fast when speed matters and deeply attentive when connection matters.

“Using Claude has completely changed my perspective for what we can create in support at Lyft,” said Hovanesian. “There is so much more that we can do to create a better experience for our customers.”
