Case Study

Magnific moves creative production from tools to agents with Claude

Industry: Software
Company size: Small
Product: Claude Platform
Location: Europe

2.5x as many

creative tasks completed end to end

+22.6 points

in blind human evaluations of the enterprise agent

A 15-second launch video starts as a brief, then becomes a storyboard, images, video clips and a soundtrack, each from a different kind of generative model. Magnific, the AI creative platform that relaunched from Freepik in April 2026, pairs those models with professional collaborative workflows and a library of more than 250 million assets, serving over a million paying subscribers. Its Magnific Agent, built on Claude, now takes enterprise teams from that brief to finished assets in one conversation.

With Claude, Magnific:

  • Raised the share of creative tasks its agent finishes fully end to end from 18% to 45%
  • Lifted the agent’s blind human-evaluation score from 66.3 to 88.9, ahead of other creative agents at 76.7
  • Raised the share of tasks where users got what they wanted from 68% to 82%
  • Now puts new Claude models in front of every product team in days, through its own AI gateway
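
The two headline figures appear to follow directly from these results. A quick check, using only the numbers reported here and assuming the same task set before and after the switch:

$$
\frac{45\%}{18\%} = 2.5, \qquad 88.9 - 66.3 = 22.6, \qquad 88.9 - 76.7 = 12.2
$$

The first value is a ratio (a gain of 27 percentage points), the second is the gain over the previous setup, and the third is the lead over other creative agents.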

The challenge

Agents that stalled halfway through the brief

Magnific, based in Málaga, Spain, began with standalone generative tools, then grew into a platform that integrates image, video, audio and 3D models from many providers, wraps them in collaborative workflows and puts custom agents on top. Its users’ expectations moved faster than the models orchestrating its tools did. Professionals now describe an outcome and expect the system to plan the steps, pick the models and see the job through.

The orchestrating models broke down in predictable ways. “Earlier orchestration models were fine for single-step prompt rewriting but struggled with long, multi-step creative tasks,” said Francisco Castro, VP of Engineering at Magnific. “They lost track of the brief across turns, called the wrong tool, or stopped before the job was done.”

Each failure landed on a paying customer. In Magnific’s evaluations, the previous setup finished only 18% of multi-step tasks fully end to end, so studios lost time and credits and fell back on chaining tools by hand. Hand-written guardrails and retries made every addition to the agent more expensive without fixing the underlying failures. Until the agent could finish reliably, Magnific couldn’t confidently offer end-to-end agentic work to enterprise customers.
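
A simple model suggests why small slips become large losses on long tasks. Assume, purely for illustration, that a task has $n$ steps and each one succeeds independently with probability $p$; neither symbol nor the values below come from Magnific’s evaluations:

$$
P(\text{finish}) = p^{n}, \qquad 0.9^{5} \approx 0.59, \qquad 0.9^{10} \approx 0.35
$$

Under that assumption, a step that works nine times out of ten still leaves most ten-step briefs unfinished.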

The solution

A reasoning model chosen in blind evaluations

Magnific, multi-model by design, tested frontier and open models side by side as the core of its agent. In these evaluations, human raters score a fixed set of creative tasks blind, comparing versions of Magnific’s agent running on different models with other creative agents on the market.
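
The mechanics of a blind comparison can be sketched in a few lines: outputs are shuffled and given neutral IDs, raters see only the task and the asset, and scores are mapped back to systems afterwards. This is a minimal sketch, not Magnific’s harness; the function names, system names, file names and ratings are all hypothetical.

```python
import random
from collections import defaultdict
from statistics import mean


def blind(outputs, rng):
    """Shuffle outputs and hide which system produced each one."""
    items = [(system, task, asset)
             for system, tasks in outputs.items()
             for task, asset in tasks.items()]
    rng.shuffle(items)
    sheet, key = [], {}
    for i, (system, task, asset) in enumerate(items):
        item_id = f"item-{i}"
        # Raters get the sheet; the key is kept away from them.
        sheet.append({"id": item_id, "task": task, "asset": asset})
        key[item_id] = system
    return sheet, key


def unblind(scores, key):
    """Average the ratings per system once scoring is finished."""
    by_system = defaultdict(list)
    for item_id, rating in scores.items():
        by_system[key[item_id]].append(rating)
    return {system: mean(ratings) for system, ratings in by_system.items()}


# Hypothetical systems, tasks and assets.
outputs = {
    "agent_a": {"video": "f01.mp4", "poster": "f02.png"},
    "agent_b": {"video": "f03.mp4", "poster": "f04.png"},
}
# Hypothetical ratings out of 100, standing in for human evaluators.
ratings = {"f01.mp4": 80, "f02.png": 90, "f03.mp4": 70, "f04.png": 60}

sheet, key = blind(outputs, random.Random(0))
scores = {row["id"]: ratings[row["asset"]] for row in sheet}
results = unblind(scores, key)
print(sorted(results.items()))
```

Keeping the task set fixed is what makes scores comparable across models and across rounds judged by the same panel.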

The agent needed a model that could reason and call tools reliably across a long session while respecting the brand constraints enterprise customers set for every asset. “The latest shift is from tools to agents,” Castro noted. “That needs a strong reasoning and tool-use model at the centre, and that’s where Claude came in.” Earlier orchestrators slipped on those constraints, but “newer Claude models changed that with reliable tool use over long sessions and much stronger instruction following,” he added.

The blind evaluations bore that out. In the first round, the Claude-powered agent scored 88.9 out of 100, up from 66.3 for Magnific’s previous setup and ahead of other market agents at 76.7. A stricter panel in the latest round still put it ahead, at 83.7 against 81.9 and 77.1. Claude Opus led on complex creative tasks, and in production it called tools more reliably and held closer to briefs, so in July 2026 Magnific made it the default for enterprise users of its main agents. Claude Opus 5.5 and Sonnet 5.5 now power the agent and Spaces, Magnific’s node-based creative canvas.

Zero data retention and the option to run Claude on Vertex AI through Magnific’s existing Google Cloud agreement secured sign-off from Legal, the data protection officer and Finance.

A creative agent that finishes the job

Say a user asks for a launch video for their brand. The agent, with Claude doing the reasoning, plans the steps, chooses the right generation models, calls Magnific’s image, video, audio and upscaling tools, reviews the results and iterates. Approval and cost cards appear before any credits are spent, and spending limits and hard-stop guards keep long runs inside budget.
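
That loop might look roughly like the sketch below: approval comes before any spending, the limit is checked before every tool call, and a failed review triggers another attempt. It assumes a plan the model has already produced; the names (`Step`, `run_plan`, `approve`, `review`), the credit costs and the retry count are hypothetical, and the tools are stubs rather than Magnific’s own.

```python
from dataclasses import dataclass


@dataclass
class Step:  # hypothetical shape of one planned step
    tool: str
    prompt: str
    cost: int  # in credits


def run_plan(plan, tools, approve, review, limit, max_attempts=2):
    """Return (status, credits spent, accepted assets)."""
    # Cost card: nothing runs until the user accepts the estimate.
    if not approve(sum(step.cost for step in plan)):
        return "declined", 0, []
    spent, assets = 0, []
    for step in plan:
        for _ in range(max_attempts):
            # Hard stop: checked before the call, so the limit is never exceeded.
            if spent + step.cost > limit:
                return "hard_stop", spent, assets
            asset = tools[step.tool](step.prompt)
            spent += step.cost
            if review(step, asset):
                assets.append(asset)
                break
        else:
            # Every attempt at this step failed review.
            return "review_failed", spent, assets
    return "done", spent, assets


# Stub tools and made-up costs, for illustration only.
tools = {name: (lambda prompt, name=name: f"{name}:{prompt}")
         for name in ("image", "video", "audio")}
plan = [Step("image", "storyboard", 10),
        Step("video", "clips", 40),
        Step("audio", "soundtrack", 15)]

full = run_plan(plan, tools, lambda total: True, lambda s, a: True, limit=100)
capped = run_plan(plan, tools, lambda total: True, lambda s, a: True, limit=50)
print(full[:2])    # ('done', 65)
print(capped[:2])  # ('hard_stop', 50)
```

Enforcing the limit in ordinary code rather than in the prompt means it holds even when the model misjudges how many attempts a step will take.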

Because every Magnific team calls models through an internal AI gateway, making Opus the default was a configuration change. “Claude sits behind our existing AI gateway, so a new integration takes days, not weeks,” Castro explained.
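
One way a gateway can make this possible is to have teams ask for a route rather than a model, so the mapping lives in one place. The sketch below assumes a lookup by product and customer tier; the route keys, fallback order and model names are placeholders, not Magnific’s configuration or real model IDs.

```python
ANY = "*"  # wildcard for product or tier

# Hypothetical routing table with placeholder model names.
ROUTES = {
    ("agent", "enterprise"): "previous-model",
    ("agent", ANY): "previous-model",
    (ANY, ANY): "general-model",
}


def resolve(routes, product, tier):
    """Return the model for a caller, trying the most specific route first."""
    for route in ((product, tier), (product, ANY), (ANY, ANY)):
        if route in routes:
            return routes[route]
    raise LookupError(f"no route for {product}/{tier}")


# Changing the enterprise default is one entry; calling code is untouched.
updated = {**ROUTES, ("agent", "enterprise"): "opus-placeholder"}

print(resolve(updated, "agent", "enterprise"))  # opus-placeholder
print(resolve(updated, "agent", "free"))        # previous-model
```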

Magnific also exposed its tools through a Model Context Protocol (MCP) server, so anyone working in Claude can create Magnific assets without opening the app. Asked in one test to build a 3D scene with no text primitives available, “Opus decided on its own to generate ten textured 3D models and upload them through the MCP to compose the scene,” Castro noted.
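
MCP is built on JSON-RPC 2.0: a client discovers tools with `tools/list` and invokes them with `tools/call`. The sketch below handles only those two methods and leaves out the initialization handshake, transport and authentication. The `generate_image` tool and its schema are hypothetical and do not describe Magnific’s server.

```python
import json

# Hypothetical tool; a real server would call a generation backend.
TOOLS = {
    "generate_image": {
        "description": "Generate an image from a text prompt.",
        "inputSchema": {
            "type": "object",
            "properties": {"prompt": {"type": "string"}},
            "required": ["prompt"],
        },
        "run": lambda args: f"created image for: {args['prompt']}",
    }
}


def handle(raw):
    """Answer one JSON-RPC request and return the JSON response."""
    request = json.loads(raw)
    reply = {"jsonrpc": "2.0", "id": request["id"]}
    if request["method"] == "tools/list":
        # Advertise each tool so the model can decide when to use it.
        reply["result"] = {"tools": [
            {"name": name, "description": tool["description"],
             "inputSchema": tool["inputSchema"]}
            for name, tool in TOOLS.items()]}
    elif request["method"] == "tools/call":
        params = request["params"]
        tool = TOOLS.get(params["name"])
        if tool is None:
            reply["error"] = {"code": -32602, "message": "Unknown tool"}
        else:
            text = tool["run"](params.get("arguments", {}))
            reply["result"] = {"content": [{"type": "text", "text": text}]}
    else:
        reply["error"] = {"code": -32601, "message": "Method not found"}
    return json.dumps(reply)


call = {"jsonrpc": "2.0", "id": 1, "method": "tools/call",
        "params": {"name": "generate_image", "arguments": {"prompt": "logo"}}}
print(handle(json.dumps(call)))
```

Because the model reads the tool descriptions and schemas at run time, it can combine tools in ways the server’s authors did not script.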

The outcome

An agent that sees the brief through

In the first evaluation round after the switch, the share of multi-step tasks completed fully end to end rose from 18% to 45%, the average share of steps completed rose from 77% to 91%, and the share of tasks where the user got what they wanted rose from 68% to 82%. More briefs now come back as finished work, without manual rescue.
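
These three measures can move differently, because a task missing one step still counts heavily toward the step average but not at all toward end-to-end completion. The sketch below shows one plausible way to compute them; the definitions, field names and task records are assumptions for illustration, not Magnific’s data.

```python
from dataclasses import dataclass
from statistics import mean


@dataclass
class TaskResult:  # hypothetical record of one evaluated task
    steps_done: int
    steps_total: int
    satisfied: bool  # whether the user got what they wanted


def summarize(results):
    """Compute the three shares, each between 0 and 1."""
    return {
        # All-or-nothing: only fully finished tasks count.
        "end_to_end": mean(r.steps_done == r.steps_total for r in results),
        # Partial credit: each task contributes its fraction of steps done.
        "avg_steps": mean(r.steps_done / r.steps_total for r in results),
        "satisfied": mean(r.satisfied for r in results),
    }


# Made-up records, for illustration only.
sample = [TaskResult(4, 4, True), TaskResult(3, 4, True),
          TaskResult(5, 5, True), TaskResult(4, 5, False)]
summary = summarize(sample)
for name, value in summary.items():
    print(f"{name}: {value:.2%}")
```

In this sample, half the tasks finish end to end while the average task completes close to 89% of its steps, which is why end-to-end completion is the stricter test.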

Creators are connecting to the Magnific MCP server on their own, and some produce complete videos without leaving Claude. Internally, the gateway keeps every team on the latest Claude models. “Enabling a new Claude model for every team is now an infrastructure-as-code change,” Castro said.

Next, the brief comes with a budget. Magnific is working with Stripe to add agentic payments to its MCP server through the Machine Payments Protocol, an open standard Stripe co-authored so agents can pay for services themselves. Given “a launch campaign for the new collection, no more than $50,” Claude would price each step, generate the assets and pay as it goes. “Agents arrive with a brief and a budget,” said Nacho Marcos, Head of Enterprise Platform and Monetization at Magnific. “We want Magnific to be among the first creative platforms they pay for directly, with a plan ready for whoever comes back every day.”
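
An agent that pays as it goes has to avoid spending so much early that it cannot finish. One possible approach, sketched below, reserves the cheapest price of every remaining step before choosing an option for the current one. The step names, prices and the use of price as a proxy for quality are assumptions, and `pay` is a stub, not the Machine Payments Protocol or any Stripe API.

```python
def run_with_budget(steps, budget_cents, pay):
    """steps: list of (name, {option: price in cents}). Return (choices, cents left)."""
    floors = [min(options.values()) for _, options in steps]
    if sum(floors) > budget_cents:
        raise ValueError("brief cannot be completed within budget")
    remaining, choices = budget_cents, []
    for i, (name, options) in enumerate(steps):
        # Hold back enough to finish every later step at its lowest price.
        cap = remaining - sum(floors[i + 1:])
        affordable = {opt: price for opt, price in options.items() if price <= cap}
        # Assumption: the pricier option is the better one.
        choice = max(affordable, key=affordable.get)
        pay(name, affordable[choice])  # stub for the payment call
        remaining -= affordable[choice]
        choices.append((name, choice))
    return choices, remaining


# Hypothetical steps and prices, kept in integer cents to avoid rounding errors.
campaign = [
    ("images", {"basic": 800, "premium": 1500}),
    ("video", {"basic": 2000, "premium": 3500}),
    ("soundtrack", {"basic": 500, "premium": 1200}),
]
ledger = []
choices, left = run_with_budget(
    campaign, 5000, lambda name, cents: ledger.append((name, cents)))
print(choices)
print(left)  # 300
```

With a $50 cap, this sketch takes the basic video because the premium one would leave nothing for the soundtrack.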
