Case study | Claude Code

Matillion reduces data pipeline creation from 40 hours to 1 with Claude-powered AI assistant

Industry: Software
Company size: Large
Product: Claude Code
Location: Europe

41% less time spent on pull requests with Claude Code

80% of Matillion’s developers use Claude Code, reporting an average 41% reduction in time spent on pull requests

40x faster pipeline creation

Sophisticated data transformations that took one customer 40 hours now take 1 hour with Maia, Matillion’s Claude-powered AI assistant

Claude Code

Anthropic's agentic coding tool. Claude Code understands your codebase, edits files, runs commands, and helps you ship faster.

Matillion is a data integration platform that helps data teams build and manage pipelines for AI and analytics. Thousands of enterprises, including Cisco, London Stock Exchange Group, and Slack, use Matillion for insights, operational analytics, and machine learning applications.

With Claude, Matillion:

  • Creates data pipelines through natural language: users describe what they need in plain English, and Maia builds production-ready pipelines
  • Translates legacy codebases automatically: migrates existing ETL processes without manual recreation
  • Performs autonomous data operations: handles everything from sampling data to optimizing transformations at machine speed
  • Enables self-service for non-engineers: business analysts can now build data infrastructure that previously required specialized expertise
  • Maintains and optimizes existing pipelines: continuously improves performance and adapts to changing requirements

Selecting the right foundation model

Matillion chose Claude after 18 months of testing across multiple model providers. Its evaluation framework measured three critical capabilities: understanding proprietary domain-specific languages, multi-step reasoning for complex data operations, and reliable tool-calling decisions. Claude consistently outperformed other models across all three. Specifically:

• Strong reasoning and tool-calling: Claude selected the right tools and sequenced complex operations, both critical for autonomous data pipeline management
• Reliability: Stable performance across model versions meant Matillion could upgrade to newer Claude releases without re-engineering its entire prompt architecture
• No training required: Claude understood Matillion’s proprietary YAML-based Data Pipeline Language (DPL) immediately, even though no public training data exists for the language
• Consistent behavior: The team found they never had to “fight” the model to achieve desired outcomes

“The decision to choose Claude was entirely data-driven,” explains Julian Wiffen, Chief of AI and Data Science at Matillion. “We tested multiple models side by side, and Claude consistently delivered the best results for both accuracy and reliability.”
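
A side-by-side comparison of this kind can be sketched as a small scoring routine: run every candidate model through the same scenarios, compute a pass rate per capability, and check whether one model leads on all of them. This is a minimal sketch, not Matillion’s framework. The capability keys, function names, model names, and pass/fail values are all hypothetical placeholders, not real results.

```python
# Hypothetical keys for the three capabilities named in the case study.
CAPABILITIES = ("dsl_understanding", "multi_step_reasoning", "tool_calling")


def pass_rates(results):
    """Map each model to its pass rate (0.0 to 1.0) per capability."""
    return {
        model: {cap: sum(runs[cap]) / len(runs[cap]) for cap in CAPABILITIES}
        for model, runs in results.items()
    }


def leader_on_every_capability(rates):
    """Return the model that strictly beats all others everywhere, or None."""
    for model, row in rates.items():
        rivals = [other for name, other in rates.items() if name != model]
        if all(row[cap] > rival[cap] for rival in rivals for cap in CAPABILITIES):
            return model
    return None


# Placeholder outcomes (1 = pass, 0 = fail), invented for illustration only.
results = {
    "model_a": {
        "dsl_understanding": [1, 1, 1, 0],
        "multi_step_reasoning": [1, 1, 0, 1],
        "tool_calling": [1, 1, 1, 1],
    },
    "model_b": {
        "dsl_understanding": [1, 0, 1, 0],
        "multi_step_reasoning": [1, 0, 0, 1],
        "tool_calling": [1, 1, 0, 1],
    },
}

rates = pass_rates(results)
winner = leader_on_every_capability(rates)
print(winner)  # prints "model_a"
```

Keeping the capabilities separate, rather than averaging them into one score, exposes a model that is strong at reasoning but unreliable at tool calling.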

The challenge: Data teams drowning in backlogs

Data engineering teams struggle to keep up with demand. Executives requesting dashboards and analysts needing new data sources often wait weeks or months for simple requests to be fulfilled. The problem is getting worse: generative AI adoption adds significantly to the load on already stretched data teams, who must build the pipelines that feed AI processes while also handling the flood of data those systems generate.

Data engineering had become a critical bottleneck. Even simple requests sat in months-long backlogs, creating friction across entire organizations. Matillion recognized that traditional approaches couldn’t scale to meet the exploding demand for data pipeline creation and maintenance.

Building Maia: From concept to production

The transformation began when Matillion found that its proprietary Data Pipeline Language, designed to be human-readable, could also be read and written by an LLM. The team initially assumed LLMs couldn’t understand a language with no public training data, but Claude proved them wrong. The model understood the YAML-based format, followed instructions, and consistently generated valid pipeline definitions.

Matillion built a testing framework that uses three LLMs in concert: one runs Maia, another plays the role of tester, and a third acts as judge to verify outcomes. The framework let the team measure performance concretely by tracking time taken, tool selection accuracy, and token consumption across sets of scenarios.
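
One way to wire up the three roles is sketched below, with plain functions standing in for the LLM calls so the loop runs offline. This is an illustration under stated assumptions, not Matillion’s harness: all class, function, and tool names are hypothetical, the token count is a placeholder, and scoring tool selection as set overlap (Jaccard similarity) is a choice made for this example.

```python
import time
from dataclasses import dataclass


@dataclass
class Reply:
    text: str
    tools_used: list
    tokens: int


def run_scenario(goal, expected_tools, tester, agent, judge, max_turns=5):
    """Let the tester drive the agent, then have the judge grade the result."""
    transcript, tools, tokens = [], [], 0
    start = time.perf_counter()
    for _ in range(max_turns):
        prompt = tester(goal, transcript)
        if prompt is None:  # the tester has nothing more to ask
            break
        reply = agent(prompt)
        transcript.append((prompt, reply.text))
        tools.extend(reply.tools_used)
        tokens += reply.tokens
    elapsed = time.perf_counter() - start

    # Assumption: tool accuracy is the Jaccard overlap of expected and used tools.
    expected, used = set(expected_tools), set(tools)
    union = expected | used
    accuracy = len(expected & used) / len(union) if union else 1.0
    return {
        "passed": judge(goal, transcript),
        "seconds": elapsed,
        "tool_accuracy": accuracy,
        "tokens": tokens,
    }


# Hypothetical stubs; in practice each would be a call to a separate LLM.
def stub_tester(goal, transcript):
    return None if transcript else goal  # ask once, then stop


def stub_agent(prompt):
    return Reply("pipeline created", ["sample_table", "create_pipeline"], 120)


def stub_judge(goal, transcript):
    return bool(transcript) and "created" in transcript[-1][1]


report = run_scenario(
    "Build a daily orders pipeline",
    ["sample_table", "create_pipeline"],
    stub_tester,
    stub_agent,
    stub_judge,
)
print(report["passed"], report["tool_accuracy"], report["tokens"])  # True 1.0 120
```

Separating the judge from the tester means the model that steers the conversation never grades its own work.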

The evolution from simple auto-documentation to full agentic capabilities took two years, but the results justify the investment. Through tool calls, Maia can now access almost all the functionality of Matillion’s Data Productivity Cloud and perform operations that challenge even expert data engineers.
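
Exposing a platform through tool calls usually follows a simple loop: the model requests a tool, the application runs it, and the result goes back to the model until it produces a final answer. The sketch below shows that general pattern with a scripted stand-in for the model. The tool names, the action and history formats, and the sample rows are hypothetical; they do not reflect Maia’s internals or the message format of Anthropic’s API.

```python
def run_agent(model, tools, request, max_steps=10):
    """Run tool calls requested by the model until it returns a final answer."""
    history = [{"role": "user", "content": request}]
    for _ in range(max_steps):
        action = model(history)
        if action["type"] == "final":
            return action["text"], history
        tool = tools.get(action["name"])
        if tool is None:
            result = {"error": f"unknown tool: {action['name']}"}
        else:
            try:
                result = tool(**action["args"])
            except Exception as exc:  # report the failure so the model can react
                result = {"error": str(exc)}
        history.append({"role": "tool", "name": action["name"], "content": result})
    raise RuntimeError("agent did not finish within max_steps")


# Hypothetical platform operations exposed as tools.
TOOLS = {
    "sample_table": lambda table: [{"id": 1, "amount": 10}],
    "create_pipeline": lambda name, source: {"created": name, "source": source},
}


def scripted_model(history):
    """Stand-in for an LLM: picks its next action from the tool results so far."""
    calls_made = sum(1 for message in history if message["role"] == "tool")
    if calls_made == 0:
        return {"type": "tool", "name": "sample_table", "args": {"table": "orders"}}
    if calls_made == 1:
        args = {"name": "daily_orders", "source": "orders"}
        return {"type": "tool", "name": "create_pipeline", "args": args}
    return {"type": "final", "text": "done"}


answer, history = run_agent(scripted_model, TOOLS, "Build a daily orders pipeline")
print(answer)  # prints "done"
```

The step limit guards against a model that keeps calling tools without converging on an answer.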

“Maia handles everything from legacy ETL migrations to building production-ready pipelines at machine speed, with logic quality we can trust,” said Ammad Baig, Director of Enterprise Data & AI Services at Precision Medicine Group. “It’s fundamentally accelerating our workflow while reducing manual overhead.”

The outcome: Redefining data team productivity

Since Maia became generally available in June, customers have seen significant changes in how they operate. Teams deliver more with their existing resources, and analysts can now self-serve data infrastructure that previously required specialized engineering expertise.

The impact extends beyond external customers. Eighty percent of Matillion’s developers have adopted Claude Code, and in internal surveys they report an average 41% reduction in time spent on pull requests. This creates a multiplier effect: junior developers handle tasks that would previously have gone to seniors, while senior developers tackle work that only veteran technical leads could manage before.
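
The two headline figures are expressed differently, one as a reduction in time and the other as a speedup, and a short conversion puts them on the same scale. The symbols are introduced here for illustration: r is the fractional time reduction and S is the speedup factor. The conversion assumes the amount of work per task stays the same and treats the surveyed 41% average as if it applied to a single task.

```latex
r = 1 - \frac{T_{\text{after}}}{T_{\text{before}}}, \qquad
S = \frac{T_{\text{before}}}{T_{\text{after}}} = \frac{1}{1 - r}

% Pull requests: a 41% reduction in time
r = 0.41 \;\Rightarrow\; S = \frac{1}{0.59} \approx 1.69

% Pipeline creation: 40 hours down to 1 hour
S = \frac{40}{1} = 40 \;\Rightarrow\; r = 1 - \frac{1}{40} = 0.975
```

Under those assumptions, 41% less time corresponds to roughly a 1.7x speedup, and 40 hours down to 1 corresponds to 97.5% less time.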

Looking ahead, Matillion plans to expand Maia’s capabilities to capture semantic information from data catalogs, existing pipelines, and documentation. The goal is to give Maia domain expertise in each customer’s data landscape and business terminology, so that it knows not just that a database contains revenue fields, but which ones are the source of truth in a given business context.
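
The revenue example can be made concrete with a small lookup that tags each column with a business term, a context, and a source-of-truth flag. This is a minimal sketch of the idea, not a description of Matillion’s planned design; the column names, contexts, and the `FieldMeaning` and `resolve` names are all hypothetical.

```python
from dataclasses import dataclass


@dataclass(frozen=True)
class FieldMeaning:
    column: str            # fully qualified column name
    term: str              # business term the column represents
    context: str           # business context in which the meaning applies
    source_of_truth: bool  # True if this column is authoritative in that context


# Hypothetical entries, as might be gathered from catalogs, pipelines, and docs.
CATALOG = [
    FieldMeaning("finance.ledger.recognized_revenue", "revenue", "reporting", True),
    FieldMeaning("staging.ledger.revenue_raw", "revenue", "reporting", False),
    FieldMeaning("crm.deals.booked_amount", "revenue", "sales", True),
]


def resolve(catalog, term, context):
    """Return the single authoritative column for a term in a given context."""
    matches = [
        entry.column
        for entry in catalog
        if entry.term == term and entry.context == context and entry.source_of_truth
    ]
    if len(matches) != 1:
        # Fail on zero or several matches rather than guessing a column.
        raise LookupError(f"{len(matches)} authoritative fields for {term} in {context}")
    return matches[0]


print(resolve(CATALOG, "revenue", "sales"))  # prints "crm.deals.booked_amount"
```

The same term resolves to different columns depending on the context, which is the kind of distinction a schema alone does not record.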

“Capturing these types of semantic detail and having Maia use them efficiently is our next challenge,” Wiffen explains. “Anthropic’s models will be key to that.”
