Case study | Claude Code

Medgate accelerates healthcare innovation with Claude Code

Industry: Healthcare
Company size: Medium
Product: Claude Code
Location: Europe

90% faster bug resolution

Automated root cause analysis gets critical systems back online faster

50% improvement in code quality

Smarter, more consistent PR reviews catch issues before they reach patients

Claude Code

Anthropic's agentic coding tool. Claude Code understands your codebase, edits files, runs commands, and helps you ship faster.

Medgate, one of Europe’s largest telemedicine providers, connects 2.5 million patients across Switzerland and Germany with doctors remotely, handling approximately 3,000 consultations a day during peak winter periods. The company operates critical healthcare infrastructure that must be both agile and dependable. Working with OWT, a Swisscom company and Switzerland’s leading technology consultancy, Medgate ran a three-month Claude Code pilot with four teams and approximately 15 engineers, and has since decided to roll the tool out across the organization.

During the Claude Code pilot, Medgate achieved:

  • Up to 80% faster test case development
  • 50-99% reduction in delivery time for some features
  • 90% faster bug resolution through automated root cause analysis
  • 50% improvement in code quality with AI-enhanced PR reviews
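
A figure such as “90% faster” can be read in two ways: as 90% less elapsed time, or as a 90% higher rate of work. The short sketch below shows how far apart the two readings are. The function names and the 10-hour baseline are hypothetical and are not Medgate measurements.

```python
def time_after_reduction(baseline: float, percent: float) -> float:
    """Reading A: the task takes `percent` less time than before."""
    return baseline * (1 - percent / 100)


def time_after_speedup(baseline: float, percent: float) -> float:
    """Reading B: the rate of work rises by `percent`, so time is divided."""
    return baseline / (1 + percent / 100)


# Assumption: a made-up baseline, used only to illustrate the arithmetic.
BASELINE_HOURS = 10.0

print(f"{time_after_reduction(BASELINE_HOURS, 90):.1f}")  # 1.0
print(f"{time_after_speedup(BASELINE_HOURS, 90):.1f}")  # 5.3
```

Under the first reading, a 10-hour fix drops to about one hour; under the second, to a little over five.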

The challenge

Millions of patients across Switzerland and Germany rely on Medgate to reach doctors through mobile apps, phone consultations, and integrations with healthcare systems. That infrastructure has to work every time.

Medgate’s engineering team faced mounting pressure to accelerate development while maintaining the reliability that healthcare demands. The feature backlog kept growing. Regulatory requirements kept evolving.

“Our development cycles were becoming bottlenecks to healthcare innovation,” explained Stefan Vogel, Head of Product Development. “We needed to deliver faster while ensuring our existing systems remained bulletproof.”

Medgate uses Claude Code to accelerate healthcare product development

Medgate partnered with consulting firm OWT, which has more than 200 experts across Switzerland, to test Claude Code across its development workflow. The solution is built on OWT’s development framework, which integrates AI at every stage, from requirements definition through testing and deployment. Within that framework, Claude Code supplied the technical capabilities that changed how Medgate’s engineers work.

“We evaluated multiple AI coding solutions, but Claude Code’s ability to understand complex healthcare domain logic while maintaining code quality standards was exceptional,” said Marc Lecoultre, OWT’s CTO.

How Claude Code transforms the development workflow

OWT integrated Claude Code into Medgate’s development workflows with a focus on core implementation work. The team used it to turn detailed healthcare specifications into working features, cutting development time from weeks to days.

“Claude Code understands our healthcare domain complexity,” noted a senior developer. “It generates compliant code, handles medical data validation, and even suggests appropriate error handling for patient-critical scenarios.”
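
To make “medical data validation” concrete, here is a minimal sketch of the kind of check the phrase might cover. The Intake record, its fields, and the temperature limits are hypothetical; they are not Medgate’s data model and not clinical guidance.

```python
from dataclasses import dataclass
from datetime import date
from typing import Optional

# Assumption: illustrative plausibility limits, not clinical thresholds.
MIN_TEMP_C, MAX_TEMP_C = 30.0, 45.0


@dataclass(frozen=True)
class Intake:
    """Hypothetical record captured before a consultation."""
    patient_id: str
    birth_date: date
    temperature_c: Optional[float] = None


class IntakeError(ValueError):
    """Raised when a record fails one or more checks."""


def find_problems(intake: Intake, today: date) -> list[str]:
    """Collect every failed check. Messages name fields, never values."""
    problems = []
    if not intake.patient_id.strip():
        problems.append("patient_id is empty")
    if intake.birth_date > today:
        problems.append("birth_date is in the future")
    temp = intake.temperature_c
    # NaN fails the range comparison, so it is rejected here as well.
    if temp is not None and not MIN_TEMP_C <= temp <= MAX_TEMP_C:
        problems.append("temperature_c is out of range")
    return problems


def validate(intake: Intake, today: date) -> Intake:
    """Return the record unchanged, or raise so bad data goes no further."""
    problems = find_problems(intake, today)
    if problems:
        raise IntakeError("; ".join(problems))
    return intake


try:
    validate(Intake("", date(1980, 5, 1), 98.6), today=date(2025, 1, 15))
except IntakeError as error:
    print(error)  # patient_id is empty; temperature_c is out of range
```

Reporting all problems at once saves repeated resubmissions, and leaving values out of the messages keeps patient data out of error logs.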

The pilot extended beyond coding to project management. Claude Code analyzed Azure DevOps issues and Jira tickets, automatically generated implementation plans, and broke complex healthcare features into manageable tasks. Business analysts used Claude to turn stakeholder requirements into comprehensive technical specifications, so that nothing was lost in translation between healthcare professionals, compliance teams, and developers.
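
One way a ticket-to-plan step could be structured is sketched below: build a prompt from the ticket, ask a model for tasks as JSON, and check the answer before using it. The Ticket and Task types, the prompt wording, the JSON shape, and the ask_model callable are all assumptions, and a canned reply stands in for the model.

```python
import json
from dataclasses import dataclass
from typing import Callable


@dataclass(frozen=True)
class Ticket:
    """Hypothetical fields pulled from a Jira or Azure DevOps item."""
    key: str
    title: str
    description: str


@dataclass(frozen=True)
class Task:
    """Hypothetical unit of work in the generated plan."""
    title: str
    depends_on: tuple[str, ...]


def build_prompt(ticket: Ticket) -> str:
    # Assumption: illustrative prompt and reply format.
    return (
        f"Ticket {ticket.key}: {ticket.title}\n{ticket.description}\n"
        "Reply with a JSON list of tasks in execution order. "
        'Each task has "title" and "depends_on" (a list of earlier titles).'
    )


def plan_ticket(ticket: Ticket, ask_model: Callable[[str], str]) -> list[Task]:
    """Parse the reply and reject dependencies on tasks not yet listed."""
    tasks: list[Task] = []
    seen: set[str] = set()
    for item in json.loads(ask_model(build_prompt(ticket))):
        deps = tuple(item.get("depends_on", []))
        unknown = [dep for dep in deps if dep not in seen]
        if unknown:
            raise ValueError(f"{item['title']} depends on unknown tasks: {unknown}")
        tasks.append(Task(item["title"], deps))
        seen.add(item["title"])
    return tasks


def canned_model(prompt: str) -> str:
    """Stand-in for a real model call; ignores the prompt."""
    return json.dumps([
        {"title": "Add consent field"},
        {"title": "Validate consent", "depends_on": ["Add consent field"]},
    ])


ticket = Ticket("DEMO-1", "Record consent", "Store consent before a call.")
plan = plan_ticket(ticket, canned_model)
print([task.title for task in plan])  # ['Add consent field', 'Validate consent']
```

Because a task may only depend on tasks listed before it, an accepted plan can be worked through from top to bottom.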

“Claude helps us bridge the gap between medical requirements and technical implementation,” explained a business analyst. “It suggests edge cases we might miss and ensures our specs account for all regulatory scenarios.”
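
Checking that a specification covers its requirements and edge cases can be partly automated with a simple traceability check. This sketch flags requirements that have no acceptance criteria, or none marked as an edge case. The Criterion type, the requirement IDs, and the sample criteria are hypothetical.

```python
from dataclasses import dataclass


@dataclass(frozen=True)
class Criterion:
    """Hypothetical acceptance criterion linked to one requirement."""
    requirement_id: str
    text: str
    is_edge_case: bool


def find_gaps(requirement_ids: list[str], criteria: list[Criterion]) -> dict[str, str]:
    """Map each under-specified requirement to the reason it was flagged."""
    gaps = {}
    for req in requirement_ids:
        linked = [c for c in criteria if c.requirement_id == req]
        if not linked:
            gaps[req] = "no acceptance criteria"
        elif not any(c.is_edge_case for c in linked):
            gaps[req] = "no edge case"
    return gaps


# Assumption: made-up requirements and criteria for illustration.
criteria = [
    Criterion("REQ-1", "Patient gives consent", False),
    Criterion("REQ-1", "Patient withdraws consent mid-call", True),
    Criterion("REQ-2", "Doctor sees the intake form", False),
]
gaps = find_gaps(["REQ-1", "REQ-2", "REQ-3"], criteria)
print(gaps)  # {'REQ-2': 'no edge case', 'REQ-3': 'no acceptance criteria'}
```

A check like this only finds missing links; judging whether the listed edge cases are the right ones is still a job for analysts and compliance teams.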

With AI accelerating code generation, the bottleneck in development shifts to review and testing. For pilot projects, OWT required all pull requests to undergo AI-enhanced review before merging. Claude Code analyzed every PR for healthcare-specific concerns: data privacy compliance, medical device regulations, security vulnerabilities, and code quality. The system caught potential issues before they reached production, from data protection violations to performance problems that could affect system reliability.
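
A review requirement like this can be expressed as a merge gate. The sketch below uses the four concerns named above as categories; the severity scale, the per-category thresholds, and all type and function names are assumptions rather than OWT’s actual policy.

```python
from dataclasses import dataclass
from enum import Enum, IntEnum


class Category(Enum):
    PRIVACY = "data privacy compliance"
    DEVICE = "medical device regulations"
    SECURITY = "security vulnerabilities"
    QUALITY = "code quality"


class Severity(IntEnum):
    """Hypothetical three-level scale; higher is more serious."""
    LOW = 1
    MEDIUM = 2
    HIGH = 3


@dataclass(frozen=True)
class Finding:
    category: Category
    severity: Severity
    message: str


# Assumption: the lowest severity that blocks a merge, per category.
BLOCK_AT = {
    Category.PRIVACY: Severity.MEDIUM,
    Category.DEVICE: Severity.MEDIUM,
    Category.SECURITY: Severity.MEDIUM,
    Category.QUALITY: Severity.HIGH,
}


def blocking(findings: list[Finding]) -> list[Finding]:
    """Keep the findings at or above their category's threshold."""
    return [f for f in findings if f.severity >= BLOCK_AT[f.category]]


def can_merge(review_completed: bool, findings: list[Finding]) -> bool:
    """Fail closed: a missing review blocks the merge, as does any blocker."""
    return review_completed and not blocking(findings)


findings = [
    Finding(Category.PRIVACY, Severity.MEDIUM, "patient name written to log"),
    Finding(Category.QUALITY, Severity.LOW, "duplicated helper function"),
]
print(can_merge(True, findings))  # False
```

Treating a review that never ran the same as a failed one matches the rule that every pull request is reviewed before merging.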

The outcome

The three-month pilot delivered results across multiple technology areas: analytics platforms processing patient interactions, backend systems, and complex integrations with external healthcare systems.

Claude Code dramatically accelerated test development: writing test cases became 80% faster, API testing improved by 50%, UI testing by 30%, and refactoring tests by 70%. This ensured test coverage met medical device standards while significantly reducing manual effort.
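
As an illustration of the API test work involved, here is a minimal table-driven test in which each new case is a single row. The book_consultation handler, its payload fields, and its status codes are hypothetical and do not describe Medgate’s API.

```python
import unittest

# Assumption: illustrative booking channels.
CHANNELS = ("app", "phone")


def book_consultation(payload: dict) -> int:
    """Hypothetical handler that returns an HTTP status code."""
    if not payload.get("patient_id"):
        return 400
    if payload.get("channel") not in CHANNELS:
        return 422
    return 201


# Each row holds a case name, a request payload, and the expected status.
CASES = [
    ("valid app booking", {"patient_id": "p1", "channel": "app"}, 201),
    ("valid phone booking", {"patient_id": "p1", "channel": "phone"}, 201),
    ("missing patient", {"channel": "app"}, 400),
    ("unknown channel", {"patient_id": "p1", "channel": "fax"}, 422),
]


class BookingTest(unittest.TestCase):
    def test_status_codes(self) -> None:
        for name, payload, expected in CASES:
            # subTest reports each failing row and keeps running the rest.
            with self.subTest(name):
                self.assertEqual(book_consultation(payload), expected)


suite = unittest.defaultTestLoader.loadTestsFromTestCase(BookingTest)
result = unittest.TextTestRunner().run(suite)
```

Keeping cases in a table also makes generated tests easier to review, since each row reads as a plain statement of expected behavior.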

Code quality improved as well. AI-enhanced reviews caught more potential issues before they reached production, and refactored systems ran more reliably under the demands of healthcare operations. Refactoring cycles that once took days now finish in hours.

“We’re developing at startup speed with enterprise reliability,” noted Paul de La Rochefoucauld, Medgate’s CTO. “Our ability to respond to changing healthcare needs has been completely transformed.”

Following the pilot’s success, Medgate has decided to roll out Claude Code and OWT’s methodology across its entire engineering organization. The partnership shows how healthcare organizations can accelerate innovation without compromising the reliability and compliance essential to patient care.

“Claude Code’s ability to understand complex healthcare domain logic while maintaining code quality standards was exceptional.”
Marc Lecoultre, Chief Technology Officer, OWT