Case Study

Transforming e-commerce in Latin America

Results

  • 100%+: Year-over-year increase in merged code
  • 500,000+: Code submissions reviewed by agents, with human oversight, over the past year
  • 78%: Share of non-engineering users active in Claude Cowork every week

Background

Mercado Libre is the leading e-commerce and financial technology company in Latin America, with operations in 18 countries. It rolled out Claude Code across its engineering organization to make its developers more productive. The goal was to help the team ship faster by shifting infrastructure upkeep (version migrations, dependency patches, and test coverage across 40,000 microservices) onto Claude.

Impact

Mercado Libre evaluated multiple AI providers to find one that could autonomously handle more of its operational burden and make its engineering team more effective. It became one of the earliest adopters of Claude Code in 2025; today more than 23,000 developers across the organization use it, both for individual productivity and for the company’s most demanding workloads: codebase migrations, automated code review, and test generation. Claude also runs the company’s large-scale autonomous changes: over the past year, agents with human oversight have reviewed more than half a million code submissions and migrated roughly 9,000 services to newer platforms.

The productivity gains are already significant: in Q2 2026, code submissions rose 110% year over year, merged code rose more than 100%, and deployments rose nearly 75%. Quality improved at the same time, with rollbacks down year over year. In 2025, about 40% of the code Mercado Libre shipped to production was written by Claude and reviewed by a human engineer before release. In 2026, human-written code has become the exception.

The shift has reshaped the company’s development team: 30% of people in managerial roles now contribute code again. Mercado Libre’s near-term goal is for 90% of its coding to run autonomously, including the full pull-request review process. It also plans to fold its separate backend, frontend, and database roles into a single builder role, with agents filling the gaps.
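
The Q2 2026 growth rates are easier to compare as multipliers. A minimal sketch, assuming “more than 100%” is read as exactly 100% and “nearly 75%” as exactly 75%; the variable and function names are hypothetical, and the two ratios are derived here rather than reported by Mercado Libre.

```python
# Year-over-year growth for Q2 2026, in percent.
# Assumption: "more than 100%" is taken as 100 and "nearly 75%" as 75.
growth_pct = {"submissions": 110, "merged": 100, "deployments": 75}


def multiplier(pct: float) -> float:
    """Hypothetical helper: turn a percent increase into this year / last year."""
    return 1 + pct / 100


mult = {name: multiplier(pct) for name, pct in growth_pct.items()}

# How each ratio moved relative to a year earlier (1.0 means unchanged).
merged_per_submission = mult["merged"] / mult["submissions"]
deploys_per_merge = mult["deployments"] / mult["merged"]

print(f"{merged_per_submission:.3f}")  # 0.952
print(f"{deploys_per_merge:.3f}")      # 0.875
```

Under these assumptions, merged code roughly kept pace with submissions, while deployments grew more slowly than merged code. Because the merged figure is a floor and the deployment figure a ceiling, 0.952 is a lower bound and 0.875 an upper bound.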

Mercado Libre then extended Claude to non-engineering teams. Finance went first: within a month, most of the team had adopted Claude Cowork, using shared skills to generate branded presentations in minutes, work that used to take several people hours a week. Cowork also shortened the monthly financial close by a third and improved internal reporting. Finance can now preview the close on demand instead of waiting for month end, so the team spots shifts like rising costs sooner and reacts faster. Because Claude is grounded in Mercado Libre’s business context, it also drafts the first explanations of why results moved, which the business and finance teams then validate.

From finance, Cowork spread to marketing, HR, legal, compliance, and the business and commercial teams, reaching more than 26,500 people, 78% of whom are now active every week. Some procurement teams even built their own Claude-powered agents to field supplier questions, without involving IT.

“I’d almost say we no longer use spreadsheets: everything’s automated, and we have dashboards built on Claude all over the place. Now we’re redesigning core processes from scratch, AI-first, things people always dreamed of but thought were impossible,” said Maria Pia Garcia, Strategic Transformation Director at Mercado Libre.
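
The Cowork percentages can be put in absolute terms. A rough sketch, assuming “more than 26,500” is read as exactly 26,500; the 9-day baseline for the monthly close is a hypothetical value chosen for illustration, since the actual length of the close is not given.

```python
from fractions import Fraction

# Assumption: "more than 26,500 people" is taken as exactly 26,500.
people_reached = 26_500
weekly_active = round(people_reached * 78 / 100)

# Hypothetical baseline: the real length of the close is not stated.
close_days_before = 9
# Shortening the close by a third leaves two thirds of the original length.
close_days_after = close_days_before * (1 - Fraction(1, 3))

print(weekly_active)     # 20670
print(close_days_after)  # 6
```

On that reading, about 20,700 people outside engineering use Cowork in a given week.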

“Productivity gains with AI have put our most senior engineers back to building code, not just reviewing it. Claude Cowork now reaches 31,000 employees—one of the largest enterprise deployments globally.”
