Case study | Claude Platform

micro1 transforms technical recruiting with Claude

Industry: Recruiting
Company size: Small
Product: Claude Platform
Location: North America

3,000+ interviews conducted daily by AI

85% reduction in recruitment costs vs. traditional methods

micro1 uses Claude to conduct thousands of technical interviews daily, helping companies evaluate global talent while giving candidates an unbiased, lower-pressure interview experience.

With Claude, micro1:

  • Conducts over 3,000 AI interviews per day
  • Reduces recruitment costs by 85% compared to traditional methods
  • Achieves 5x higher pass rates in human interviews (from 10% to 50% at Deel)
  • Enables teams like Legal Soft to maintain 10,000 monthly interviews with 64% less staff time

The challenge of transforming technical recruitment

Traditional recruiting methods have reached their breaking point. Companies are under pressure to hire exceptional talent while drowning in inefficient processes. Resumes alone cannot show who merits an interview, and manual screening calls consume countless recruiter hours. Take-home tests fare no better: with up to 85% of candidates using AI to complete the exercises, these assessments reveal little about a candidate’s actual abilities.

The cost is also staggering. Legal Soft, for example, previously needed 33 staff members just to handle screening interviews. Even then, manual screening often misses the best candidates, because recruiters lack the bandwidth to evaluate every qualified applicant properly.

micro1 recognized that this challenge required more than incremental improvements. The company aims to make every recruiter on the planet 100x more powerful through AI-powered interviewing. That means rebuilding the technical assessment process as a scalable system that still meets the high standards companies set for technical hires.

Choosing Claude for intelligent interviewing

After evaluating multiple AI models, micro1 selected Claude, citing three key factors. First, Claude demonstrated superior understanding of technical concepts. “Claude stands out for its general intelligence and ability to truly understand technical queries,” said Aruj Mahajan, Lead Engineer at micro1.

Second, the implementation process was straightforward. Mahajan said, “The documentation is very well presented, and the prompting guidelines helped us get exactly what we wanted.”

Finally, Claude’s ethical foundation aligned with micro1’s values. Sydney Levin, Head of Partnerships at micro1, said, “We really value Anthropic’s commitment to ethical standards as a safety-minded research company.”

How Claude powers AI-driven interviews

micro1’s platform uses Claude to:

  • Evaluate technical skills through dynamic conversations
  • Provide consistent, unbiased assessments
  • Create anxiety-free interview experiences
  • Generate comprehensive interview reports
  • Enable 24/7 candidate evaluation across time zones
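To make these capabilities concrete, here is a minimal sketch of how a dynamic interview followed by a written report might be structured. It is not micro1’s implementation, which the case study does not describe. The function names (`run_interview`, `stub_model`), the prompts, the rubric, and the `Model` interface are all hypothetical; the stub simply stands in for a real call to Claude.

```python
from typing import Callable

# Hypothetical interface: (system prompt, message history) -> reply text.
Model = Callable[[str, list[dict[str, str]]], str]

# Hypothetical prompts and rubric, written for illustration only.
INTERVIEW_PROMPT = (
    "You interview candidates on {skill}. Ask one question at a time "
    "and adapt each follow-up to the previous answer."
)
REPORT_PROMPT = (
    "You grade a {skill} interview transcript. Score correctness, depth, "
    "and clarity from 1 to 5, citing only what the candidate said."
)


def run_interview(
    model: Model, get_answer: Callable[[str], str], skill: str, turns: int = 3
) -> dict[str, str]:
    """Run a multi-turn interview, then grade the transcript separately."""
    system = INTERVIEW_PROMPT.format(skill=skill)
    messages = [{"role": "user", "content": "I am ready to begin."}]

    for _ in range(turns):
        # The full history is sent each turn so follow-ups can adapt.
        question = model(system, list(messages))
        messages.append({"role": "assistant", "content": question})
        messages.append({"role": "user", "content": get_answer(question)})

    # Drop the opening message and label each remaining turn.
    labels = {"assistant": "Interviewer", "user": "Candidate"}
    transcript = "\n".join(
        f"{labels[m['role']]}: {m['content']}" for m in messages[1:]
    )

    # The grading call sees only the transcript and the fixed rubric.
    report = model(
        REPORT_PROMPT.format(skill=skill),
        [{"role": "user", "content": transcript}],
    )
    return {"transcript": transcript, "report": report}


def stub_model(system: str, messages: list[dict[str, str]]) -> str:
    """Hypothetical offline stand-in for a real model call."""
    if system.startswith("You grade"):
        return "Report placeholder"
    return f"Question {len(messages) // 2 + 1}"


if __name__ == "__main__":
    result = run_interview(stub_model, lambda q: "My answer", "Python", turns=2)
    print(result["transcript"])
    print(result["report"])
```

Separating the interview from the grading step is one plausible way to keep assessments consistent: the questions can vary with each conversation, while every transcript is scored against the same rubric.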

Transforming companies through efficient, unbiased technical hiring

micro1’s impact spans companies of all sizes. At Deel, where 85% of candidates used AI on take-home tests, micro1’s AI interviewer raised the pass rate in human interviews from 10% to 50%. This helped Deel cut recruitment costs by over 80% while improving candidate quality.

Legal Soft demonstrates the platform’s scalability. After adopting micro1, the company reduced its interviewing team from 33 people to 12 while maintaining 10,000 candidate screenings per month. The change improved its EBITDA margins by 30% and saved over $400,000 annually in recruitment costs.
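A quick check suggests how the headline figures of 5x higher pass rates and 64% less staff time follow from the Deel and Legal Soft numbers. The second line assumes staff time is proportional to headcount, which the case study does not state explicitly.

```latex
\begin{aligned}
\text{Pass-rate multiple (Deel)} &= \frac{50\%}{10\%} = 5\times \\
% Assumption: staff time scales linearly with team size.
\text{Staff reduction (Legal Soft)} &= \frac{33 - 12}{33} = \frac{21}{33} \approx 0.636 \approx 64\%
\end{aligned}
```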

For micro1, success goes beyond metrics. William Almeida, CRO at micro1, said, “Our goal is to empower recruiters. We want to 10x their efficiency.” The platform frees recruiters from routine screenings so they can focus on high-value hiring decisions.

Most importantly, the system creates fairer opportunities for candidates. Almeida said, “We want to give everyone a voice. We know that there are tons of talent that can’t sell themselves properly, so we give them the opportunity to define the areas they excel at.” Through unbiased AI evaluation, micro1 gives every candidate the same chance to demonstrate their abilities.

Building the future of technical recruiting

micro1 envisions a future where every qualified candidate gets a fair chance, regardless of background or ability to craft the perfect resume. Through its partnership with Anthropic, the company continues to push the boundaries of what’s possible in technical recruiting.

micro1 aims to transform lives by democratizing access to opportunity. By combining Claude’s capabilities with its commitment to fair evaluation, the company is working to ensure that exceptional talent never goes undiscovered. Together with Anthropic, micro1 is changing not only how companies hire but also who gets the chance to be hired in the first place.