Case Study

Mid-Ohio Food Collective rebuilds the software behind 2,500 food pantries with Claude

Industry: Nonprofit
Company size: Large
Location: North America

24 to 36 hours from idea to production

for new features across the FreshTrak platform, down from two to three months

35,000 families a day

served through FreshTrak nationwide, more than 12.5 million household visits a year

Mid-Ohio Food Collective is Ohio’s largest food bank, serving a 20-county region across central and eastern Ohio through more than 500 partner agencies and programs. It is also, less visibly, a software maker. Its platform, FreshTrak, runs at some 2,500 pantries, soup kitchens, shelters and food banks across the country, where it has logged 68 million visits since launch. To keep pace, the Food Collective runs one of the largest software and data teams in the charitable food system, and that team builds with Claude Code, Claude Tag, Claude Design, and the Claude Developer Platform.

With Claude, Mid-Ohio Food Collective:

  • Ships new features from idea to production in 24 to 36 hours, down from two to three months
  • Serves 35,000 families a day on average through FreshTrak nationwide
  • Rebuilt FreshTrak from a pantry check-in system into a platform neighbors use directly: a mobile app to find food, create a profile, reserve a visit at participating pantries, and get nutrition guidance, healthy recipes, health referrals and the other assistance they qualify for
  • Cut onboarding and training time for partner food banks by 50%, and is now bringing on five more of the country’s largest food banks
  • Put a technical support team member’s first pull request into production in under 12 hours, working through Slack
  • Built a new design system and modern UI for all of its applications with Claude Design
  • Turned a business analyst’s food bank visit into a working prototype over one weekend, starting with a Claude voice mode conversation on his drive home
  • Keeps leadership current on agricultural, economic, regulatory and environmental trends through a recurring research environment built on the Claude Developer Platform

The challenge

Serving more people with less food

Food banks have always depended on surplus. For decades, the food that grocers and manufacturers could not sell flowed to regional food banks, and from there to the pantries that serve families directly. That flow is shrinking. “As grocers get better at supply chain management and demand forecasting, some of the supply that used to end up at food banks is captured before it reaches us,” explained Nick Davis, Chief Innovation Officer at Mid-Ohio Food Collective.

The drop in donated pounds has arrived at a difficult moment. In the Food Collective’s central and eastern Ohio service area, changes to SNAP and disruptions to federal and state funding have landed while the number of people asking for help has nearly doubled compared to before the pandemic. With less food and more need, the Food Collective has had to become more precise about where each item goes. “Right food, right time, right place, right service,” Davis said. “We have to get the right unit of food, that individual item, to the right person exactly when they need it, so we can get them stabilized as fast as we can.”

A pantry visit is usually a symptom of something else, such as a lost shift, a medical bill or a rent increase, and food alone does not fix it. So the Food Collective works to connect households with the services and supports that help them regain stability, and to shorten the time they need charitable food assistance. Doing that depends on knowing more about each household than the fact of a pantry visit, and on connecting it to housing, health and benefits support.

Mark Mollenkopf, Director of Software Engineering, built FreshTrak to support that work. In the 17 years since its first iteration, FreshTrak has become the system on the pantry side of the desk. It records each visit so that every neighbor is welcomed with the same consistency and clarity and never has to repeat information they have already shared. But the team has never had the bandwidth to improve and expand the software as much as it wanted. “Nick and I have been in rooms with those big post-it notes on the wall, dot voting on ideas, for almost a decade,” Mollenkopf said. “We could only ever go after a fraction of them, because there was time, there was money, there was knowledge. Hundreds of them are rolled up in cardboard tubes in the corner of my office.”

Taking the platform to other food banks at scale was the largest of those unbuilt ideas. Every food bank is its own organization, and every state has its own regulations for federal food programs such as The Emergency Food Assistance Program (TEFAP) and the Commodity Supplemental Food Program (CSFP), so each deployment meant adapting the software by hand. “There’s an adage in our world: if you’ve seen one food bank, you’ve seen one food bank,” Davis said. “Until AI, that made it extremely difficult to scale to the next state or the next location.”

The solution

Building FreshTrak, and the tools around it, with Claude

The Food Collective’s engineers tried several AI tools and over the past six months found that most of the organization had settled on Claude. “I haven’t sent Mark an approval for one of the other tools in months,” Davis said. “As the institution gets better at being on the same tool, we’re learning tricks and trades we can share, which accelerates our own capability to deploy it.”

The deciding moment was a state-rules problem. Every state that adopts FreshTrak brings its own eligibility logic, reporting formats and consent language, and adapting to each one had always been done by hand. Given the full FreshTrak codebase and a new state’s regulations, Claude Code produced a working, tested implementation that respected how the platform was already built. The Food Collective’s engineers and local program staff still own the content expertise and the relationships with state agencies: they interpret each requirement, review every rule Claude implements against the state’s guidance, and sign off before anything ships. “Other tools could write a function,” Davis said. “Claude understood the whole system. It read our code the way a senior engineer who had been here for years would read it, and it was willing to be reviewed, challenged and sent back.”
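
To make the state-rules problem concrete, here is a minimal sketch of one way to keep each state’s logic separate from the core platform and block it until a person has signed off. It is not FreshTrak’s design. The StateRules type, its fields, the linear income formula, the state code and the dollar amounts are all hypothetical, and real eligibility rules are more involved.

```python
from dataclasses import dataclass, replace
from typing import Optional


@dataclass(frozen=True)
class StateRules:
    """Hypothetical per-state configuration; every field is illustrative."""
    state: str
    base_limit: int          # monthly income cap for a one-person household
    per_extra_member: int    # amount added to the cap per additional member
    consent_text: str        # state-specific consent language
    approved_by: Optional[str] = None  # set only after human review


def is_eligible(rules: StateRules, household_size: int, monthly_income: int) -> bool:
    """Apply one state's income test, refusing rules nobody has approved."""
    if rules.approved_by is None:
        raise PermissionError(f"{rules.state} rules have not been signed off")
    if household_size < 1:
        raise ValueError("household_size must be at least 1")
    # Assumption: the cap grows linearly with household size.
    limit = rules.base_limit + rules.per_extra_member * (household_size - 1)
    return monthly_income <= limit


# Made-up state and numbers, for illustration only.
draft = StateRules("XX", 2000, 700, "Placeholder consent language")
approved = replace(draft, approved_by="program-staff-reviewer")
print(is_eligible(approved, 3, 3200))  # True: the cap is 2000 + 2 * 700 = 3400
```

Treating the rules as data gives reviewers one small object to check against the state’s guidance, and an unapproved draft fails loudly instead of making decisions.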

Claude is now part of how the whole engineering team works. Engineers brief Claude Tag in Slack, and it works through the FreshTrak codebase, opens a pull request, and takes the team through rounds of review before anything reaches the CI/CD pipeline. Claude Code is where engineers do the deeper work: larger refactors, migrations and multi-service changes. Nothing merges without a human engineer’s approval, passing automated tests, and at least one round of Claude-assisted code review on the pull request.
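
That merge policy has three conditions, and all three must hold. The sketch below writes them as a single check. The PullRequest type, its field names and the merge_blockers function are hypothetical; in practice a team would likely enforce this through its repository’s branch settings.

```python
from dataclasses import dataclass


@dataclass
class PullRequest:
    """Hypothetical summary of a pull request's review state."""
    human_approvals: int
    tests_passed: bool
    claude_review_rounds: int


def merge_blockers(pr: PullRequest) -> list:
    """Return every unmet condition; an empty list means the PR may merge."""
    blockers = []
    if pr.human_approvals < 1:
        blockers.append("needs a human engineer's approval")
    if not pr.tests_passed:
        blockers.append("needs passing automated tests")
    if pr.claude_review_rounds < 1:
        blockers.append("needs a round of Claude-assisted review")
    return blockers


# Tests pass and Claude has reviewed it twice, but no engineer has approved.
waiting = PullRequest(human_approvals=0, tests_passed=True, claude_review_rounds=2)
print(merge_blockers(waiting))  # ["needs a human engineer's approval"]
```

Returning every blocker, rather than a single yes or no, tells the author exactly what is left to do.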

Much of that deeper work is modernization. FreshTrak’s codebase goes back more than 15 years, and Claude Code is how the team is bringing it forward. “We’ve been using Claude Code to help us refactor our legacy code base. That goes back fifteen-plus years, and we’re now modernizing it with new levels of access, security, and an enhanced user interface,” Mollenkopf said.

That new interface is being designed with Claude too. The team uses Claude Design to combine its UI partners’ Figma designs with requirements gathered in customer interviews, and it is turning the result into a single design system for every FreshTrak application. “We’re now building our own design system and modern UI for all of our applications using Claude’s support,” Mollenkopf said. “Converting Figma to a design system has enabled us to accelerate what we’re doing on our new application.”

Claude Tag has opened the codebase to people who never expected to work in it. A technical support team member, set up on Claude Tag and talked through her first task by phone, had a pull request waiting in Slack by the time Mollenkopf got home, and it went to production the next day. “She’s not an engineer. She is now,” Mollenkopf said. “That’s why she wanted to be on our team.” The rest of the support team uses Claude chat the same way when something unusual breaks, asking Claude to look through the codebase for the likely cause, which gets them to the source of an issue faster.

Beyond FreshTrak

FreshTrak was the team’s first focus. With Claude, the team has rebuilt it from a pantry check-in system into a platform neighbors use directly. The FreshTrak mobile app, launching this fall, puts that platform in a neighbor’s pocket. Someone can find open pantries nearby, create a profile once, reserve a visit at participating pantries, and arrive with their check-in already done. The team used Claude to build the app’s neighbor-facing flows and the APIs that feed it. Next is agentic verification, a planned use of the Claude Developer Platform in which Claude confirms pantry hours directly with agencies, so a family is never sent to a closed door.
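
Verification is still planned, so the following is only a rough sketch of how confirmed hours could feed an “open now” list: pantries with stale or missing confirmations are held back and queued for a check instead of being shown. The Pantry type, the triage function, the seven-day freshness window and the sample pantries are assumptions, not details of the FreshTrak app.

```python
from dataclasses import dataclass
from datetime import datetime, time, timedelta
from typing import Optional

MAX_AGE = timedelta(days=7)  # assumption: how long a confirmation stays valid


@dataclass
class Pantry:
    """Hypothetical listing; hours maps weekday (Monday = 0) to (open, close)."""
    name: str
    hours: dict
    confirmed_at: Optional[datetime]


def triage(pantries, now):
    """Split pantries into those open now and those whose hours need checking."""
    open_now, needs_check = [], []
    for pantry in pantries:
        if pantry.confirmed_at is None or now - pantry.confirmed_at > MAX_AGE:
            needs_check.append(pantry.name)  # queue for confirmation
            continue
        window = pantry.hours.get(now.weekday())
        if window and window[0] <= now.time() < window[1]:
            open_now.append(pantry.name)
    return open_now, needs_check


now = datetime(2025, 1, 6, 10, 0)  # a Monday morning
monday = {0: (time(9), time(12))}
pantries = [
    Pantry("A", monday, now - timedelta(days=2)),   # recently confirmed
    Pantry("B", monday, now - timedelta(days=30)),  # stale confirmation
    Pantry("C", {}, now - timedelta(days=1)),       # confirmed, closed today
]
print(triage(pantries, now))  # (['A'], ['B'])
```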

The same rebuild connected the pantry to the clinic. Through FreshTrak Health, the platform behind the Mid-Ohio Farmacy program, providers at partner health systems screen patients for food insecurity and refer them to the Food Collective, with a link to the patient’s electronic health record. With Claude, the team built the integration that carries that referral into FreshTrak, enrolls the patient, records every Farmacy visit, and sends the outcome back to the care team. The team also built, in a matter of weeks, a self-sufficiency assessment that case managers record in the same system: a picture of a household’s housing, income and health needs beyond the food visit. Health plan partners can now see whether a referral became a visit, and whether a visit became a healthier patient.
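
The referral loop has four steps: receive, enroll, record visits and report back. A minimal in-memory sketch of that sequence might look like this. The ReferralLedger class, its methods, the outcome fields and the referral ID are hypothetical, and the sketch leaves out the health-record integration, consent and privacy controls a real system would need.

```python
from dataclasses import dataclass, field
from datetime import date


@dataclass
class Referral:
    """Hypothetical record of one clinic referral."""
    referral_id: str
    enrolled: bool = False
    visits: list = field(default_factory=list)


class ReferralLedger:
    """Hypothetical in-memory store; a real system would persist this."""

    def __init__(self):
        self._referrals = {}

    def receive(self, referral_id):
        # setdefault ignores a repeat delivery of the same referral.
        self._referrals.setdefault(referral_id, Referral(referral_id))

    def enroll(self, referral_id):
        self._referrals[referral_id].enrolled = True

    def record_visit(self, referral_id, day):
        referral = self._referrals[referral_id]
        if not referral.enrolled:
            raise ValueError("enroll the patient before recording a visit")
        referral.visits.append(day)

    def outcome(self, referral_id):
        """Summary to send back to the care team."""
        referral = self._referrals[referral_id]
        return {
            "enrolled": referral.enrolled,
            "visit_count": len(referral.visits),
            "became_visit": bool(referral.visits),
        }


ledger = ReferralLedger()
ledger.receive("ref-1")
ledger.enroll("ref-1")
ledger.record_visit("ref-1", date(2025, 1, 6))
print(ledger.outcome("ref-1"))
# {'enrolled': True, 'visit_count': 1, 'became_visit': True}
```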

Empowering the entire team to build

Staff outside engineering prototype with Claude on their own and hand working ideas to the engineering team to ship. The Food Collective’s Director of Research and Nutrition built a feature that lets someone photograph what is in their refrigerator and pantry and get back healthy recipes they can make tonight with what they already have. Engineering took her prototype to production in days.
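
One simple way to picture the last step of such a feature, assuming a model has already turned the photo into a list of ingredients, is a set comparison against a recipe list. This sketch is illustrative only and may differ from how the prototype works. The cookable function, the staples list and the recipes are made up.

```python
# Assumption: most kitchens already have these, even if the photo misses them.
STAPLES = {"salt", "pepper", "oil", "water"}

# Hypothetical recipes: name -> required ingredients.
RECIPES = {
    "bean and rice bowl": {"rice", "black beans", "onion", "oil"},
    "vegetable omelet": {"eggs", "spinach", "oil", "salt"},
}


def cookable(detected, recipes):
    """Return the recipes whose ingredients are all on hand."""
    on_hand = {item.strip().lower() for item in detected} | STAPLES
    return sorted(name for name, needed in recipes.items() if needed <= on_hand)


print(cookable(["Rice", "Black beans", "Onion", "Eggs"], RECIPES))
# ['bean and rice bowl']
```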

Much of that prototyping now starts as a conversation. “One of the game-changing uses of Claude for me and members of my team has been using Claude in voice mode to have a two-way conversation on a particular topic,” Mollenkopf said. He uses voice mode to work through infrastructure, architecture and pipeline options, and the team’s business analysts use it to turn what they see in the field into prototypes. “Our business analyst spent several hours at a food bank in northeast Ohio, and on his two-and-a-half-hour drive home, he had a Claude conversation. By Monday morning, he had a working prototype to send to me.”

The Claude Developer Platform keeps the Food Collective looking outward, too. One developer built a recurring research environment on the Claude API that scans news and publications for anything that could affect food banking: crop losses and overproduction of particular crops; economic conditions for the people the Food Collective serves, such as fuel and utility prices; regulatory changes in Ohio, or in other states, that could spill over into its work; and environmental and technology changes. “We use the APIs to help us do that fundamental research on a recurring basis so we can stay current and keep our leadership team current on conditions that could be affecting the neighbors we serve,” Mollenkopf said.
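
A recurring scan of this kind could be structured roughly as follows: skip what earlier runs have already handled, ask a model to sort each new item into one of the topics above, and collect the matches into a briefing. This is a sketch, not the developer’s implementation. The scan and build_prompt functions, the topic labels, the prompt wording and the headlines are assumptions, and the classify argument stands in for a call to the Claude API.

```python
# Assumption: short labels for the topic areas the scan watches.
TOPICS = ("agricultural", "economic", "regulatory", "environmental", "technology")


def build_prompt(title):
    """Hypothetical prompt asking for exactly one label."""
    return (
        "Which topic could affect food banking here? Reply with one of: "
        f"{', '.join(TOPICS)}, none.\nHeadline: {title}"
    )


def scan(articles, seen, classify):
    """Group unseen articles by topic; classify maps a prompt to a label."""
    briefing = {topic: [] for topic in TOPICS}
    for article in articles:
        if article["id"] in seen:
            continue  # handled in an earlier run
        label = classify(build_prompt(article["title"])).strip().lower()
        seen.add(article["id"])  # mark only after a successful call
        if label in briefing:  # drop "none" and any unexpected reply
            briefing[label].append(article["title"])
    return briefing


def fake_classify(prompt):
    """Stand-in for a model call so the sketch runs offline."""
    return "economic" if "fuel" in prompt.lower() else "none"


seen = set()
articles = [
    {"id": 1, "title": "Fuel prices climb"},
    {"id": 2, "title": "Local team wins title"},
]
first = scan(articles, seen, fake_classify)
second = scan(articles, seen, fake_classify)
print(first["economic"], second["economic"])  # ['Fuel prices climb'] []
```

Saving the seen set between runs keeps each briefing limited to what is new.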

“Everything we’ve dreamed of for the last 15 years is on those post-it notes. Now, if I can have a conversation with someone and put it into Claude on my drive home, we’re off and running.”
Mark Mollenkopf, Director of Software Engineering, Mid-Ohio Food Collective

The outcome

What it has meant for neighbors and partner food banks

FreshTrak now serves 35,000 families a day on average across the country, more than 12.5 million household visits a year, and those visits are no longer just a count. Every neighbor who arrives through a physician’s referral is enrolled in the Farmacy program before they walk in. Every household that sits down with a benefits or neighbor services staff member can be assessed across housing, income and health. The mobile app will give families a way to find food, reserve a visit at participating pantries, and get recipes and referrals without filling out a form at a folding table. The Food Collective is also exploring ways to follow households from their first visit through the services and supports they receive, to identify which interventions restore family stability most quickly and effectively.
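
As a rough check, the daily and annual figures line up, assuming the daily average is taken over all 365 days of the year and each family served counts as one household visit:

$$
35{,}000 \ \text{visits/day} \times 365 \ \text{days/year} = 12{,}775{,}000 \ \text{visits/year} > 12.5 \ \text{million}
$$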

The platform is also reaching food banks beyond the 22 it already serves. The new version of FreshTrak is live, with expanded deployments across the country and several new food banks now onboarding. Onboarding and training time has fallen by half since the team started building with Claude, because the state-specific adaptation that once took months of hand work now takes days. In Houston, where the food bank serves roughly 1,600 partner agencies across 18 counties, the Food Collective mapped the food bank’s entire neighbor-services model against FreshTrak in a single working session and left with a 90-day build plan. “We know this work well. We know how to build the solutions for it. We just couldn’t have taken it everywhere so quickly,” Davis said. “Now we can.”

The next build is for neighbors themselves. The FreshTrak mobile app will carry an assistant built on the Claude Developer Platform. It will help someone who needs housing, rent, food or childcare assistance find the right resources in their own language and understand what each program asks of them. A possible future capability is helping neighbors prepare paperwork for programs such as SNAP, Medicaid, housing and utility assistance; the team is working to build, test and validate it in partnership with the agencies involved, to see whether it works and belongs in the platform. The assistant will also coordinate care with partners through the Food Collective’s 211 and housing data connections. A local pilot, specific to central Ohio, is being scoped now, with the hope of helping families regain stability more quickly.

For Mollenkopf, the measure of all of it is the same as it was on his first day in a pantry. “The idea that we can achieve the things that were never achievable, that I can feed more people, find more food, help more people,” he said. “That’s a big thing.”

“Hunger is an income and root cause problem, and software is how we get at the problem one household at a time,” Davis said. “Claude did not change what we believe. It changed how fast we can act on it.”
