Case study | Claude Platform

Mintlify ships 3x faster automating developer documentation with Claude

Industry: Software
Company size: Small
Product: Claude Platform
Location: North America

3-4x increase in engineering code output per engineer

50% faster time-to-market for new features

Mintlify, a developer documentation platform serving companies like Coinbase, HubSpot, and Perplexity, uses Claude to power an AI assistant that resolves 67% of documentation queries without human intervention, while an automated agent keeps its customers’ docs synchronized with code changes. Internally, its engineering team ships features 3-4x faster using Claude Code. Mintlify documentation sites receive as many requests from AI agents as from human developers.

With Claude, Mintlify achieved:

  • 67% of documentation queries resolved by the AI assistant without human intervention
  • 3-4x increase in engineering code output per engineer
  • 40% reduction in documentation bugs and outdated content
  • 50% faster time-to-market for new features

The challenge

Mintlify’s customers faced two persistent problems: developer relations teams overwhelmed by repetitive documentation questions, and documentation that couldn’t keep pace with rapidly evolving codebases. For enterprise customers with thousands of API developers, this meant dedicating significant support resources to answering questions that were already covered in documentation.

Meanwhile, API endpoints changed, code examples went out of date, and parameter names drifted, and these mismatches often went unnoticed for weeks or months. Technical writers reviewing commits by hand couldn’t keep up with the volume of changes, and the resulting documentation gaps eroded developer trust.

Mintlify also wanted to help its own engineering team, not just its customers. The team needed to accelerate feature development and ship customer-requested improvements faster without sacrificing quality.

Selecting Claude

Mintlify evaluated multiple AI providers, measuring resolution rate for its AI assistant and merge rate for its documentation agent. Claude consistently outperformed alternatives on both metrics. The 200k-token context window in Opus 4.5 proved essential, because documentation sites often span hundreds of pages covering APIs, SDKs, tutorials, and reference materials. Processing an entire documentation codebase in a single request, rather than chunking content and losing context, let the AI assistant give more accurate, contextually relevant answers.
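
Mintlify’s exact scoring method isn’t described here, but a comparison on these two metrics might look like the minimal sketch that follows. It assumes resolution rate means queries resolved without human intervention divided by all queries, and merge rate means agent pull requests merged divided by pull requests opened. `EvalRun`, the helper functions, and all counts are hypothetical placeholders, not Mintlify’s data.

```python
from dataclasses import dataclass


@dataclass
class EvalRun:
    """Hypothetical outcome counts for one provider."""
    queries: int      # questions sent to the assistant
    resolved: int     # questions answered without human intervention
    prs_opened: int   # pull requests opened by the documentation agent
    prs_merged: int   # pull requests that reviewers merged


def rate(successes: int, total: int) -> float:
    """Return successes / total, treating an empty sample as 0."""
    return successes / total if total else 0.0


def metrics(run: EvalRun) -> tuple[float, float]:
    """Return (resolution rate, merge rate) under the assumed definitions."""
    return rate(run.resolved, run.queries), rate(run.prs_merged, run.prs_opened)


def wins_on_both(a: EvalRun, b: EvalRun) -> bool:
    """True only if `a` is strictly better than `b` on both metrics."""
    return all(x > y for x, y in zip(metrics(a), metrics(b)))


# Made-up counts, for illustration only.
provider_a = EvalRun(queries=200, resolved=150, prs_opened=40, prs_merged=30)
provider_b = EvalRun(queries=200, resolved=100, prs_opened=40, prs_merged=20)
print(metrics(provider_a), wins_on_both(provider_a, provider_b))
```

Requiring a win on both metrics avoids picking a model that answers questions well but writes pull requests reviewers reject, or the reverse.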

“Everyone on our team is writing far more code using Claude than they are manually,” explains Nick Khami, an engineering manager at Mintlify. “Our engineers find Claude the best for programming; everyone prefers it relative to all other models we have tried.”

Implementing Claude

The AI assistant went from prototype to production in two weeks. Most of that time was spent on prompt engineering and designing the context pipeline; the Claude API integration itself was straightforward. Building the documentation maintenance agent took 3-4 weeks instead of the typical 7-8. It took longer than the assistant because of the complexity of analyzing codebases and handling git operations, not because of any friction with Claude. Claude Code required no implementation work: engineers installed it and started using it the same day, with a minimal learning curve because it integrates directly into existing development workflows.
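
One plausible core decision in such a context pipeline is whether the whole site fits in the 200k window. The sketch below is not Mintlify’s pipeline. It assumes roughly four characters per token, a hypothetical 20k-token reserve for the prompt and answer, and a simple keyword-overlap ranking as the fallback when the docs are too large. `select_pages` and the sample pages are hypothetical.

```python
import math
import re

CONTEXT_WINDOW = 200_000
RESERVED = 20_000      # assumption: room for instructions, question, and answer
CHARS_PER_TOKEN = 4    # assumption: rough heuristic, not a real tokenizer


def estimate_tokens(text: str) -> int:
    return math.ceil(len(text) / CHARS_PER_TOKEN)


def words(text: str) -> set[str]:
    return set(re.findall(r"\w+", text.lower()))


def select_pages(pages: dict[str, str], question: str,
                 budget: int = CONTEXT_WINDOW - RESERVED) -> list[str]:
    """Hypothetical helper: choose which pages to send with the question."""
    cost = {path: estimate_tokens(text) for path, text in pages.items()}

    # Preferred case: every page fits, so nothing is left out.
    if sum(cost.values()) <= budget:
        return list(pages)

    # Fallback: rank pages by words shared with the question, then add
    # whole pages greedily while they still fit in the budget.
    terms = words(question)
    ranked = sorted(pages, key=lambda p: len(terms & words(pages[p])), reverse=True)
    selected, used = [], 0
    for path in ranked:
        if used + cost[path] <= budget:
            selected.append(path)
            used += cost[path]
    return selected


# Hypothetical pages.
pages = {
    "auth.md": "Configure SSO authentication here.",
    "billing.md": "Invoices and payment methods.",
}
print(select_pages(pages, "How do I set up SSO?"))             # everything fits
print(select_pages(pages, "How do I set up SSO?", budget=10))  # fallback path
```

A production version would count tokens with the provider’s own tooling rather than estimate them, but the shape is the same: the larger the window, the less often the lossy fallback runs.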

Mintlify deploys Claude from customer docs to internal dev

AI-powered documentation assistant: Every Mintlify documentation site now includes an assistant built on Opus 4.5 that answers natural language questions using documentation, code examples, and live API schemas. It handles complex, multi-step queries by breaking down compound questions like “How do I set up authentication with SSO and then customize the user profile page?”, pulling from multiple documentation sections, and delivering coherent step-by-step answers. The assistant relies on tool use to fetch live API schemas, so its responses reflect the current state of each customer’s product.
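
To make the tool-use step concrete, here is a minimal sketch of the application side of that exchange: declaring a tool and turning the model’s `tool_use` blocks into `tool_result` blocks in the Messages API format. The tool name `fetch_api_schema`, the `load_spec` callback, and the assumption that each customer publishes an OpenAPI document are all hypothetical, and the model response is stubbed so no network call is made.

```python
import json
from typing import Callable

# Hypothetical tool definition that would be passed to the model.
FETCH_SCHEMA_TOOL = {
    "name": "fetch_api_schema",
    "description": "Return the current OpenAPI definition for one API path.",
    "input_schema": {
        "type": "object",
        "properties": {"path": {"type": "string", "description": "e.g. /users"}},
        "required": ["path"],
    },
}


def run_tools(blocks: list[dict], load_spec: Callable[[], dict]) -> dict:
    """Answer each tool_use block and wrap the results in a user message."""
    results = []
    for block in blocks:
        if block["type"] != "tool_use":
            continue  # plain text blocks need no response
        result = {"type": "tool_result", "tool_use_id": block["id"]}
        if block["name"] != FETCH_SCHEMA_TOOL["name"]:
            result.update(content="Unknown tool", is_error=True)
        else:
            path = block["input"]["path"]
            # Load the spec on every call so the answer reflects the live API.
            entry = load_spec().get("paths", {}).get(path)
            if entry is None:
                result.update(content=f"No such path: {path}", is_error=True)
            else:
                result["content"] = json.dumps(entry)
        results.append(result)
    return {"role": "user", "content": results}


# Stubbed spec and model output, for illustration only.
def load_spec() -> dict:
    return {"paths": {"/users": {"get": {"summary": "List users"}}}}


model_blocks = [
    {"type": "text", "text": "Let me check the current schema."},
    {"type": "tool_use", "id": "call_1", "name": "fetch_api_schema",
     "input": {"path": "/users"}},
]
reply = run_tools(model_blocks, load_spec)
print(reply)
```

The returned message would be appended to the conversation and sent back to the model. Reporting a missing path as an error lets the model say the endpoint doesn’t exist instead of guessing from stale prose.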

Automated documentation maintenance: An agentic system monitors code repositories and automatically opens pull requests when it detects drift between code and docs, such as an API endpoint that has changed while the documentation still references the old version. One enterprise customer reported that 43 outdated code examples were identified and fixed in the first month alone, issues that would otherwise have gone unnoticed and potentially generated support tickets.
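
Mintlify’s agent uses Claude to analyze code; the sketch below swaps in a much simpler rule-based check just to show what endpoint drift looks like. It assumes the live routes have already been extracted from the repository and that docs mention endpoints in the form `GET /path`. `find_drift`, the file name, and the routes are hypothetical.

```python
import difflib
import re

# Assumption: docs write endpoints as "METHOD /path".
ENDPOINT = re.compile(r"\b(GET|POST|PUT|PATCH|DELETE)\s+(/[\w/{}-]*)")


def find_drift(live_routes: set[tuple[str, str]], docs: dict[str, str]) -> list[dict]:
    """Hypothetical helper: list documented endpoints missing from the code."""
    findings = []
    for filename, text in docs.items():
        for line_no, line in enumerate(text.splitlines(), start=1):
            for method, path in ENDPOINT.findall(line):
                if (method, path) in live_routes:
                    continue  # docs and code agree
                # Suggest the most similar live path that uses the same method.
                candidates = sorted(p for m, p in live_routes if m == method)
                match = difflib.get_close_matches(path, candidates, n=1)
                findings.append({
                    "file": filename,
                    "line": line_no,
                    "stale": f"{method} {path}",
                    "suggested": f"{method} {match[0]}" if match else None,
                })
    return findings


# Hypothetical routes and documentation page.
live_routes = {("GET", "/v2/users"), ("POST", "/v2/orders")}
docs = {"quickstart.md": "Call GET /v1/users to list users.\nThen POST /v2/orders."}
drift = find_drift(live_routes, docs)
print(drift)
```

Findings like these could seed a pull request. Delivering fixes as pull requests rather than direct commits keeps a human reviewer in the loop, which is also what makes merge rate a meaningful quality signal.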

Internal engineering with Claude Code: The team uses Claude Code for daily development, including implementing features, refactoring legacy code, debugging complex issues, and writing tests. The tool has proven particularly valuable for framework migrations and for helping engineers understand unfamiliar parts of the codebase. A recent authentication system refactor, estimated at 3-4 days of work, was completed in 6 hours.

The outcome

Developer satisfaction scores at one enterprise customer rose from 3.8 to 4.6 out of 5 after the assistant was deployed; developers particularly appreciated getting instant answers during off-hours. For customers with thousands of API developers, the AI assistant saves hundreds of support hours each month.

Documentation quality improved as well, with a 40% reduction in documentation bugs and outdated content, and customers report saving 8-12 hours per week on documentation maintenance. Engineering velocity also accelerated: Mintlify’s team now ships features at 3-4x its previous rate, and time from feature request to deployment dropped from 3-4 weeks to 1-2 weeks.
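
As a rough consistency check, one can relate those week ranges to the 50% faster time-to-market figure. This assumes “faster” means the fractional reduction in elapsed time, written here as r, and that the two ranges are compared end to end or at their midpoints; how Mintlify actually computed the figure isn’t stated.

$$
r = 1 - \frac{t_{\text{after}}}{t_{\text{before}}}, \qquad
r_{\text{upper}} = 1 - \frac{2}{4} = 50\%, \qquad
r_{\text{mid}} = 1 - \frac{1.5}{3.5} \approx 57\%, \qquad
r_{\text{lower}} = 1 - \frac{1}{3} \approx 67\%
$$

Under that reading, 50% matches the comparison of the upper ends and is the most conservative of the three.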

Customer retention improved by 15%, with the AI assistant becoming a competitive differentiator that prospects specifically cite when choosing Mintlify. Looking ahead, Mintlify is building multi-repository documentation orchestration to maintain consistency across related codebases, and exploring proactive documentation intelligence to identify gaps before they become support issues.
