Q&A | Claude Cowork
How Miro’s champions run their week with Claude Cowork

Claude Cowork spread across Miro, the company building a collaborative workspace where agents and teams converge, on the strength of what its champions are building with it. That includes an influencer content reviewer, an automated project tracker, and a thought partner that pressure-tests half-formed problems before there’s anything to draft. We spoke with three of those champions about the workflows they run, how they keep quality high as more colleagues build, and where the value has surprised them.
Anthropic: What’s surprised you most about how Claude Cowork gets used?
Kate Hostetler, Senior Product Marketing Manager at Miro: I wasn’t surprised how quickly Claude Cowork spread. What surprised me was where the value turned up. I expected an output machine: something to churn out drafts, dashboards, and briefs faster. And it does all of that. What I didn’t see coming is how much of the real use is thinking, not producing.
I started talking through half-formed problems with Cowork and having it pressure-test my logic, flag what I’m missing, and push back instead of just agreeing. It’s become a thought partner for the messy, upstream part of the work: figuring out how to approach an ambiguous project before there’s anything to draft. That’s changed where the team reaches for it: less the last step in a process, cleaning up and formatting, and more the first step, when you’re still figuring out what you’re trying to do.
Anthropic: How were you handling that work before Claude Cowork?
Hostetler: On any given project, the context I need is scattered across multiple teams and tools: Slack threads, meeting notes, emails, docs, and Miro boards. I spent more time gathering, reconciling, and distributing information than actually doing the thinking. Claude Code’s learning curve is steeper, and the terminal is intimidating, so what I initially automated mostly stayed locked to me. I couldn’t easily hand things off or bring my team along, which meant I was running fast on my own, and that only gets you so far.
Claude Cowork closed that gap. The superpowers are there, but it’s collaborative and far more approachable. The time back is real, too. Between triaging Slack and email, prepping for meetings, and keeping projects documented, my automations easily save me several hours a day.
Anthropic: How did you evaluate Claude models?
Hostetler: I’ve personally cross-tested every frontier model, and what separates Claude, and Claude Opus 5 specifically, is judgment. Claude is strongest in long-running, multi-step work where other models lose the thread, holding the full picture without dropping standards or details. Claude also challenges me when my logic is loose and flags when the strategy is off. It disagrees, it has taste, it knows when to push. It tells me what I need to hear, not just what I want to hear. That’s what I want in a strategic partner.
Anthropic: Nicole, what first led you to try Claude Cowork?
Nicole Judson, Influencer Marketing Manager at Miro: For Miro’s global event series, I managed nearly 90 influencers across three events with the goal of treating each one as a tentpole moment. That translated into having all influencer content live within 48 hours. The bottleneck was specific: the errors I’d catch were often small (capitalize “Sidekicks,” use “Canvas 26” not “2026 Miro Canvas” to name the event), but multiply those across nearly 90 creators in a compressed timeline and you’re spending an enormous amount of time on things that don’t require creative judgment. I saw a LinkedIn post from a creator marketing leader using Claude Cowork to take a first pass on influencer scripts against a brief, and it clicked immediately.
Anthropic: What specifically did you build?
Judson: The Influencer Content Reviewer became the backbone of our review process. An influencer would submit their script or caption, and I’d run it through as a first pass alongside the event brief: what they were supposed to cover, how to reference products, naming conventions, and what was off-limits before the announcement. The output cut review time in half. It was reliably clean on brand consistency and brief adherence.
Where I still stepped in was anything requiring creative judgment: does this sound authentic to the creator’s voice, does the story land, and is the framing on-brand without being stiff? Those aren’t things you can fully brief into a system, but the mechanical layer came back solid every time.
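For readers who want to see what that mechanical layer covers, here’s a minimal sketch in Python. It isn’t Judson’s reviewer: she has Claude read scripts against a brief, while this swaps in plain pattern matching to show which checks are rule-shaped. The two naming rules come from her examples; the function name and the embargoed term are hypothetical.

```python
import re

# Naming rules from the interview; pattern matching stands in for Claude's review.
NAMING_RULES = [
    (re.compile(r"\bsidekicks\b"), "Sidekicks"),  # case-sensitive: flags lowercase only
    (re.compile(r"\b2026 Miro Canvas\b", re.IGNORECASE), "Canvas 26"),
]
EMBARGOED = ["Project Example"]  # hypothetical off-limits term


def first_pass(script: str) -> list[str]:
    """Hypothetical helper: list mechanical issues, leaving voice and story to a human."""
    issues = []
    for pattern, preferred in NAMING_RULES:
        for match in pattern.finditer(script):
            issues.append(f'Use "{preferred}" instead of "{match.group()}"')
    for term in EMBARGOED:
        if term.lower() in script.lower():
            issues.append(f'Off-limits before the announcement: "{term}"')
    return issues


for issue in first_pass("Trying sidekicks live at 2026 Miro Canvas!"):
    print(issue)
# Use "Sidekicks" instead of "sidekicks"
# Use "Canvas 26" instead of "2026 Miro Canvas"
```

An empty result would only mean the script is mechanically clean, not that it sounds like the creator.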
Anthropic: What did the results look like once the events wrapped?
Judson: At each event, I wasn’t just behind a screen reviewing content. I was on the ground with influencers and managing logistics. Without Cowork, keeping up with review volume at that pace would have been a serious lift.
The numbers tell the story: at our Canvas 2025 event, we hit 64% of influencer content live within 48 hours. Across our three Canvas 2026 events, after implementing Cowork, we averaged 99%. Cowork was central to making review fast enough to hit that window.
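Going from 64% to 99% is a gain of 35 percentage points. One way a team might track the same metric is sketched here, assuming each post is logged as hours elapsed until it went live and that unpublished posts count as misses. The interview doesn’t say how Miro defines these details, and the function name and sample values are hypothetical.

```python
from typing import Optional

WINDOW_HOURS = 48  # the target window named in the interview


def on_time_rate(hours_to_live: list[Optional[float]]) -> float:
    """Hypothetical helper: share of posts live within the window.

    Assumption: None means the post never went live and counts as a miss.
    """
    on_time = sum(1 for h in hours_to_live if h is not None and h <= WINDOW_HOURS)
    return on_time / len(hours_to_live)


# Placeholder values for illustration, not Miro data.
sample_event = [10.0, 47.5, 50.0, None]
print(f"{on_time_rate(sample_event):.0%}")  # 50%
```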
Anthropic: Betty, what’s a Claude Cowork workflow that’s become part of your regular routine?
Betty Woods, Scaled Success Lead for Global Programs at Miro: I built a workflow to manage and track all of the different projects my team is working on. It used to be a highly manual process where I had to update a Miro table line by line. I was spending my Friday mornings acting as a historian, just documenting things that had already happened. It was an administrative drain that took over 90 minutes.
I started wondering if Cowork could read through all of my messages across channels to summarize that information for me. Because Cowork integrates directly with Miro, I took it a step further and automated it. Now a scheduled task runs every Friday morning: Cowork pulls context from my Slack DMs, emails, calendar, and chat sessions throughout the week and suggests updates for the table. I spend a few minutes reviewing the suggestions, and then it pushes the updates directly to the board.
Now that Cowork handles the documentation in about 10 minutes, I use the saved hours to draft briefs for the next phase of a project, identify our key wins, and proactively solve blockers. Cowork took over the busywork of documenting the past so I can focus entirely on strategizing for the future.
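The shape of Woods’s Friday task (gather, suggest, review, then push) can be sketched in a few lines. This is an illustration under assumptions rather than how Cowork runs it: a dictionary stands in for the Miro table, plain functions stand in for Slack and email, and a simple “project: status” parser stands in for Claude’s summarizing. All names and messages are hypothetical.

```python
from typing import Callable

Update = tuple[str, str]  # (project, new status)


def suggest(messages: list[str], board: dict[str, str]) -> list[Update]:
    """Hypothetical stand-in for Claude: parse 'project: status' messages."""
    latest = {}
    for message in messages:
        project, sep, status = message.partition(": ")
        if sep and project in board:
            latest[project] = status  # the last mention processed wins
    return [(p, s) for p, s in latest.items() if board[p] != s]


def friday_run(
    sources: list[Callable[[], list[str]]],
    board: dict[str, str],
    approve: Callable[[Update], bool],
) -> list[Update]:
    """Gather context, suggest changes, and write only the approved ones."""
    messages = [m for fetch in sources for m in fetch()]
    approved = [u for u in suggest(messages, board) if approve(u)]
    for project, status in approved:
        board[project] = status
    return approved


# Hypothetical table and channels.
board = {"Onboarding": "planning", "Webinar": "drafting"}
sources = [lambda: ["Onboarding: launched", "lunch?"], lambda: ["Webinar: blocked"]]
friday_run(sources, board, approve=lambda u: u[0] == "Onboarding")
print(board)  # {'Onboarding': 'launched', 'Webinar': 'drafting'}
```

The design choice worth copying is the order: nothing reaches the board until a person has approved it.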
Anthropic: Beyond the automations, how do you actually work with Cowork day to day?
Woods: I use Cowork as a thought partner about 80% of the time. My typical input is just a brain dump: “Here’s the problem I’m trying to solve, and here’s what I’m thinking. What do you recommend?”
The magic is in the Cowork project I’ve set up, which acts as the main holder of “who Betty is.” I’ve loaded in our entire team’s strategy, how our work connects to specific OKRs, and my exact communication styles for Slack versus email versus LinkedIn. Because of that baseline, I don’t have to constantly remind Claude why I care about talking to an IT leader or why an upcoming product launch matters. It even acts as my career coach: I’ve built skills that pull coaching themes and wins from my internal and external meetings to track for performance reviews. Because it has all that deep context, what comes back is usable right out of the gate. I only really spend time refining when I’m crafting specific messages.

Anthropic: As more people across Miro build their own workflows and connect more tools, how do you keep quality and trust high?
Hostetler: Once a whole team is building, you can’t personally check every output, so the standards can’t live in your head or in a review step at the end. They have to live in the skills themselves, so they travel with the work no matter who runs it. Our shared skills have become a critical piece of team infrastructure. Before a skill rolls out team-wide, it gets a quality pass: does it cite sources, does it respect data boundaries, does it conflict with another skill? Anything that makes a factual claim has to trace back to a real source. For my team, Claude is required to add a link to where each claim came from, whether that’s a Slack message, a doc, or a webpage. Making everything checkable matters more the more people are building. A human still owns the final call on anything external.
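Two of Hostetler’s rules, a link for every claim and human sign-off on anything external, are simple enough to express as a gate. Her team builds them into skills; this is only a rough sketch of the same logic, assuming claims arrive as text-and-source pairs. The field names, functions, and URL are hypothetical.

```python
from urllib.parse import urlparse

Claim = dict[str, str]  # assumed shape: {"text": ..., "source": ...}


def has_link(source: str) -> bool:
    """Check that the source looks like a web link (format only)."""
    parsed = urlparse(source)
    return parsed.scheme in ("http", "https") and bool(parsed.netloc)


def uncited(claims: list[Claim]) -> list[str]:
    """Return the text of every claim that lacks a link."""
    return [c["text"] for c in claims if not has_link(c.get("source", ""))]


def ready_to_ship(claims: list[Claim], external: bool, human_approved: bool) -> bool:
    """Require links on all claims, plus human approval for external work."""
    return not uncited(claims) and (human_approved or not external)


# Hypothetical claims.
claims = [
    {"text": "Launch date is confirmed", "source": "https://example.com/doc"},
    {"text": "Customers asked for this"},
]
print(uncited(claims))  # ['Customers asked for this']
```

A check like this confirms a link exists, not that the source supports the claim, so someone still has to click through.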
Judson: The trust I have in the output comes from knowing I’ve built in a high level of specificity, and humans never leave the loop. Cowork handles the volume, but every high-stakes call still comes to me.
Anthropic: What patterns do you notice in how teams across Miro adopt AI?
Hostetler: What teams get right is starting with a real problem, usually the repetitive one that eats their day. That’s where the payoff is obvious and adoption sticks.
What they get wrong tends to be one of two extremes. Some overbuild. It’s tempting to pile on skills and automations, but the trap is not maintaining them: skills that contradict each other, ones so long or detailed you don’t actually know what’s in them. That clutter makes Claude less reliable, not more. Others go the opposite way and never really customize Claude to their team. They use it as a personal chatbot, without the shared skills, projects, scheduled tasks, and artifacts that make it powerful, so they only ever see a fraction of the value.
The best version starts by zooming out: you keep each piece clean and simple, then chain them, automating the thing that triggers the automation that triggers your deliverables.
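As a loose analogy for keeping each piece simple and then chaining them, here’s a minimal sketch using function composition, where each step’s output feeds the next. It assumes notes are tagged with a “win:” prefix; the steps, names, and notes are hypothetical and don’t represent Cowork features.

```python
from functools import reduce


def split_notes(raw: str) -> list[str]:
    """Step 1: break raw notes into lines."""
    return raw.splitlines()


def keep_wins(lines: list[str]) -> list[str]:
    """Step 2: keep lines tagged 'win: ' (assumed convention) and drop the tag."""
    return [line[len("win: "):] for line in lines if line.startswith("win: ")]


def draft_brief(wins: list[str]) -> str:
    """Step 3: turn the wins into a one-line deliverable."""
    return "Wins: " + "; ".join(wins)


def chain(*steps):
    """Hypothetical helper: run steps in order, passing each result forward."""
    return lambda value: reduce(lambda acc, step: step(acc), steps, value)


weekly_brief = chain(split_notes, keep_wins, draft_brief)
print(weekly_brief("win: launch shipped\nchat: lunch plans\nwin: demo booked"))
# Wins: launch shipped; demo booked
```

Because each step does one job, it can be read, tested, or replaced without touching the others.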
Anthropic: That’s a lot to build toward. What’s the right starting point for a team new to Cowork?
Judson: Start with the task you dread most, not the one that sounds most impressive. For me, that was content review: high-volume, tedious, low creative reward (and that’s exactly where Cowork delivered). The other thing I’d say: involve the people who will actually use the workflow in the setup. I recorded a Miro talktrack walking my team through the project and had them test it with mock content before we went live. Adoption happens when people see a tool solving a real problem from someone they trust. The pitfall to avoid is thinking you can set it and forget it. The output is only as good as the context you give it, and that takes some iteration to get right.
Woods: My number one piece of advice is to nominate a few champions within your team to lead the charge. Having dedicated people who stay on top of updates, filter down what the team actually needs to know, and act as a first line of defense for questions makes adopting a powerful new tool feel a lot less overwhelming.
And don’t let a lack of control paralyze you. Early on, I was actually afraid to connect my Google Drive or Gmail because I was worried about accidentally deleting something or sending an email I didn’t mean to. That fear definitely delayed some of the workflows I could have built sooner. Once I took the time to read into how the permissions were structured, those concerns completely vanished. You pick which folders and tools Claude can reach, and it can’t touch anything outside that.
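The model Woods describes is an allowlist: access is denied unless you granted it. A small sketch of that idea follows, assuming Python 3.9 or later. It illustrates the concept and isn’t how Cowork enforces permissions; the folder paths, tool names, and function are hypothetical.

```python
from pathlib import Path

# Hypothetical grants chosen by the user.
ALLOWED_FOLDERS = [Path("/work/briefs")]
ALLOWED_TOOLS = {"read_file"}


def is_allowed(tool: str, path: str) -> bool:
    """Allow an action only if both the tool and the folder were granted."""
    target = Path(path).resolve()  # resolves ".." so a path can't climb out
    in_folder = any(target.is_relative_to(f.resolve()) for f in ALLOWED_FOLDERS)
    return tool in ALLOWED_TOOLS and in_folder


print(is_allowed("read_file", "/work/briefs/event.md"))          # True
print(is_allowed("read_file", "/work/briefs/../payroll/q1.md"))  # False
print(is_allowed("delete_file", "/work/briefs/event.md"))        # False
```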