Case study | Claude Code
Money Forward builds an AI-native engineering organization with Claude Code
Money Forward, one of Japan’s largest cloud-based financial software companies, serves more than 17 million individual users and 400,000 businesses with products spanning personal finance, accounting, payroll, and invoicing. Founded in 2012, the company is evolving from digital transformation to AI transformation, with the goal of becoming Japan’s leading back-office AI company.
With Claude Code, Money Forward:
- Achieved 80% engineer adoption with over 70% using it as their daily driver
- Reduced API endpoint implementation time by about 70%, from 2 days to 5 hours
- Saved an average of 7 hours per engineer per week, according to an internal survey of early adopters
- Compressed new developer onboarding from a week to a single day
- Built internal tools including Sherlock for incident response and Lumos for automated Kubernetes fixes
- Enabled a single engineer to build the entire Money Forward Cloud MCP Server in 3 months
The problem
Money Forward’s engineering team had experience with AI coding tools but kept running into their limits, and the challenge went deeper than IDE compatibility. When the team needed to migrate code, existing tools hit a wall because they understood only a single project within one IDE. Claude Code, by contrast, understood and navigated the full context across languages and repositories.
Money Forward launched MEPAR (Money Forward Engineering Productivity AI Research) with a clear mission: ensure every engineer gets a productivity boost.
Choosing Claude through rigorous evaluation
Money Forward built a disciplined evaluation process within MEPAR, running trials with small groups of engineers and rolling out only the tools that received strong feedback. For each trial, the team created a public channel where members could exchange thoughts and share how they were using the tools.
The team built an internal template to integrate Claude Code into PR workflows based on their style guide, then tested several options side by side. Teams consistently found Claude Code’s reviews to be the most useful. Developers could fix issues before human review, which elevated overall PR quality and made reviewers’ jobs significantly easier.
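Money Forward’s template is internal, so the following is only a minimal sketch of how a style-guide-driven review step could be wired up. It pipes a diff to the Claude Code CLI in non-interactive print mode (`claude -p`), assuming the CLI is installed and authenticated. The function names, the prompt wording, and the injectable `run` parameter are hypothetical.

```python
import subprocess


def build_review_prompt(style_guide: str) -> str:
    """Hypothetical helper: combine review instructions with a style guide."""
    # Assumption: this wording is illustrative, not Money Forward's template.
    return (
        "Review the diff provided on standard input against the style guide below. "
        "List each violation with its file name and a suggested fix.\n\n"
        f"Style guide:\n{style_guide}"
    )


def review_diff(diff: str, style_guide: str, run=subprocess.run) -> str:
    """Hypothetical helper: send a diff to Claude Code and return its review text."""
    # Skip the CLI call entirely when there is nothing to review.
    if not diff.strip():
        return "No changes to review."
    result = run(
        ["claude", "-p", build_review_prompt(style_guide)],
        input=diff,           # the diff is passed on standard input
        capture_output=True,
        text=True,
        check=True,           # raise an error if the CLI exits with a nonzero status
    )
    return result.stdout
```

A CI job might pass the output of `git diff` and the contents of the style guide file to `review_diff`, then post the result as a PR comment so the author can address it before a human reviewer is assigned.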
The trial’s visibility across the company meant any employee could follow along. When trial members shared their results, more than 200 engineers from teams outside the trial requested access. Adoption became bottom-up rather than top-down: engineers pulled Claude Code into their workflows because they saw their peers getting real productivity gains.
After Money Forward rolled it out organization-wide in July and hosted a training workshop with Anthropic in August, Claude Code became essential infrastructure. The original trial channel became the official Claude Code channel and the most active AI-related channel in the company.
The outcome: Money Forward uses Claude Code for development and automation
More than 80% of engineers have adopted Claude Code, with over 70% using it daily. The code acceptance rate exceeds 90%, a sign that engineers trust Claude Code’s output enough to integrate it without extensive review. In an internal survey, engineers reported saving an average of 7 hours each per week.
Claude Code now serves as the foundation for Money Forward’s engineering productivity across complex project development, automation tooling, and developer experience. Engineers use it for full feature implementations, large-scale refactoring, PR review automation, and an automated onboarding system that handles frontend, backend, and end-to-end repository setup with a simple /onboarding command.
The CLI-based architecture proved essential for Money Forward’s diverse IDE ecosystem. Engineers can use Claude Code with WebStorm, RubyMine, other JetBrains IDEs, and VS Code without changing their preferred tools.
For the Public API Initiative, API endpoint implementation time dropped from 2 days to 5 hours. Claude Code generated approximately 80% of the implementation code. Developers shifted from writing code to directing it: planning architecture, reviewing output, and making the judgment calls that matter.
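As a rough check, the drop from 2 days to 5 hours lines up with the 70% reduction cited in the summary if one assumes an 8-hour working day (an assumption, since the case study does not define a day):

$$
\frac{2 \times 8 - 5}{2 \times 8} = \frac{11}{16} = 0.6875 \approx 70\%
$$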
The transformation in onboarding proved equally significant. Cloud Accounting Plus, one of Money Forward’s fastest-growing products, expanded its development team from Tokyo and Kansai to include teams in India and Vietnam. Previously, onboarding meant hours of troubleshooting and senior engineers getting pulled away from their work. Now, a simple /onboarding command guides new members through the process interactively.
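Claude Code reads project-level custom slash commands from Markdown files in `.claude/commands/`, where the file name becomes the command name. The sketch below shows one way such an /onboarding command could be scaffolded. The prompt steps and the helper name are assumptions for illustration, not Money Forward’s actual command.

```python
from pathlib import Path

# Assumption: these steps are illustrative, not Money Forward's real prompt.
ONBOARDING_PROMPT = """\
---
description: Set up a local development environment step by step
---
Guide the new team member through setup, one step at a time:
1. Check that the runtimes listed in the README are installed.
2. Install frontend and backend dependencies.
3. Start the services and run the end-to-end tests.
If a step fails, explain the error and propose a fix before continuing.
"""


def install_onboarding_command(repo_root: Path) -> Path:
    """Hypothetical helper: write the command file into a repository."""
    commands_dir = repo_root / ".claude" / "commands"
    commands_dir.mkdir(parents=True, exist_ok=True)
    # The file name onboarding.md is what makes the command /onboarding.
    command_file = commands_dir / "onboarding.md"
    command_file.write_text(ONBOARDING_PROMPT, encoding="utf-8")
    return command_file
```

Committing the file to version control would give every new member the same guided setup, regardless of location.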
“Claude Code’s agentic capability transformed onboarding from frustration to enjoyment,” said Aaron Li, Staff Engineer. “What used to take a week now takes a day. And we’ve saved countless hours for existing team members who used to get pulled away from their other work to help someone get their environment running. From a developer experience perspective, the difference is profound.”
Another Staff Software Engineer, Tamai Ayumi, built Money Forward’s entire MCP Server—solo. “I built Money Forward’s entire MCP Server in three months using Claude Code. It implemented my plans and reviewed code—essentially acting as my only colleague on the project. I couldn’t have done it without Claude Code.”
The team also built two internal tools: Sherlock, which helps investigate incidents by searching logs and surfacing past cases, and Lumos, an AI agent that automatically fixes Kubernetes issues and submits a PR within five minutes.
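The case study does not describe Sherlock’s internals. As a minimal sketch of what surfacing past cases can mean, the example below ranks earlier incidents by word overlap (Jaccard similarity) with a log excerpt. The ranking technique, function names, and sample cases are all hypothetical stand-ins.

```python
import re


def tokens(text: str) -> set[str]:
    """Hypothetical helper: lowercase the text and extract alphanumeric words."""
    return set(re.findall(r"[a-z0-9]+", text.lower()))


def similar_cases(log_excerpt: str, past_cases: dict[str, str], top_k: int = 3) -> list[str]:
    """Return the IDs of past cases that share words with the log, best match first."""
    # Assumption: Jaccard similarity stands in for whatever search Sherlock uses.
    query = tokens(log_excerpt)
    scored = []
    for case_id, summary in past_cases.items():
        words = tokens(summary)
        shared = query & words
        if shared:  # ignore cases with no words in common
            scored.append((len(shared) / len(query | words), case_id))
    # Highest score first; ties are broken alphabetically by case ID.
    scored.sort(key=lambda pair: (-pair[0], pair[1]))
    return [case_id for _, case_id in scored[:top_k]]


# Hypothetical incident history.
past = {
    "case-a": "database connection pool exhausted",
    "case-b": "pod OOMKilled after deploy",
    "case-c": "connection timeout to payment gateway",
}
print(similar_cases("ERROR database connection timeout", past))  # ['case-a', 'case-c']
```

An agent could then read the top matches alongside the live logs when proposing a likely cause.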
Looking ahead
Money Forward plans to extend Claude Code across the full software development lifecycle, from product discovery and test generation to SRE operations and multilingual code explanations for distributed teams in Japan, India, and Vietnam.
“Speed is our core value and moat,” said Tran Ba Vinh Son, Group Company CTO and Manager of MEPAR. “Developer productivity is therefore a business strategy: the faster we turn ideas into reliable products, the stronger our competitive position. Claude Code compresses cycle times, elevates code quality, and lets small teams ship bigger features with confidence. Our vision is an AI-assisted development model where Claude is an integral teammate across planning, implementation, testing, and operations. That’s how we scale innovation across Money Forward.”

