Case Study

Montgomery County Food Bank extends a small team’s reach across the county with Claude

Industry: Nonprofit
Company size: Large
Product: Claude for Nonprofits
Location: North America

99 to 11 hours of biweekly driver/warehouse associate overtime after Claude helped analyze work shifts

40% lower food costs for the first partner agency to buy through the food bank

Montgomery County Food Bank supplies food across Montgomery County, Texas, where roughly 120,000 neighbors face food insecurity. In the last 12 months, a staff of 46 and more than 10,000 unique volunteers distributed over 12 million meals through partner agencies, mobile distributions and pantries. Claude supports that work across the organization, from sourcing and fleet scheduling to donor stewardship and strategic planning, with Claude Opus 5.5 handling most daily tasks and Claude Fable 5.1 taking on the hardest strategy and data problems.

With Claude, Montgomery County Food Bank:

  • Cut biweekly driver/warehouse associate overtime from 99 hours to 11 after analyzing shifts and delivery requirements
  • Lowered food costs by 40% for a large partner agency that buys through the food bank, using Claude in Excel to compare agency purchases with the food bank’s at-cost prices
  • Benchmarked fundraising and operations against peer food banks using public Form 990 filings, replacing work that would have gone to outside consultants
  • Flagged non-food items in the roughly 25% of inbound pounds that are non-nutritious, so other agencies can sort them while staff and volunteers stay focused on food
  • Automated donor stewardship, using Claude skills to cut email drafting time while still personalizing messages to major donors
  • Aligned records across donor, email and volunteer platforms with Claude Fable, which reduced email bounces
  • Cut a monthly reporting spreadsheet from a week of work to 30 seconds with Claude Fable and Claude in Excel

The challenge

A growing county, a lean budget and work that pulled staff away from food

Montgomery County is the fourth-fastest-growing county in the United States, and its master-planned communities sit beside rural food deserts. About one in six residents and one in four children experience food insecurity. During a government shutdown, the food bank served its neighbors more than 115,000 times in one month.

With 96% of donations going directly to programs, the food bank has little room for anything that isn’t food, yet non-food tasks kept stacking up. About 25% of the pounds entering the warehouse were non-nutritious, from paper goods to bicycles to pool floats, and staff and volunteers spent hours sorting them. Drivers and operations personnel serving 96 partner agencies built up overtime because the food bank accepted every requested delivery time. Donor, email and volunteer records sat in separate platforms with gaps between them.

“Our default was to sort everything, so we were spending a lot of volunteer and employee time on things that aren’t value add for our primary mission, which is food,” said Scott Burns, President and CEO.

The solution

Putting every dollar and hour back into food

Jay Martin, Marketing and Communications Manager, was an early adopter of Claude. When Claude Opus 4 launched, he saw capability climbing quickly and told Burns, and the food bank signed up for a nonprofit license. “It felt like having a coworker I could explain the mission of the food bank to and not have to re-explain,” Martin said.

The Montgomery County team now uses Claude to extend its impact. About 14 staff hold paid seats, which Martin reserves for people who will use tools such as Claude Cowork in depth, and he shows each team how to build a Claude project that holds its own documents. Martin tells staff to use Claude Opus 5.5 when they don’t know the answer to what they’re asking, and Claude Sonnet 5.5 when they already know how the result should look and want Claude to be the workhorse.

Martin uses Claude in Chrome daily for form building and website editing, while the Programs, Sourcing and Operations teams use Claude in the food bank’s Microsoft apps to build slide decks, dashboards and one-pagers. The work falls into three areas: lowering the cost of getting food to neighbors, using data to decide where to invest, and caring for donors.

Every dollar and hour saved on logistics goes back into food, so the team started where those costs accumulate. The sourcing team noticed that many partner agencies still bought supplemental food from grocery stores at retail margins. Working with one agency in Claude in Excel, the team reviewed what it bought, where and at what price, then compared those prices with the at-cost rates the food bank gets from retail partners. That agency now buys all of its food through the food bank and spends 40% less.
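
The logic of such a comparison is simple enough to sketch in a few lines of Python. This is a minimal illustration, not the food bank’s spreadsheet: the items, prices and names (Purchase, compare_costs) are hypothetical, and it assumes an item with no at-cost price stays at its retail price.

```python
from dataclasses import dataclass


@dataclass
class Purchase:
    """One line of an agency's purchase history (hypothetical fields)."""
    item: str
    quantity: int
    retail_cents: int  # retail unit price, in cents to avoid rounding error


def compare_costs(purchases, at_cost_cents):
    """Return (retail total, at-cost total, fractional savings)."""
    retail = sum(p.quantity * p.retail_cents for p in purchases)
    # Assumption: items with no at-cost price stay at their retail price.
    at_cost = sum(
        p.quantity * at_cost_cents.get(p.item, p.retail_cents) for p in purchases
    )
    savings = 1 - at_cost / retail if retail else 0.0
    return retail, at_cost, savings


# Made-up sample data, for illustration only.
history = [
    Purchase("rice", 100, 250),
    Purchase("canned beans", 200, 120),
    Purchase("cooking oil", 50, 400),
]
at_cost_prices = {"rice": 150, "canned beans": 90}

retail_total, at_cost_total, saved = compare_costs(history, at_cost_prices)
print(retail_total, at_cost_total, f"{saved:.1%}")  # 69000 53000 23.2%
```

Because the totals are weighted by quantity, the savings figure reflects what the agency actually buys rather than an average of shelf-price gaps.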

The same thinking applies inside the warehouse and the fleet. Claude parses exports from the food bank’s older inventory system to show which mixed-load items are worth sorting in house, and the food bank now sends pallet-size cartons of the rest to other agencies. For the fleet, Claude analyzed routing and shift patterns, which led the food bank to stagger start times so overtime no longer fell on the same few drivers.
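
A minimal sketch shows why staggered start times can reduce overtime. It assumes a 40-hour week, an eight-hour target shift, one hour of loading before the first stop and no breaks. These rules, the schedules and the function names are hypothetical and do not represent the food bank’s actual analysis.

```python
# Assumed rules, for illustration only.
WEEKLY_LIMIT = 40  # hours before overtime begins
TARGET_SHIFT = 8   # desired shift length in hours
LOAD_TIME = 1      # hours needed before the first stop


def weekly_overtime(schedule):
    """Map each driver to hours worked beyond the weekly limit."""
    return {
        driver: max(0, sum(end - start for start, _, end in days) - WEEKLY_LIMIT)
        for driver, days in schedule.items()
    }


def stagger(schedule):
    """Delay each start toward the target shift length, but keep time to load."""
    return {
        driver: [
            (max(start, min(end - TARGET_SHIFT, first - LOAD_TIME)), first, end)
            for start, first, end in days
        ]
        for driver, days in schedule.items()
    }


# Made-up five-day schedules: (start hour, first stop hour, end hour).
uniform_start = {
    "A": [(6, 7, 14)] * 5,
    "B": [(6, 10, 17)] * 5,
    "C": [(6, 8, 16)] * 5,
}

before = weekly_overtime(uniform_start)
after = weekly_overtime(stagger(uniform_start))
print(before)  # {'A': 0, 'B': 15, 'C': 10}
print(after)   # {'A': 0, 'B': 0, 'C': 5}
```

In this toy schedule, driver C keeps some overtime because an early first stop and a late finish cannot fit in one eight-hour shift, so a later start alone does not remove it.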

Claude gives the leadership team evidence for deciding where to invest staff time and fundraising effort. Burns downloaded Form 990 filings, the public annual returns nonprofits file with the IRS, from local peers and similarly sized food banks across the country. Claude compared government versus donor funding, pounds distributed, meals and fundraising efficiency, giving the board a view beyond year-over-year growth. Burns now runs the same comparison event by event to decide where staff time returns the most. “Nonprofit is a lot of ‘this feels like the right thing to do,’” Burns said. “The great thing about what Claude is doing is that it makes it very data driven.”
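
One way to picture this kind of benchmark is to turn raw totals into ratios and compare them with a peer median. The sketch here assumes the figures have already been pulled from the filings. The numbers, field names and the definition of fundraising efficiency (fundraising expense per donor dollar) are hypothetical choices, not the metrics Burns used.

```python
from statistics import median


def ratios(org):
    """Compute two size-independent ratios from hypothetical summary fields."""
    funding = org["government"] + org["donor"]
    return {
        "government_share": org["government"] / funding,
        # Assumed definition of fundraising efficiency; lower is better.
        "cost_per_dollar_raised": org["fundraising_expense"] / org["donor"],
    }


def benchmark(own, peers):
    """Pair each of the organization's ratios with the peer median."""
    peer_ratios = [ratios(peer) for peer in peers]
    return {
        name: (value, median(r[name] for r in peer_ratios))
        for name, value in ratios(own).items()
    }


# Made-up figures in dollars, for illustration only.
own = {"government": 2_000_000, "donor": 8_000_000, "fundraising_expense": 800_000}
peers = [
    {"government": 3_000_000, "donor": 7_000_000, "fundraising_expense": 1_050_000},
    {"government": 5_000_000, "donor": 5_000_000, "fundraising_expense": 600_000},
    {"government": 1_000_000, "donor": 9_000_000, "fundraising_expense": 900_000},
]

results = benchmark(own, peers)
for name, (value, peer_median) in results.items():
    print(f"{name}: own {value:.2f}, peer median {peer_median:.2f}")
# government_share: own 0.20, peer median 0.30
# cost_per_dollar_raised: own 0.10, peer median 0.12
```

Ratios make organizations of different sizes comparable, and a median keeps one unusual peer from skewing the reference point.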

Donor stewardship is a big part of Burns’s job as CEO, so the development office looks to Claude for ways to keep each gift personal. Burns built a donor thank-you skill in Claude for Outlook. He enters a donor’s name, gift amount and first gift date, and Claude drafts a personalized message in about a minute, which he reads once and sends. Martin left a Claude Cowork session running one evening and returned to a finished workflow in which a first gift triggers a thank-you, a one-week survey, a three-month invitation to give monthly and a one-year anniversary note. He estimates building it by hand would have taken about a day. “Claude lowers the barrier between a good idea and not enough time,” Martin said.
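
The timing of that first-gift sequence can be sketched as a short schedule. The four touchpoints come from the workflow Martin describes. The function names are hypothetical, and the sketch assumes every interval is measured from the first gift date and the thank-you goes out the same day.

```python
import calendar
from datetime import date, timedelta


def add_months(start, months):
    """Add calendar months, clamping to the last day of a shorter month."""
    index = start.month - 1 + months
    year, month = start.year + index // 12, index % 12 + 1
    day = min(start.day, calendar.monthrange(year, month)[1])
    return date(year, month, day)


def stewardship_schedule(first_gift):
    """Return (send date, message) pairs. Hypothetical helper."""
    # Assumption: every interval is measured from the first gift date.
    return [
        (first_gift, "thank-you"),
        (first_gift + timedelta(weeks=1), "survey"),
        (add_months(first_gift, 3), "monthly giving invitation"),
        (add_months(first_gift, 12), "anniversary note"),
    ]


schedule = stewardship_schedule(date(2024, 11, 30))  # made-up gift date
for send_on, message in schedule:
    print(send_on, message)
# 2024-11-30 thank-you
# 2024-12-07 survey
# 2025-02-28 monthly giving invitation
# 2025-11-30 anniversary note
```

Clamping the day matters for gifts made late in a month: three months after November 30 has no February 30, so the invitation moves to the last day of February.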

Personal outreach depends on clean data, but the food bank’s records sat in separate donor, email and volunteer platforms. Martin and Stephanie Arend, Data Analytics Manager, wanted past volunteers to appear in the right email and donor lists for targeted campaigns, but third-party import tools never closed the gaps. With Claude Fable, they began to match records across the three platforms, and email bounces fell. “Data cleanliness for us was always a faraway, ‘one day we’ll figure it out’ goal, but Fable helped us finally turn the corner on finding solutions and getting every database clean and cohesive,” Arend said. The team keeps donor records, which hold personal information, out of Claude.
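
A minimal sketch of cross-platform matching, assuming a normalized email address is a usable key for a person: index every record by that key, then list who appears on one platform but not another. The addresses and function names are hypothetical, and exact-key matching is a simple stand-in technique rather than the team’s method.

```python
from collections import defaultdict


def normalize_email(raw):
    """Trim whitespace and lowercase so trivial variants share one key."""
    # Assumption: addresses can be treated as case-insensitive.
    return raw.strip().lower()


def build_index(platforms):
    """Map each normalized email to the set of platforms that contain it."""
    index = defaultdict(set)
    for platform, emails in platforms.items():
        for email in emails:
            index[normalize_email(email)].add(platform)
    return dict(index)


def find_gaps(index, present_in, missing_from):
    """List emails found on one platform but absent from another."""
    return sorted(
        email
        for email, seen in index.items()
        if present_in in seen and missing_from not in seen
    )


# Made-up exports, for illustration only.
exports = {
    "donor": ["Ana@Example.org"],
    "email": ["ana@example.org ", "ben@example.org"],
    "volunteer": ["ana@example.org", "BEN@example.org", "cai@example.org"],
}

index = build_index(exports)
print(find_gaps(index, "volunteer", "email"))  # ['cai@example.org']
```

Exact matching misses people who use different addresses on different platforms, so a real cleanup would likely need additional keys and human review.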

“If you want your team of five to feel like a team of 15, use Claude. It allows more focused and precise work.”
Jay Martin, Marketing and Communications Manager, Montgomery County Food Bank

The outcome

More capacity for the neighbors the food bank serves

Claude has given the food bank’s lean team more capacity for the neighbors it serves, and the effect shows up in the fleet, in sourcing and in how staff spend their days.

Fleet and operations costs offer the clearest measure so far. Biweekly driver and warehouse associate overtime fell from 99 hours to 11, which Burns credits in large part to the shift analysis Claude supported. Lower operating costs let the food bank deliver more food while holding overhead near 4%. The savings extend to partner agencies: the first agency to buy through the food bank now spends 40% less to serve the same neighbors. Reporting sped up as well. A monthly spreadsheet that took Arend a week to put together now takes 30 seconds with Claude Fable and Claude in Excel.
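
A rough calculation puts the overtime change in perspective. The 99 and 11 are the reported figures. The annual estimate is an assumption: it treats “biweekly” as every two weeks (26 periods a year) and supposes both levels would hold all year.

```latex
% Relative reduction, from the reported figures
\frac{99 - 11}{99} = \frac{88}{99} \approx 0.889 \quad (\text{about } 89\%)

% Assumption: 26 two-week periods per year at a constant rate
88 \times 26 = 2{,}288 \text{ hours per year}
```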

The largest effect so far, Burns said, is work the team would not have attempted before, such as the Form 990 benchmarking, which would otherwise have required a consulting firm. “We’re doing things we wouldn’t have done but for Claude,” he said.

“If you want your team of five to feel like a team of 15, use Claude,” Martin added. “It allows more focused and precise work.”

“What surprised me most about the leap forward with Fable was it felt like the first model that didn’t just respond to a question or task with an answer but gave me a runway to bigger ideas and angles I hadn’t even considered,” Arend said.

The team plans to extend this work in the coming months. The food bank is adding a GPS routing system this year, and Burns intends to use Claude Fable on the strategic plan he aims to finish by year-end. He wants an estimated return for every fundraising and program effort so he can direct resources where they reach the most neighbors.

“The biggest impact will be the ability to do new and impactful things that I wouldn’t have been able to do otherwise,” Burns said. “I’m going to be a much better steward of dollars as a result of this capability.”