Case study | Claude Platform

How Mutiny gives every seller a full creative team with Claude

Industry: Software
Company size: Startup
Product: Claude Platform
Location: North America

3x improvement in design satisfaction since making Claude Opus the default model

4.5x faster asset creation for sales teams compared to previous workflows

Mutiny helps go-to-market (GTM) teams create the customer-facing assets they need to generate pipeline and close deals: personalized pitch decks, deal rooms, and business cases, all produced in the customer’s own brand. Instead of waiting on marketing or design, sales reps describe what they need and Mutiny’s AI agents build it.

With Claude, Mutiny:

  • Measured a 3x improvement in design satisfaction since making Claude Opus the default model, based on in-app user feedback
  • Made asset creation 4.5x faster for sales teams using Mutiny, compared to previous workflows
  • Saw 9 out of 10 sales reps using Mutiny report that the product gives them an edge in competitive deals
  • Generates fully branded assets in a single shot from just a website URL
  • Re-architected its entire creation experience from constrained, task-specific AI to an agent-first platform

The challenge

Isolated AI capabilities with no way to combine them

Mutiny began integrating large language models in 2022, but those early implementations were constrained. AI could pull styling from a website, generate text variations for different target companies, and conduct basic research. Each task needed its own well-defined guardrails, however, and the tasks couldn’t be combined in new ways.

The arrival of Claude Opus 4 changed what Mutiny decided to build. “We really saw an opportunity to re-architect the whole system and make this a very agent-first experience,” said Nikhil Mathew, Co-founder and CTO of Mutiny. “The agent is now multimodal and has tool-based access to do research, build the brand, and design the entire experience.”

The solution

Quantifying taste: How Mutiny evaluated Claude

Choosing the right model for creative output meant solving an unusual evaluation problem: how do you quantify design taste? Mutiny built a two-part internal benchmark. The first part measured tool-call accuracy. The second, and more important, was a creative evaluation. “We take screenshots of the output and provide those to a different LLM to judge how well the user’s original intent was captured and whether the output embodied the brand,” Mathew explained.
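
To make the two-part structure concrete, here is a minimal sketch of such a benchmark. Every name below is hypothetical, as are the matching rule for tool calls and the 0 to 1 judge scale. The screenshot renderer and the judge model are passed in as plain functions and stubbed out rather than tied to any real API.

```python
from collections import Counter
from typing import Callable


def call(name: str, **args) -> tuple:
    """Hypothetical helper: a hashable tool call (argument values must be hashable)."""
    return (name, tuple(sorted(args.items())))


def tool_call_accuracy(expected: list, actual: list) -> float:
    """Part 1 (assumed rule): exact matches, ignoring order.

    Dividing by the longer list penalizes both missing and extra calls.
    """
    longest = max(len(expected), len(actual))
    if longest == 0:
        return 1.0
    matches = sum((Counter(expected) & Counter(actual)).values())
    return matches / longest


def run_case(
    case: dict,
    screenshot: Callable[[str], bytes],
    judge: Callable[[bytes, str, str], dict],
) -> dict:
    """Score one case on tool use, then on intent and brand fit."""
    # Part 2: the judge receives the rendered image, not the markup.
    image = screenshot(case["html"])
    verdict = judge(image, case["prompt"], case["brand_notes"])
    return {
        "tool_accuracy": tool_call_accuracy(case["expected"], case["actual"]),
        "intent": verdict["intent"],
        "brand": verdict["brand"],
    }


# Stubs standing in for a headless browser and a separate judge LLM.
# The scores are placeholders, not measured results.
case = {
    "html": "<h1>Pitch</h1>",
    "prompt": "One-page pitch",
    "brand_notes": "Navy, serif headings",
    "expected": [call("fetch_brand", url="example.com"), call("render", page=1)],
    "actual": [call("fetch_brand", url="example.com"), call("search", q="pitch")],
}
result = run_case(
    case,
    screenshot=lambda html: html.encode(),
    judge=lambda image, prompt, brand: {"intent": 0.9, "brand": 0.8},
)
print(result)
```

Reporting the two parts separately keeps a clean tool trace from hiding a weak design, and the reverse.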

The team scored outputs across multiple axes: brand alignment, typography, color usage, imagery, layout, and whether the output avoided common design tropes. They used vision capabilities to measure brand quality objectively across those axes, a process they still rely on as they iterate.

The tipping point came during a weekend of testing. Mutiny had been refining its system prompt with Anthropic’s team, drawing on techniques from Anthropic’s frontend design research to steer Claude past its default design patterns toward more varied, distinctive output.

“It was the highest benchmark we had achieved on our internal design eval,” Mathew said. “That was a visceral moment where not only are we seeing high-quality outputs, but a much wider range of those outputs as well, which made it a very valuable part of our product experience.”
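
An eval like this has to capture both quality and range. The sketch below shows one way that roll-up might look: the six axes come from Mutiny’s description, while the 1 to 5 scale, equal weighting, the `layout_family` label, and the variety ratio are assumptions made for illustration.

```python
from statistics import fmean

# The six axes described by the team; the identifier names are hypothetical.
AXES = (
    "brand_alignment", "typography", "color_usage",
    "imagery", "layout", "trope_avoidance",
)


def summarize(outputs: list) -> dict:
    """Roll judge scores up into per-axis quality, overall quality, and variety."""
    if not outputs:
        raise ValueError("need at least one scored output")
    for out in outputs:
        missing = set(AXES) - set(out["scores"])
        if missing:
            raise ValueError(f"unscored axes: {sorted(missing)}")

    per_axis = {axis: fmean(o["scores"][axis] for o in outputs) for axis in AXES}
    return {
        "per_axis": per_axis,
        # Assumption: every axis counts equally.
        "overall": fmean(per_axis.values()),
        # Assumed proxy for range: share of distinct layout families in the batch.
        "variety": len({o["layout_family"] for o in outputs}) / len(outputs),
    }


# Placeholder scores on an assumed 1 to 5 scale, not real benchmark data.
batch = [
    {"layout_family": "split", "scores": dict.fromkeys(AXES, 4)},
    {"layout_family": "split", "scores": dict.fromkeys(AXES, 4)},
    {"layout_family": "grid", "scores": dict.fromkeys(AXES, 5)},
    {"layout_family": "hero", "scores": dict.fromkeys(AXES, 3)},
]
summary = summarize(batch)
print(summary["overall"], summary["variety"])  # 4.0 0.75
```

Tracking variety alongside the average matters because a model that repeats one safe layout can still score well on every axis.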

The result of that work was an agent that could, as Mathew described it, “produce a wide range of well designed outputs on the first try.” Reaching that point required more than a model swap. The team rebuilt its core creation experience around an LLM-native data model, aligned with coding principles and frameworks that Claude handles well, such as Tailwind, so the agent could make visual decisions independently.

For Jaleh Rezaei, CEO and Co-founder of Mutiny, the upgrade was an inflection point. “Once we put in Opus, the product worked,” she said. “It enabled us to have a public launch.”

Three agents, one brand

Mutiny’s architecture splits the work across three specialized agents, each powered by Claude Opus 4.7. The Brand Agent operates against a live browser to understand a customer’s website and build a taxonomy of their visual identity: fonts, button styles, color palettes, spacing, and what Mathew called “the feel of the brand.” The team’s goal was “to make it so anybody could onboard to Mutiny and within minutes create something in their brand,” he said.
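
The measurable half of such a taxonomy can be sketched as simple frequency counting, assuming computed styles have already been sampled from elements in a live browser (for example with `getComputedStyle`). The sample format, the `role` label, and the function names are hypothetical, and frequency ranking is a stand-in technique rather than the Brand Agent’s method.

```python
from collections import Counter
from typing import Optional


def top_values(samples: list, prop: str, n: int, role: Optional[str] = None) -> list:
    """Return the n most common values of a CSS property, optionally for one role."""
    counts = Counter(
        s[prop] for s in samples
        if prop in s and (role is None or s["role"] == role)
    )
    return [value for value, _ in counts.most_common(n)]


def build_taxonomy(samples: list) -> dict:
    """Hypothetical taxonomy: fonts, palette, spacing, and button style."""
    return {
        "fonts": top_values(samples, "font-family", 2),
        "palette": top_values(samples, "color", 3),
        "spacing": top_values(samples, "padding", 2),
        "button": {
            "background": top_values(samples, "background-color", 1, role="button"),
            "radius": top_values(samples, "border-radius", 1, role="button"),
        },
    }


# Invented samples standing in for styles collected from a customer's site.
samples = [
    {"role": "heading", "font-family": "Georgia", "color": "#0a2540"},
    {"role": "body", "font-family": "Inter", "color": "#333333", "padding": "16px"},
    {"role": "body", "font-family": "Inter", "color": "#333333", "padding": "16px"},
    {"role": "button", "font-family": "Inter", "color": "#ffffff", "padding": "12px",
     "background-color": "#635bff", "border-radius": "6px"},
]
taxonomy = build_taxonomy(samples)
print(taxonomy["fonts"])  # ['Inter', 'Georgia']
```

Counting covers fonts, colors, and spacing, but not “the feel of the brand,” which would likely need a multimodal model looking at the rendered page.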

The Research Agent and Creative Agent work in tandem. When a sales rep wants to build a pitch deck for a specific prospect, the Creative Agent dispatches the Research Agent to pull context from CRM data, past call transcripts, and previous interactions. That research flows back into the Creative Agent’s context alongside the brand taxonomy, and the result is an asset that is visually on-brand and tailored to the prospect’s specific priorities.
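
That handoff can be sketched as follows. The class and field names are hypothetical, the data sources and model are stubs, and the dispatch is hard-coded here for brevity, whereas an agent-first system would presumably let the model trigger it as a tool call.

```python
import json
from typing import Callable


class ResearchAgent:
    """Hypothetical: collects prospect context from named sources."""

    def __init__(self, sources: dict):
        self.sources = sources  # source name -> function(prospect) -> list of notes

    def gather(self, prospect: str) -> dict:
        return {name: fetch(prospect) for name, fetch in self.sources.items()}


class CreativeAgent:
    """Hypothetical: merges research with the brand taxonomy, then generates."""

    def __init__(self, researcher: ResearchAgent, brand: dict,
                 model: Callable[[str], str]):
        self.researcher = researcher
        self.brand = brand
        self.model = model

    def create(self, request: str, prospect: str) -> str:
        research = self.researcher.gather(prospect)  # dispatch the Research Agent
        context = json.dumps({
            "request": request,
            "prospect": prospect,
            "brand": self.brand,      # what the asset should look like
            "research": research,     # what the asset should say
        })
        return self.model(context)


def stub_model(context: str) -> str:
    """Stand-in for an LLM call: echoes parts of the context it was given."""
    ctx = json.loads(context)
    priority = ctx["research"]["calls"][0]
    return f"{ctx['request']} for {ctx['prospect']}: {priority} ({ctx['brand']['font']})"


researcher = ResearchAgent({
    "crm": lambda prospect: ["stage: evaluation"],
    "calls": lambda prospect: ["faster onboarding"],
})
agent = CreativeAgent(researcher, brand={"font": "Inter"}, model=stub_model)
deck = agent.create("Pitch deck", "Acme")
print(deck)  # Pitch deck for Acme: faster onboarding (Inter)
```

Keeping research behind its own interface means a new source can be added without changing the generation step.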

Customer feedback reflects the difference. “When they see our product, they’re like, this is something I’m proud to put in front of my customer,” Rezaei said.

The architecture also emphasizes human-agent collaboration. “Everything the agent generates is a hundred percent editable in the browser. It can stream in real time, and it’s fully multiplayer,” Mathew noted. “You can have multiple people and agents working together in the same workspace.”
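
Mutiny doesn’t describe how it synchronizes edits. As one simple possibility, the sketch below uses a server-ordered operation log with last-write-wins per field, where people and agents submit the same kind of edit and every subscriber receives it immediately. All names are hypothetical.

```python
import threading
from typing import Callable


class Workspace:
    """Hypothetical shared document: ordered log, last write wins per field."""

    def __init__(self):
        self._lock = threading.Lock()
        self.state = {}         # (node_id, field) -> latest value
        self.log = []           # every accepted edit, in order
        self._subscribers = []  # callbacks, e.g. one per open browser tab

    def subscribe(self, callback: Callable[[dict], None]) -> None:
        with self._lock:
            self._subscribers.append(callback)

    def edit(self, author: str, node_id: str, field: str, value: str) -> int:
        """Apply an edit from a person or an agent and broadcast it."""
        # Holding the lock gives all subscribers the same order of edits.
        # Callbacks must not call back into this workspace, or they deadlock.
        with self._lock:
            op = {"seq": len(self.log) + 1, "author": author,
                  "node": node_id, "field": field, "value": value}
            self.log.append(op)
            self.state[(node_id, field)] = value
            for notify in self._subscribers:
                notify(op)
            return op["seq"]


workspace = Workspace()
seen = []
workspace.subscribe(seen.append)
workspace.edit("agent", "title", "text", "Draft headline")
workspace.edit("agent", "title", "classes", "text-4xl")
workspace.edit("rep", "title", "text", "Final headline")
print(workspace.state[("title", "text")])  # Final headline
```

Per-field writes let a rep change the copy while an agent restyles the same element. Simultaneous edits inside one text field would call for something finer-grained, such as a CRDT or operational transformation.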

The outcome

3x design satisfaction

Since making Claude Opus the default model in late January 2026, Mutiny has measured a 3x improvement in design satisfaction through in-app asset quality ratings. In early customer surveys, users said the product made creating sales assets 4.5x faster. Nine out of 10 sales reps also said Mutiny gives them an edge in competitive deals. Every respondent rated Mutiny’s design quality as meeting or exceeding the bar set by their own designers.
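
As a rough guide to what the speed figure implies, assume “4.5x faster” refers to time per asset, and let T_old and T_new (symbols introduced here for illustration) be the time before and after:

$$
T_{\text{new}} = \frac{T_{\text{old}}}{4.5} \approx 0.22\,T_{\text{old}},
\qquad
1 - \frac{1}{4.5} \approx 78\%
$$

Under that reading, the time saved is about 78%, so a hypothetical asset that took 90 minutes would take about 20.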

Product quality translated directly into business traction: since launch, Mutiny’s monthly recurring revenue (MRR) has grown 120% week over week. “Opus is what allowed us to connect all of those dots,” Mathew said. “Being able to one-shot assets in your visual language is what opens up the next level of automation.”

That next level is proactive preparation: generating the right materials before a rep even opens the app. “The next piece is to actually create those for you automatically,” Mathew added, “so that they’re just prepared for you when you need them.”
