Case Study

MVB Bank gives its teams 87,000 hours back with Claude

Industry: Financial services
Company size: Small
Location: North America

87,000 annualized hours saved across 37 digital workers

30 min for a loan operations task, human review included, down from 6 hrs

Founded in 1999, MVB Bank powers payments, card issuance, sponsorship lending and online gaming programs for fintech companies nationwide, and provides traditional retail and commercial banking services in its established markets. With Claude, it builds reusable “digital workers” that take on the bank’s routine manual work.

With Claude, MVB Bank achieves:

  • 87,000 annualized hours saved across 37 digital workers, 30 of them built on Claude
  • A loan operations workflow cut from 6 hours to 30 minutes with a 99% accuracy rate
  • Process improvement reviews cut from 40 hours to 2

The challenge

Manual work behind every process

MVB operates in a highly regulated industry where nearly every process requires extensive documentation that someone must read, check and record. In loan operations, staff worked through loan files by hand, pulling out the figures each process needed and keying them into the bank’s systems. Every hour spent on data entry was an hour an experienced banker wasn’t spending on customers or harder problems. Every figure had to be right, or the bank risked questions from regulators.

Third-party tools could automate the work, but they’d force business lines to adapt to the tool and add another vendor for a regulated bank to govern. MVB built in-house instead, so it could shape each solution around its own workflows and keep governance under its direct control.

The solution

Governance first, then Claude

Building in-house meant MVB had to trust the results, so Joel Hawks, SVP of AI, Automation, and Data, started by rebuilding the bank’s cloud and data infrastructure. AI is only as reliable as the data behind it, and clean, monitored data lets the bank catch errors early and add automation without adding risk.

The team then worked with Information Security to put governance in place before the first build. A person is always in the loop when AI is involved. Each digital worker has a confidence threshold, set through testing, and any result that falls short goes to a person for review. Those safeguards cover the model’s output, but the team also built protections for what goes in. “We take protecting our customers’ data very seriously, which is why information is anonymized before it ever reaches the model,” said Hawks.
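
A minimal sketch can show how these two safeguards fit together, one on the input and one on the output. It is not MVB’s implementation: simple pattern masking stands in for the bank’s anonymization, and the function names, patterns, test results, accuracy target and rule for choosing a threshold are all assumptions made for illustration.

```python
import re

# Assumption: two example patterns standing in for real anonymization.
MASKS = [
    (re.compile(r"\b\d{3}-\d{2}-\d{4}\b"), "[SSN]"),
    (re.compile(r"[\w.+-]+@[\w-]+(?:\.[\w-]+)+"), "[EMAIL]"),
]


def mask(text: str) -> str:
    """Hypothetical input safeguard: replace identifiers before any model call."""
    for pattern, placeholder in MASKS:
        text = pattern.sub(placeholder, text)
    return text


def pick_threshold(trials: list, target: float) -> float:
    """Hypothetical rule: return the lowest confidence at which the test
    results scoring at or above it meet the accuracy target."""
    for candidate in sorted({confidence for confidence, _ in trials}):
        kept = [correct for confidence, correct in trials if confidence >= candidate]
        if sum(kept) / len(kept) >= target:
            return candidate
    return float("inf")  # No safe level found: every result goes to a person.


def route(confidence: float, threshold: float) -> str:
    """Hypothetical output safeguard: results that fall short go to review."""
    return "human_review" if confidence < threshold else "continue"


# Made-up test results as (confidence, was the result correct?) pairs.
trials = [(0.55, False), (0.70, True), (0.80, False), (0.90, True), (0.97, True)]
threshold = pick_threshold(trials, target=0.95)  # Assumed target.

print(mask("Borrower 123-45-6789, jane@example.com"))  # Borrower [SSN], [EMAIL]
print(threshold, route(0.82, threshold))  # 0.9 human_review
```

Two patterns and five trials are far too few for production use. The point is the ordering: data is masked before the model sees it, and the threshold comes from measured results rather than a guess.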

The model had to fit those controls. MVB chose Claude because Anthropic’s approach to safety matches the oversight a regulated bank works under. “We were confident we could use Claude to deliver a return while keeping compliance and stewardship of our clients’ information at the center of everything we build,” Hawks explained.

MVB also tested several AI models on its document-heavy work. “Claude handles natural language remarkably well, far better than the other models we tested,” Hawks noted. “Banks work with complex documents every day, from loan files to regulations and policies, and Claude breaks them down into relevant summaries our teams can act on.”

Digital workers, built once and reused

MVB’s first digital worker, built for loan operations, was a standalone tool for a single process. The team found that about 80% of the technical work is the same from one process to the next, so it rebuilt its document-reading digital worker on Claude to be reused and governed the same way wherever it runs.

Given a loan file in any digital format, the digital worker finds the information the process needs, even when the document labels it differently. If its confidence falls below the threshold, a person checks the result before anything moves. A robotic process automation (RPA) worker then enters the data into the bank’s system, and a person reviews the output. Because the hardest step, reading the document, is already built and governed, each new process starts from a worker the bank trusts.
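
The sequence of read, check, enter and review can be sketched as follows, assuming plain-text input. A small lookup table stands in for Claude’s document reading, and callbacks stand in for the RPA worker and the people involved. Every name, label, score and value is hypothetical.

```python
from dataclasses import dataclass

# Assumption: this table stands in for the model. It maps a document label
# to the field it means and a made-up confidence score.
LABELS = {
    "loan amount": ("loan_amount", 0.99),
    "principal": ("loan_amount", 0.95),
    "interest rate": ("interest_rate", 0.99),
    "rate": ("interest_rate", 0.70),
}


@dataclass
class Process:
    """Hypothetical per-process settings; the reader below is shared."""
    fields: list
    threshold: float


def read_document(text: str, wanted: list) -> dict:
    """Return {field: (value, confidence)} for each wanted field found."""
    found = {}
    for line in text.splitlines():
        label, separator, value = line.partition(":")
        match = LABELS.get(label.strip().lower())
        if separator and match and match[0] in wanted:
            found[match[0]] = (value.strip(), match[1])
    return found


def run_worker(text, process, check, enter, review):
    """Read, send weak or missing results to a person, enter, then review."""
    found = read_document(text, process.fields)
    record = {}
    for name in process.fields:
        value, confidence = found.get(name, (None, 0.0))
        if confidence < process.threshold:
            value = check(name, value)  # A person checks before anything moves.
        record[name] = value
    enter(record)          # Stand-in for the RPA worker keying in the data.
    return review(record)  # A person reviews the output.


checked, bank_system = [], []


def person_checks(name, value):
    """Stand-in reviewer: note the field and confirm the value as read."""
    checked.append(name)
    return value


loan_intake = Process(fields=["loan_amount", "interest_rate"], threshold=0.90)
approved = run_worker(
    "Principal: 250000\nRate: 6.5%",
    loan_intake,
    check=person_checks,
    enter=bank_system.append,
    review=lambda record: all(record.values()),
)
print(checked)  # ['interest_rate']
```

In this sketch, a new process needs only its own list of fields and its own threshold. The reading step and the review points stay the same.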

That reuse depends on knowing where an existing worker fits, so MVB built a second digital worker to find those opportunities. It guides a team through mapping its process, spots where the process can improve and recommends solutions from the technology and digital workers MVB already has. Claude handles only the steps that call for judgment, such as working out what a document means, while RPA and other established tools carry out the routine steps. AI is used only where it is needed.
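
One way to picture the recommendation step is as a match between mapped process steps and a catalog of existing assets. This is a simplified sketch rather than MVB’s method: the catalog, step names and exact-match rule are hypothetical, and it assumes each step has already been marked as needing judgment or not.

```python
from dataclasses import dataclass


@dataclass(frozen=True)
class Step:
    """Hypothetical mapped process step."""
    capability: str
    needs_judgment: bool


@dataclass(frozen=True)
class Asset:
    """Hypothetical entry in a catalog of tools the bank already governs."""
    name: str
    capability: str
    uses_ai: bool


# Assumption: an invented two-item catalog.
CATALOG = [
    Asset("document-reading worker", "read_document", uses_ai=True),
    Asset("RPA entry worker", "enter_data", uses_ai=False),
]


def recommend(step: Step) -> str:
    """Offer AI assets only for judgment steps, non-AI assets for routine ones."""
    for asset in CATALOG:
        if asset.capability == step.capability and asset.uses_ai == step.needs_judgment:
            return asset.name
    return "no existing fit"


mapped_process = [
    Step("read_document", needs_judgment=True),
    Step("enter_data", needs_judgment=False),
    Step("send_notice", needs_judgment=False),
]
plan = [recommend(step) for step in mapped_process]
print(plan)  # ['document-reading worker', 'RPA entry worker', 'no existing fit']
```

Steps with no match are useful output too, since they show where something new might need to be built.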

The outcome

87,000 hours back to the business

MVB’s 37 digital workers now save an annualized 87,000 hours. In loan operations, a task that took 6 hours now takes 30 minutes, with a person still reviewing the result. Process improvement reviews that took 40 hours now take 2, so each new automation starts sooner and builds on assets the bank already governs. Employees put those hours toward more complex work and the customers they serve.
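
A quick calculation puts these reported figures on a common scale. The inputs come from the numbers above. The helper function is hypothetical, and the per-worker figure is a simple average that assumes nothing about how the savings are actually spread across workers.

```python
def improvement(before_hours: float, after_hours: float) -> tuple:
    """Hypothetical helper: return (speedup factor, percent of time saved)."""
    speedup = before_hours / after_hours
    percent_saved = 100 * (before_hours - after_hours) / before_hours
    return speedup, round(percent_saved, 1)


loan_task = improvement(6, 0.5)        # 6 hours down to 30 minutes
process_review = improvement(40, 2)    # 40 hours down to 2
hours_per_worker = round(87_000 / 37)  # Simple average, not a reported figure

print(loan_task)         # (12.0, 91.7)
print(process_review)    # (20.0, 95.0)
print(hours_per_worker)  # 2351
```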

Teams have identified more than 130 use cases, from an internal knowledge assistant to further operational automations. “We think like a technology company that happens to be a bank,” said Mike Giorgio, COO and CIO at MVB Bank. “AI is how we build for what’s next, and our teams are already shaping it.”

Larry F. Mazza, MVB’s CEO and President, ties the work to the bank’s values. “At MVB, one of our core values is being adaptive,” he said. “We see a lot of future upside from an operating leverage and cost management perspective going forward, given where we are in our AI journey.”
