N26 is building the bank the world loves to use, serving diverse, digital-native customers across 24 European markets. As a fully licensed bank, N26 provides a 100% digital banking experience powered by advanced digital, data, and AI technologies.
With Claude, N26 has:
- Automated up to 70% of tasks across targeted processes, with ongoing improvements
- Deployed 15+ internal use cases within the first year, growing AI initiatives fivefold
- Reduced manual processing by up to 50% across specific processes
- Launched new implementations in as little as 1-2 weeks, from ideation to initial evaluation
The problem
As N26 rapidly scaled its customer base across multiple European markets, the company faced a critical challenge: keeping service quality in step with growth. Many essential processes remained manual, document-heavy, and time-consuming. The rising volume of customer interactions created bottlenecks that hurt both customer experience and internal efficiency. Teams spent a growing share of their time classifying documents, extracting information, translating, and drafting materials from complex multilingual sources.
N26 needed to fundamentally re-engineer these workflows to maintain the high-quality, responsive service its digital-native customers expected while supporting continued business expansion.
Claude enables responsible, intelligent automation of complex banking workflows
N26 selected Claude for its advanced reasoning and multimodal capabilities, which proved essential for the sophisticated decision-making that financial processes require. Claude’s availability through Amazon Bedrock in Europe provided the regulatory compliance, security, and scalability that N26 needed as a fully licensed bank.
N26 deploys Claude across customer service functions
Since it began working with Claude in 2024, N26 has integrated the AI assistant into more than 15 internal applications, working toward its goal of 70% automation in targeted areas. The deployments span the full customer service lifecycle.
N26’s customer-facing virtual assistant now provides instant support in five languages, operating around the clock. Behind the scenes, Claude analyzes thousands of daily conversations, summarizing interactions and identifying trends to help improve service quality.
For chargeback requests, Claude handles the entire process of translating documentation, analyzing claims, and recommending decisions on complex cases with multiple verification requirements. “Claude was able to identify some details that the human eye missed,” said Carolina Tavares, Lead Product Manager at N26.
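A translate, analyze, and recommend flow of this kind might look like the minimal sketch below. It is an illustration, not N26’s implementation: the function names, prompts, verification checks, and decision labels are all hypothetical, and the model is assumed to be any callable that takes a prompt and returns text.

```python
from dataclasses import dataclass
from typing import Callable

# Assumption: the model is any callable mapping prompt text to reply text.
Model = Callable[[str], str]

# Hypothetical verification requirements; real ones are not specified here.
CHECKS = {
    "filed_in_time": "Was the claim filed within the dispute window?",
    "merchant_contacted": "Did the customer contact the merchant first?",
}


@dataclass
class Recommendation:
    decision: str           # "accept", "reject", or "manual_review"
    checks: dict[str, str]  # answer per check, kept for traceability
    translation: str


def review_chargeback(document: str, model: Model) -> Recommendation:
    """Hypothetical pipeline: translate, run each check, then recommend."""
    translation = model(f"Translate into English:\n{document}")

    checks = {}
    for name, question in CHECKS.items():
        reply = model(f"{question} Answer YES, NO, or UNCLEAR.\n{translation}")
        answer = reply.strip().upper()
        # Any reply other than YES or NO is treated as UNCLEAR.
        checks[name] = answer if answer in {"YES", "NO"} else "UNCLEAR"

    if "UNCLEAR" in checks.values():
        decision = "manual_review"
    elif all(answer == "YES" for answer in checks.values()):
        decision = "accept"
    else:
        decision = "reject"
    return Recommendation(decision, checks, translation)


def stub_model(prompt: str) -> str:
    """Canned replies so the sketch runs without calling a real model."""
    if prompt.startswith("Translate"):
        return "I wrote to the merchant and received no reply."
    return "YES" if "merchant first" in prompt else "UNCLEAR"


result = review_chargeback("Ich habe dem Händler geschrieben.", stub_model)
print(result.decision)  # manual_review
```

Storing one answer per check alongside the translation lets a reviewer see why a decision was recommended, and any unclear answer sends the case to a person.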
Claude also processes incoming physical claim letters, classifying documents and initiating appropriate actions within the relevant teams. In financial crime analysis, the AI assists analysts by synthesizing customer data, recommending actions, and auto-drafting investigation reports.
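The classify-and-route step for claim letters can be sketched as follows, assuming each letter has already been converted to text. The categories, team names, prompt, and function names are hypothetical rather than taken from N26’s system, and the model is assumed to be a callable that takes a prompt and returns text.

```python
from typing import Callable

# Hypothetical document categories and the teams that own them.
ROUTES = {
    "card_dispute": "chargeback_team",
    "complaint": "complaints_team",
    "legal_notice": "legal_team",
}
FALLBACK_TEAM = "manual_triage"  # hypothetical queue for unrecognized labels


def route_letter(text: str, model: Callable[[str], str]) -> tuple[str, str]:
    """Hypothetical helper: classify a letter, return (category, team)."""
    labels = ", ".join(ROUTES)
    prompt = f"Classify this letter as one of: {labels}. Reply with the label only.\n{text}"
    category = model(prompt).strip().lower()
    # A label outside the allowed set falls back to manual triage.
    return category, ROUTES.get(category, FALLBACK_TEAM)


# A stub that returns a fixed label stands in for the model call.
print(route_letter("I do not recognize this payment.", lambda p: "card_dispute"))
# ('card_dispute', 'chargeback_team')
```

Keeping the routing table in code rather than in the prompt means the model only chooses a label, while the action taken for each label stays fixed and auditable.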
Tavares added: “Deployment was rapid.” For some use cases, the team went from initial implementation to testing in only 1-2 weeks, a pace enabled by Claude’s performance and straightforward integration.
The outcome
One year after implementing Claude, N26 has automated up to 70% of tasks across targeted processes, and ongoing improvements continue to push that figure higher. The impact extends across several parts of the business.
Manual processing time and backlogs have decreased significantly, allowing teams to focus on higher-value work. Customers receive faster answers and quicker resolution of critical issues. The accuracy and traceability of decision-making have improved, meeting the strict standards of the highly regulated banking sector.
Looking ahead, N26 is focusing on three key areas. First, the company is scaling existing automations. Second, it is using advanced models and agentic capabilities to handle more intricate customer interactions and improve customer journeys. Third, it is pursuing growth and engagement initiatives, including rapid onboarding of new products and features and personalized, contextual insights for customers.
The partnership with Anthropic continues to deepen. N26 plans to pioneer adoption of Anthropic’s most advanced models and capabilities, including new Claude versions and the Agent SDK, to address complex scenarios. The two companies are working closely to exchange best practices on AI development, including multi-agent approaches and secure use of the Model Context Protocol (MCP) and agent-to-agent communication in highly regulated sectors. N26 is also integrating Claude Code to support its engineering teams and boost productivity.

