Case study | Claude Platform

n8n turns natural language into workflow automations with Claude

Industry: Software
Company size: Medium
Product: Claude Platform
Location: EMEA

2 months from concept to first production of the AI Workflow Builder, powered by Claude

Cuts 80% of the work out of building a workflow, leaving engineers to handle the final refinements

n8n empowers technical teams to build, orchestrate, and deploy reliable AI workflows and agents, combining the speed of a visual builder with the flexibility of custom code. Its platform has earned more than 170,000 GitHub stars, putting it among the top 50 projects of all time, and its customers range from solo founders to Fortune 100 companies.

With Claude, n8n:

  • Took its AI Workflow Builder from concept to production on Claude in two months; the architecture has since evolved into a multi-agent system in which specialized agents manage different tasks
  • Developed a chat-based workflow creator and debugger that replaces the two-tab routine of switching between an LLM and the n8n interface
  • Cut 80% of the work out of building a workflow, leaving engineers to handle the final refinements
  • Built reliable function calling for complex, multi-step workflow assembly, with Claude performing best at precise instruction following among the models evaluated

The challenge: Getting a model to generate a precise structured format

Before n8n built its AI Workflow Builder, many users had a familiar two-tab setup: n8n on one side, a chat-based LLM on the other. They’d describe what they wanted to automate, copy a suggested workflow, paste it into n8n, hit an error, and repeat. It worked, but the external model lacked context about what was actually happening inside the tool.

n8n had been shipping AI features since 2023. But the next step was more ambitious: what if building a workflow felt like having a conversation?

The challenge was structural. An n8n workflow is a precise object: nodes that need to be found, connected in a specific order, and configured with the right parameters. The team’s first approach was to have the model generate the workflow’s underlying JSON directly. “That turned out to be quite a big challenge for models,” said JP van Oosten, Engineering Manager of n8n’s AI team. Generating a complete workflow in one shot required the model to understand the full schema, all node definitions, and all connection logic simultaneously. “These models haven’t seen more than maybe 10,000 n8n workflows, compared to millions of TypeScript code files,” van Oosten said.
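
A minimal sketch can show how many constraints one-shot generation has to satisfy at once. The JSON layout, the node types, and the `validate_workflow` helper are all hypothetical simplifications for illustration, not n8n’s real schema.

```python
import json

# Hypothetical node catalog (not n8n's schema): type -> required parameters.
NODE_TYPES = {
    "webhook": {"path"},
    "http_request": {"url", "method"},
    "send_email": {"to", "subject"},
}


def validate_workflow(raw: str) -> list[str]:
    """Return the problems found in a one-shot workflow JSON string."""
    try:
        workflow = json.loads(raw)
    except json.JSONDecodeError as exc:
        return [f"invalid JSON: {exc.msg}"]

    errors = []
    names = set()
    for node in workflow.get("nodes", []):
        names.add(node["name"])
        required = NODE_TYPES.get(node["type"])
        if required is None:
            errors.append(f"{node['name']}: unknown type {node['type']}")
            continue
        # Every required parameter for this node type must be present.
        missing = required - set(node.get("parameters", {}))
        for param in sorted(missing):
            errors.append(f"{node['name']}: missing parameter {param}")

    # Both ends of every connection must name a node that exists.
    for source, target in workflow.get("connections", []):
        for end in (source, target):
            if end not in names:
                errors.append(f"connection references unknown node {end}")
    return errors


# A plausible-looking draft with one missing parameter and one dangling link.
draft = json.dumps({
    "nodes": [
        {"name": "Start", "type": "webhook", "parameters": {"path": "/in"}},
        {"name": "Fetch", "type": "http_request",
         "parameters": {"url": "https://example.com"}},
    ],
    "connections": [["Start", "Fetch"], ["Fetch", "Notify"]],
})
print(validate_workflow(draft))
```

In this toy version, the draft is valid JSON and still fails twice. Problems like these only surface after the whole document has been written.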

Selecting Claude for precise instruction following

To solve the JSON generation problem, the team shifted to a tool-based architecture where Claude adds nodes one at a time, connects them, and configures them through discrete function calls. This played to the model’s strengths and made the process, as van Oosten described it, “much more digestible for the model.”
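
The general pattern might look like the following sketch, which is not n8n’s implementation. The tool names (`add_node`, `connect_nodes`, `set_parameters`), the node types, and the result format are assumptions, and a scripted list of calls stands in for the model’s output.

```python
# Hypothetical node types, for illustration only.
KNOWN_TYPES = {"webhook", "http_request", "send_email"}


class WorkflowBuilder:
    """Holds the workflow under construction; each method is one tool."""

    def __init__(self) -> None:
        self.nodes: dict[str, dict] = {}
        self.connections: list[tuple[str, str]] = []

    def add_node(self, name: str, node_type: str) -> None:
        if node_type not in KNOWN_TYPES:
            raise ValueError(f"unknown node type: {node_type}")
        if name in self.nodes:
            raise ValueError(f"duplicate node: {name}")
        self.nodes[name] = {"type": node_type, "parameters": {}}

    def connect_nodes(self, source: str, target: str) -> None:
        for end in (source, target):
            if end not in self.nodes:
                raise ValueError(f"no such node: {end}")
        self.connections.append((source, target))

    def set_parameters(self, name: str, parameters: dict) -> None:
        if name not in self.nodes:
            raise ValueError(f"no such node: {name}")
        self.nodes[name]["parameters"].update(parameters)


def run_tool_call(builder: WorkflowBuilder, call: dict) -> dict:
    """Run one call and return a result that could be sent back to the model."""
    tools = {
        "add_node": builder.add_node,
        "connect_nodes": builder.connect_nodes,
        "set_parameters": builder.set_parameters,
    }
    tool = tools.get(call["name"])
    if tool is None:
        return {"is_error": True, "content": f"unknown tool: {call['name']}"}
    try:
        tool(**call["input"])
    except (TypeError, ValueError) as exc:
        # Bad arguments or a rejected step become feedback, not a crash.
        return {"is_error": True, "content": str(exc)}
    return {"is_error": False, "content": "ok"}


# Scripted stand-in for model output; the second call links to a missing node.
calls = [
    {"name": "add_node", "input": {"name": "Start", "node_type": "webhook"}},
    {"name": "connect_nodes", "input": {"source": "Start", "target": "Mail"}},
    {"name": "add_node", "input": {"name": "Mail", "node_type": "send_email"}},
    {"name": "connect_nodes", "input": {"source": "Start", "target": "Mail"}},
    {"name": "set_parameters",
     "input": {"name": "Mail", "parameters": {"to": "team@example.com"}}},
]
builder = WorkflowBuilder()
results = [run_tool_call(builder, call) for call in calls]
print(results)
```

In a design like this, each call is small and checked immediately, so a mistake comes back as a specific error the model can correct on its next step.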

The team evaluated multiple models. Claude stood out in particular for instruction following. Other models either over-relied on function calls or ignored them entirely. Claude sat in what the team called a “sweet spot”: consistently following instructions while using tools as intended.

“Latency and quality were really good,” said Oleg Ivaniv, Lead Engineer on the AI Workflow Builder. “Workflows can be a bit of a challenge to understand.”

Claude’s documentation also helped with specifics like prompt caching, and Anthropic’s team reviewed n8n’s implementation to ensure the launch went smoothly from a rate-limiting perspective. The first iteration of the AI Workflow Builder took roughly two months from concept to production.
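
Prompt caching suits a setup where the same tool definitions and instructions are sent on every turn. As a rough sketch, the code below builds a Messages API request body with a `cache_control` marker on the system prompt. The `build_request` helper, the `add_node` tool, the prompt text, and the token limit are assumptions for illustration; how n8n configures caching is not described here.

```python
# Hypothetical tool definition; it stays identical across requests.
TOOLS = [{
    "name": "add_node",
    "description": "Add one node to the workflow being built.",
    "input_schema": {
        "type": "object",
        "properties": {
            "name": {"type": "string"},
            "node_type": {"type": "string"},
        },
        "required": ["name", "node_type"],
    },
}]

# Placeholder text; a real prompt must be long enough to be eligible for caching.
SYSTEM_PROMPT = "You assemble workflows by calling the provided tools."


def build_request(model: str, messages: list[dict]) -> dict:
    """Return a request body whose static prefix is marked for caching."""
    return {
        "model": model,
        "max_tokens": 1024,  # assumed limit for this example
        "tools": TOOLS,
        "system": [{
            "type": "text",
            "text": SYSTEM_PROMPT,
            # Marks the end of the reusable prefix (tools, then system prompt).
            "cache_control": {"type": "ephemeral"},
        }],
        # The conversation changes every turn, so it sits after the marker.
        "messages": messages,
    }


first = build_request("MODEL_ID", [{"role": "user", "content": "Email me form entries"}])
second = build_request("MODEL_ID", [{"role": "user", "content": "Add a filter step"}])
print(first["system"] == second["system"])
```

The design point is ordering: stable content goes first and changing content goes last, so repeated turns can reuse the cached prefix.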

The results: How n8n assembles workflows through conversation

The AI Workflow Builder gives n8n users a familiar chat interface for a task that used to require understanding node types, connection logic, and configuration options. Users describe what they want to automate, and Claude figures out which pieces to assemble and how. Generating the first version of a workflow typically takes three minutes, compared with the 10-30 minutes it usually takes to build one manually.

“Tool calling is top-notch in Claude, as well as its coding capabilities,” van Oosten said. “These are essential to our approach in the AI Workflow Builder.”

The clearest before-and-after is the two-tab experience. Users who previously moved back and forth between n8n and an external LLM now have that conversation inside the product. The AI Workflow Builder has context about what’s actually happening in their workflow, which makes errors more diagnosable and suggestions more relevant. “Claude has enabled us to provide a familiar chat-based interface to go from idea to fully functional workflows,” van Oosten said.

Since launch, the architecture has evolved into a multi-agent system where specialized agents manage different parts of the workflow creation process. The team’s prompts are now heavily tailored to Claude Sonnet 4.5, and early experiments with a code-based approach, where Claude generates code rather than making tool calls, have shown promising results with more capable models.
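
One common way to split such work is a supervisor that routes shared state to specialized agents. The sketch below assumes three roles (discovery, wiring, and configuration) that mirror finding, connecting, and configuring nodes. The roles, names, and routing rules are hypothetical rather than n8n’s design, and plain functions stand in for model calls.

```python
from dataclasses import dataclass, field
from typing import Callable, Optional

# Hypothetical keyword -> node type catalog.
CATALOG = {"form": "form_trigger", "sheet": "append_row", "email": "send_email"}


@dataclass
class BuildState:
    """Shared state that every agent reads and updates."""
    request: str
    nodes: list[str] = field(default_factory=list)
    connections: list[tuple[str, str]] = field(default_factory=list)
    parameters: dict[str, dict] = field(default_factory=dict)


def discovery_agent(state: BuildState) -> None:
    # Stub: keyword matching, in catalog order, in place of a model call.
    text = state.request.lower()
    state.nodes = [node for word, node in CATALOG.items() if word in text]


def wiring_agent(state: BuildState) -> None:
    # Stub: link the nodes in a straight line.
    state.connections = list(zip(state.nodes, state.nodes[1:]))


def config_agent(state: BuildState) -> None:
    # Stub: give each node an empty parameter set to be filled in.
    state.parameters = {node: {} for node in state.nodes}


def next_agent(state: BuildState) -> Optional[Callable[[BuildState], None]]:
    """Supervisor: pick the agent for the first unfinished task, if any."""
    if not state.nodes:
        return discovery_agent
    if len(state.connections) < len(state.nodes) - 1:
        return wiring_agent
    if set(state.parameters) != set(state.nodes):
        return config_agent
    return None


def build(request: str, max_steps: int = 10) -> BuildState:
    state = BuildState(request)
    for _ in range(max_steps):  # the cap prevents an endless loop
        agent = next_agent(state)
        if agent is None:
            break
        agent(state)
    return state


state = build("When a form is submitted, add a row to a sheet and send an email")
print(state.connections)
```

A split like this can keep each agent’s prompt narrow, since each one only needs the instructions and tools for its own task.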

For experienced users, the value is speed. The AI Workflow Builder delivers roughly 80% of a target workflow without manual assembly, so engineers can focus on refinement rather than construction. For first-time users, the value is different. n8n has thousands of templates, but its strength is flexibility, and many users choose the platform for unique use cases that templates don’t cover. The AI Workflow Builder gives them a starting point. “It helps first-time users get over that initial mental hump of ‘I don’t know what I don’t know,’” said Ophir Prusak, from the Product Marketing team.

The same interface also helps users debug: when a workflow breaks, they can describe the problem and get help fixing it, rather than relying purely on documentation or community forums. The team recently saw this play out internally when the AI Workflow Builder assembled a complex workflow for tracking engineering progress. It correctly used multiple form nodes on the first attempt, a result van Oosten attributed to the team’s ongoing work on optimizing prompts for specific node types.
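
In-product debugging can work because the tool, unlike an external chat tab, can attach workflow state to the user’s question. A minimal sketch of that idea follows, assuming hypothetical `workflow` and `execution` structures and a hypothetical `build_debug_prompt` helper; none of these names come from n8n.

```python
import json


def build_debug_prompt(workflow: dict, execution: dict, question: str) -> str:
    """Combine the user's question with the context around the failed node."""
    failed = execution["failed_node"]
    node = next(n for n in workflow["nodes"] if n["name"] == failed)
    # Only nodes that feed directly into the failed node are included.
    upstream = [src for src, dst in workflow["connections"] if dst == failed]
    context = {
        "failed_node": node,
        "error": execution["error"],
        "upstream_output": {n: execution["outputs"].get(n) for n in upstream},
    }
    return f"{question}\n\nWorkflow context:\n{json.dumps(context, indent=2)}"


# Hypothetical data: Mail reads "email", but Form produced "address".
workflow = {
    "nodes": [
        {"name": "Form", "type": "form_trigger", "parameters": {}},
        {"name": "Mail", "type": "send_email", "parameters": {"to_field": "email"}},
    ],
    "connections": [("Form", "Mail")],
}
execution = {
    "failed_node": "Mail",
    "error": "recipient is empty",
    "outputs": {"Form": {"address": "user@example.com"}},
}
prompt = build_debug_prompt(workflow, execution, "Why is my email not sending?")
print(prompt)
```

Here the prompt puts the node’s configuration next to the upstream data, so the field mismatch is visible without any copying and pasting. A production version would also need to redact credentials and personal data.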

Future use cases

Looking ahead, the team is exploring whether building node-by-node or subgraph-by-subgraph, mirroring how experienced users actually construct automations, might offer a tighter feedback loop during the creation process. The current version presents a completed workflow at the end; a more incremental approach could let users shape it as it takes form.
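
The node-by-node idea can be sketched as a loop that pauses for user review after each proposal. The `propose` and `review` callbacks and the node names are hypothetical stand-ins for the model and the user, not a preview of n8n’s plans.

```python
from typing import Callable, Optional


def build_incrementally(
    propose: Callable[[list[str]], Optional[str]],
    review: Callable[[str], str],
    max_nodes: int = 20,
) -> list[str]:
    """Add one node at a time, letting the user adjust each proposal."""
    accepted: list[str] = []
    while len(accepted) < max_nodes:
        proposal = propose(accepted)  # sees the user's earlier choices
        if proposal is None:          # nothing left to add
            break
        accepted.append(review(proposal))
    return accepted


def propose(accepted: list[str]) -> Optional[str]:
    # Hypothetical stub for the model: the third node depends on the second.
    if len(accepted) == 0:
        return "form_trigger"
    if len(accepted) == 1:
        return "send_email"
    if len(accepted) == 2:
        return "log_email" if accepted[-1] == "send_email" else "log_message"
    return None


def review(proposal: str) -> str:
    # Hypothetical stub for the user, who prefers chat over email.
    return "send_chat_message" if proposal == "send_email" else proposal


nodes = build_incrementally(propose, review)
print(nodes)
```

Because each proposal sees the accepted nodes so far, an early correction carries into later steps instead of requiring edits to a finished workflow.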

n8n is continuing to expand the AI Workflow Builder’s capabilities and deepen its work with Claude. The multi-agent architecture opens up new possibilities for handling increasingly complex automation requests, and the team’s experiments with code-based generation suggest further quality improvements ahead.

“The AI Workflow Builder allows us to lower the bar to entry for users to start building with n8n,” van Oosten said, “but also allows more technical users to iterate faster on their ideas.”

“Tool calling is top-notch in Claude, as well as its coding capabilities.”
JP van Oosten, AI Engineering Manager, n8n