Case study | Claude

National Domestic Workers Alliance helps domestic workers advocate for better pay with Claude

Industry: Beneficial Deployments
Company size: Small
Product: Claude for Nonprofits
Location: North America

93% of beta testers took action on Ask Aya’s advice

25% of beta testers negotiated a pay increase

Founded 19 years ago, the National Domestic Workers Alliance (NDWA) works for the respect, recognition, and rights of nannies, house cleaners, and home care workers. The organization has built a community of roughly 400,000 workers within a workforce the Economic Policy Institute estimates at 2.2 million people, most of them women and many of them immigrants. Ask Aya, its AI support tool built on Claude, helps bring the collective wisdom of that movement to a worker facing a hard workplace moment alone.

With Claude, the National Domestic Workers Alliance equipped domestic workers to:

  • Act on real-time guidance: 93% of beta testers applied Ask Aya’s advice
  • Negotiate higher pay: 25% secured a pay increase during the beta
  • Feel more in control: 61% reported more influence over their pay
  • Approach conflict prepared: 50% felt more ready to resolve disputes with employers
  • Get help in English or Spanish, at any hour
  • Reach a trusted human expert for high-stakes questions through a built-in handoff

The challenge

Advocating alone, behind closed doors

A domestic worker is usually the only worker in their workplace. There is no HR department, no manager to escalate to, and no coworkers to compare notes with. “You’re really on your own to negotiate,” said Ai-jen Poo, president and co-founder of the National Domestic Workers Alliance. For decades, domestic work sat outside many of the basic labor protections most workers take for granted, like minimum wage and social security. Some of this has changed, but enforcing those protections, or negotiating for anything beyond the legal minimum, still falls to each individual worker.

The stakes are high and personal. “Every time you’re asking for something, you are risking potentially losing your job,” Poo said, describing a “wild west” with no clear work agreements and little job security. The cost is paid quietly: workers go in sick rather than ask for paid time off, or miss a child’s school event rather than risk the conversation. NDWA had spent decades building a response to this: know-your-rights trainings, sample contracts, one-on-one guidance. But that collective wisdom can’t always reach a worker at the moment they need it most, alone and unsure, often late at night.

Q&A: National Domestic Workers Alliance

Read the interview with co-founder Ai-jen Poo to see how they use Claude for Nonprofits.

The solution

An AI platform chosen by workers

Chief Strategy and Impact Officer Alistair Stephenson says that Ask Aya “turns the collective wisdom of thousands of domestic workers into something a worker can access and hold in her hand.” Getting there started not with technology but with the workers. NDWA asked 1,000 of them what problem to solve, and whether AI should be involved at all. “We weren’t even sure it was going to be AI in the beginning,” Poo said. In 2024, members of the organization’s home care council traveled to San Francisco to meet with technology companies, then brought their findings back to a national assembly that ratified a set of core principles. “One principle was simply: AI must enhance and not degrade the quality of work,” Stephenson said. “Human-centered care must be at the heart of everything.” The principles also required that the tool protect worker privacy, stay opt-in, and remain worker-governed.

Worker governance runs through the whole organization. NDWA has elected leadership councils for its three main sectors (nannies, cleaners, and home care workers), plus an AI working group that meets with the product team monthly to weigh in on design decisions and content accuracy. The team stresses that the councils are not a feedback afterthought. “My bosses are all domestic workers, and elected from our affiliates,” Poo said. “If they say no AI, it’s no AI.” Workers chose the name and the logo and helped design and vet the product through the same board and council structures NDWA uses for its policy work. Stephenson has a name for the approach: “Dignity-driven AI is the type of AI that serves the people most affected by technology, and where those people aren’t treated as an afterthought or a focus group.”

Why Claude: An emphasis on privacy

Anthropic’s public emphasis on safety, Stephenson said, was “our entryway into the conversation.” From there, the deciding factor was privacy. For a workforce that includes vulnerable communities, the security of user data was the first thing the team evaluated in choosing a model.

NDWA used Claude to create privacy-conscious features when designing Ask Aya. The privacy work included a zero-data-retention agreement with Anthropic and NDWA-built systems that anonymize and aggregate conversations, allowing the organization to track themes while respecting its users’ privacy. For Poo, the tradeoff was obvious. Worker organizations are “one of the last institutions that working people actually do trust,” she said, “and so it’s worth not having that data, because it’s worth more than anything.”
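
One way to track themes without keeping conversations is to reduce each one to a set of theme labels, store only the totals, and hide any theme too rare to report safely. The minimal sketch below assumes keyword tagging and a minimum-count cutoff; the theme names, keywords, cutoff, and function names are all hypothetical and are not a description of NDWA’s systems.

```python
from collections import Counter

# Hypothetical themes and keywords (English and Spanish), for illustration only.
THEME_KEYWORDS = {
    "pay": ("raise", "pay", "aumento", "sueldo"),
    "time_off": ("time off", "day off", "sick", "día libre"),
    "conflict": ("argument", "dispute", "conflicto"),
}
MIN_COUNT = 3  # Assumed cutoff: rarer themes are left out of the report.


def tag_themes(text):
    """Return the set of themes whose keywords appear in the text."""
    lowered = text.lower()
    return {
        theme
        for theme, words in THEME_KEYWORDS.items()
        if any(word in lowered for word in words)
    }


def aggregate(conversations, min_count=MIN_COUNT):
    """Count conversations per theme; the result holds no text or identifiers."""
    counts = Counter()
    for text in conversations:
        counts.update(tag_themes(text))  # At most one count per theme per conversation.
    return {theme: n for theme, n in counts.items() if n >= min_count}


# Made-up sample messages.
sample = [
    "How do I ask for a raise?",
    "Quiero pedir un aumento",
    "My pay is late again",
    "I need a day off for my daughter's birthday",
]
print(aggregate(sample))  # {'pay': 3}
```

The single time-off message is suppressed because a count of one could point back to a specific worker.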

Beyond privacy, the team evaluated each candidate model provider continuously for accuracy, for a tone that sounds like NDWA’s own organizers, and for cultural fluency across English and Spanish. Ask Aya routes queries, evaluations, and monitoring across Claude Opus, Sonnet, and Haiku depending on the complexity of the question, keeping the architecture model-agnostic while managing cost.
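
Routing by complexity can be sketched as a scoring step in front of a table of interchangeable models. This is a minimal illustration, assuming a simple length-and-keyword heuristic; the tier names, terms, threshold, and stub models are hypothetical, and no real API is called.

```python
from typing import Callable, Dict

# Any function that maps a query to a reply can serve as a model.
Model = Callable[[str], str]

TIERS = ("small", "medium", "large")  # Hypothetical tiers, cheapest first.
COMPLEX_TERMS = ("contract", "overtime", "contrato", "horas extra")  # Assumed.
LONG_QUERY_WORDS = 20  # Assumed threshold.


def pick_tier(query: str) -> str:
    """Add one point for a long query and one for a complex term."""
    score = 0
    if len(query.split()) > LONG_QUERY_WORDS:
        score += 1
    if any(term in query.lower() for term in COMPLEX_TERMS):
        score += 1
    return TIERS[score]


def route(query: str, models: Dict[str, Model]) -> str:
    """Send the query to whichever model is registered for its tier."""
    return models[pick_tier(query)](query)


# Stubs that stand in for real model calls and only report their own name.
models: Dict[str, Model] = {
    "small": lambda query: "haiku",
    "medium": lambda query: "sonnet",
    "large": lambda query: "opus",
}

print(route("How do I ask for a day off?", models))    # haiku
print(route("Is overtime in my contract?", models))    # sonnet
```

Because the router knows only tier names, changing a model or provider means replacing one entry in the table, and simple questions never reach the most expensive tier.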

The hardest evaluation work concerns the tool’s behavior in high-stakes moments. The NDWA team built guardrails so Ask Aya does not stray into the unauthorized practice of law or sensitive immigration questions, referring workers instead to attorneys, local affiliates, or NDWA’s fully staffed worker experience team. “Ask Aya knows the nuances of these cases,” said Laura Liibbe, NDWA’s Senior Director of Product. “We are legitimately getting in contact with people based on those referrals.” A tool like this can look simple, she said, but “building a durable digital product that’s embedded in an organization, connected to the rest of the human-centered ecosystem, and verifiably providing accurate and helpful information is much harder.”
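
One way to sketch such a handoff is a check that runs before the model answers. The sketch below uses whole-word matching; the trigger words and the function names are the example's own, not Ask Aya's.

```python
import re
from typing import Callable, Optional

# Sample rules, checked in order: (trigger words, who to refer to).
REFERRAL_RULES = [
    ({"immigration", "visa", "deportation", "inmigración", "deportación"},
     "an attorney, a local affiliate, or the worker experience team"),
    ({"sue", "lawsuit", "court", "demanda", "demandar"},
     "an attorney, a local affiliate, or the worker experience team"),
]


def find_referral(query: str) -> Optional[str]:
    """Return the first matching referral, or None if no rule applies."""
    # Whole words only, so "issue" and "sueldo" do not match "sue".
    words = set(re.findall(r"\w+", query.lower()))
    for triggers, destination in REFERRAL_RULES:
        if words & triggers:
            return destination
    return None


def respond(query: str, model: Callable[[str], str]) -> str:
    """Refer high-stakes questions to a person; otherwise call the model."""
    destination = find_referral(query)
    if destination is not None:
        return f"Let's connect you with {destination}."
    return model(query)


def stub_model(query: str) -> str:
    """Placeholder for a real model call."""
    return "Here is a draft message."


print(respond("Can I sue my employer?", stub_model))
# Let's connect you with an attorney, a local affiliate, or the worker experience team.
print(respond("Help me ask for a raise", stub_model))
# Here is a draft message.
```

A word list like this misses any phrasing it did not anticipate.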

“Almost half of our beta testers came into testing very skeptical of AI, and 50% left feeling more comfortable using Ask Aya than any other chatbot.”
Laura Liibbe, Senior Director of Product, National Domestic Workers Alliance

The outcome

Negotiated raises and confident requests

In a beta with 35 English- and Spanish-speaking domestic workers, 93% applied the advice Ask Aya gave them and 25% negotiated an increase in their pay. In addition, 61% said they felt more influence over their pay, and 50% felt more prepared to resolve conflicts with an employer. Workers come to Ask Aya with concrete questions: how to request time off for a daughter’s birthday, how to draft a raise request, or how to write a message to an employer in English when their first language is Spanish.

Trust shows up in the numbers too. “Almost half of our beta testers came into testing very skeptical of AI,” Liibbe said, “and 50% left feeling more comfortable using Ask Aya than any other chatbot. Out of the participants who expressed low trust in AI, 93% took concrete workplace action after using Ask Aya.” Ask Aya launched in March 2026 and now has about 2,200 users, with a larger rollout planned. NDWA’s goal is for Ask Aya to reach 10% of the 2.2 million domestic workers, or about 220,000 people.

For NDWA, Ask Aya is a door into something larger than any single negotiation. “There is a level of empowerment that can be achieved individually and supported by technology,” Poo said. “But there is a different level of impact that can be achieved in community.” According to Poo, “that is the promise of dignity-driven AI: technology built with workers, governed by workers, and connected to the trusted support systems that help some of the most vulnerable workers in our economy build dignity, security, and voice.”

“That is the promise of dignity-driven AI: technology built with workers, governed by workers, and connected to the trusted support systems that help some of the most vulnerable workers.”
Ai-jen Poo, Co-founder and President, National Domestic Workers Alliance