Q&A | Claude

Building dignity-driven AI: A conversation with the National Domestic Workers Alliance

Industry: Beneficial Deployments
Company size: Small
Location: North America

93% of beta testers acted on Ask Aya's advice, and 25% negotiated increases in compensation
Worker-governed by design: Elected councils of nannies, cleaners, and home care workers shape product decisions monthly

Case Study

National Domestic Workers Alliance helps domestic workers advocate for better pay with Claude

The National Domestic Workers Alliance (NDWA) represents nannies, house cleaners, and home care workers, a workforce of an estimated 2.2 million people who often work in isolation, with no HR department and few of the protections other workers take for granted. To bring decades of organizing and rights knowledge to workers at the moment they need it, NDWA built Ask Aya, an AI support tool built on Claude and governed by the workers it serves. Anthropic spoke with Co-founder and President Ai-jen Poo, Chief Strategy and Impact Officer Alistair Stephenson, and Senior Director of Product Laura Liibbe about worker governance, designing for privacy, and what NDWA calls dignity-driven AI.

Anthropic: Domestic work is often described as invisible. What makes this workforce so hard to reach, and what is Ask Aya built to do for them?

Ai-jen Poo, National Domestic Workers Alliance: Our organization was founded to uplift the dignity and value of the workforce that works inside our homes, providing caregiving and cleaning as nannies, house cleaners, and home care workers. It's the work that makes all other work possible, and it's also some of the most undervalued and insecure work in our entire economy. You could go into any neighborhood and not know which homes are also workplaces. There's no list, no registry. So much happens behind closed doors in isolation, and nobody knows you're working there except you and your boss. That level of invisibility really defines the workforce, and it defines the challenge of improving working conditions and organizing, which is why technology has been such a powerful tool for us. Against the backdrop of crushing care worker shortages across the United States, good-quality jobs really matter.

Alistair Stephenson, National Domestic Workers Alliance: Ask Aya is NDWA's AI support system, built by and for domestic workers. It exists to help a nanny, a cleaner, or a home care worker navigate a hard workplace moment and self-advocate when they are alone, unsure, or afraid to ask someone else.

AI raises real risks for a community already worried about surveillance. How did you decide it was the right tool rather than the wrong one?

Stephenson: We gathered a cohort of members from our home care council and visited San Francisco nearly two years ago to meet with technology leaders. We came prepared with questions about the intersection of AI and domestic work. What are the opportunities? What are the harms? We went through a robust process of research, worker organizing, and governance just to get to the question, let alone presuppose AI as some kind of silver bullet. What came out of it was a set of core principles we ratified at our national assembly: AI must enhance and not degrade the quality of work; human-centered care has to stay at the heart of everything. It must protect worker privacy, it has to be opt-in, and it has to be worker-governed.

"My bosses are all domestic workers, elected from our affiliates. If they say no AI, it's no AI. "
Ai-jen Poo
Co-founder and President, National Domestic Workers Alliance

You say Ask Aya is worker-governed. What does that look like day to day?

Stephenson: We have leadership across each of the three main sectors that make up the domestic workforce: a council for nannies, a council for cleaners, and a council for home care workers, each made up of elected representatives from our workers across the country. All of them participate in an AI working group. Those leadership spaces are incredibly alive. It's not a feedback afterthought, and it's not a group we send the PDF off to. They're baked into our working cycles to create an AI product that supports their needs. 

Poo: My bosses are all domestic workers, elected from our affiliates. If they say no AI, it's no AI. The council members are elected from our membership, so you actually have to run to represent the broader group of workers. And our board of directors is also elected from our membership. We went through a discovery process with a thousand workers to hone in on the problem we wanted to solve. We weren't even sure our solution was going to even be AI in the beginning. Workers helped shape the questions we tested, picked the logo and name, and trained the AI from the beginning. 

Privacy was your first design constraint. Walk us through the choices, and the tradeoffs.

Laura Liibbe, National Domestic Workers Alliance: Once our governance said yes to exploring AI, we first explored the privacy and security of user data. We have a zero data retention policy with Anthropic. As an organization, we delete user conversation data after seven days. We also practice data minimization, so we're not collecting information like legal status that we don't need, and we built admin role limitations into the foundation of our platform for Ask Aya. As a nonprofit, losing that data after seven days can be significant for any kind of impact analysis. We've had to get creative by anonymizing and aggregating conversations, as well as doing weekly monitoring to pull out themes and key impact indicators. But it's worth it to protect workers’ data.

Poo: A big problem in our country right now is trust: trust of institutions, of government, of politics. Worker organizations like ours are one of the last institutions that working people actually do trust, and that trust is everything to us. So it's worth not having that data, because that trust is worth more than anything.
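
The pattern Liibbe describes, keeping aggregate themes while deleting raw conversations after seven days, can be sketched roughly as follows. Only the seven-day window comes from the interview. The record fields, function names, sample data, and the minimum group size of three are hypothetical, and this is a minimal illustration rather than NDWA's system.

```python
from collections import defaultdict
from dataclasses import dataclass
from datetime import datetime, timedelta, timezone

RETENTION = timedelta(days=7)  # Window stated in the interview.
MIN_USERS = 3  # Hypothetical: hide themes raised by fewer distinct users.


@dataclass
class Conversation:
    """Hypothetical record; it has no field for legal status (data minimization)."""
    user_id: str
    created_at: datetime
    themes: frozenset


def summarize_themes(conversations):
    """Return theme -> distinct user count, with no user IDs in the result."""
    users_by_theme = defaultdict(set)
    for conv in conversations:
        for theme in conv.themes:
            users_by_theme[theme].add(conv.user_id)
    # Drop small groups, which are easier to trace back to one person.
    return {
        theme: len(users)
        for theme, users in users_by_theme.items()
        if len(users) >= MIN_USERS
    }


def purge_expired(conversations, now):
    """Keep only conversations younger than the retention window."""
    return [c for c in conversations if now - c.created_at < RETENTION]


# Hypothetical sample data.
now = datetime(2025, 1, 15, tzinfo=timezone.utc)
store = [
    Conversation("a", now - timedelta(days=7), frozenset({"pay"})),
    Conversation("b", now - timedelta(days=2), frozenset({"pay", "hours"})),
    Conversation("c", now - timedelta(days=1), frozenset({"pay"})),
]

summary = summarize_themes(store)  # Aggregate first, while raw data exists.
store = purge_expired(store, now)  # Then discard expired raw records.
print(summary)     # {'pay': 3}
print(len(store))  # 2
```

The order matters: any theme not counted before the purge cannot be recovered later, which is the tradeoff for impact analysis that Liibbe describes.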

You've coined a phrase for your approach, "dignity-driven AI." What do you mean by it?

Stephenson: For us, dignity-driven AI starts with a different question: not "What can this technology automate?" but "Whose life and work can this improve, and who gets to decide?"

Domestic work and care work are not usually the first jobs people think about when they talk about AI disruption. But they should be. Care is one of the fastest-growing and most essential sectors of our economy, and it depends on the human relationships, trust, judgment, and dignity that AI cannot replace. So dignity-driven AI means using technology to strengthen workers, support human connection, expand worker voice, and improve the quality of work.

That is why worker governance is central to Ask Aya. Workers help set the red lines, test the responses, shape the tone, and decide whether the tool is useful in the real moments they face on the job. This is part of a bigger question about the social contract in the AI era: whether technology will concentrate power and devalue human labor, or help us build more dignity, security, and voice into the jobs of the future. Ask Aya is our answer: AI that helps a worker feel more prepared, less alone, and more connected to a broader community that has her back.

How does Ask Aya handle questions that shouldn't be answered by AI at all?

Liibbe: This is where guardrails come in, and it's one of the biggest topics we discuss with our council from the product side: what can we address with really solid information, and where does it need to be a human? For example, we make sure Ask Aya isn't giving significant input when someone might need an attorney. On immigration, we've carefully guard-railed what Ask Aya answers and instead refer people to human entities we trust. We have a fully staffed worker experience team. So when someone reaches a point in a high-stakes situation, Ask Aya can say in the chat, ‘this is a referral, but also contact our team for 1:1 help.’ We connect with the individuals based on those referrals.
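
One way to picture this kind of guardrail is as a routing step that runs before the model answers. The sketch below assumes an earlier step has already labeled each message with a topic. The topic names, referral wording, and the `plan_response` helper are all hypothetical; the interview does not describe how Ask Aya implements its guardrails.

```python
from dataclasses import dataclass
from typing import Optional

# Hypothetical: topics the model is allowed to answer directly.
ANSWERABLE = {"pay", "hours", "hard_conversation"}

# Hypothetical: high-stakes topics mapped to a human resource.
REFERRALS = {
    "immigration": "a trusted immigration organization",
    "legal": "an attorney",
}


@dataclass
class Plan:
    use_model: bool          # Whether the model drafts the answer.
    message: Optional[str]   # Fixed referral text, if any.
    staff_follow_up: bool    # Whether the human team should follow up.


def plan_response(topic: str) -> Plan:
    """Decide whether a message goes to the model or to people."""
    if topic in ANSWERABLE:
        return Plan(use_model=True, message=None, staff_follow_up=False)
    if topic in REFERRALS:
        text = (f"Please reach out to {REFERRALS[topic]}, "
                "and also contact our team for 1:1 help.")
    else:
        # Unrecognized topics go to staff instead of the model.
        text = "Please contact our team for 1:1 help."
    return Plan(use_model=False, message=text, staff_follow_up=True)


print(plan_response("pay").use_model)          # True
print(plan_response("immigration").use_model)  # False
```

Using an allowlist of answerable topics means that anything the labeling step does not recognize falls back to a person, a cautious default when a wrong answer could cause harm.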

You talk with a lot of nonprofits deploying AI. What do they underestimate?

Liibbe: It can look easy to scale this kind of impact work, like you just use AI to solve the problem. But building a durable digital product that's embedded in an organization, connected to the rest of a human-centered ecosystem, and verifiably providing accurate and helpful information is much harder. It's a deep process that involves human capacity, subject matter expertise, trust, and building in real internal processes. There's so much work to make it verifiably trustworthy. Evaluating your AI platform’s quality is so important. It can feel like an afterthought, and it needs to be central.

"On immigration, we've carefully guard-railed what Ask Aya answers and instead refer people to human entities we trust."
Laura Liibbe
Senior Director of Product, National Domestic Workers Alliance

What's next for Ask Aya?

Stephenson: Our immediate focus is growing toward our goal of bringing 10% of the 2.2 million domestic workers in the U.S. into Ask Aya in the next 36 months.

We are exploring a broader set of features that directly benefit care workers in the day-to-day reality of their work, including tools for documenting hours, understanding pay, preparing for hard conversations, contracts, benefits navigation, career growth, and on-the-job decision support. Done safely and responsibly, Ask Aya can also help us understand the patterns workers are facing across the economy in ways that strengthen our campaigns, policy work, and standards-setting without compromising individual worker privacy. The future of Ask Aya is both individual and collective: helping one worker in one hard moment, and helping the workforce as a whole build more power. 

Looking beyond domestic workers, Ask Aya is increasingly being recognized as a pilot for what's possible when AI is built to serve working people. We are already being approached by other industries and workforce communities asking us to help replicate this model for their workers. 
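
For a rough sense of scale, the growth goal Stephenson names can be worked out from the figures in the interview. The monthly number is only an illustration: it assumes steady growth from a starting point of zero users, which the interview does not specify.

```latex
% Assumption: linear growth from zero users (illustrative only)
0.10 \times 2{,}200{,}000 = 220{,}000 \text{ workers},
\qquad
\frac{220{,}000}{36 \text{ months}} \approx 6{,}100 \text{ workers per month}
```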

You talk about wanting to help workers beyond negotiating. What's the bigger goal?

Poo: There's a different level of impact that can be achieved in community. Being connected to a collective voice for your workforce leads to a different outcome for you individually and for the whole workforce than what you can negotiate on your own. Anybody can get information. It's about what that information leads you to, and what we're trying to lead people to is each other.
