Q & A | Claude Platform

A conversation with Puneet Mehta and Justin Wexler about how Netomi is enabling the agentic web with Claude

Industry: Software
Company size: Medium
Product: Claude Platform
Location: North America

Sub-second adaptation of the digital experience to each customer’s activity as they browse

Less than 10% of the cost to adapt a full website in real time, compared with running every interaction through a frontier model live

Netomi builds the AI that large enterprises use to help their customers online. For years that meant the chat assistant on an airline’s or a retailer’s website, which reaches only a small share of the people who visit. With ADX Studio, its new Agentic Digital Experience product, Netomi enables the whole site to adapt to each customer as they browse while staying inside the brand’s policies. Claude powers Cortex, the interface digital teams use to set their objectives, and enables it to reason through much of each brand’s context in advance, which is what makes this practical at the scale of the web.

We spoke with Puneet Mehta, Founder and CEO of Netomi, and Justin Wexler, President of Netomi, about why the chat window falls short, how Netomi made frontier reasoning fast and affordable enough to run across a whole website, and what changes for the teams that run a brand’s digital experience.

Let’s start with the basics. What does Netomi do, and how has that changed?

Puneet Mehta: Our ambition is to make a brand’s entire digital presence intelligent. A global enterprise knows a great deal about its customers and its business, yet most websites are still built around pages and journeys that someone decided long before the customer arrived.

We’ve spent years bringing customer-facing AI into some of the world’s largest enterprises, and conversation was the first place customers met it. Our recent technical breakthroughs make it possible for frontier reasoning to run continuously across the whole digital experience, at the speed and scale of the web. We call this new category Agentic Digital Experience, or ADX. With ADX Studio, the enterprise sets the direction, and the experience takes shape around each customer as they explore.

Before we get into how it works, why did you build on Claude, and which models are you using?

Puneet Mehta: When a brand’s digital experience can reason, the way its teams manage it has to change. They can’t design every variation in advance, and they also can’t give frontier AI unlimited discretion over a global brand. So we built Cortex, the Claude-powered interface in ADX Studio.

In Cortex, teams describe their business objectives in natural language, and Claude reasons through them against the brand’s products, policies, and competing priorities. Teams can then simulate how the experience would unfold for customers in different circumstances before anything goes live.

That takes sophisticated reasoning, which is why we chose Claude. We evaluated five frontier models in Cortex, and Claude Fable 5.2 came out ahead on the measures we care about most, which are reliability, accuracy, safety, and quality. Claude Opus 5.5 also performed strongly, with attractive speed and economics compared with our existing models. We’re working toward making Fable the default for Cortex’s most demanding reasoning.

Can you make that concrete? What does a digital team actually do in Cortex?

Justin Wexler: Imagine a retailer that wants more repeat purchases without driving up returns or hurting customer satisfaction. Those goals can pull against each other. In Cortex, the team describes its priorities in natural language, and Claude reasons through the trade-offs using everything we know about the brand’s products, policies, and customers.

A returning customer might see an easy way to reorder something they buy regularly, while someone who just bought that product wouldn’t be prompted to buy it again. As the visit unfolds, ADX uses multi-objective optimization to balance the chance of an immediate purchase against its effect on returns, customer satisfaction, and the longer-term relationship.
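To make the trade-off concrete, here is a minimal sketch of one common form of multi-objective optimization, a weighted sum of the objectives. The interview doesn’t say which method ADX uses, so the technique is a stand-in, and the names (`Action`, `score`, `choose`), weights, and predicted effects are all hypothetical.

```python
from dataclasses import dataclass


@dataclass(frozen=True)
class Action:
    """A candidate adaptation with hypothetical predicted effects."""
    name: str
    purchase: float      # chance of an immediate purchase
    returns: float       # chance the purchase is returned
    satisfaction: float  # expected change in customer satisfaction
    relationship: float  # expected change in the longer-term relationship


# Assumed weights: returns count against an action, the rest count for it.
WEIGHTS = {"purchase": 1.0, "returns": -1.5, "satisfaction": 0.5, "relationship": 1.0}


def score(action, weights=WEIGHTS):
    """Collapse the objectives into one number with a weighted sum."""
    return sum(w * getattr(action, objective) for objective, w in weights.items())


def choose(actions, weights=WEIGHTS):
    """Pick the action with the highest weighted score."""
    return max(actions, key=lambda a: score(a, weights))


# Made-up values, for illustration only.
candidates = [
    Action("aggressive_upsell", purchase=0.6, returns=0.3, satisfaction=-0.2, relationship=-0.1),
    Action("easy_reorder", purchase=0.4, returns=0.05, satisfaction=0.3, relationship=0.3),
]

print(choose(candidates, {"purchase": 1.0}).name)  # aggressive_upsell
print(choose(candidates).name)                     # easy_reorder
```

Optimizing for the purchase alone picks the upsell. Once returns, satisfaction, and the relationship carry weight, the reorder prompt wins.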

In our Experience Simulator, teams can watch how ADX responds to synthetic customers with different histories, goals, and circumstances. They refine their objectives and policies before deployment, then measure the live experience against them. The team directs the outcomes it cares about without having to script every possible customer journey.
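The simulate-then-refine loop can be sketched as running a candidate policy over synthetic customers and flagging responses that break a rule. This is an illustration of the idea rather than the Experience Simulator itself: the customer fields, both policies, the day thresholds, and the function names are assumptions.

```python
from dataclasses import dataclass


@dataclass(frozen=True)
class SyntheticCustomer:
    """Hypothetical profile describing one customer's history with a product."""
    name: str
    times_bought: int
    days_since_last: int


def draft_policy(c):
    # Prompts every frequent buyer, regardless of how recently they bought.
    return "show_reorder" if c.times_bought >= 3 else "show_default"


def refined_policy(c):
    # Adds an assumed 21-day wait before prompting again.
    due = c.times_bought >= 3 and c.days_since_last >= 21
    return "show_reorder" if due else "show_default"


def violations(policy, customers):
    """Names of customers prompted to reorder within an assumed 7-day window."""
    return [c.name for c in customers
            if policy(c) == "show_reorder" and c.days_since_last < 7]


customers = [
    SyntheticCustomer("regular_due", times_bought=5, days_since_last=30),
    SyntheticCustomer("just_bought", times_bought=5, days_since_last=2),
    SyntheticCustomer("occasional", times_bought=1, days_since_last=90),
]

print(violations(draft_policy, customers))    # ['just_bought']
print(violations(refined_policy, customers))  # []
```

The check describes an outcome the team cares about, so the same test can be reused against any later version of the policy.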

You’ve spent years building chat assistants. What’s wrong with the chat window?

Justin Wexler: Most of the industry has pointed frontier intelligence at the chatbot. You can call it a concierge or an AI agent, but it’s still a small part of the digital experience. A traveler can spend twenty minutes comparing flights, connections, and seats, then open a chatbot and get asked, “How can I help?” They’ve been showing the airline what matters to them the whole time, and the chatbot starts the conversation as though none of that happened.

That’s the limit of turn-based AI. It waits for a question and tries to complete a task, but a digital experience is a scene that keeps changing, with many signals and decisions happening at once. Our stream-based agentic system follows the experience as it unfolds and adapts it in real time. Turn-based AI is task-oriented. Stream-based AI is scene-aware.
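A toy comparison may help show the difference. Both functions in this sketch receive the same visit, but only one keeps track of it. The event format, the rule that highlights a flight on its second view, and the function names are hypothetical.

```python
from collections import Counter

# Hypothetical visit: three page views, then a typed question.
visit = [
    ("view", "flight A"),
    ("view", "flight B"),
    ("view", "flight A"),
    ("ask", "Which one is better?"),
]


def turn_based(events):
    """Acts only on a question, and starts with no browsing context."""
    for kind, value in events:
        if kind == "ask":
            yield ("reply", value, {})


def stream_based(events):
    """Updates state on every event and can act before any question arrives."""
    views = Counter()
    for kind, value in events:
        if kind == "view":
            views[value] += 1
            if views[value] == 2:  # assumed sign of interest
                yield ("highlight", value)
        elif kind == "ask":
            yield ("reply", value, dict(views))  # reply carries the visit so far


print(list(turn_based(visit)))
print(list(stream_based(visit)))
```

The stream-based version highlights flight A before the traveler types anything, and its reply starts from what was already viewed.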

We work with the two largest airlines in the world. For one of them, we handle about 6.4 million chat visits a year, compared with more than 2.2 billion visits across its digital experiences. Why limit frontier intelligence to a corner of the website when it could shape the whole experience?
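As a rough check on those figures, assuming both counts cover the same year and define a visit in comparable ways:

$$
\frac{6.4 \times 10^{6}}{2.2 \times 10^{9}} \approx 0.0029 = 0.29\%
$$

Since the total is more than 2.2 billion, chat accounts for roughly 3 in every 1,000 visits at most.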

If the customer isn’t typing anything, how does the site know what they need?

Puneet Mehta: Customers show a lot about what they’re trying to do without typing a word. We draw on three sources of context, which are what’s happening in the world, what the brand already knows about the customer, and how they behave during the visit. Is a traveler comparing the same two itineraries again and again? Are they spending more time on seat availability than on ticket prices? Those signals tell us something about what matters to them.

Working within each brand’s privacy and consent policies, we bring those signals together and keep refining our picture of the customer’s circumstances as the visit goes on.
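One plausible way to keep refining that picture is a Bayesian update over possible intents, skipping any signal whose source isn’t covered by consent. This is a sketch under that assumption, not a description of Netomi’s method. The intents, signal names, source tags, and likelihood values are invented for illustration, and signals are treated as independent given the intent.

```python
# Hypothetical P(signal | intent) values.
LIKELIHOOD = {
    "viewed_seat_map": {"comfort": 0.6, "price": 0.2},
    "past_budget_fares": {"comfort": 0.2, "price": 0.6},
}


def update(belief, signal):
    """One Bayes step: weight each intent by the likelihood, then normalize."""
    weighted = {intent: p * LIKELIHOOD[signal][intent] for intent, p in belief.items()}
    total = sum(weighted.values())
    return {intent: w / total for intent, w in weighted.items()}


def refine(prior, events, allowed_sources):
    """Fold in each (source, signal) pair, ignoring sources that aren't allowed."""
    belief = dict(prior)
    for source, signal in events:
        if source in allowed_sources:
            belief = update(belief, signal)
    return belief


prior = {"comfort": 0.5, "price": 0.5}
events = [
    ("session", "viewed_seat_map"),    # behavior during the visit
    ("profile", "past_budget_fares"),  # what the brand already knows
    ("session", "viewed_seat_map"),
]

print(round(refine(prior, events, {"session"})["comfort"], 2))             # 0.9
print(round(refine(prior, events, {"session", "profile"})["comfort"], 2))  # 0.75
```

Filtering before the update means a signal from a disallowed source never influences the estimate.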

When something is genuinely ambiguous, the AI can ask a quick question right there in the experience. Conversation is very powerful in those moments. It just shouldn’t require the customer to leave the experience and explain everything from scratch.
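“Genuinely ambiguous” could be approximated as the two most likely intents being too close to call. The following minimal sketch assumes that definition; the `next_step` name and the 0.2 margin are hypothetical.

```python
def next_step(belief, margin=0.2):
    """Adapt when one intent clearly leads; otherwise ask a short question.

    `belief` maps at least two intents to probabilities.
    The default margin is an assumed value.
    """
    ranked = sorted(belief.items(), key=lambda item: item[1], reverse=True)
    (top, p_top), (second, p_second) = ranked[:2]
    if p_top - p_second >= margin:
        return ("adapt", top)
    return ("ask", f"Which matters more for this trip: {top} or {second}?")


print(next_step({"seat comfort": 0.8, "price": 0.2}))
print(next_step({"seat comfort": 0.55, "price": 0.45}))
```

The question names only the two leading options, so the customer can answer in a single step without restating the context.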

“Much of what a model needs to understand about a brand stays the same from one customer to the next, so why reason through it billions of times?”
Puneet Mehta, Founder and CEO, Netomi

Why not just run a frontier model on every page view?

Puneet Mehta: Because the latency and economics of frontier models weren’t designed for continuous reasoning at the speed and scale of the web. We’re bringing ADX to one of the largest banks in the world, and its website alone receives more than 10 billion visits a year. Every visit produces a steady stream of signals as customers explore and compare options. To keep the experience fast and efficient at that scale, we optimized when and how a frontier model reasons, so it isn’t working through the bank’s entire business context every time something changes.

That meant rethinking the architecture, and three new technologies work together.

The first is our stream-based agentic runtime, which keeps interpreting the scene, including what the customer is doing, which elements are on screen, and how they relate to one another. That lets it adapt content, offers, and layout together as circumstances change.
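A simplified sketch of such a loop might hold a scene, update it on each event, and emit content, offer, and layout as one plan. The `Scene` fields, event types, element names, and the hand-written rule in `plan` are all assumptions standing in for whatever the real runtime does.

```python
from dataclasses import dataclass, field

# Hypothetical relationship: the seat map describes the itinerary card.
RELATED = {("seat_map", "itinerary_card")}
DEFAULT = {"content": "overview", "offer": None, "layout": "list"}


@dataclass
class Scene:
    activity: str = "browsing"
    on_screen: set = field(default_factory=set)

    def apply(self, kind, value):
        """Fold one event into the scene."""
        if kind == "shown":
            self.on_screen.add(value)
        elif kind == "hidden":
            self.on_screen.discard(value)
        elif kind == "activity":
            self.activity = value


def plan(scene):
    """Decide content, offer, and layout together from the whole scene."""
    visible_pairs = {pair for pair in RELATED if set(pair) <= scene.on_screen}
    if scene.activity == "comparing_seats" and ("seat_map", "itinerary_card") in visible_pairs:
        return {"content": "legroom_details", "offer": "seat_upgrade", "layout": "side_by_side"}
    return DEFAULT


def run(events):
    """Yield a new plan only when the scene change alters the decision."""
    scene = Scene()
    last = plan(scene)
    for kind, value in events:
        scene.apply(kind, value)
        current = plan(scene)
        if current != last:
            yield current
            last = current


events = [("shown", "itinerary_card"), ("shown", "seat_map"),
          ("activity", "comparing_seats"), ("hidden", "seat_map")]
for adaptation in run(events):
    print(adaptation)
```

Returning the three fields as one plan keeps them consistent: the upgrade offer disappears in the same step as the layout that framed it.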

The second is our digital world model, a structured graph of the brand’s products, content, policies, and actions and the relationships between them, so every page and interaction is understood in the context of the whole brand.
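A structured graph of this kind can be pictured as labeled edges plus a breadth-first walk that gathers the context around a page. This is a minimal sketch; the `WorldModel` class, the node and relation names, and the depth limit are hypothetical, and the real schema isn’t described here.

```python
from collections import defaultdict, deque


class WorldModel:
    """Hypothetical directed graph with labeled edges."""

    def __init__(self):
        self.edges = defaultdict(list)

    def link(self, src, relation, dst):
        self.edges[src].append((relation, dst))

    def context(self, start, depth):
        """Breadth-first walk returning (src, relation, dst) within `depth` hops."""
        facts, seen, queue = [], {start}, deque([(start, 0)])
        while queue:
            node, hops = queue.popleft()
            if hops == depth:
                continue
            for relation, dst in self.edges.get(node, []):
                facts.append((node, relation, dst))
                if dst not in seen:
                    seen.add(dst)
                    queue.append((dst, hops + 1))
        return facts


# Invented nodes covering products, content, policies, and actions.
world = WorldModel()
world.link("product:trail_shoe", "described_by", "content:sizing_guide")
world.link("product:trail_shoe", "governed_by", "policy:returns")
world.link("policy:returns", "allows", "action:start_return")

for fact in world.context("product:trail_shoe", depth=2):
    print(fact)
```

Starting from a product page, two hops are enough in this example to reach both the policy that applies and the action it permits.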

The third is primed reasoning. Much of what a model needs to understand about a brand stays the same from one customer to the next, so why reason through it billions of times? Claude Fable 5.2 is among the models we use to work through much of that complexity in advance, and the conclusions are kept in the digital world model. One brand we work with has about 4,000 products, for example, and that reasoning happens once, then again when a new product comes in. The runtime draws on that prepared work as customers browse and saves live reasoning for what’s actually changing.
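The reason-once idea resembles precomputation with change detection. The sketch here assumes each product’s conclusions depend only on that product and uses a content hash to decide when to redo the work; the interview doesn’t specify either detail. `PrimedStore` is a hypothetical name, and `fake_reason` stands in for a model call.

```python
import hashlib
import json


class PrimedStore:
    """Hypothetical store of conclusions worked out ahead of time."""

    def __init__(self, reason):
        self.reason = reason   # the expensive step
        self.conclusions = {}  # product id -> (fingerprint, conclusion)

    def prime(self, catalog):
        """Reason over new or changed products; return how many were processed."""
        processed = 0
        for product_id, product in catalog.items():
            payload = json.dumps(product, sort_keys=True).encode()
            fingerprint = hashlib.sha256(payload).hexdigest()
            cached = self.conclusions.get(product_id)
            if cached is None or cached[0] != fingerprint:
                self.conclusions[product_id] = (fingerprint, self.reason(product))
                processed += 1
        return processed

    def lookup(self, product_id):
        """What the runtime would call while a customer browses: no reasoning."""
        return self.conclusions[product_id][1]


def fake_reason(product):
    # Placeholder for a model call; the rule is invented for illustration.
    return {"tier": "premium" if product["price"] >= 100 else "standard"}


catalog = {f"p{i}": {"price": i % 200} for i in range(4000)}
store = PrimedStore(fake_reason)
first = store.prime(catalog)   # every product is new
second = store.prime(catalog)  # nothing changed
catalog["new"] = {"price": 150}
third = store.prime(catalog)   # only the added product
print(first, second, third)    # 4000 0 1
```

In practice a new product could also change conclusions about related products, which this version doesn’t track.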

These three together deliver sub-second adaptations of the digital experience at less than 10% of the cost of running the full website through a frontier model live.
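A back-of-the-envelope cost model suggests where savings of that kind could come from. It is an assumption-laden sketch, not Netomi’s accounting, and every symbol is introduced here: $N$ is the number of interactions, $P$ the number of advance reasoning calls, $f$ the fraction of interactions that still need live reasoning, $c_{\text{full}}$ the cost of a full-context frontier call, $c_{\text{live}}$ the cost of a narrower live call, and $c_{\text{look}}$ the cost of looking up prepared work.

$$
C_{\text{all-live}} = N\,c_{\text{full}}, \qquad
C_{\text{primed}} = P\,c_{\text{full}} + f N\,c_{\text{live}} + N\,c_{\text{look}}
$$

$$
\frac{C_{\text{primed}}}{C_{\text{all-live}}} = \frac{P}{N} + f\,\frac{c_{\text{live}}}{c_{\text{full}}} + \frac{c_{\text{look}}}{c_{\text{full}}}
$$

If $P$ is in the thousands and $N$ is in the billions, the first term is negligible. Under this model, staying below 10% depends on how rarely live reasoning is needed and how cheap the live calls and lookups are.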

How does this change the job of the people who run a brand’s website?

Justin Wexler: Today, digital teams spend much of their time designing pages, mapping customer journeys, and optimizing individual conversion points. They decide how customers should experience the brand long before those customers arrive.

When the experience itself can reason, that role changes. Teams define what the brand stands for, what it wants to achieve, and the trade-offs it’s willing to make. In Cortex, they direct that intelligence, explore how it behaves in different circumstances, and refine their priorities over time. As customers explore, ADX weighs competing priorities across marketing, commerce, and service and adapts the experience around them.

It might seem counterintuitive, but sometimes a sale is a bad thing. You win the moment, but if the customer returns the product and calls support, they might swear off the whole brand. Digital teams can now direct how the enterprise’s collective judgment shapes millions of individual customer relationships, with customer lifetime value as the main objective.
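The point about a bad sale can be written as a simple expected value. The formula and numbers are hypothetical, chosen only to illustrate the reasoning: $m$ is the margin on the sale, $p_{\text{ret}}$ the chance of a return, $c_{\text{ret}}$ and $c_{\text{sup}}$ the return and support costs, $p_{\text{churn}}$ the chance the customer leaves after a return, and $L$ their remaining lifetime value.

$$
\Delta V = (1 - p_{\text{ret}})\,m - p_{\text{ret}}\left(c_{\text{ret}} + c_{\text{sup}} + p_{\text{churn}}\,L\right)
$$

With assumed values $m = 20$, $p_{\text{ret}} = 0.3$, $c_{\text{ret}} + c_{\text{sup}} = 15$, $p_{\text{churn}} = 0.2$, and $L = 500$:

$$
\Delta V = 0.7 \times 20 - 0.3\,(15 + 0.2 \times 500) = 14 - 34.5 = -20.5
$$

The sale books a margin of 20 in the moment, yet it lowers expected value once the risk to the relationship is counted.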

Last question. What does a brand’s website look like a few years from now?

Justin Wexler: I think the very idea of a website is going to change. For thirty years, the internet has been organized around pages, menus, and journeys that someone designed in advance. Why should every customer have to navigate the same experience?

Imagine something closer to stepping into a video game, a digital world that responds to what you’re doing, remembers what’s happened, and keeps evolving as you explore. Every customer has a unique experience, but they’re all interacting with the same brand, grounded in its knowledge, values, and policies. That’s what excites me about the agentic web. You’re entering a digital world that responds to you and draws on the knowledge and judgment of the entire enterprise.


“Every customer has a unique experience, but they’re all interacting with the same brand, grounded in its knowledge, values, and policies.”
Justin Wexler, President, Netomi