Case study | Claude Platform

Nevis accelerates advisor productivity with Claude

Industry: Financial services
Company size: Small
Product: Claude Platform
Location: Europe

5+ hours per week saved per advisor on administrative tasks

$50B+ in client assets managed by wealth management firms using Nevis

Nevis is an AI platform for wealth management that helps financial advisors automate administrative tasks end-to-end. The company serves some of the fastest-growing wealth management firms in the US, supporting Registered Independent Advisors who collectively manage more than $50 billion in client assets.

With Claude, Nevis Wealth:

  • Saves advisors 5+ hours per week on routine tasks, potentially allowing them to double their client capacity
  • Automatically generates meeting notes, follow-up tasks, and context-aware client emails
  • Powers intelligent document search and analysis across client data and communications
  • Implemented production systems in days, with minimal engineering friction
  • Enables wealth management firms to scale operations while their teams focus on higher-value client service

The problem

It’s estimated that financial advisors today spend up to 80% of their time on administrative work. Client data is scattered across multiple siloed, outdated systems. Advisors spend hundreds of hours moving data from one platform to another, managing CRM entries, drafting follow-up emails, and writing up meeting notes. This slows advisors down, limits firm growth, and ultimately restricts access to expert financial advice for millions of families.

“Each of our advisors spends 1-2 hours each day managing data input into our CRM. Then each member of our ops team spends 2-3 hours each day inputting that information into our custodial platform,” says Michael Dodds, President and Financial Advisor at Dodds Wealth. “Nevis is fixing that. It’s a strategic step forward for our growth.”

The founding team at Nevis saw this problem firsthand. Mark Swan (CEO), Philipp Burda (CPO), and Ivan Chalov (COO) were previously executives at Revolut, where Burda led AI initiatives and saw the potential of large language models to automate middle- and back-office operations in financial services. They left to build Nevis around a simple belief: AI will transform the part of financial services with the heaviest administrative burden and the most to gain from automation.

Why Nevis chose Claude for mission-critical operations

Nevis selected Opus 4.5 and Haiku 4.5 because the models consistently deliver the best combination of accuracy, speed, and reliability for financial services. In testing, Claude demonstrated materially lower hallucination rates and tighter adherence to complex, multi-step instructions than comparable models. Claude’s ability to process an entire meeting transcript in a single request eliminated the error-prone chunking required by other models the team evaluated. For a platform that handles sensitive client data and produces work that advisors rely on to manage millions of dollars, these qualities are non-negotiable.
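
A minimal sketch can show why chunking is error-prone: once a transcript exceeds the available context, related statements may land in different requests. The function names, the four-characters-per-token estimate, the token limits, and the sample transcript are all illustrative assumptions, not Nevis’s code or real model limits.

```python
import math

CHARS_PER_TOKEN = 4  # assumption: rough heuristic, not a real tokenizer


def estimate_tokens(text: str) -> int:
    """Approximate the token count from the character count."""
    return math.ceil(len(text) / CHARS_PER_TOKEN)


def plan_requests(transcript: str, context_tokens: int, reserved_tokens: int) -> list[str]:
    """Hypothetical helper: one request if the transcript fits, else fixed-size chunks."""
    budget = context_tokens - reserved_tokens  # leave room for instructions and output
    if budget <= 0:
        raise ValueError("no room left for the transcript")
    if estimate_tokens(transcript) <= budget:
        return [transcript]
    size = budget * CHARS_PER_TOKEN
    return [transcript[i:i + size] for i in range(0, len(transcript), size)]


# Invented transcript in which the client corrects an earlier instruction.
transcript = (
    "Client: move 10% into bonds. "
    "Advisor: noted. "
    "Client: actually, make that 5%."
)

whole = plan_requests(transcript, context_tokens=1000, reserved_tokens=200)
chunks = plan_requests(transcript, context_tokens=12, reserved_tokens=2)
```

With the small budget, the original instruction and its correction end up in separate chunks, so a summary of the first chunk alone would record the wrong figure. With the large budget, the model sees both statements together.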

“The type of work our AI agents perform requires a combination of strong logical reasoning capabilities and deep finance domain expertise,” says Burda. “Anthropic’s models excel at both, so we were not surprised to see them outperform other models on our internal, tailor-made evaluations. We have developed and are using a targeted set of synthetic evaluation datasets that closely approximate financial advisors’ day-to-day tasks and processes. We use Claude models in our production agentic pipelines and are very satisfied with the quality of work they deliver for our users.”
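
Nevis’s evaluation method is not described in detail, but a synthetic evaluation of this kind might look roughly like the sketch below. The case format, the substring-matching grader, and the sample data are assumptions chosen for simplicity.

```python
from dataclasses import dataclass
from typing import Callable


@dataclass(frozen=True)
class EvalCase:
    """Hypothetical synthetic case modeled on an advisor's task."""
    prompt: str
    must_include: tuple[str, ...]       # facts the output has to preserve
    must_exclude: tuple[str, ...] = ()  # stale or invented facts that fail the case


def passes(case: EvalCase, output: str) -> bool:
    # Assumption: case-insensitive substring matching stands in for a real grader.
    text = output.lower()
    has_required = all(s.lower() in text for s in case.must_include)
    has_forbidden = any(s.lower() in text for s in case.must_exclude)
    return has_required and not has_forbidden


def pass_rate(model: Callable[[str], str], cases: list[EvalCase]) -> float:
    """Fraction of cases the model passes; `model` maps a prompt to its output."""
    if not cases:
        raise ValueError("need at least one case")
    return sum(passes(c, model(c.prompt)) for c in cases) / len(cases)


# Invented example: the review date was moved during the meeting.
cases = [
    EvalCase(
        prompt="Summarize: review was set for May, then moved to June.",
        must_include=("June",),
        must_exclude=("scheduled for May",),
    ),
]
```

Running several candidate models through the same cases gives a like-for-like comparison, and the exclusion list offers one simple way to catch outdated or fabricated details.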

Building an AI-first platform for wealth management

Claude powers several core workflows within the Nevis platform. AI Meeting Agents create transcripts, correct speech-to-text errors, and generate client meeting summaries and notes. Smart Tasks automatically creates complete task items with titles, subtasks, descriptions, and assignees. Smart Emails drafts context-aware communications that understand meeting history and adapt to each advisor’s writing style.
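
As a rough illustration, a generated task item with those four parts could be parsed and checked before it reaches an advisor’s to-do list. The JSON shape, field names, staff check, and sample values below are assumptions rather than the Smart Tasks schema.

```python
import json
from dataclasses import dataclass


@dataclass(frozen=True)
class TaskItem:
    """Hypothetical task record: title, description, subtasks, assignee."""
    title: str
    description: str
    subtasks: tuple[str, ...]
    assignee: str


def parse_task(model_output: str, staff: set[str]) -> TaskItem:
    """Parse model-generated JSON and reject incomplete or misassigned tasks."""
    data = json.loads(model_output)
    missing = {"title", "description", "subtasks", "assignee"} - data.keys()
    if missing:
        raise ValueError(f"missing fields: {sorted(missing)}")
    # Assumption: assignees must match a known staff member.
    if data["assignee"] not in staff:
        raise ValueError(f"unknown assignee: {data['assignee']}")
    return TaskItem(
        title=data["title"],
        description=data["description"],
        subtasks=tuple(data["subtasks"]),
        assignee=data["assignee"],
    )


# Invented model output for illustration.
raw = json.dumps({
    "title": "Update beneficiary form",
    "description": "Client asked to add a second beneficiary.",
    "subtasks": ["Send form", "Record change in CRM"],
    "assignee": "ops-team",
})
task = parse_task(raw, staff={"ops-team", "advisor"})
```

Checking the assignee against a known list is one inexpensive guard against a model naming someone who does not work at the firm.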

Implementation was fast: Nevis had Claude powering real operations within days. The team uses Pydantic AI for its meeting intelligence products, which made integration straightforward. For search and document analysis, it calls the Anthropic API directly through the Python SDK.
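
A direct document-analysis call might look something like this minimal sketch, assuming a client from Anthropic’s Python package and its Messages API. The function name, prompt wording, tag layout, and token limit are illustrative assumptions, and the model ID is left to the caller.

```python
def ask_about_document(client, model: str, document: str, question: str) -> str:
    """Hypothetical helper: answer a question using only the supplied document."""
    response = client.messages.create(
        model=model,
        max_tokens=1024,  # assumption: arbitrary cap on the answer length
        # Assumption: example instruction meant to discourage unsupported answers.
        system=(
            "Answer using only the provided document. "
            "If the answer is not in the document, say so."
        ),
        messages=[{
            "role": "user",
            "content": f"<document>\n{document}\n</document>\n\n{question}",
        }],
    )
    # The response content is a list of blocks; keep only the text blocks.
    return "".join(block.text for block in response.content if block.type == "text")
```

In practice the client would be created with anthropic.Anthropic(). Passing it in as an argument also makes the function easy to test with a stub instead of a live API key.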

The impact on day-to-day work is immediate. “Wrapping up a meeting at 7pm used to mean I’d not be home before 8pm, as my wife will testify,” says a financial advisor at United Capital. “Now, I can close my laptop and know that Nevis has my back: all my notes are there, my to-do list is up to date and there’s a recap email ready for me to review and send to my client.”

Nevis is also an AI-first company internally. The team uses Claude Code for rapid code generation, refactoring, and first-pass PR reviews. Claude models power internal meeting intelligence, search based on retrieval-augmented generation (RAG) across documentation and customer call notes, product spec drafting, and customer call preparation. With low-code tools like n8n, Nevis now gives its operations team access to the same Claude APIs that developers use.
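
RAG search generally works in two steps: retrieve the most relevant sources, then hand them to the model along with the question. The sketch below swaps in simple keyword overlap for the retrieval step, since Nevis’s retrieval method is not specified; the function names, prompt layout, and sample documents are all hypothetical.

```python
import re


def words(text: str) -> set[str]:
    """Lowercase the text and split it into a set of alphanumeric words."""
    return set(re.findall(r"[a-z0-9]+", text.lower()))


def retrieve(query: str, docs: dict[str, str], k: int = 2) -> list[str]:
    """Return names of up to k documents ranked by words shared with the query."""
    # Assumption: keyword overlap stands in for embedding or hybrid search.
    query_words = words(query)
    scored = [(len(query_words & words(body)), name) for name, body in docs.items()]
    scored.sort(key=lambda pair: (-pair[0], pair[1]))  # best score first, ties by name
    return [name for score, name in scored[:k] if score > 0]


def build_prompt(query: str, docs: dict[str, str]) -> str:
    """Combine the retrieved sources and the question into one prompt."""
    sources = "\n".join(f"[{name}] {docs[name]}" for name in retrieve(query, docs))
    return f"Sources:\n{sources}\n\nQuestion: {query}\nCite sources by name."


# Invented documentation pages and call notes.
docs = {
    "call-notes": "Customer asked how CRM sync handles duplicate contacts.",
    "docs-crm": "CRM sync runs nightly and merges duplicate contacts.",
    "docs-email": "Recap emails are drafted after each meeting.",
}
query = "How does CRM sync treat duplicate contacts?"
prompt = build_prompt(query, docs)
```

Labeling each source by name lets the model point back to the page or call note it relied on, which makes its answers easier to verify.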

The outcome

Nevis expects the average advisor using the platform to save more than five hours per week. Over time, this should enable advisors to double the number of clients they can serve, going from 100 to more than 200 clients while maintaining the highest levels of service. For wealth management firms, this translates to the ability to grow assets under management while their operations teams focus on higher-value client service rather than routine data entry.

“We expect Nevis to eliminate thousands of hours of manual work across the firm,” says Dave Breslin, Executive Vice President at GC Wealth. “That will free up advisors to spend more time with clients and less time on routine operational tasks.”

Nevis’s implementation demonstrates that AI can address wealth management’s fundamental capacity challenge by removing the administrative burden that keeps advisors from doing what they do best. Its approach of starting with back-office automation and progressively moving toward client-facing applications offers a practical roadmap for firms navigating AI adoption.

Looking ahead, Nevis plans to bring AI closer to end clients. The company started with back-office applications and has since moved to the middle office, where advisors and relationship managers use AI-powered tools internally. As a next step, Nevis may soon offer AI-powered experiences directly to end consumers.

“As we scale, we expect Claude to power an increasing share of our platform, from meeting intelligence to agentic processes,” says Swan. “We see Claude powering some of our most advanced AI agents, enabling fully autonomous operational pipelines that support thousands of financial advisors across the US.”
