Case study | Claude Platform

Newfront modernizes insurance experiences with Claude

Industry: Insurance
Company size: Small
Product: Claude Platform
Location: North America

60% cost savings in document processing through automation
12 out of 20 complex insurance questions answered correctly

Newfront, a modern insurance platform serving 20% of US startups with unicorn status, uses Claude to automate tedious insurance tasks and provide instant support, making insurance more accessible and efficient for everyone.

With Claude, Newfront:

  • Saves HR teams one month per year and delivers 24/7 personalized support for employees
  • Reduces document processing costs by 60%
  • Provides instant contract reviews for legal teams

Building a better way to handle insurance

Insurance professionals and their clients have long struggled with time-consuming manual processes. Brokers work through complex documents and toggle between systems, copying data by hand. HR teams spend hours answering the same benefits questions. Legal departments face repeated cycles of contract review. Many insurance-tech companies try to solve these inefficiencies by fully automating insurance, believing that removing human brokers will reduce costs and speed up processes.

"We see it differently: the insurance industry needs both human expertise and advanced technology," said Gordon Wintrob, Co-founder and CTO at Newfront. "Our platform uses AI to handle routine tasks so our brokers can focus on what matters: providing strategic guidance and solving complex problems for clients."

Why Newfront chose Claude

Newfront found Claude while searching for a model to power its benefits chatbot. The team had compiled twenty critical customer questions that existing AI models struggled to answer, covering specific benefit plans, insurance terminology, and complex coverage scenarios.

"When we tested Claude, the results were remarkable," said Wintrob. "Without any changes to our system, Claude correctly handled twelve of our twenty toughest cases, questions that had stumped other AI models." Where other models gave generic responses, Claude incorporated specific details from individual client plans and delivered nuanced, accurate answers. It understood complex insurance terminology and explained it in clear, accessible language for employees.

This initial success convinced Newfront to expand Claude's role across its platform. Today, the company picks the AI model best suited to each task and relies on Claude for its most complex natural language needs.
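
Newfront has not described how it graded its twenty questions, but a fixed set of hard cases can be turned into a repeatable model comparison. Here is a minimal sketch, assuming an answer counts as correct when it mentions every plan-specific detail a reviewer listed in advance. The names (Case, score, the two stand-in models), the questions, the dollar amount, and the deadline are all hypothetical, and phrase matching is a simple substitute for whatever grading Newfront actually used.

```python
from dataclasses import dataclass
from typing import Callable


@dataclass(frozen=True)
class Case:
    """Hypothetical test case: a question plus the details a correct answer must cite."""
    question: str
    required: tuple[str, ...]


def score(ask: Callable[[str], str], cases: list[Case]) -> tuple[int, int]:
    """Return (passed, total). Assumption: grading is case-insensitive phrase matching."""
    passed = 0
    for case in cases:
        answer = ask(case.question).lower()
        # A case passes only if every required plan detail appears in the answer.
        if all(phrase.lower() in answer for phrase in case.required):
            passed += 1
    return passed, len(cases)


# Invented plan details, for illustration only.
CASES = [
    Case("Does my plan cover prescription sunglasses?",
         ("prescription sunglasses", "$150")),
    Case("Can I change my coverage after a divorce?",
         ("qualifying life event", "30 days")),
]


def generic_model(question: str) -> str:
    """Hypothetical stand-in for a model that ignores the client's plan."""
    return "Coverage varies. Please check your plan documents."


def plan_aware_model(question: str) -> str:
    """Hypothetical stand-in for a model that cites plan-specific details."""
    if "sunglasses" in question:
        return "Prescription sunglasses count toward your $150 allowance."
    return "Divorce is a qualifying life event; you have 30 days to make changes."


print(score(generic_model, CASES))     # (0, 2)
print(score(plan_aware_model, CASES))  # (2, 2)
```

Because the model is passed in as a function, the same questions can be rerun against any candidate without changing the rest of the system. Phrase matching misses correct paraphrases, so an expert review of the failures would still be needed.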

[Image: Newfront product screen]

How Claude transforms insurance work

Newfront has deployed Claude across its most demanding insurance workflows, automating tedious tasks while improving accuracy:

  • The benefit assistant gives employees instant answers about coverage limits, eligible expenses, and life event changes, with no need to wait for an HR email or for business hours. Wintrob added, "Whether it's questions about prescription sunglasses coverage or help during a divorce, the assistant handles sensitive inquiries privately and accurately."
  • The contract review tool replaces days of back-and-forth emails with instant insights on coverage gaps and suggested adjustments for CFOs and legal teams.
  • The insurance management platform processes complex loss run documents (insurers' reports of a client's claims history) automatically, with AI extracting structured data from inconsistent PDF formats. It also eliminates manual data entry by transferring information between modern and legacy systems.
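
To illustrate the loss run workflow, here is a minimal sketch of one step such a pipeline might include: checking a model's extracted rows against a fixed schema before they move to another system. It assumes the model was asked to return a JSON list of claims. The field names (claim_id, loss_date, paid), the accepted date formats, the helper functions, and the sample rows are all hypothetical, not Newfront's implementation.

```python
import json
from dataclasses import dataclass
from datetime import date, datetime
from decimal import Decimal, InvalidOperation

# Assumption: source PDFs use one of these date formats.
DATE_FORMATS = ("%Y-%m-%d", "%m/%d/%Y")


@dataclass(frozen=True)
class Claim:
    """Hypothetical target schema for one loss run row."""
    claim_id: str
    loss_date: date
    paid: Decimal


def parse_date(text: str) -> date:
    """Try each known format in turn; raise ValueError if none match."""
    for fmt in DATE_FORMATS:
        try:
            return datetime.strptime(text.strip(), fmt).date()
        except ValueError:
            continue
    raise ValueError(f"unrecognized date: {text!r}")


def parse_money(text: str) -> Decimal:
    """Strip dollar signs and commas; Decimal avoids float rounding on currency."""
    return Decimal(text.replace("$", "").replace(",", "").strip())


def validate(model_output: str) -> tuple[list[Claim], list[dict]]:
    """Split extracted rows into clean claims and rows that need human review."""
    claims, needs_review = [], []
    for row in json.loads(model_output):
        try:
            claims.append(Claim(
                claim_id=str(row["claim_id"]),
                loss_date=parse_date(str(row["loss_date"])),
                paid=parse_money(str(row["paid"])),
            ))
        except (KeyError, ValueError, InvalidOperation):
            # Missing or unparsable fields are set aside instead of guessed.
            needs_review.append(row)
    return claims, needs_review


# Invented sample standing in for a model's JSON response.
SAMPLE = json.dumps([
    {"claim_id": "A-1", "loss_date": "2023-03-14", "paid": "$1,250.00"},
    {"claim_id": "B-7", "loss_date": "11/02/2022", "paid": "800"},
    {"claim_id": "C-3", "loss_date": "unknown", "paid": "n/a"},
])

claims, needs_review = validate(SAMPLE)
print(len(claims), len(needs_review))  # 2 1
```

Setting unclear rows aside, rather than discarding or guessing them, leaves the routine entries to software and the judgment calls to brokers.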

Real results for everyone

Newfront's AI-powered platform delivers measurable improvements across its insurance operations. The benefit assistant handles hundreds of thousands of inquiries annually, giving employees 24/7 access to accurate benefits information; with routine questions off their desks, HR teams recover a full month of productivity each year. Processing loss run documents now costs 60% less and is more accurate. Legal teams no longer need time-consuming calls and email chains, and contract reviews are completed in minutes instead of days.

Creating the future of insurance

Newfront sees AI as key to making insurance work better for everyone. Wintrob said, "Even with today's AI capabilities, we have hundreds of workflows to enhance." The company is systematically identifying opportunities where AI can reduce friction and improve accuracy, while maintaining the human expertise that clients value.

Newfront envisions a future where technology removes the administrative burden from insurance, freeing professionals to focus on strategic guidance and complex problem-solving. Its AI-powered platform already shows what that future might look like: employees understand their benefits, businesses manage risk effectively, and insurance professionals spend their time on meaningful work. By combining Claude's capabilities with human expertise, Newfront is making insurance more accessible, efficient, and transparent for everyone involved.
