Q&A | Claude Platform

How Notability built a study tool that improves with every Claude release

Industry: Software
Company size: Startup
Location: North America

220 million quiz questions answered by students in the past year

45% lower rate of user-flagged content issues after upgrading to newer Claude models

Notability is a digital note-taking app where millions of students and professionals capture ideas through handwriting, typing, and audio recording. Notability Learn, the app’s AI study layer, uses Claude to turn a student’s own notes into flashcards, quizzes, and summaries.

With Claude, Notability:

  • Shipped the first version of Notability Learn in two months
  • Helped students answer 220 million quiz questions in the past year
  • Cut the rate of user reports of problem content by 45% by upgrading to newer Claude models
  • Created live Smart Notes that turn audio recordings into summaries, viewed more than 1 million times in the past year

The challenge

Notes that students never opened

When students take notes in a paper notebook, a doc, or an app, most of those notes are written once and never revisited. “Most notes students take are one touch: they create them and never view them again,” said Matt Todd, Senior Engineer at Notability. Studying has traditionally been the student’s own project: flashcards built by hand, or review material found online that may not match what they learned in class, while the notes that cover the exam topics sit untouched.

Students were already searching for a fix, bringing AI tools into their studying, and Notability saw the chance to close that loop where notes already lived. “It’s the perfect context to get ready for exams,” explained Marc Provost, Chief Product Officer at Notability. The goal was exam prep that asks nothing extra of students: nothing to assemble or organize beyond the notes they already had.

The solution

Study materials generated from a student’s own notes

Notability designed Learn around a simple promise. “Notability Learn is like a personal trainer,” Provost said. “We wanted to make it easier for students to get ready for exams by removing as much friction as possible.” Delivering on that meant finding a model that could turn a note’s content into trustworthy study materials.

The gap between models showed up in the quiz questions themselves. “Claude performed much better than other models, for example, on generating questions that were accurate, challenging, and varied,” Provost said. Summarizing mattered just as much, since Learn also condenses long, complex material on a student’s behalf. “Claude’s ability to synthesize information is unmatched, enabling Notability to automatically take notes without missing a beat,” he added.

Learn turns those strengths into three kinds of study material, all of it written by Claude. Flashcards answered a years-long user request: “Through Claude we were able to finally generate powerful, useful flashcards from a user’s notes,” said Alison Wu, Product Manager at Notability. Multiple-choice quizzes come with an “Explain This” button, and Claude writes both the questions and the explanations the button reveals. With live Smart Notes, a student who would rather just listen can hit record, and Claude builds a structured summary from the recording in real time. “Students don’t have to worry about whether or not they remembered to write something down,” Wu added. “They can simply be present and listen.”
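
One way to picture the quiz flow is a prompt that confines the model to the student’s notes and asks for structured output, followed by a validation pass. The sketch below is illustrative rather than Notability’s implementation: the prompt wording, the JSON fields, every function name, and the choice to generate explanations up front are all assumptions, and a stub stands in for the call to Claude.

```python
import json
from dataclasses import dataclass
from typing import Callable


@dataclass(frozen=True)
class QuizQuestion:
    """Hypothetical shape of one multiple-choice question."""
    question: str
    choices: list
    answer_index: int
    explanation: str  # assumed to be the text behind "Explain This"


def build_prompt(notes: str, count: int) -> str:
    # Assumed wording: restrict the model to the notes and request JSON.
    return (
        f"Write {count} multiple-choice questions using only these notes. "
        "Reply with a JSON array of objects with the keys question, choices, "
        f"answer_index, and explanation.\n\n<notes>\n{notes}\n</notes>"
    )


def parse_quiz(raw: str) -> list:
    """Keep well-formed questions and drop the rest."""
    questions = []
    for item in json.loads(raw):
        try:
            q = QuizQuestion(**item)
            valid = (isinstance(q.choices, list) and len(q.choices) >= 2
                     and 0 <= q.answer_index < len(q.choices))
        except TypeError:  # missing keys, extra keys, or unusable types
            continue
        if valid:
            questions.append(q)
    return questions


def generate_quiz(notes: str, count: int, complete: Callable[[str], str]) -> list:
    # `complete` is a placeholder for any function that sends a prompt to a model.
    return parse_quiz(complete(build_prompt(notes, count)))


def stub_model(prompt: str) -> str:
    # Canned reply for illustration; the second item has an out-of-range answer.
    return json.dumps([
        {"question": "Which organelle produces most of a cell's ATP?",
         "choices": ["Mitochondrion", "Ribosome"], "answer_index": 0,
         "explanation": "The notes link mitochondria to ATP production."},
        {"question": "Broken item", "choices": ["A", "B"],
         "answer_index": 5, "explanation": ""},
    ])


quiz = generate_quiz("Mitochondria produce most of a cell's ATP.", 2, stub_model)
print(len(quiz))  # 1
```

A structural check like this catches malformed output, but it cannot tell whether a question is accurate or challenging; that still takes evaluation of the content itself.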

The first version of Learn shipped in two months, in time to anchor Notability’s back-to-school release in 2024. The integration went smoothly, Provost said, in part because “we used Claude itself to improve our prompts and fix issues.” The rest arrived in updates timed to new Claude releases: live Smart Notes, new quiz types, summaries, and takeaways, along with steady gains in the quality of the materials.

Learn runs on Claude Haiku 4.5 through the Claude Platform, with quiz questions for Pro subscribers routed to Claude Sonnet 4.6. “We do a lot of qualitative evaluation of model output since there are so many different failure mechanisms,” Todd explained. “Our most important metric when evaluating a new model is user reports via our thumbs up/down buttons.” New models roll out slowly while the team watches perceived performance and builds confidence, and an internal evaluator runs on every release.
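
The routing rule can be sketched in a few lines. The Haiku and Sonnet split comes from Notability’s description; the task labels and function name are hypothetical. The model strings are display names, not API identifiers.

```python
DEFAULT_MODEL = "Claude Haiku 4.5"     # display name, not an API model ID
PRO_QUIZ_MODEL = "Claude Sonnet 4.6"   # display name, not an API model ID


def baseline_model(task: str, is_pro: bool) -> str:
    # Quiz questions for Pro subscribers go to Sonnet; everything else to Haiku.
    return PRO_QUIZ_MODEL if task == "quiz" and is_pro else DEFAULT_MODEL


print(baseline_model("quiz", True))  # Claude Sonnet 4.6
```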

User reports have moved steadily in one direction: since Learn’s early releases, they have fallen from 33 per 10,000 questions to roughly 18, a drop of about 45%. “This is a good keystone indicator that user experience is improving with each new model,” Todd said.
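
The 45% figure is a relative drop in a rate, not a change in the raw count of reports. A minimal check using the two reported rates (the helper names are hypothetical):

```python
def reports_per_10k(reports: int, questions: int) -> float:
    # Hypothetical helper: normalize by volume so usage growth does not skew the metric.
    return reports * 10_000 / questions


def relative_drop(before: float, after: float) -> float:
    # Fraction of the starting rate that was eliminated.
    return (before - after) / before


before = reports_per_10k(33, 10_000)
after = reports_per_10k(18, 10_000)
drop = relative_drop(before, after)  # 15 / 33
print(f"{drop:.0%}")  # 45%
```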

The outcome

220 million questions answered

In the past year, students answered 220 million of Learn’s quiz questions, about 600,000 a day, and viewed its Smart Notes summaries more than 1 million times. Every question came directly from a student’s own notes. In April 2026 alone, roughly 273,000 students answered a study question, and Learn is now a core part of how students use the app.
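
The daily figure follows from the annual total. This quick check assumes a 365-day window and an even spread across days, so it gives an average rather than a typical day:

```python
questions_per_year = 220_000_000
days = 365  # assumption: "the past year" is 365 days

# Simple mean; actual daily volume likely varies over the school year.
per_day = questions_per_year / days
print(f"{per_day:,.0f}")  # 602,740
```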

Notability’s analysis points to a deeper pattern: students who use Learn to view summaries and answer questions stay with the app longer, and their quiz accuracy climbs the more they study with it. Learn users also spend 90% more time in Notability. In an April 2026 cohort, 85% of Learn users returned the following week, versus a 58% baseline, and 57% were still active at week eight, versus 37% across all Notability users. These figures are correlations, and self-selection may explain part of the gap. “Students who reach for Learn are already more motivated than the average note-opener,” Todd said.
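
Cohort retention of this kind is commonly computed as the share of a starting group that is active in a given later week. The sketch below assumes that definition, which Notability does not spell out; the function names and the four-user activity log are invented for illustration, while the percentages at the end are the ones reported.

```python
def retention(activity: dict, week: int) -> float:
    """Share of the cohort active in `week` (assumed definition; week 0 = start)."""
    return sum(week in weeks for weeks in activity.values()) / len(activity)


# Toy log, not real data: user -> weeks in which the user opened the app.
toy_cohort = {"a": {0, 1, 8}, "b": {0, 1}, "c": {0, 1, 8}, "d": {0}}
print(retention(toy_cohort, 1), retention(toy_cohort, 8))  # 0.75 0.5


def compare(learn_pct: int, baseline_pct: int) -> tuple:
    # Returns the gap in percentage points and the ratio of the two rates.
    return learn_pct - baseline_pct, round(learn_pct / baseline_pct, 2)


print(compare(85, 58))  # following week: (27, 1.47)
print(compare(57, 37))  # week eight: (20, 1.54)
```

The gap narrows in percentage points (27 to 20) while the ratio grows slightly (1.47 to 1.54). Neither number separates the effect of Learn from the motivation of the students who choose it.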

Beyond the student-facing product, Notability has put Claude to work internally with Claude Code and Claude Enterprise: shipping projects faster, creating advanced UX flows, and building internal dashboards to measure the impact of a campaign or release. “What used to live in one person’s head or a buried Slack thread now lives in one place that Claude reads and writes as naturally as we do,” Provost said.

Notability plans to keep investing in ways to make students’ own material work harder for them. The team is building a study flow on three pillars: memorizing with spaced-repetition flashcard decks, practicing with multiple-choice quizzes, and testing with an exam mode that combines multiple-choice, fill-in-the-blank, true-or-false, and mix-and-match questions in one exam. “Imagine being able to ask a question and get an answer grounded in everything you’ve ever written or saved,” Wu said of a note-library chat the team is exploring. Provost’s longer-term vision is a fully agentic version of Learn: “We want to look at notes and previous quizzes to generate the most personalized next step, whether it’s a visualization to better explain a specific concept, a burst quiz to go over weaknesses, a quick two-minute explainer to review something on the go.”
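
Spaced repetition, the first of those pillars, shows a card less often as a student keeps getting it right. Notability has not said which scheduler it will use, so this sketch substitutes the Leitner box system, a simple and well-known one; the intervals, field names, and sample card are assumptions.

```python
from dataclasses import dataclass, replace
from datetime import date, timedelta

INTERVAL_DAYS = (1, 2, 4, 8, 16)  # assumed review gap for each Leitner box


@dataclass(frozen=True)
class Card:
    """Hypothetical flashcard state."""
    front: str
    box: int
    due: date


def review(card: Card, correct: bool, today: date) -> Card:
    # Correct: move up one box (capped at the last). Wrong: back to the first box.
    box = min(card.box + 1, len(INTERVAL_DAYS) - 1) if correct else 0
    return replace(card, box=box, due=today + timedelta(days=INTERVAL_DAYS[box]))


def due_cards(deck: list, today: date) -> list:
    # Cards due today or earlier, with the lowest (weakest) boxes first.
    return sorted((c for c in deck if c.due <= today), key=lambda c: c.box)


card = Card("What produces most of a cell's ATP?", box=0, due=date(2026, 4, 1))
for correct in (True, True, False):
    card = review(card, correct, today=card.due)
    print(card.box, card.due)
# 1 2026-04-03
# 2 2026-04-07
# 0 2026-04-08
```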
