Case study | Claude Managed Agents

Notion builds agent orchestration where teams and Claude collaborate on real work

Industry: Software
Company size: Large
Product: Claude Managed Agents
Location: North America

30+ concurrent agent tasks from a single task board

with Claude handling coding, artifact creation, and client deliverables

90% cost reduction with prompt caching

while cutting latency by up to 85%

Notion is a collaborative AI workspace where teams and agents work together, used by millions, from individuals to Fortune 100 companies. Claude powers AI features across the product, helping users write, search, and automate data entry. Now Notion is also building agent orchestration with Claude Managed Agents, letting teams delegate real work, from coding to client deliverables, directly from their task boards.

With Claude, Notion:

  • Helps large enterprises like Osaka Gas reduce time spent searching for information by 35%
  • Reduces costs by 90% and latency by up to 85% with prompt caching
  • Saves customers like Remote an estimated 10 minutes per search across 300 daily queries
  • Helps companies like dbt Labs save over $35k annually by eliminating the need for additional AI tools
  • Lets teams kick off 30+ concurrent agent tasks from a single task board, with results routed to the right people for review
  • Supports artifact creation across formats, including code, PowerPoints, PDFs, and websites, for both technical and non-technical teams

The challenge

From finding information to doing the work

Notion users generate enormous amounts of knowledge: meeting notes, project docs, process guides, product specs. The first challenge was making it all findable. Customer support teams need troubleshooting steps. New sales reps need Salesforce processes. Product designers need brand guidelines. Before Claude, answering these questions meant searching across pages manually or waiting for a colleague who knew where to look.

“We want to automate busy work out of knowledge work and free up humans so they can do more high-value activities,” said Simon Last, the Notion co-founder who leads its AI efforts.

But as AI agents became capable of producing real work, a second challenge emerged: most agent interactions are one-to-one, a single person working with a single agent on a single machine. There’s no visibility into what agents produce, no approval workflows, no way for colleagues to step in and iterate together. “People are building super powerful agents for every vertical slice of work, from customer support to coding,” said Eric Liu, Product Manager at Notion. “Why don’t we bring it all into Notion?”

The solution

Selecting Claude for agent workflows

When evaluating models for its AI features, Notion looked for quality that matched the product’s standards. Last’s team tested multiple providers and found Claude Opus consistently ahead on the criteria that mattered most: reasoning, instruction-following, and tone.

“Claude powers many use cases where we really care about the response’s feel and vibe,” Last said. “Claude’s model quality really impressed us, especially as we wanted to expand to one-click skills where certain tasks like writing and editing were better served by Anthropic’s models. Ultimately, we found Claude to be the best across the board.”

As Notion expanded into agent workflows, Claude’s strengths proved equally relevant. “We’ve found that Opus 4.6 excels at interpreting what users actually want, producing shareable content on the first try,” said Sarah Sachs, AI Lead Engineer at Notion. “Combined with its speed, token efficiency, and surprisingly low cost, it’s the first time we’re making Opus available in Notion Agent.”

Claude Managed Agents: Get to production 10x faster

We're launching Claude Managed Agents, a suite of composable APIs for building and deploying cloud-hosted agents at scale.

The outcome

Notion builds agent orchestration on Claude Managed Agents

Notion’s customers made the case for building agents natively into the workspace. After a demo showing agents working on a kanban board went viral, customers began building their own integrations, rigging together webhooks and custom servers to get Claude running inside Notion. “We saw that customers were willing to jump through hoops to have a native experience of agents within Notion,” Liu said, “and Claude was the one people wanted most.”

Claude Managed Agents gave Notion a way to offer that experience natively. “We want Notion to be the best place for teams to work with agents and get things done,” Liu said. “We integrated Claude Managed Agents, which can handle long-running sessions, manage memory, and deliver high-quality outputs over time, to make that possible. Our users can now delegate open-ended, complex tasks, everything from coding to generating slides and spreadsheets, without ever leaving Notion.”

The result is a workflow where teams create a task, move it to “ready to start,” and Notion invokes a Claude session. Claude picks up context from connected pages, design systems, API docs, and product requirements documents, then gets to work. For engineering teams, this means prototyping: a product manager records a meeting note, Notion transcribes it into action items, and Claude writes the code. For non-technical teams, Claude generates client deliverables: presentations, brand strategy decks, sample websites.
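
A minimal sketch of that trigger pattern: a status change gathers context from linked pages, starts a session, and hands the result back for review. Only the “ready to start” status comes from the workflow described here. The `Task` fields, the other status names, `move_task`, and the `run_session` callback are hypothetical, and they do not represent Notion’s code or the Claude Managed Agents API.

```python
from dataclasses import dataclass, field
from typing import Callable, Dict, List, Optional

READY = "ready to start"


@dataclass
class Task:  # hypothetical task-board record
    title: str
    status: str = "draft"  # assumed initial status
    linked_pages: List[str] = field(default_factory=list)
    result: Optional[str] = None


def move_task(
    task: Task,
    new_status: str,
    pages: Dict[str, str],
    run_session: Callable[[str, str], str],  # hypothetical stand-in for an agent session
) -> None:
    """Update a task's status and start a session when it becomes ready."""
    task.status = new_status
    if new_status != READY:
        return
    # Collect context from the linked pages, skipping any that are missing.
    context = "\n\n".join(
        f"{name}:\n{pages[name]}" for name in task.linked_pages if name in pages
    )
    task.status = "in progress"  # assumed status name
    task.result = run_session(task.title, context)
    task.status = "in review"  # assumed status name: a person checks the output


def fake_session(title: str, context: str) -> str:
    # Hypothetical stub so the example runs without any external service.
    return f"Draft for {title!r} using:\n{context}"


pages = {"PRD": "Add a dark mode toggle.", "Design system": "Use neutral grays."}
task = Task("Dark mode prototype", linked_pages=["PRD", "Design system"])
move_task(task, READY, pages, fake_session)
print(task.status)  # in review
```

In this sketch the board itself is the interface: moving a card is the only action a person takes, and the task ends in a review state rather than being marked done automatically.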

“Our agent is good at using Notion, but it’s not the best at coding, and Claude is very good at that,” Liu explained. “And there’s a whole world of files beyond Notion pages. Claude is really good at generating that long tail of artifacts.”

The workflow isn’t one task at a time. Liu described kicking off 30 prototype tasks at once, leaving, and returning to find them all completed. “We turned what used to be solo work into a collaborative moment,” he said. The completed work also feeds back into Notion’s shared skills database: Claude identifies lessons from finished tasks and updates the skills that future sessions draw from, so agent performance improves over time without manual maintenance.
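
One way to picture the batch run and the feedback loop together is a concurrent fan-out followed by a skills update. This is a sketch under stated assumptions: `run_session` is a hypothetical stub, the skills database is modeled as a plain list, and the concurrency cap and de-duplication rule are illustrative choices rather than details Notion has described.

```python
import asyncio
from typing import List, Tuple


async def run_session(task: str, skills: Tuple[str, ...]) -> Tuple[str, str]:
    """Hypothetical stub: returns (deliverable, lesson learned)."""
    await asyncio.sleep(0.01)  # simulates long-running work
    return f"{task} (saw {len(skills)} skills)", f"lesson from {task}"


async def run_batch(tasks: List[str], skills: List[str], limit: int = 30) -> List[str]:
    snapshot = tuple(skills)  # every session in this batch sees the same skills
    gate = asyncio.Semaphore(limit)  # assumed cap on simultaneous sessions

    async def run_one(task: str) -> Tuple[str, str]:
        async with gate:
            return await run_session(task, snapshot)

    # gather() returns results in the same order as the input tasks.
    outcomes = await asyncio.gather(*(run_one(t) for t in tasks))

    # Feed new lessons back so later batches can draw on them.
    for _, lesson in outcomes:
        if lesson not in skills:
            skills.append(lesson)
    return [deliverable for deliverable, _ in outcomes]


skills: List[str] = []
first = asyncio.run(run_batch([f"prototype {i}" for i in range(30)], skills))
second = asyncio.run(run_batch(["follow-up"], skills))
print(first[0])   # prototype 0 (saw 0 skills)
print(second[0])  # follow-up (saw 30 skills)
```

Writing lessons only after the batch finishes keeps concurrent sessions from reading a skills list that is changing underneath them.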

Claude powers AI features for millions of users

Alongside agent workflows, Claude continues to power the AI features Notion’s users rely on daily. AI Writer helps users create and refine content. Autofill populates database fields automatically. And Enterprise Search lets users ask questions about anything in their workspace and get answers drawn from their entire knowledge base and connected apps.

“We’ve integrated our retrieval system throughout the platform, including in our writing assistance,” Last explained. “This allows users to instantly access relevant information from their entire workspace, whether drafting a document or asking a specific question.”
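
A toy sketch of that idea is a single retrieval step shared by both drafting and question answering. Notion’s retrieval method is not described here, so simple keyword overlap is swapped in for ranking. The function names, prompt wording, and sample pages are all hypothetical.

```python
import re
from typing import Dict, List, Set


def tokenize(text: str) -> Set[str]:
    return set(re.findall(r"[a-z0-9]+", text.lower()))


def retrieve(query: str, pages: Dict[str, str], k: int = 2) -> List[str]:
    """Return up to k page titles, ranked by keyword overlap (an assumed stand-in)."""
    terms = tokenize(query)
    scored = [(len(terms & tokenize(body)), title) for title, body in pages.items()]
    scored.sort(key=lambda pair: (-pair[0], pair[1]))  # best score first, ties by title
    return [title for score, title in scored[:k] if score > 0]


def build_prompt(mode: str, text: str, pages: Dict[str, str]) -> str:
    """Both modes reuse the same retrieval step; only the instruction differs."""
    instruction = {"draft": "Continue this draft", "ask": "Answer this question"}[mode]
    context = "\n".join(f"[{title}] {pages[title]}" for title in retrieve(text, pages))
    return f"{context}\n\n{instruction}: {text}"


workspace = {  # hypothetical workspace content
    "Brand guidelines": "Use the primary logo on white backgrounds.",
    "Sales process": "Log every new lead in Salesforce within one day.",
    "Troubleshooting": "Restart sync if pages fail to load.",
}
question = "How do I log a lead in Salesforce?"
print(retrieve(question, workspace))  # ['Sales process']
print(build_prompt("ask", question, workspace))
```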

The results at enterprise scale have been significant. Osaka Gas estimates a 35% reduction in time spent searching for information. Remote saves an estimated 10 minutes per search across 300 daily queries. For companies like dbt Labs, the comprehensive functionality has eliminated the need for separate AI tools, saving over $35k annually. On the infrastructure side, prompt caching reduced Notion’s costs by 90% and latency by up to 85%. “Prompt caching makes Notion AI faster and cheaper, all while maintaining quality,” Last said. “This enables us to create a more responsive user experience for our customers.”
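
A rough sketch of why prompt caching can produce savings of this size: a large, stable prefix is marked cacheable once and then reread at a discount. The request shape follows the `cache_control` convention of Anthropic’s Messages API. The price multipliers (1.25x for a cache write, 0.10x for a cache read), the token counts, and both function names are assumptions for illustration, not Notion’s figures.

```python
from typing import Any, Dict


def build_request(model: str, shared_context: str, question: str) -> Dict[str, Any]:
    """Put stable content first and mark it cacheable; the question varies per call."""
    return {
        "model": model,
        "max_tokens": 1024,  # assumed limit
        "system": [
            {
                "type": "text",
                "text": shared_context,
                "cache_control": {"type": "ephemeral"},
            }
        ],
        "messages": [{"role": "user", "content": question}],
    }


def input_cost_savings(
    prefix_tokens: int,
    suffix_tokens: int,
    requests: int,
    write_mult: float = 1.25,  # assumed price multiplier for a cache write
    read_mult: float = 0.10,   # assumed price multiplier for a cache read
) -> float:
    """Fraction of input cost saved, assuming one write and then only cache hits."""
    uncached = requests * (prefix_tokens + suffix_tokens)
    cached = (
        prefix_tokens * write_mult                    # first request writes the cache
        + prefix_tokens * read_mult * (requests - 1)  # later requests read it
        + suffix_tokens * requests                    # questions are billed normally
    )
    return 1 - cached / uncached


# Hypothetical workload: 50,000-token shared context, 200-token questions, 100 calls.
savings = input_cost_savings(50_000, 200, 100)
print(f"{savings:.1%}")  # 88.5%
```

Under these assumed multipliers, input savings approach 90% as the cached prefix grows relative to each question and as more requests reuse it. A prefix used only once costs more than not caching at all.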

The AI assistant has proven especially valuable for onboarding. “When someone new joins the company, they use it 10-20 times daily,” Last shared. “We get consistent feedback that it’s amazingly useful for the first few weeks.”

Looking ahead

Notion is building toward a workspace where the same tools that organize human collaboration (task boards, suggested edits, version history) also serve as the interface for working with agents. “Approval flows, suggested edits, all those things that humans already understand,” Liu said. “We are the translation layer to agents.” As Claude’s capabilities advance, Notion plans to add broader data sources, additional connectors, and deeper agent workflows that span both technical and non-technical work. Liu added: “We want to be the place where people and agents meet to do work.”
