Q&A | Claude Managed Agents

How Notion ships and scales agents with Claude Managed Agents

Industry: Software
Company size: Large
Product: Claude Managed Agents
Location: North America

18,000 Claude agents created in the first three weeks

90% of agent turns triggered by automations, not chat

Three weeks after launching External Agents, the collaborative AI workspace Notion had 18,000 customer-created agents, with 90% of agent activity running on automated triggers rather than chat. Notion built the feature on Claude Managed Agents, Anthropic’s suite of composable APIs for building and deploying agents at scale. Product manager Eric Liu spoke with Anthropic about what Managed Agents handled and what has surprised him since launch.

Anthropic: You shipped External Agents on Managed Agents recently. How are people actually using them?

Eric Liu, Notion: We want Notion to be the best collaboration platform for agents and teams. A key part of that mission is bringing the best agents to work natively in Notion, and Claude is at the top of that list: the number one external agent people wanted to use in Notion. So far it’s about 18,000 Claude agents created, and those agents have done about 140,000 steps. We were pleasantly surprised by how quickly it ramped up, with very little marketing. A large percentage of people creating agents in Notion now create Claude agents.

We’re seeing strong depth of usage too. 90% of the turns people are doing with Claude are automations in Notion, triggered on a Notion page, a Slack message, or scheduled runs. It’s not directly chatting with Claude; the wrapper we built around it for automations is what’s resonating with our customers. Our top workspaces are really using it for multiplayer workflows: a workspace will have three or four agents running dozens of threads per day, mainly through automations.

Anthropic: How would you explain what you’ve built with Managed Agents?

Liu: You’re creating these software building blocks in Notion and you can construct them into any workflow you want. For example, we created a task board that acts as an orchestrator. You create a task, move it to “ready to start,” and it invokes a Claude session. Claude picks up context from connected pages, our design system, API docs, and product requirements documents. In other words, you’re working with Claude just like a colleague.

The nice thing is that you’re not limited to one task. Customers can kick off 30 or 40 jobs at the same time, and our platform routes them to the right person for approvals. People are automating the busy work: experiment flag cleanup, a lot of different mini tasks around triage.
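
The task board pattern Liu describes (a status change starts a session, sessions run in parallel, results go to an approver) can be sketched in Python. This is a minimal illustration, not Notion’s implementation or the Managed Agents API: `Task`, `run_agent_session`, `drain_board`, the concurrency cap, and every status except “ready to start” are hypothetical.

```python
import asyncio
from dataclasses import dataclass, field


@dataclass
class Task:  # Hypothetical model of one card on the board.
    title: str
    approver: str
    linked_pages: list[str] = field(default_factory=list)
    status: str = "backlog"
    output: str = ""


async def run_agent_session(prompt: str) -> str:
    """Hypothetical stand-in for a hosted agent session; not a real API call."""
    await asyncio.sleep(0)  # Yield to the event loop, as a network call would.
    return f"draft from {len(prompt.splitlines())} prompt lines"


async def start_task(task: Task, pages: dict[str, str], limit: asyncio.Semaphore) -> None:
    async with limit:  # Wait here if too many sessions are already running.
        task.status = "in progress"
        # The prompt is the task title plus the text of each connected page.
        context = [pages[name] for name in task.linked_pages]
        task.output = await run_agent_session("\n".join([task.title, *context]))
        task.status = "needs review"


async def drain_board(
    tasks: list[Task], pages: dict[str, str], max_parallel: int = 40
) -> dict[str, list[str]]:
    """Run every ready task concurrently, then group titles by approver."""
    limit = asyncio.Semaphore(max_parallel)  # Assumed cap, not a documented limit.
    ready = [t for t in tasks if t.status == "ready to start"]
    await asyncio.gather(*(start_task(t, pages, limit) for t in ready))
    queues: dict[str, list[str]] = {}
    for task in ready:
        queues.setdefault(task.approver, []).append(task.title)
    return queues


# Hypothetical sample data.
pages = {"design system": "Use the shared button styles.", "PRD": "Ship a settings page."}
board = [
    Task("Clean up experiment flags", "eng-lead", [], "ready to start"),
    Task("Prototype settings page", "design-lead", ["design system", "PRD"], "ready to start"),
    Task("Triage new bugs", "eng-lead"),  # Still in the backlog, so it is skipped.
]
review_queues = asyncio.run(drain_board(board, pages))
print(review_queues)
```

In this sketch the status field is the only control surface: starting work means moving a card, and finished work stops at “needs review” until a person picks it up.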

“Claude is the number one external agent people wanted to use in Notion.”
Eric Liu, Product Manager, Notion

Anthropic: Why did you decide to add Managed Agents into Notion?

Liu: Users were asking us for Claude. Our customers don’t want to use one agent to talk to another agent to do a backflip to get things connected. They just want to be in Notion and say, “Claude, help me make this website.” Managed Agents was a great solution because we just pulled in the API and it worked within the product.

We focus on what’s native to Notion: your company knowledge. Our agent is good at using Notion, but it’s not the best at coding, and Claude models are very good at that. There’s a whole world of other files that Claude is really good at generating. Underneath, all agents are basically coding agents. And that’s unlocking a lot of non-coding use cases. If you’re creating a presentation for marketing or sales, you’re taking knowledge and generating an artifact, whether that’s a PDF, slides, or something else. That synthesis of information into an artifact is roughly the same workflow that works really well in coding. We’re seeing that transition into the rest of knowledge work.

Anthropic: Teams can implement Managed Agents three ways: as Claude-branded agents in the product, as an unbranded engine behind their own agent, or as internal agents. Why did Notion go Claude-branded?

Liu: Our vision with Notion is to make it the command center for agents: allowing teams to use their favorite agent and use it natively within Notion. If you are a collaboration product, the idea of being able to use an agent in the product is the core user journey. The benefit of bringing in Claude is people trust the intelligence of the model and the experience.

The session streams from Managed Agents into Notion’s client. But to the user, they don’t know any of that is happening. All they’re seeing is that Claude is writing files, writing Notion pages, updating things, commenting and doing everything that teammates and other agents can do.

Anthropic: What did Managed Agents handle that you didn’t have to build yourselves?

Liu: Having an infrastructure layer that can do long-running tasks was really essential. That ability to continue to run tasks, to manage memory, and to have high quality outputs over time is a layer that’s super critical on top of the model itself.

The best surprise was that we didn’t have to set up any of this. All of the skills, all the different packages we need, it was very easy to go and spin up.

The sandbox is really important if you want coding use cases. Part of our flow for users is the ability to connect their GitHub, and through that they can pull in their repos and then run the code. The GitHub endpoint in Managed Agents was really useful.

Anthropic: You’ve said most agent tools are designed for a single person working with a single agent. What breaks when organizations try to scale that?

Liu: The challenge of deploying agents at scale is really about collaboration. Right now, agents feel very one-to-one. It’s you and an agent in an interface. But what does it look like for your whole team, with all of the approval processes and everything required to actually use agents at scale? That’s fundamentally the same problem we’ve solved before at Notion, which is human collaboration. Now it’s agent and human collaboration, and it turns out a lot of the same patterns around suggested edits, version history, and shared knowledge bases are really critical.

Anthropic: You’ve been using this yourself. What’s that been like?

Liu: The Managed Agents product is like a playground for me. Even with the early prototype, we saw 12 hours of prototyping work collapse into about 20 minutes. Then your whole team can jump in and refine it together.

When I was prototyping new features for Notion using the task board workflow, I had about 30 tasks. I took all of them and just dragged them to start. I went and got a snack, came back, and all the prototypes were made. Then I tagged in somebody on my team, and we jammed on the same output together right in Notion. We’ve turned AI solo work into a collaborative moment. That was the point where I was like, everybody should be doing this.

People now see Claude show up in their Notion task doing work, and they give a thumbs up or thumbs down. That’s an interface they already understand.

Anthropic: You’ve described teams deploying an army of agents: a separate Claude for each stage of work, mostly running on triggers. How do you make sure they act safely?

Liu: We’ve created a Claude agent for each stage: one that investigates, one that plans, and one that builds. What’s useful about that is each agent can have its own permissions, its own contexts, and its own automations. The review agent is managed by a few people, but many people can manage the investigator agent.

Every agent that you create is locked down from a permission standpoint by default, which means it starts private. You have to share it explicitly. Then we have a bunch of different access permissions: some people will only be able to chat with it, some people can trigger it, some people can edit it. When you have 20 or 30 people working on the same shared task board, how do you make sure that at the right point, the right person is brought in? The way that we think about solving the automated workflow is also solving the permissions and collaboration problems. Those go hand in hand.
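
A minimal sketch of that private-by-default model, with chat, trigger, and edit as separate grants per agent. The `Access` and `Agent` types and the user names are placeholders.

```python
from dataclasses import dataclass, field
from enum import Flag


class Access(Flag):  # Hypothetical encoding of the three access types.
    NONE = 0
    CHAT = 1
    TRIGGER = 2
    EDIT = 4


@dataclass
class Agent:
    name: str
    # Empty by default, so a new agent starts private.
    grants: dict[str, Access] = field(default_factory=dict)

    def can(self, user: str, needed: Access) -> bool:
        return needed in self.grants.get(user, Access.NONE)

    def share(self, user: str, access: Access) -> None:
        self.grants[user] = self.grants.get(user, Access.NONE) | access


# Hypothetical setup: one agent per stage, each with its own grants.
investigator = Agent("investigator")
reviewer = Agent("reviewer")

# Many people can manage the investigator.
for teammate in ("dev1", "dev2", "dev3"):
    investigator.share(teammate, Access.CHAT | Access.TRIGGER | Access.EDIT)

# Fewer people can manage the reviewer; dev2 may only chat with it.
reviewer.share("dev1", Access.CHAT | Access.TRIGGER | Access.EDIT)
reviewer.share("dev2", Access.CHAT)

print(reviewer.can("dev2", Access.TRIGGER))  # False
```

Storing grants on each agent, rather than on the board, is what lets one stage stay tightly held while another is open to the whole team.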


Anthropic: You preload Claude’s public skills, run a skills marketplace, and let agents maintain their own skills database. Why are skills such a big part of this?

Liu: Claude has a lot of great skills, so we preloaded the ones that are publicly available for making PowerPoints, PDFs, and docs. Within Notion, we have a whole marketplace of skills, and we’re letting folks bring in their own skills for their own Claude agent.

With skills, it’s more about how you do something, and not so much if it can do it. It’s not about knowing how to make a PowerPoint, but more about “Hey, this is our flavor of PowerPoint. This is how we like it written.”

A lot of these skills are basically auto-maintained. Once there’s a merged pull request or a completed task, Claude identifies the lessons the agent can learn and feeds them back into the skills as updates. Every time you say “this is a great prototype” or “this is a great PDF,” that feeds into the skills. The quality keeps improving without someone manually updating the knowledge base.
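
That feedback loop can be sketched as follows. In Liu’s description Claude identifies the lessons; here a plain prefix match on “Lesson:” is swapped in so the example runs without a model. `Outcome`, `Skill`, `extract_lessons`, the duplicate check, and the version counter are all hypothetical.

```python
from dataclasses import dataclass, field


@dataclass
class Outcome:  # Hypothetical record of finished work or user feedback.
    skill: str
    source: str  # For example "merged_pr", "completed_task", or "feedback".
    notes: list[str]


@dataclass
class Skill:  # Hypothetical entry in a skills database.
    name: str
    lessons: list[str] = field(default_factory=list)
    version: int = 1


def extract_lessons(outcome: Outcome) -> list[str]:
    """Stand-in for the model step: keep only notes prefixed with 'Lesson:'."""
    prefix = "Lesson:"
    return [n.removeprefix(prefix).strip() for n in outcome.notes if n.startswith(prefix)]


def update_skills(skills: dict[str, Skill], outcomes: list[Outcome]) -> None:
    """Fold new lessons into each skill, bumping its version only on change."""
    for outcome in outcomes:
        skill = skills.setdefault(outcome.skill, Skill(outcome.skill))
        changed = False
        for lesson in extract_lessons(outcome):
            if lesson not in skill.lessons:  # Skip exact duplicates.
                skill.lessons.append(lesson)
                changed = True
        if changed:
            skill.version += 1


# Hypothetical sample data.
skills: dict[str, Skill] = {}
update_skills(skills, [
    Outcome("slides", "feedback", ["Great deck.", "Lesson: one chart per slide"]),
    Outcome("slides", "completed_task",
            ["Lesson: one chart per slide", "Lesson: end with owners and dates"]),
    Outcome("slides", "feedback", ["Lesson: one chart per slide"]),  # Nothing new.
])
print(skills["slides"])
```

Bumping the version only when something changes would give a human reviewer a short list of updates to inspect.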

Anthropic: How do you think Notion changes over the next six months as a result of this?

Liu: The interface is becoming more about human beings reviewing the work of agents. We are the translation layer to agents. We’ll keep the same primitives around the page and the database, but we’re going to build a lot more around version control and humans in the loop.

The question becomes: how can humans become the reviewers of agentic work rather than directly the doers? I think that paradigm applies to a lot of AI.