Case study | Claude Platform

NRI cuts document review time in half with Claude in Amazon Bedrock

Industry: Professional services
Company size: Small
Product: Claude Platform
Partner: AWS
Location: Asia Pacific

50% faster reviews for complex Japanese business documents

Top performance in internal benchmarks with Claude 3.5 Sonnet

Nomura Research Institute (NRI), a leading Japanese consulting and IT solutions firm, uses Claude in Amazon Bedrock to automate the analysis of complex Japanese documents for clients in the financial, manufacturing, and distribution sectors. The result is measurable time savings and improved accuracy.

Key results:

  • 50% reduction in review times for complex Japanese business documents containing specialized terminology
  • Top performance in internal benchmarks using Claude 3.5 Sonnet
  • Significant time savings for clients, with AI usage expanding across departments

Meeting Japan’s business challenges with AI

NRI was formed through the merger of the original Nomura Research Institute, established in 1965 as Japan’s first private think tank, and Nomura Computer Systems, which introduced Japan’s first commercial computers. With nearly 60 years of history, NRI now provides services and solutions across four business segments: Consulting, Financial IT Solutions, Industrial IT Solutions, and IT Platform Services.

For over 20 years, NRI has been researching and developing natural language processing technologies in Japan for customer-facing services. As the country faces a labor shortage, NRI sees AI as a critical solution for businesses across sectors.

Takahiko Inaba, Head of AI at NRI, explained, “While AI began with basic applications, as we advance to more sophisticated implementations, we believe it can address various challenges faced by our customers. Generative AI can automate routine tasks, enhance productivity of existing workers, and provide 24/7 customer service capabilities—directly supplementing Japan’s workforce needs amid the country’s growing workforce shortage.”

NRI has developed a three-phase approach to AI adoption. The first phase applies AI to individual business operations, the second integrates it with enterprise-wide systems, and the third develops AI-native applications. This progression has enabled NRI to deliver measurable improvements to a diverse client base that includes top Japanese companies with global operations across many industries.

Selecting Claude for superior Japanese language comprehension

When building AI solutions for clients, NRI evaluates multiple AI models to determine the best fit for specific tasks. Instead of standard industry benchmarks, NRI develops custom tests based on real Japanese business operations to assess performance in practical settings.
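
NRI has not described its test harness here, so the following is only a minimal sketch of how such a task-specific comparison might look. It assumes each test case pairs a business document with the issues a human reviewer flagged, and it scores candidates with average F1, a metric chosen purely for illustration. All names, sample cases, and stub models are hypothetical.

```python
from dataclasses import dataclass
from typing import Callable

# Assumption: a model is any callable mapping a document to a set of issue labels.
Model = Callable[[str], set[str]]


@dataclass(frozen=True)
class Case:
    """Hypothetical test case: a document plus reviewer-labeled issues."""
    document: str
    expected: frozenset[str]


def f1(predicted: set[str], expected: frozenset[str]) -> float:
    """F1 over issue labels; reporting nothing on a clean document scores 1.0."""
    if not predicted and not expected:
        return 1.0
    hits = len(predicted & expected)
    return 2 * hits / (len(predicted) + len(expected))


def rank_models(models: dict[str, Model], cases: list[Case]) -> list[tuple[str, float]]:
    """Average each model's F1 across all cases and sort best first."""
    scores = {
        name: sum(f1(model(c.document), c.expected) for c in cases) / len(cases)
        for name, model in models.items()
    }
    return sorted(scores.items(), key=lambda item: item[1], reverse=True)


# Hypothetical cases and stub models standing in for real model calls.
cases = [
    Case("Total: 1,000 yen. Sum of items: 900 yen.", frozenset({"amount_mismatch"})),
    Case("No problems here.", frozenset()),
]
models: dict[str, Model] = {
    "careful_stub": lambda doc: {"amount_mismatch"} if "Sum" in doc else set(),
    "noisy_stub": lambda doc: {"amount_mismatch"},
}
ranking = rank_models(models, cases)
print(ranking)  # [('careful_stub', 1.0), ('noisy_stub', 0.5)]
```

Including clean documents in the test set matters in this sketch: a model that flags everything still catches the real issue but loses points for false alarms, which a human reviewer would otherwise have to dismiss.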

Through this evaluation process, NRI selected Claude in Amazon Bedrock to power a review system for Japanese business documents containing specialized terminology.

NRI was also impressed by Claude’s ability to accurately interpret and follow detailed business instructions. Yuki Kitamura, promotion leader in NRI’s AI Center of Excellence (AI-CoE), explained, “What surprised us was how Claude could understand and follow complex instructions where other AI models had more trouble.”

This capability proved valuable for Japanese business documents with distinctive formats and specialized terminology. Claude’s grasp of Japanese nuance made it the best fit for NRI’s document review system, where an accurate reading of context and business requirements is essential.

Transforming document review with Claude-powered analysis

NRI built its Claude solution in Amazon Bedrock. It was the first company in Japan to obtain the AWS Generative AI Competency and is the only one providing consulting and system integration services specific to generative AI. Its document review system works by:

  • Prompting Claude with checklists and complex Japanese documents containing specialized terminology (such as financial documents) to identify issues and suggest corrections
  • Storing past reviews in a database and drawing on them as few-shot examples in prompts
  • Matching human reviewer accuracy in identifying document issues
  • Filtering out common AI mistakes, like suggesting non-substantive changes
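
The prompting, few-shot, and filtering steps in this list could be sketched roughly as follows. This is not NRI’s implementation: the SQLite table, the character-bigram similarity used to pick examples, the JSON response format, the filter rule, and every function name are assumptions made for illustration. The model call uses the Amazon Bedrock Converse API through a client and model ID supplied by the caller.

```python
import json
import sqlite3
import unicodedata


def bigrams(text: str) -> set[str]:
    """Character bigrams, since Japanese text has no spaces between words."""
    return {text[i:i + 2] for i in range(len(text) - 1)}


def similar_reviews(db: sqlite3.Connection, document: str, k: int = 2) -> list[tuple]:
    """Return the k stored reviews with the highest Jaccard bigram overlap."""
    target = bigrams(document)

    def jaccard(row: tuple) -> float:
        other = bigrams(row[0])
        union = target | other
        return len(target & other) / len(union) if union else 0.0

    # Assumed schema: past_reviews(document TEXT, findings TEXT)
    rows = db.execute("SELECT document, findings FROM past_reviews").fetchall()
    return sorted(rows, key=jaccard, reverse=True)[:k]


def build_prompt(document: str, checklist: list[str], examples: list[tuple]) -> str:
    """Combine the checklist, few-shot examples, and target document."""
    parts = ["Review the document against this checklist:"]
    parts += [f"- {item}" for item in checklist]
    for past_doc, findings in examples:
        parts.append(f"Example document:\n{past_doc}\nExample findings:\n{findings}")
    parts.append(f"Document to review:\n{document}")
    # Assumed output contract; real replies may need stricter validation.
    parts.append('Reply with only a JSON array of {"original", "suggestion"} objects.')
    return "\n".join(parts)


def core_text(text: str) -> str:
    """Unify full/half-width forms, then drop whitespace and Japanese commas/periods."""
    text = unicodedata.normalize("NFKC", text)
    return "".join(ch for ch in text if not ch.isspace() and ch not in "、。")


def review(client, model_id: str, db: sqlite3.Connection,
           document: str, checklist: list[str]) -> list[dict]:
    """Request findings from the model and keep only substantive suggestions."""
    prompt = build_prompt(document, checklist, similar_reviews(db, document))
    response = client.converse(
        modelId=model_id,
        messages=[{"role": "user", "content": [{"text": prompt}]}],
    )
    blocks = response["output"]["message"]["content"]
    findings = json.loads(next(block["text"] for block in blocks if "text" in block))
    # Assumed filter: discard edits that vanish after normalization.
    return [f for f in findings
            if core_text(f["original"]) != core_text(f["suggestion"])]
```

In practice, client would be something like boto3.client("bedrock-runtime"). The filter deliberately leaves ASCII periods and commas alone, because a change from 1.5 to 15 in a financial document is substantive even though only punctuation differs.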

Delivering measurable business impact across industries

NRI’s Claude-powered document review system has transformed workflows across industries, cutting review times by 50% and freeing more time for customer engagement. NRI’s client reports significant work-hour savings and plans to expand the system to more departments.

NRI applies its generative AI expertise across the securities, banking, distribution, and manufacturing sectors. This broad adoption helps address Japan’s labor shortage while modernizing operations for major clients.

NRI’s internal production innovation efforts have also demonstrated AI’s value, with productivity improvements of up to 85% in testing processes and 40% in development processes. These results support NRI’s continued expansion of AI across Japanese businesses.

The company’s AI Center of Excellence coordinates knowledge sharing between industry teams, ensuring efficient solution deployment while maintaining security standards. This organizational approach has established NRI as Japan’s trusted AI implementation partner, uniquely offering both consulting and system integration services.

Building Japan’s AI-powered business future

NRI envisions AI adoption progressing through multiple phases, from basic information systems to business analytics and ultimately company-wide productivity innovations.

The company anticipates specialized AI for specific industries, with fine-tuned models and AI agents emerging as new business tools. This strategy aligns with NRI’s philosophy of “creating a sustainable future society” through digital transformation, with AI becoming integral to business operations.

“I personally love Claude. It’s my favorite AI model,” said Kitamura. “I’m excited to show Japanese companies how to use it in their businesses.” Through its partnership with Anthropic and AWS, NRI is transforming Japan’s business landscape, turning AI from a technological novelty into an essential driver of the country’s economic future.