Case study | Claude Agent SDK

OffDeal powers every stage of M&A advisory with one Claude-based agent

Industry: Financial services
Company size: Small
Product: Claude Agent SDK, Claude Platform
Location: North America

25% to 85% internal eval accuracy after migrating to the Claude Agent SDK and refining MCP design and prompting

5 to 8 concurrent deals managed by each banker, with AI handling work across every phase of the deal lifecycle

OffDeal is an AI-native investment bank that helps founder-led businesses sell their companies. By pairing bankers with software engineers, the firm brings full-service M&A advisory to businesses making $1 to $20 million in annual profit, the largest segment of the market by deal count but historically the least served.

With Claude, OffDeal:

  • Increased eval accuracy from 25% to 85% after switching to the Claude Agent SDK and iterating on MCP design and prompting
  • Cut API call failures caused by context overflow to zero overnight
  • Consolidated 12+ independent agentic workflows into a single general-purpose agent, Archie
  • Enabled each banker to manage 5 to 8 concurrent deals, with AI handling work across every phase of the deal lifecycle
  • Built a buyer sourcing agent that runs autonomously for up to 4 hours, researching potential acquirers across 10 different sourcing methods
  • Equipped each banker to meet 2 to 3 new potential clients per day, supported by AI-generated prep and materials
  • Closed 8 deals totaling $91M in transaction value in the firm’s first year, with a team of two bankers

The challenge

Context, not intelligence, as the bottleneck

OffDeal uses AI across virtually every stage of a deal, from originating new clients to finding buyers, preparing materials, and running diligence. “I think we’re the only investment bank in the world that has more engineers than bankers,” said Ori Eldarov, CEO and founder at OffDeal. “We have 5 engineers and 4 bankers right now.” Before the Claude Agent SDK, each of these workstreams ran on its own dedicated agentic workflow: one for building seller lists, another for buyer lists, another for creating confidential investment memorandums, and so on.

“Each individual API call was smart,” Eldarov explained. “But because we had to define the best way to solve a certain problem in advance, if we came across a problem outside the predefined instructions, the models did very poorly.” The brittleness compounded with scale: OffDeal was growing fast, and every time a standard operating procedure changed, the corresponding workflow broke.

But the deepest constraint was context. A single deal can involve more than a hundred million tokens of relevant information: buyer profiles, past transactions, financial documents, market data. “The gap was coming not from the model intelligence, but from context, lack of context,” Eldarov said. The team had been using a long-context model from another provider, packing the full context into each call because that preserved accuracy better than retrieval-augmented generation (RAG). The approach worked until a request exceeded the million-token limit, at which point the API call simply failed.
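A minimal sketch of that failure mode, using the million-token limit and the hundred-million-token deal size described above. The function names, the exception class, and the per-document token counts are hypothetical, not OffDeal’s code or any provider’s API.

```python
import math

CONTEXT_LIMIT = 1_000_000  # the million-token limit from the text


class ContextOverflowError(Exception):
    """Hypothetical stand-in for a provider rejecting an oversized request."""


def pack_full_context(doc_tokens, limit=CONTEXT_LIMIT):
    """Hypothetical helper: put every document in one call, or fail outright."""
    total = sum(doc_tokens)
    if total > limit:
        raise ContextOverflowError(f"{total:,} tokens exceeds {limit:,}")
    return total


def min_windows(doc_tokens, limit=CONTEXT_LIMIT):
    """Lower bound on the context windows needed to read everything once."""
    return math.ceil(sum(doc_tokens) / limit)


# Assumed sizes: 20,000 tokens per document, for illustration only.
small_deal = [20_000] * 40
large_deal = [20_000] * 5_000

print(pack_full_context(small_deal))  # 800000
print(min_windows(large_deal))        # 100
```

There is no gradual degradation: the small deal fits, while the large one needs at least 100 full windows and raises an error if packed into a single call.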

Building agents with the Claude Agent SDK

The Claude Agent SDK is a collection of tools that helps developers build powerful agents on top of Claude Code.

The solution

Claude Agent SDK for subagent orchestration

The team started investigating solutions: custom compaction, auto-summarization, and structured note-taking. Then they came across an early blog post about the Claude Agent SDK. “It seems like this is a solved problem with coding when you’re traversing super large codebases,” Eldarov noted. “How different is really traversing a bunch of files on different buyers from that?”

The Agent SDK’s built-in context management, including subagent orchestration and automatic compaction, meant the team could stop building workarounds and focus on banking workflows.
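A toy simulation can show why these two mechanisms keep the main agent’s context bounded. It does not use the Agent SDK’s API or reflect its internals: every name and number here is hypothetical, word counts stand in for tokens, and truncation stands in for a model-written summary.

```python
def count_tokens(text):
    """Assumption: one word equals one token."""
    return len(text.split())


def summarize(text, max_tokens):
    """Assumption: truncation stands in for a model-written summary."""
    return " ".join(text.split()[:max_tokens])


def run_subagent(document, report_tokens=20):
    """Hypothetical subagent: reads a whole document, returns a short report."""
    return summarize(document, report_tokens)


class Orchestrator:
    """Hypothetical main agent that compacts its history before overflowing."""

    def __init__(self, limit):
        self.limit = limit
        self.history = []
        self.compactions = 0

    def used(self):
        return sum(count_tokens(message) for message in self.history)

    def add(self, message):
        if self.used() + count_tokens(message) > self.limit:
            # Compaction: replace the history with one quarter-window summary.
            merged = " ".join(self.history)
            self.history = [summarize(merged, self.limit // 4)]
            self.compactions += 1
        self.history.append(message)


# 100 documents of 500 tokens each, against a 200-token main context.
documents = [" ".join(["word"] * 500) for _ in range(100)]
agent = Orchestrator(limit=200)
peak = 0
for doc in documents:
    agent.add(run_subagent(doc))  # only the report enters the main context
    peak = max(peak, agent.used())

print(peak, agent.compactions)  # 200 13
```

In this sketch, subagents limit how much each document adds to the main context, and compaction limits how much accumulates over a long run. The tradeoff is that any detail a summary drops has to be fetched again from the source.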

Archie, OffDeal’s Claude-powered agent, drafts personalized chaser emails to 34 buyers from within the firm’s Deal Portal. All names shown have been modified to preserve client confidentiality.

One agent across the entire deal lifecycle

Since December, OffDeal has consolidated nearly all of its AI workloads into Archie, a single general-purpose agent built on the Claude Agent SDK. Archie is connected to more than 20 data sources and handles work across every phase of a deal.

Instead of hardcoding each workflow, the team now builds modular capabilities it calls “skills”: self-contained instructions that Archie can combine and apply flexibly. Take buyer sourcing: finding the right 300 to 400 potential acquirers out of millions of companies and tens of thousands of private equity firms. An experienced banker typically uses roughly 10 different approaches, from checking past deal activity to scanning company websites for active acquisition mandates and current portfolio investments. The banker works across all of them simultaneously, using findings from one to refine another.

OffDeal encoded that expertise into a buyer sourcing skill. A long-running agent now handles the work autonomously for up to 4 hours, researching buyers across all 10 methods, cross-referencing findings, and recursively refining its search. It vets each candidate individually, at a depth that would be difficult to sustain manually across hundreds of candidates. The same buyer list would traditionally take a team of analysts more than a week to assemble and cost upward of $12,000. The agent produces it for roughly $200 in compute. And because it can programmatically sweep every permutation of sector, geography, and acquisition history, “it surfaces buyers that a human team would be unlikely to find regardless of time or budget,” Eldarov added.
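One way to picture that loop is an iterative search in which every vetted buyer becomes a new lead for every method. The sketch below assumes that structure; it is not OffDeal’s skill. The three lookup tables, the buyer names, the vetting rule, and the ranking by number of agreeing methods are all hypothetical.

```python
from collections import defaultdict


def source_buyers(seed, methods, vet, max_rounds=10):
    """Hypothetical loop: feed each round's new buyers back into every method."""
    evidence = defaultdict(set)  # buyer -> names of methods that surfaced it
    searched = set()
    frontier = {seed}
    for _ in range(max_rounds):
        searched |= frontier
        for name, method in methods.items():
            for lead in frontier:
                for buyer in method(lead):
                    if buyer != seed and vet(buyer):
                        evidence[buyer].add(name)
        frontier = set(evidence) - searched  # found but not yet searched from
        if not frontier:
            break
    # Cross-reference: buyers confirmed by more methods rank higher.
    return sorted(evidence, key=lambda b: (-len(evidence[b]), b))


# Made-up data standing in for real research tools.
PAST_DEALS = {"Target": ["Buyer A"], "Buyer A": ["Buyer C"]}
MANDATES = {"Target": ["Buyer A", "Buyer B", "Buyer X"]}
PORTFOLIOS = {"Buyer B": ["Buyer C"], "Buyer C": ["Buyer D"]}

methods = {
    "past_deals": lambda lead: PAST_DEALS.get(lead, []),
    "mandates": lambda lead: MANDATES.get(lead, []),
    "portfolios": lambda lead: PORTFOLIOS.get(lead, []),
}

# Assumed vetting rule: Buyer X is a poor fit and is rejected.
ranked = source_buyers("Target", methods, vet=lambda b: b != "Buyer X")
print(ranked)  # ['Buyer A', 'Buyer C', 'Buyer B', 'Buyer D']
```

Buyer D appears only in the third round, reached through Buyer C, so a single pass from the seed company would miss it.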

The skill architecture also opened up iteration to non-engineers. When OffDeal needed branded presentation capabilities, it was a banker, not an engineer, who built the skill. The banker taught Claude the firm’s design system: fonts, margins, indentation, and 20 different slide templates. “End-to-end, no engineering was required, and now every banker on the team can use it,” Eldarov said. “We’ve created hundreds of decks since then.” Each deck takes about an hour with Archie, compared to the 30 to 40 hours a traditional team would spend on research, production, and review cycles.
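A rough sketch of why this needs no engineering: if a skill is just written instructions plus a note on when to use them, adding one changes data, not code. The skill names, trigger words, and instruction text below are hypothetical, and keyword matching is a simplification of how an agent would judge relevance; this is not the Agent SDK’s skill format.

```python
import re

# Hypothetical registry: each skill is plain text plus words that trigger it.
skills = {
    "buyer_sourcing": {
        "triggers": {"buyers", "acquirers"},
        "instructions": "Research acquirers across all sourcing methods.",
    },
}


def select_skills(task, registry):
    """Assumption: keyword overlap stands in for the model's relevance check."""
    words = set(re.findall(r"[a-z]+", task.lower()))
    return sorted(name for name, s in registry.items() if s["triggers"] & words)


def build_prompt(task, registry):
    """Combine the instructions of every matching skill with the task."""
    parts = [registry[name]["instructions"] for name in select_skills(task, registry)]
    return "\n".join(parts + [f"Task: {task}"])


# Adding a capability is one new entry; the functions above stay unchanged.
skills["branded_deck"] = {
    "triggers": {"deck", "slides"},
    "instructions": "Follow the firm's fonts, margins, and slide templates.",
}

task = "Build a deck summarizing likely buyers"
print(select_skills(task, skills))  # ['branded_deck', 'buyer_sourcing']
```

A request that touches two capabilities picks up both sets of instructions, whereas a hardcoded workflow would need a new branch for each combination.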

The outcome

A step change in accuracy and capacity

The impact showed up immediately. Context overflow failures, previously a persistent source of broken workflows, dropped to zero. “We basically never ran out of tokens after that,” Eldarov said. “We just stopped getting that error.”

With reliability solved, the accuracy gains followed. OffDeal tracks them with an internal eval that scores Archie’s accuracy on complex, multi-part M&A queries executed over real production data, often spanning 10 million to more than 100 million tokens of deal context. Each test case is evaluated against actual deal outcomes and human-verified data. “Just switching to the SDK moved our score on that eval from 25% to 60%,” Eldarov said. “That’s a massive climb on an eval, just from switching a few lines of code.” He noted that the 60% figure is a composite score across complex qualitative and quantitative rubrics, not a simple pass/fail rate. Since then, improvements to MCP design and prompting have pushed the score to 85%.
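A small example may clarify how a composite score differs from a pass/fail rate. It assumes a weighted average of rubric ratings; the rubric names, weights, and ratings are invented for illustration and do not describe OffDeal’s actual eval.

```python
from statistics import mean

# Hypothetical rubric weights.
WEIGHTS = {"facts": 5, "quantitative": 3, "qualitative": 2}


def case_score(ratings):
    """Weighted average of one test case's ratings, each between 0 and 1."""
    weighted = sum(WEIGHTS[name] * ratings[name] for name in WEIGHTS)
    return weighted / sum(WEIGHTS.values())


def composite_score(cases):
    """Partial credit: average the per-case scores."""
    return mean(case_score(case) for case in cases)


def pass_rate(cases):
    """All-or-nothing: a case passes only with full marks on every rubric."""
    return mean(all(v == 1 for v in case.values()) * 1.0 for case in cases)


# Made-up ratings for three test cases.
cases = [
    {"facts": 1.0, "quantitative": 1.0, "qualitative": 1.0},  # scores 1.00
    {"facts": 1.0, "quantitative": 0.5, "qualitative": 0.5},  # scores 0.75
    {"facts": 0.5, "quantitative": 0.0, "qualitative": 0.5},  # scores 0.35
]

print(f"{composite_score(cases):.0%}")  # 70%
print(f"{pass_rate(cases):.0%}")        # 33%
```

The same answers yield very different numbers, so a composite percentage should not be read as the share of queries answered perfectly.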

Each OffDeal banker now manages 5 to 8 concurrent deals and meets 2 to 3 new potential clients per day, supported by Archie’s ability to rapidly prepare materials and generate analysis. In its first year, the firm closed 8 deals totaling $91M in transaction value with a team of two bankers, in a market where a single deal typically takes 9 to 12 months. In 2026, OffDeal’s average deal size climbed from $11M to over $20M.

The team can also prototype new capabilities in Claude Code and push them to production almost overnight, because both environments run on the same SDK.

A year in, the new process is working. Businesses that historically couldn’t attract investment banking coverage now get the same rigor of process, from buyer sourcing to deal execution, that was once reserved for much larger transactions. OffDeal plans to expand beyond its current focus on sell-side M&A, adding buy-side advisory, capital raises, and debt origination as it works toward becoming a full-service investment bank. “Effectively, Archie is your deal team,” Eldarov said. “You basically get the hive mind of the firm available to you.”
