Case study | Claude Code

OpusClip builds its GTM engine with Claude Code

Industry: Software
Company size: Startup
Location: North America

100% automated sales call review coverage, up from 5–10% manual review

$200K+ in new pipeline, surfaced from a single customer insight

OpusClip is an AI video clipping platform used by more than 16 million creators and media companies to turn long-form content into short-form social video. Six months ago, no one on OpusClip’s B2B revenue team had written production code. Today, using Claude Code, the ten-person team builds and maintains its own call intelligence, renewal automation, and customer dashboards.

With Claude Code, OpusClip:

  • Increased sales call review coverage from 5–10% manual to 100% automated, with structured coaching briefs generated for every conversation
  • Surfaced $200K+ in new pipeline after a single call transcript revealed a previously undetected customer support routing issue
  • Built an ROI calculator in 60 minutes after weeks of failed internal attempts, unblocking five enterprise deals in the first month
  • Delivered a customer dashboard prototype in one week with real data, buying the engineering team time to build the production version
  • Reduced renewal brief preparation from hours to minutes per account, now fully automated and visible in HubSpot

The challenge

Sellers stretched thin, context scattered everywhere

OpusClip’s B2B team was growing fast and running into familiar pain. Franz-Josef Schrepf, Head of Enterprise Revenue and Partnerships, managed six sales and customer success reps but had visibility into only a fraction of their work. “I could sit in on maybe two or three calls per week,” Schrepf said. “The rest was invisible unless someone wrote up call notes, which were unreliable and often missed the most important details.”

With so few calls observed, the vast majority of rep performance went unreviewed. Renewal prep meant hours of manual work per account: screenshotting dashboards, downloading contracts, pulling transcripts, copying notes. Context was scattered across five or six tools. Patterns predicting churn existed in the sales data, but no one had the bandwidth to quantify them.

By September 2025, Schrepf had scoped a go-to-market (GTM) software stack to address these gaps: revenue intelligence, sales engagement, data enrichment, signal providers, and CRM middleware. Combined, the tools would have cost six figures and taken months to roll out, with significant overlap between vendors. In October, he started experimenting with Claude Code.

The solution

Selecting Claude Code for GTM engineering

OpusClip’s engineering team was already using Claude Code, but no one had brought it to the GTM side of the business. Once Schrepf saw what was possible, the conversation shifted from buying software to building tools. “Claude Code made more sense for us than buying more software,” said Blake Umlauf, GTM Engineer. “For a small team like ours, it lets us move quickly and build lightweight tools, creating workflows that fit the way we work.”

For Umlauf, what made Claude Code work as a building tool was how it handled existing code. “It actually read my existing scripts before writing new ones,” he said. “It behaved like a teammate who’d read the repo, not a stranger pasting snippets.”

The tipping point came when the team started feeding call transcripts into Claude Code. It surfaced a conversation with a customer who had tried to upgrade six times in two weeks but kept being misrouted by OpusClip’s support chatbot. The customer signed a $20K annual plan that same day, and once the routing issue was fixed, that channel generated more than $200K in additional pipeline.

From call transcripts to cross-functional intelligence

The core workflow is call intelligence, and the weekly revenue report runs in two steps. First, a custom Zoom MCP (Model Context Protocol) server that the team built with Claude Code automatically pulls all external call transcripts, and Claude Code spawns parallel subagents that distill each call into a structured summary. Then a second session gathers those summaries, along with data from HubSpot, Linear, and internal call transcripts, and writes an eight-section executive brief that includes a coaching brief for each rep and sections tailored to product, marketing, and GTM. The whole process takes about 15 minutes.
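
The two-step report follows a fan-out, fan-in pattern: summarize calls independently, then merge the results with CRM data. The minimal sketch below shows only that shape and is not OpusClip’s implementation. A thread pool stands in for parallel subagents, a simple question filter stands in for the model’s summary, and all class names, fields, and sample data are hypothetical.

```python
from collections import defaultdict
from concurrent.futures import ThreadPoolExecutor
from dataclasses import dataclass


@dataclass(frozen=True)
class Call:
    # Hypothetical fields; a real transcript source would return more.
    rep: str
    account: str
    transcript: str


@dataclass(frozen=True)
class Summary:
    rep: str
    account: str
    questions: tuple[str, ...]


def summarize(call: Call) -> Summary:
    """Stand-in for one subagent: keep only lines that end in a question mark."""
    lines = (line.strip() for line in call.transcript.splitlines())
    questions = tuple(line for line in lines if line.endswith("?"))
    return Summary(call.rep, call.account, questions)


def summarize_all(calls: list[Call], workers: int = 4) -> list[Summary]:
    """Step 1 (fan-out): summarize calls concurrently, preserving input order."""
    with ThreadPoolExecutor(max_workers=workers) as pool:
        return list(pool.map(summarize, calls))


def coaching_briefs(
    summaries: list[Summary], deal_values: dict[str, int]
) -> dict[str, list[str]]:
    """Step 2 (fan-in): join summaries with CRM deal values and group by rep."""
    briefs: defaultdict[str, list[str]] = defaultdict(list)
    for s in summaries:
        value = deal_values.get(s.account, 0)  # 0 if the CRM has no open deal
        briefs[s.rep].append(
            f"{s.account} (${value:,}): {len(s.questions)} question(s)"
        )
    return dict(briefs)


# Invented sample data, for illustration only.
calls = [
    Call("ana", "Acme", "Can we add seats?\nThanks."),
    Call("ben", "Globex", "Looks good."),
]
print(coaching_briefs(summarize_all(calls), {"Acme": 12_000}))
```

Splitting the work this way means the second step reads compact summaries rather than every raw external transcript.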

The move from Claude Opus 4.5 to 4.6 made a practical difference: the larger context window lets the team load multiple call transcripts and data exports into a single session. MCP servers connect Claude Code to HubSpot, Mixpanel, Zoom, Linear, Clay, and n8n.
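
One way to share such connections across a team is a project-level .mcp.json file, which Claude Code reads from the repository root. The sketch below generates an entry for a locally run server, here a Python script launched over stdio; the server name, script path, and environment variable names are hypothetical, since OpusClip’s actual configuration isn’t described.

```python
import json


def stdio_server(script: str, env_vars: list[str]) -> dict:
    """Describe a local MCP server that is launched as a subprocess."""
    return {
        "command": "python",
        "args": [script],
        # Write ${NAME} references so secret values never land in the repo.
        "env": {name: f"${{{name}}}" for name in env_vars},
    }


# Hypothetical server name, script path, and variable names.
config = {
    "mcpServers": {
        "zoom-transcripts": stdio_server(
            "servers/zoom_mcp.py", ["ZOOM_CLIENT_ID", "ZOOM_CLIENT_SECRET"]
        )
    }
}

# Save this output as .mcp.json at the repository root.
print(json.dumps(config, indent=2))
```

Each teammate then supplies credentials through their own environment, while the list of servers stays under version control.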

Feature requests now surface with exact customer quotes and deal sizes attached, automatically mapped to Linear tickets. Product marketers get competitive intelligence from calls they never joined. The business development (BDR) team gets ideal customer profile (ICP) patterns distilled from conversations it didn’t have.
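
Attaching deal sizes to requests makes it possible to rank tickets by the revenue behind them. The sketch below illustrates the idea under loose assumptions: plain keyword overlap is swapped in for whatever matching Claude performs, and the ticket IDs, quotes, deal sizes, and threshold are all hypothetical.

```python
import re
from collections import defaultdict
from typing import Optional


def keywords(text: str) -> set[str]:
    """Lowercase words of four or more letters, a crude filter for filler words."""
    return set(re.findall(r"[a-z]{4,}", text.lower()))


def best_ticket(
    quote: str, tickets: dict[str, str], min_shared: int = 2
) -> Optional[str]:
    """Return the ticket whose title shares the most keywords, if enough overlap."""
    scores = {
        tid: len(keywords(quote) & keywords(title)) for tid, title in tickets.items()
    }
    if not scores:
        return None
    best = max(scores, key=scores.get)
    return best if scores[best] >= min_shared else None


def rank_requests(requests: list[tuple[str, int]], tickets: dict[str, str]) -> list:
    """Group (quote, deal size) pairs by ticket and sort by total deal value."""
    grouped = defaultdict(lambda: {"value": 0, "quotes": []})
    for quote, deal_size in requests:
        key = best_ticket(quote, tickets) or "UNMATCHED"
        grouped[key]["value"] += deal_size
        grouped[key]["quotes"].append(quote)  # keep the customer's exact words
    return sorted(grouped.items(), key=lambda kv: kv[1]["value"], reverse=True)


# Invented tickets and requests, for illustration only.
tickets = {"T-1": "Bulk export clips", "T-2": "Custom caption fonts"}
requests = [
    ("We need bulk export for every clip", 15_000),
    ("Can we upload custom fonts?", 8_000),
    ("Bulk export would save us hours", 10_000),
    ("Do you support SSO?", 5_000),
]
for ticket, info in rank_requests(requests, tickets):
    print(ticket, info["value"], info["quotes"])
```

Keeping an explicit unmatched bucket, rather than forcing every quote onto a ticket, leaves new requests visible for someone to triage.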

“Claude will feed back the top 10 decisions I need to make this week, flag topics for my 1-on-1s with team members, and surface cross-functional updates,” Schrepf said. “Suddenly the dots between sales, product, marketing, and CS connected themselves.”

The team also used Claude Code to build an ROI calculator for live sales calls. Schrepf fed it transcripts from internal meetings and asked it to design the calculator. Within 60 minutes, it produced a spreadsheet the sales team now uses daily, detailed enough to build a business case but simple enough for customers to experiment with. It unblocked five deals in the first month.
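
The spreadsheet’s formulas aren’t published, so the sketch below shows only one plausible core for such a calculator: value the editing hours saved, then compare that value with the annual cost. The labor-savings model, parameter names, and figures are all assumptions made for illustration.

```python
from dataclasses import dataclass


@dataclass(frozen=True)
class Roi:
    hours_saved: float      # per year
    annual_savings: float   # dollars per year
    roi: float              # net gain divided by cost (2.0 means 200%)
    payback_months: float


def estimate_roi(
    clips_per_month: int,
    manual_hours_per_clip: float,
    tool_hours_per_clip: float,
    hourly_rate: float,
    annual_cost: float,
) -> Roi:
    """Hypothetical model that counts labor savings as the only benefit."""
    if annual_cost <= 0:
        raise ValueError("annual_cost must be positive")
    hours = clips_per_month * 12 * (manual_hours_per_clip - tool_hours_per_clip)
    savings = hours * hourly_rate
    # With no savings, the purchase never pays back.
    payback = annual_cost / (savings / 12) if savings > 0 else float("inf")
    return Roi(hours, savings, (savings - annual_cost) / annual_cost, payback)


# Invented inputs: 200 clips/month, 1 h by hand vs. 0.25 h, $40/h, $24,000/year.
print(estimate_roi(200, 1.0, 0.25, 40, 24_000))
```

With those invented inputs, the model saves 1,800 hours ($72,000) a year, for a 200% return and a four-month payback. Limiting the model to a handful of inputs is what would let a customer change a number mid-call and see the effect.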

Every workflow follows the same method. A new use case starts with unstructured data: screenshots, CSVs, and text files dragged into Claude Code. Once the team validates the output, it turns the process into a Claude Code skill and uploads it to a shared GitHub repo. Because the skill includes the instructions, it teaches the process as it runs it. When someone runs /renewal-analysis, Claude Code shows a checklist of uploads: the contract PDF, an admin dashboard screenshot, and a user export CSV. Minutes later, the team has a structured renewal brief with a health scorecard, risk assessment, pricing options, and call prep scripts, with no separate training doc needed.
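
The sketch below is a hypothetical helper script such a skill could bundle, not the team’s actual skill. The three checklist items come from the workflow described here; matching by file extension, the accepted image formats, and the function names are the sketch’s own choices.

```python
from pathlib import PurePath

# This sketch recognizes each checklist item by file extension alone.
CHECKLIST = {
    "Contract PDF": {".pdf"},
    "Admin dashboard screenshot": {".png", ".jpg", ".jpeg"},
    "User export CSV": {".csv"},
}


def missing_inputs(files: list[str]) -> list[str]:
    """Return the checklist items that none of the uploaded files satisfy."""
    suffixes = {PurePath(name).suffix.lower() for name in files}
    return [
        label for label, accepted in CHECKLIST.items() if accepted.isdisjoint(suffixes)
    ]


def render_checklist(files: list[str]) -> str:
    """Format the checklist with [x] for uploaded items and [ ] for missing ones."""
    missing = set(missing_inputs(files))
    return "\n".join(
        f"[{' ' if label in missing else 'x'}] {label}" for label in CHECKLIST
    )


# Hypothetical uploads: the screenshot has not been provided yet.
print(render_checklist(["contract.PDF", "users.csv"]))
```

Showing what is still missing is part of how a workflow can teach itself: a new hire learns which inputs a renewal brief needs simply by running it.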


The outcome

Revenue leaders writing production workflows

The tools the GTM team built weren’t handed down from engineering. “I’m a revenue leader, not an engineer,” Schrepf said. “I’ve never written production code. But after a few weeks with Claude Code, I was building workflows that my team uses daily.”

The shift extended across the team. Umlauf went from BDR to GTM Engineer and is now the team’s most engaged member. Revenue Operations Manager Patrick Donnelly automated renewal prep and now focuses on customer health scoring and pipeline automation. The shared GitHub repo of skills doubles as onboarding: new team members clone it on day one and immediately have access to /renewal-analysis, /morning-brief, /call-coaching, and every other workflow the team has built.

What’s next

OpusClip’s next step is moving from on-demand workflows to proactive ones: agents that flag risks and surface insights continuously rather than waiting for a slash command or a scheduled report. The team is building toward three use cases:

  • An agent that triages inbound campaign replies by classifying intent and drafting responses in each account executive’s (AE’s) voice
  • A pre-call research agent that listens for new calendar events and drops a brief into the meeting 12 hours before it starts
  • An account-health watcher for customer success managers (CSMs) that continuously monitors usage, support, and CRM data and surfaces churn risk or expansion opportunities before either side has asked

“We’ve already validated the workflows,” Schrepf said. “Now we want them running continuously.”
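
For the pre-call research agent, running continuously mostly comes down to deciding when a brief is due. The minimal sketch below assumes a periodic polling job rather than calendar push notifications. Only the 12-hour lead time comes from the team’s plan; the event fields, function names, and sent-brief tracking are hypothetical.

```python
from dataclasses import dataclass
from datetime import datetime, timedelta, timezone

LEAD_TIME = timedelta(hours=12)


@dataclass(frozen=True)
class Event:
    # Hypothetical subset of a calendar event.
    id: str
    start: datetime


def briefs_due(events: list[Event], now: datetime, sent: set[str]) -> list[str]:
    """Return IDs of upcoming meetings inside the lead window with no brief yet."""
    return [
        e.id
        for e in events
        if e.id not in sent and e.start - LEAD_TIME <= now < e.start
    ]


def poll(events: list[Event], now: datetime, sent: set[str]) -> list[str]:
    """Run one polling pass and record each due ID so it is briefed only once."""
    due = briefs_due(events, now, sent)
    sent.update(due)  # a real agent would record this after delivery succeeds
    return due


# Invented events: one meeting in 10 hours, one in 30 hours.
now = datetime(2026, 1, 5, 9, 0, tzinfo=timezone.utc)
events = [
    Event("demo", now + timedelta(hours=10)),
    Event("renewal", now + timedelta(hours=30)),
]
print(poll(events, now, set()))  # ['demo']
```

Checking a window instead of an exact timestamp means a meeting booked with less than 12 hours’ notice still gets a brief on the next pass.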
