Case study | Claude Platform

Orange localizes manga at an unprecedented scale with Claude

Industry: Entertainment
Company size: Small
Product: Claude Platform
Location: Asia Pacific

5-7x efficiency improvements over existing processes
10x improvement in delivery capacity, from 5 to 50 books per month

Orange, a leading manga startup, uses Claude to deliver English translations of digital manga to a global audience. Claude automates complex translation tasks while preserving the natural dialogue and character voices that make manga unique.

With Claude, Orange:

  • Achieves 5-7x efficiency improvements over existing processes
  • Has increased delivery capacity from 5 to 50 books per month, a 10x improvement
  • Has reduced generation time from over 10 hours to under 2 hours per manga volume
  • Maintains a 50-75% adoption rate for Claude-generated translations
  • Successfully translates complex elements like onomatopoeia and specialized expressions
  • Enables translators to focus on creative and nuanced aspects of localization
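
A quick back-of-the-envelope check shows how these figures fit together. The symbols are introduced here only for illustration: $C$ is delivery capacity in books per month and $T$ is generation time in hours per volume.

$$
\frac{C_{\text{after}}}{C_{\text{before}}} = \frac{50}{5} = 10,
\qquad
T_{\text{before}} > 10,\; T_{\text{after}} < 2 \;\Rightarrow\; \frac{T_{\text{before}}}{T_{\text{after}}} > \frac{10}{2} = 5
$$

The per-volume time savings imply a speedup of more than 5x in generation time.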

Meeting global demand for translated manga

The manga industry faces a massive translation bottleneck. Only 2% of Japanese manga is officially translated, even as demand grows with anime's rising popularity. Because manga combines cultural context, visuals, text, and specialized expressions, translating it is challenging and time-consuming.

"By developing a more efficient translation process, we aim to deliver all manga to everyone, creating a world where all can enjoy manga and ensuring creators receive proper returns for their work," said Rei Kuroda, VP of Studio Localization/Head of International Business at Orange.

Selecting Claude for superior translation capabilities

Orange worked with professional translators to evaluate the capabilities of various AI models. Kuroda said, "Our existing model couldn't solve several issues, but Claude 3 Opus solved every issue that we had. Our translators were very surprised and strongly recommended Opus for translation."

"Our Claude-powered agent model creates translations that feel natural and authentically capture the characters' tone and personality, while traditional machine and LLM-based translation struggle with 'mechanical accuracy.'"

The support experience also set Anthropic apart. Kuroda said, "The sales, support, and marketing teams were fantastic. AI companies don't usually offer so much support for startups, but the Anthropic team is unique in that regard."

Transforming manga localization with AI

Orange's technical implementation combines multiple AI technologies with Claude at its core:

  • Translation agent model powered by Claude for core translation tasks
  • Integration with inpainting technology to handle visual elements
  • Direct image input capabilities with Claude 3.5 Sonnet, eliminating the need for intermediate processing steps
  • Quality assurance automation to streamline the review process
  • Claude-assisted software development and internal tool creation
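
One way the translation, inpainting, and quality assurance components could fit together is sketched below. This is a minimal illustration rather than Orange's actual system: the `Bubble` record, the `localize_page` function, the stub `translate` and `inpaint` callbacks, the sample dialogue, and the 40-character length check are all hypothetical.

```python
from dataclasses import dataclass
from typing import Callable


@dataclass
class Bubble:
    """Hypothetical record for one text region on a manga page."""
    speaker: str
    source: str
    translation: str = ""
    cleaned: bool = False


def localize_page(
    bubbles: list[Bubble],
    translate: Callable[[str, str], str],
    inpaint: Callable[[Bubble], None],
    max_chars: int = 40,  # assumed limit for fitting text in a bubble
) -> tuple[list[Bubble], list[Bubble]]:
    """Translate and clean each bubble, then split by a simple QA check."""
    passed, flagged = [], []
    for bubble in bubbles:
        # The speaker is passed along so a model could keep character voice.
        bubble.translation = translate(bubble.speaker, bubble.source)
        inpaint(bubble)
        # Automated QA (assumed rule): flag empty or overlong translations.
        if bubble.translation and len(bubble.translation) <= max_chars:
            passed.append(bubble)
        else:
            flagged.append(bubble)
    return passed, flagged


# Hypothetical stand-in for a Claude call: a fixed lookup table.
GLOSSARY = {"ありがとう": "Thanks!", "ドン": "BOOM"}


def stub_translate(speaker: str, source: str) -> str:
    return GLOSSARY.get(source, "")


def stub_inpaint(bubble: Bubble) -> None:
    # A real step would erase the original lettering from the artwork;
    # this stub only records that the step ran.
    bubble.cleaned = True


page = [Bubble("hero", "ありがとう"), Bubble("sfx", "ドン"), Bubble("rival", "まさか")]
passed, flagged = localize_page(page, stub_translate, stub_inpaint)
print([b.translation for b in passed])  # ['Thanks!', 'BOOM']
print([b.speaker for b in flagged])     # ['rival']
```

In a design like this, the automated check does not replace human review; it points translators to the lines most likely to need attention first.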

The migration to Claude 3.5 Sonnet brought significant improvements. Kuroda said, "It's now faster and cheaper, provides more concise expressions, closer to the style of manga." Because the model processes images directly, Orange has removed intermediate steps from its workflow. The team also applies translations to the images themselves, which integrates translation into the design process and eliminates the need for multiple design or translation tools.
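
To make direct image input concrete, here is a minimal sketch that packages a page image and instructions into a single request body in the shape used by Anthropic's Messages API. The `build_page_request` helper, the prompt wording, the style notes, the token limit, and the specific model version are assumptions for illustration, not Orange's configuration. The sketch only builds the request and does not send it.

```python
import base64


def build_page_request(png_bytes: bytes, style_notes: str) -> dict:
    """Hypothetical helper: bundle a page image with translation instructions."""
    encoded = base64.b64encode(png_bytes).decode("ascii")
    return {
        "model": "claude-3-5-sonnet-20240620",  # assumed model version
        "max_tokens": 1024,  # assumed limit
        # Assumed prompt: character voice guidance goes in the system prompt.
        "system": f"You localize manga into natural English. {style_notes}",
        "messages": [
            {
                "role": "user",
                "content": [
                    # The page itself is sent as a base64-encoded image block.
                    {
                        "type": "image",
                        "source": {
                            "type": "base64",
                            "media_type": "image/png",
                            "data": encoded,
                        },
                    },
                    {
                        "type": "text",
                        "text": "Translate each speech bubble and sound effect in reading order.",
                    },
                ],
            }
        ],
    }


# Placeholder bytes stand in for the contents of a real PNG file.
request = build_page_request(b"fake-png-bytes", "Keep the hero's lines short and casual.")
print([block["type"] for block in request["messages"][0]["content"]])  # ['image', 'text']
```

Sending the artwork alongside the instructions lets the model see expressions and panel layout while it translates, rather than working from text extracted in a separate step.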

Delivering impact for creators and readers

The impact extends beyond efficiency gains to the quality of the final product. Manga artist Yajima said, "I'm comfortable with Orange's localization process. While AI plays a role, professionals polish the dialogue and capture the characters' nuances. It's great to see the care translators, typesetters, and others put into staying true to the story's original intent and world-building. I'm genuinely happy with how the English versions turn out."

Yajima continued, "As an artist, it's always exciting to see my work shared in other languages. It's a chance to connect with readers I never imagined reaching before. For those of us creating stories in niche or unique genres, having more people experience and enjoy our work is really rewarding. Through Orange's process, I'd love to see my manga translated into not just English but as many languages as possible, so readers worldwide can enjoy it."

Building a global future for manga

Orange aims to use AI to break down language barriers in entertainment, making manga accessible to readers worldwide while ensuring proper compensation for creators. The company also plans to expand its use of Claude beyond manga to anime and other forms of entertainment.

Kuroda concluded, "We hope to continue being partners who engage in open communication while exploring how this new technology can enrich us creatively. We aspire to collaborate beyond the boundaries of countries like Japan and the United States, creating global value together."
