Case study | Claude Platform

Otter transforms meetings into lasting organizational knowledge with Claude

Industry: Software
Company size: Small
Product: Claude Platform
Location: North America

50 million meetings summarized annually

200K context window improved transcript processing

Otter, a leading AI meeting assistant, is redefining how organizations unlock value from their conversations. By combining Claude with its proprietary AI models, Otter automatically summarizes discussions, identifies action items, and extracts meaningful insights. AI-powered Chat supports collaboration, and its Channel Chat feature lets teams hold focused, topic-specific discussions with both colleagues and AI.

Last year, Otter announced that it had used its own model to summarize over 50 million meetings. Now, with the help of Claude, Otter can extract more valuable insights from the millions of meetings it processes every day.

Capturing institutional knowledge

Organizations worldwide face a critical challenge: how to transform the flood of daily conversations into lasting institutional knowledge. Richard Tasker, Director of Product Management at Otter, explained, “Otter is no longer just a transcriber. While being a system of record for conversations is great, it’s evolving into an assistant that helps you do your job better and get work done faster.”

Why Otter chose Claude

After carefully evaluating performance, cost, and security, Otter decided to switch from another large language model provider to Claude.

Claude’s 200K-token context window dramatically improved Otter’s ability to process long meeting transcripts. Tasker explained that while testing other models, the team “had to make compromises in our solution.” Claude’s larger context window eliminated those constraints.
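
A rough back-of-the-envelope sketch can show why window size matters for long transcripts. Only the 200K figure comes from this case study. The rate of about 200 tokens per minute of speech, the 2,000 tokens reserved for instructions and output, the 8,000-token comparison window, and the function name are all illustrative assumptions, not Otter’s actual numbers or design.

```python
# Assumption: roughly 200 tokens per minute of transcribed speech.
TOKENS_PER_MINUTE = 200
# Assumption: tokens set aside in each request for instructions and the reply.
RESERVED_TOKENS = 2_000


def requests_needed(meeting_minutes: int, context_window: int) -> int:
    """Hypothetical helper: how many pieces must a transcript be split into?"""
    usable = context_window - RESERVED_TOKENS
    if usable <= 0:
        raise ValueError("context window too small for the reserved tokens")
    transcript_tokens = meeting_minutes * TOKENS_PER_MINUTE
    # Integer ceiling division; any meeting needs at least one request.
    return max(1, -(-transcript_tokens // usable))


# A two-hour meeting is about 24,000 tokens under these assumptions.
print(requests_needed(120, 8_000))    # 4 (hypothetical smaller window)
print(requests_needed(120, 200_000))  # 1 (fits in a single request)
```

When a transcript has to be split, each piece is processed without seeing the others, so the partial results must be stitched together afterward. A window large enough for the whole meeting avoids that step.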

Privacy and security requirements were equally crucial. Tasker said, “The Anthropic team was really accommodating in working with us. One of our requirements was zero data retention with Anthropic, which they agreed to. That was key for us.”

The combination of technical capabilities and competitive pricing made enterprise-wide deployment feasible. Despite the logistics of switching platforms, Otter completed the integration without delaying its launch. Otter now uses Claude for many new features because it allows quick experimentation and gives the team an easy way to gather customer feedback on whether a feature is useful.

How Claude delivers organizational impact

Claude powers features that transform how organizations capture and use their collective knowledge, delivering value to everyone from individual users to enterprise teams.

For individual users, Otter saves significant time in information retrieval and meeting follow-up. Product managers, researchers, and consultants can instantly surface insights from information-dense meetings through natural language queries. “Having meetings summarized and actions identified removes that legwork. You don’t have to have that next meeting to recap what you discussed last time,” explained Tasker.

For sales teams, Otter automatically analyzes sales calls according to established methodologies and syncs insights directly to CRMs like Salesforce and HubSpot. This automation keeps revenue teams aligned without requiring manual documentation. “That’s a huge time saver and also just the value of having your Salesforce or HubSpot CRM up to date with what’s going on in the deal,” said Tasker.
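
One way such a sync might be structured is to have the model return its call analysis as JSON and then map that JSON onto CRM fields. The minimal sketch here assumes BANT (budget, authority, need, timeline) as the sales methodology; the case study does not say which methodologies Otter supports. The JSON shape, field names, and function are hypothetical and do not reflect Otter’s implementation or the Salesforce or HubSpot schemas.

```python
import json

# Assumption: BANT criteria mapped to hypothetical CRM field names.
FIELD_MAP = {
    "budget": "deal_budget_notes",
    "authority": "deal_decision_maker",
    "need": "deal_customer_need",
    "timeline": "deal_timeline",
}


def build_crm_update(model_output: str) -> dict:
    """Hypothetical helper: turn a model's JSON call analysis into CRM fields."""
    extracted = json.loads(model_output)
    if not isinstance(extracted, dict):
        raise ValueError("expected a JSON object from the model")
    update = {}
    for criterion, crm_field in FIELD_MAP.items():
        value = extracted.get(criterion)
        # Skip missing, null, or blank values so existing CRM data is not erased.
        if isinstance(value, str) and value.strip():
            update[crm_field] = value.strip()
    return update


# Invented sample output for a call that covered need and timeline only.
sample = '{"budget": null, "need": "Faster onboarding", "timeline": "Q3"}'
print(build_crm_update(sample))
```

Sending only the fields a call actually covered lets each conversation add to the deal record rather than overwrite it.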

At the organizational level, Otter breaks down traditional information silos by making its platform accessible across departments. Unlike specialized tools whose cost limits them to specific teams, Otter is priced competitively enough for company-wide deployment. “The value is in having everybody using the same AI meeting note taker regardless of which virtual meeting platform is used,” Tasker added, explaining that this is crucial for seamless information exchange and handoffs between teams.

Otter has become a living knowledge hub for all of an organization’s meetings. “Our institutional knowledge, our spoken knowledge, is inside of Otter,” Tasker said. By continuously capturing critical context across teams and syncing real-time conversation insights to key business systems, Otter helps organizations stay current, learn from live interactions, and make better-informed decisions both in the moment and over time.

[Images: two Otter product screens]

Looking forward

Otter envisions AI meeting agents taking on increasingly sophisticated roles in workplace communication and collaboration. Tasker described the company’s vision: “When my avatar joins a meeting, it will know everything I know: every conversation, document, Slack message, and email.” These avatars will be able to represent users in some meetings while people focus on higher-value work. With Claude as a trusted technology partner, Otter continues to push the boundaries of how AI can enhance human communication and knowledge sharing.