Case study | Claude

Pacific Community Ventures scales worker feedback 10x with Claude

Industry: Beneficial Deployments
Company size: Small
Location: North America

~300 workers reached in one nationwide voice survey, up from 12 in a comparable focus group

10x+ the scale of qualitative research the team can now run with Claude

Pacific Community Ventures (PCV) is a mission-driven community lender that backs small business owners who can’t access capital or quality mentorship from traditional banks, with the goal of creating good jobs in the communities it serves. That work has two halves: conducting research that centers the workers and owners behind the numbers, and moving capital to entrepreneurs whom conventional finance overlooks. PCV supports both with Claude-powered solutions built by its own team: AIKKA, its voice survey tool, and an underwriting co-pilot in early development.

With Claude, Pacific Community Ventures:

  • Reached close to 300 small business workers in a single nationwide voice survey, uncovering a depth of insight that had previously required a 12-person focus group run over several weeks.
  • Scaled its qualitative research to 10x what the same small team could manage before.
  • Collected responses in clients’ native languages and tagged them for sentiment and theme at scale.
  • Shifted its data scientists from coding every response to running spot checks, freeing time for deeper analysis.
  • Synthesized anonymized worker feedback for small business owners, creating feedback loops that strengthen retention and job satisfaction, a practice often out of reach for businesses of that size.

The challenge

Lending fairly at scale

PCV’s research only works if it reflects what people actually experience, and its lending only works if it reaches the people the rest of finance won’t. Both halves of the work share a problem: the tools built to do them at scale tend to lose the individual person. “We could send standard surveys out at scale, but you don’t get into the real nuance,” said Sachi Shenoy, Chief Data Officer at Pacific Community Ventures. “You don’t lift people’s voices and their stories in that format.”

On the research side, PCV faced a tradeoff. A multiple-choice survey could reach hundreds of clients at once but reduced their answers to checkboxes, while the one-on-one conversations that captured real depth reached only a handful. On the lending side, the issue is who gets a fair hearing. The entrepreneurs PCV serves often apply with sparse financials, no credit score, and no banking history: the exact profile a conventional risk model is built to screen out. Underwriters have always made those calls through hours of conversation. The question was whether AI could speed that up without importing the biases community lenders exist to correct.

The solution

A voice survey that captures what people mean

PCV’s answer on the research side is AIKKA, a smartphone tool it built more than three years ago. Clients who opt in answer open-ended questions by speaking, up to five minutes at a time, in their native language. An engine transcribes every response, and Claude tags it for sentiment, emotion, and theme, feeding a dashboard that updates as answers arrive. While the underlying technology supports a broad range of languages, PCV’s testing has confirmed accuracy specifically in English, Spanish, Hindi, and Punjabi.
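The flow of a single response (transcribe, tag, update the dashboard) can be sketched in a few lines. This is a minimal illustration, not AIKKA’s code: every class and function name is hypothetical, the language codes are an assumption, and simple stubs stand in for the transcription engine and the call to Claude.

```python
from collections import Counter
from dataclasses import dataclass, field
from typing import Callable

MAX_SECONDS = 5 * 60  # responses run up to five minutes
# Languages with confirmed accuracy; using ISO 639-1 codes is an assumption.
VALIDATED_LANGUAGES = {"en", "es", "hi", "pa"}


@dataclass
class Tags:
    """Hypothetical shape of the tags returned for one response."""
    sentiment: str
    emotions: list[str]
    themes: list[str]


@dataclass
class Dashboard:
    """Running totals that are updated as each answer arrives."""
    sentiments: Counter = field(default_factory=Counter)
    emotions: Counter = field(default_factory=Counter)
    themes: Counter = field(default_factory=Counter)
    unvalidated_language: int = 0

    def update(self, tags: Tags, language: str) -> None:
        self.sentiments[tags.sentiment] += 1
        self.emotions.update(tags.emotions)
        self.themes.update(tags.themes)
        if language not in VALIDATED_LANGUAGES:
            self.unvalidated_language += 1  # count these for extra review


def process_response(
    audio: bytes,
    seconds: int,
    language: str,
    transcribe: Callable[[bytes, str], str],
    tag: Callable[[str], Tags],
    dashboard: Dashboard,
) -> Tags:
    if seconds > MAX_SECONDS:
        raise ValueError("response is longer than five minutes")
    transcript = transcribe(audio, language)  # speech to text
    tags = tag(transcript)                    # sentiment, emotion, theme
    dashboard.update(tags, language)
    return tags


# Stubs (assumptions) standing in for the transcription engine and the model call.
def fake_transcribe(audio: bytes, language: str) -> str:
    return audio.decode("utf-8")


def fake_tag(transcript: str) -> Tags:
    return Tags("mixed", ["hopeful", "uncertain"], ["scheduling"])


board = Dashboard()
process_response(b"Me gusta el equipo", 42, "es", fake_transcribe, fake_tag, board)
```

Passing the transcription and tagging steps in as functions keeps them swappable, so the same pipeline could be pointed at a different provider without other changes.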

The choice of AI model mattered. Building AIKKA, the team ran the same voice transcripts through several providers, watching how each categorized, or “coded,” the responses. “When we compared across providers for the level of nuance and the accuracy of the coding, Claude always won out,” Shenoy said.
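One possible way to structure such a comparison is to score each provider’s codes against a human-coded reference for the same transcripts. PCV’s actual evaluation method is not described here; the reference set, the use of Jaccard overlap as the score, and the provider names and labels are all illustrative assumptions.

```python
from statistics import mean


def jaccard(a: set[str], b: set[str]) -> float:
    """Overlap between two label sets: 1.0 is identical, 0.0 is disjoint."""
    if not a and not b:
        return 1.0
    return len(a & b) / len(a | b)


def rank_providers(reference, outputs):
    """Rank providers by mean overlap with the human-coded reference."""
    scores = {
        name: mean(
            jaccard(coded.get(rid, set()), labels)
            for rid, labels in reference.items()
        )
        for name, coded in outputs.items()
    }
    return sorted(scores.items(), key=lambda item: item[1], reverse=True)


# Invented toy data (assumption), not real evaluation results.
reference = {"r1": {"pay", "schedule"}, "r2": {"growth", "uncertainty"}}
outputs = {
    "provider_a": {"r1": {"pay", "schedule"}, "r2": {"growth"}},
    "provider_b": {"r1": {"pay"}, "r2": {"growth"}},
}
ranking = rank_providers(reference, outputs)
print(ranking)  # [('provider_a', 0.75), ('provider_b', 0.5)]
```

A score like this speaks to accuracy; judging nuance still means reading the outputs side by side.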

The gap showed up on the messy, human answers. A worker might be upbeat about some things and unsure about others. Other providers averaged it out: mostly positive, call it positive. Claude held onto the contradictions.

“Claude would say something like, ‘tepid positivity mixed with uncertainty, and there’s uncertainty around how long this respondent might remain in their job, which is leading to some hesitation,’” Shenoy explained. “It was going so much deeper. It seemed to have its finger on the pulse of human emotion.” PCV moved to Claude exclusively, running AIKKA on Claude Opus through the API. The surveys run as part of PCV’s national Good Jobs Community of Practice program among small business owners and their workers.
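The difference between averaging an answer out and keeping its contradictions can be shown with a small sketch. It assumes a hypothetical JSON reply in which a model labels each topic in a response separately; the schema, stance names, and sample content are invented for illustration and are not AIKKA’s format.

```python
import json
from collections import Counter

# Hypothetical model reply (assumption): one stance per topic in the answer.
sample_reply = """
{"aspects": [
  {"topic": "coworkers", "stance": "positive"},
  {"topic": "pay", "stance": "positive"},
  {"topic": "how long they will stay", "stance": "uncertain"}
]}
"""


def collapse(aspects: list[dict]) -> str:
    """Majority vote: mostly positive becomes simply 'positive'."""
    return Counter(a["stance"] for a in aspects).most_common(1)[0][0]


def preserve(aspects: list[dict]) -> dict:
    """Group topics by stance and flag answers that hold more than one."""
    by_stance: dict[str, list[str]] = {}
    for a in aspects:
        by_stance.setdefault(a["stance"], []).append(a["topic"])
    return {"mixed": len(by_stance) > 1, "by_stance": by_stance}


aspects = json.loads(sample_reply)["aspects"]
print(collapse(aspects))           # positive
print(preserve(aspects)["mixed"])  # True
```

The collapsed label drops the one signal an owner worried about retention would most want to see: the worker’s uncertainty about staying.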

An underwriting co-pilot built on Claude

Underwriting turns on the same thing AIKKA does: the story underneath the financials. The predictive credit risk model PCV is building is entirely its own. It is a machine learning classifier, not a large language model, and it is trained only on PCV’s historical inclusive lending data. That is by design.

“It is designed for us, by us, with us,” said Bulbul Gupta, CEO and President of Pacific Community Ventures. “We did not want a financial model trained on what traditional finance considers successful, because that would bring in exclusion to the very entrepreneurs we exist to include.”
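The type of classifier PCV uses is not specified, so the following sketch swaps in a plain logistic regression to show the idea of learning only from a lender’s own history. The two features, the 0-to-1 scaling, the missing-score indicator, and the toy records are all assumptions.

```python
import math


def encode(cash_flow: float, credit_score):
    """Encode a missing credit score as an explicit flag instead of dropping the applicant."""
    missing = credit_score is None
    # Layout (assumption): bias term, cash flow, score, score-missing flag.
    return [1.0, cash_flow, 0.0 if missing else credit_score, float(missing)]


def predict(weights, features) -> float:
    """Estimated probability of repayment."""
    z = sum(w * x for w, x in zip(weights, features))
    return 1.0 / (1.0 + math.exp(-z))


def train(history, lr: float = 0.5, epochs: int = 2000):
    """Fit logistic regression by stochastic gradient descent on log loss."""
    weights = [0.0] * 4
    for _ in range(epochs):
        for cash_flow, score, repaid in history:
            x = encode(cash_flow, score)
            error = predict(weights, x) - repaid
            weights = [w - lr * error * xi for w, xi in zip(weights, x)]
    return weights


# Invented toy records: (cash flow, credit score or None, repaid), scaled 0 to 1.
own_history = [
    (0.9, None, 1), (0.8, 0.7, 1), (0.7, None, 1),
    (0.3, None, 0), (0.2, 0.6, 0), (0.1, None, 0),
]
weights = train(own_history)
strong = predict(weights, encode(0.85, None))
weak = predict(weights, encode(0.15, None))
```

Because this history includes borrowers with no credit score who repaid, the model can learn that a missing score is not by itself a reason to decline.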

A classifier only reads numbers, though. In practice, underwriters balance financial indicators with qualitative signals to reach a decision. Without Claude, an applicant might go through three or four rounds of phone calls while an underwriter builds an evidence base. “They might not have a long banking history or a strong credit score, but we’re going to take a bet on this entrepreneur based on full context,” Shenoy explained.

That evidence gathering is the target of PCV’s second Claude build: an underwriting co-pilot. Through the API, Claude will read applications and pull out the qualitative information underwriters rely on, then tag and quantify it to feed the predictive model. The team is starting with the backlog, running Claude over historical applications. The co-pilot will then do the same for every new application that comes in.
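A rough sketch of the tag-and-quantify step might look like this. The signal names, rating scale, evidence check, and application fields are hypothetical, and a stub replaces the API call to Claude; none of it is drawn from PCV’s co-pilot.

```python
# Hypothetical qualitative signals and rating scale (assumptions).
SIGNALS = ["industry_experience", "customer_demand", "community_ties"]
SCALE = {"weak": 0.25, "moderate": 0.5, "strong": 1.0}


def quantify(text: str, tags: dict) -> dict:
    """Turn tags into numbers, keeping only those backed by a quote from the text."""
    features = {}
    for name in SIGNALS:
        tag = tags.get(name)
        supported = (
            tag is not None and bool(tag["evidence"]) and tag["evidence"] in text
        )
        features[name] = SCALE[tag["rating"]] if supported else 0.0
        # A separate flag lets the model tell "not mentioned" apart from "weak".
        features[name + "_missing"] = 0.0 if supported else 1.0
    return features


def build_row(application: dict, extract) -> dict:
    """Join financial indicators with quantified qualitative signals."""
    text = application["narrative"]
    return {**application["financials"], **quantify(text, extract(text))}


# Stub (assumption) standing in for the model call.
def fake_extract(text: str) -> dict:
    return {
        "industry_experience": {"rating": "strong", "evidence": "ten years"},
        "customer_demand": {"rating": "moderate", "evidence": "long waitlist"},
    }


backlog = [{
    "narrative": "I cooked for ten years before opening my own food truck.",
    "financials": {"cash_flow": 0.6},
}]
rows = [build_row(app, fake_extract) for app in backlog]
```

Using one function for both historical and new applications keeps the features consistent between training and scoring. In the example, the customer demand tag is dropped because its quoted evidence does not appear in the application.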

The work is early. PCV has set aside two months for testing, with a rollout targeted for late September if all goes well. The co-pilot augments the underwriters’ decisions in a way that “never replaces the human,” Shenoy said.

“What we’re hoping is that this helps us speed up the decisions to get to yes, and allows our underwriting team to spend more time building trust and outreach in our communities and getting more maybes to yes,” Gupta added. “That helps us deploy affordable capital into the communities faster, scaling efficiencies at an important time for our economy. As a nonprofit responsible small business lender, it is a rare competitive advantage our field needs to compete with much larger venture-backed fintechs who offer higher rates.”

The outcome

Capturing depth at scale

The clearest proof is on the research side. With Claude as the engine, PCV’s most recent worker voice survey reached close to 300 workers nationwide for a research paper on job quality. The comparison Shenoy reaches for is a focus group of 12, run by the same team over several weeks two years earlier.

“An effort like that would have been nearly impossible for a relatively small team,” Shenoy said. “Now we’re surfacing the same depth of information from 300 people in a much shorter amount of time. And we’re just getting started.”

That single survey reflects a broader shift. Across its qualitative research, the team now works at 10x or more its old scale, and how it spends its time has changed too. In AIKKA’s early days, the data scientist still reviewed nearly everything by hand. Over the past year, confidence in Claude’s tagging grew enough that the team moved to spot checks, which freed them for the analysis itself.
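A spot-check routine could be as simple as drawing a random sample for human review and widening the review if agreement drops. The 10 percent sample, the minimum sample size, the 90 percent threshold, and the function names are illustrative assumptions rather than PCV’s settings.

```python
import random


def pick_spot_checks(ids: list[int], percent: int = 10, minimum: int = 5, seed: int = 0):
    """Randomly choose responses for a person to code by hand."""
    size = (len(ids) * percent + 99) // 100  # percentage, rounded up
    size = min(len(ids), max(minimum, size))  # at least `minimum`, at most all
    return random.Random(seed).sample(ids, size)


def needs_wider_review(model_tags: dict, human_tags: dict, threshold: float = 0.9) -> bool:
    """Return True when model and reviewer agree on too few sampled responses."""
    matches = sum(model_tags[i] == label for i, label in human_tags.items())
    return matches / len(human_tags) < threshold


sample = pick_spot_checks(list(range(300)))
print(len(sample))  # 30
```

A fixed seed makes the sample reproducible, so a second reviewer can check the same responses.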

“Claude has brought the analysis time down massively,” Gupta added. “It’s still on our team to monitor, evaluate, and assess the insights, and communicate the ‘so what’ to external stakeholders.”

That reach also benefits the owners PCV serves, most of whom run small businesses without the HR teams larger companies rely on to hear from their people. Workers tell an anonymous survey things they would never say to their boss, and PCV packages those responses, names stripped out, into feedback on retention and satisfaction that owners can act on.
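Packaging responses for an owner might be sketched as two steps: redact known names, then group by theme. Matching against a list of names, the minimum group size of three, and the sample responses are assumptions; PCV’s actual anonymization process is not described beyond removing names.

```python
import re


def redact(text: str, names: list[str]) -> str:
    """Replace any listed name with a placeholder, ignoring case."""
    if not names:
        return text
    # Longest names first so full names match before their parts.
    ordered = sorted(names, key=len, reverse=True)
    pattern = r"\b(?:" + "|".join(re.escape(n) for n in ordered) + r")\b"
    return re.sub(pattern, "[name]", text, flags=re.IGNORECASE)


def owner_report(responses: list[dict], names: list[str], min_group: int = 3) -> dict:
    """Group redacted comments by theme and hide themes with too few responses."""
    by_theme: dict[str, list[str]] = {}
    for r in responses:
        by_theme.setdefault(r["theme"], []).append(redact(r["text"], names))
    return {t: c for t, c in by_theme.items() if len(c) >= min_group}


# Invented sample responses (assumption).
responses = [
    {"theme": "scheduling", "text": "Maria posts the schedule late."},
    {"theme": "scheduling", "text": "Shifts change without notice."},
    {"theme": "scheduling", "text": "I want more weekend options."},
    {"theme": "pay", "text": "I have not had a raise."},
]
report = owner_report(responses, ["Maria"])
print(report["scheduling"][0])  # [name] posts the schedule late.
```

The group-size rule matters because on a small team a lone comment can identify its author even with the name removed.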

“Being able to share that feedback back with business owners has been game-changing for them,” Shenoy said. The worker surveys show what the approach can do at scale. The underwriting work is where PCV hopes to feel it next.
