Q&A | Claude

A conversation with Pacific Community Ventures on building AI for fair lending

Pacific Community Ventures (PCV) is a community development financial institution (CDFI) based in the Bay Area. A mission-driven lender, it backs small business owners overlooked by traditional banks so they can create good jobs, and its research and data work reaches nationally. PCV uses Claude across that work, from a voice survey tool that gathers candid feedback from workers to an underwriting co-pilot in early development. Chief Data Officer Sachi Shenoy and CEO and President Bulbul Gupta sat down with Anthropic in June 2026 to talk about why a community lender is building its own AI rather than adopting the credit risk models built for traditional finance, the national data commons PCV is starting, and the mission that drives the work.

Anthropic: As a community lender, how is AI changing the way you approach your work?

Sachi Shenoy, Pacific Community Ventures: It is accelerating our work in almost every way, shape, and form. Lending is at the core of what we do, and we’ve been developing a predictive financial model with AI to augment our underwriters’ decisions, so we can get capital to the small business owners who need it faster. It’s also supporting our impact measurement and management work.

A lot of the work you’ve built with Claude relies on human judgment. How do you think about what stays with your team?

Shenoy: With lending, Claude comes in on the qualitative side. A lot of applicants have sparse financials and no credit history. The thing underwriters rely on most is what they learn in conversation. We use Claude to pull all of the qualitative signals out of an application and quantify them so it can feed the model. The financial model augments our underwriters’ decisions. It never replaces the human. These are decisions about a person, not a credit score, and that judgment has to stay with our underwriters.
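
To make the "quantify" step concrete, here is a minimal sketch of how qualitative signals could become numeric inputs for a model. It is an illustration, not PCV's code. It assumes the language model has already returned its reading of an application as JSON; the signal names, the 1-to-5 scale, the `_missing` flags, and the `to_features` helper are all hypothetical.

```python
import json

# Hypothetical signal names; the interview does not describe PCV's schema.
SIGNALS = ("industry_experience", "customer_demand", "plan_clarity")


def to_features(extraction: str) -> dict:
    """Hypothetical helper: turn JSON ratings (assumed 1 to 5, or null) into features."""
    ratings = json.loads(extraction)
    features = {}
    for name in SIGNALS:
        rating = ratings.get(name)
        if rating is None:
            # No evidence found: use a placeholder value and flag the gap.
            features[name] = 0.0
            features[f"{name}_missing"] = 1.0
        elif rating in (1, 2, 3, 4, 5):
            # Rescale the 1-to-5 rating onto the range 0 to 1.
            features[name] = (rating - 1) / 4
            features[f"{name}_missing"] = 0.0
        else:
            # Reject anything off the scale rather than pass it to the model.
            raise ValueError(f"invalid rating for {name}: {rating!r}")
    return features


# Invented example of an extraction result for one application.
example = '{"industry_experience": 5, "customer_demand": 3, "plan_clarity": null}'
features = to_features(example)
```

The separate missing flag matters when applications are sparse: it lets a model tell "not mentioned" apart from "rated poorly". The function produces only model inputs, so the lending decision is left to the underwriter.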

Bulbul Gupta, Pacific Community Ventures: On the research side, Claude helps us reach many more people, but the analysis is still done by humans on our team. Reaching more people is one thing. Deciding what their feedback actually means is the part that stays with us.

You’ve been deliberate about not simply adopting the financial models built for traditional finance. Why?

Bulbul Gupta, Pacific Community Ventures: AI is coming into more and more financial decision-making. It already exists in traditional finance in investment banking and banking. CDFIs were intentionally created as an industry about 35 years ago to meet low- and moderate-income entrepreneurs and communities where banks and traditional financial institutions have historically excluded, or don’t do small enough checks to reach them. So we do not want to bring in a financial model based on what is considered successful in traditional finance. It would disrupt the whole point of the existence of our field. Our whole journey these last few years has been figuring out how to train a financial model on our own inclusive lending data, intentionally designed to serve low- and moderate-income, underserved communities and entrepreneurs. It is designed for us, by us, with us. Our values, our mission.

That financial model is trained only on your own historical lending data. You’re now extending the idea beyond PCV with a data commons, a shared pool of lending data from CDFIs across the country. How does it work?

Shenoy: Our financial model uses a machine learning classifier trained only on data points from PCV’s lending history. We’re also helping a cohort of other CDFIs build customized financial models, each trained only on their own historical data. The larger effort is the data commons, something we launched in June 2026. We invited CDFIs across the country to contribute de-identified historical data, bring it all into the commons so we get adequate data volume, and then we’ll train a much larger predictive financial model on the amalgamation of all those data sets.
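
The contribute, pool, and train sequence can be sketched in a few lines. This is an illustration under stated assumptions, not the commons' actual pipeline: the interview does not name the classifier, so logistic regression stands in for it, and the field names, helper functions, training settings, and loan records are all hypothetical.

```python
import math

# Hypothetical shared schema: two model inputs and one outcome label.
FEATURES = ("debt_to_revenue", "years_in_business")
SHARED_FIELDS = FEATURES + ("repaid",)


def deidentify(records):
    """Hypothetical helper: keep only allowlisted fields before data leaves a CDFI."""
    return [{field: record[field] for field in SHARED_FIELDS} for record in records]


def predict(weights, row):
    """Estimated probability of repayment; weights[0] is the intercept."""
    z = weights[0] + sum(w * row[f] for w, f in zip(weights[1:], FEATURES))
    return 1 / (1 + math.exp(-z))


def train(rows, rate=0.1, epochs=2000):
    """Fit logistic regression (an assumed stand-in) by batch gradient descent."""
    weights = [0.0] * (len(FEATURES) + 1)
    for _ in range(epochs):
        gradient = [0.0] * len(weights)
        for row in rows:
            error = predict(weights, row) - row["repaid"]
            gradient[0] += error
            for i, feature in enumerate(FEATURES, start=1):
                gradient[i] += error * row[feature]
        # Step against the average gradient of the log loss.
        weights = [w - rate * g / len(rows) for w, g in zip(weights, gradient)]
    return weights


# Invented toy records for two hypothetical lenders.
cdfi_a = [
    {"owner": "A1", "debt_to_revenue": 0.2, "years_in_business": 6, "repaid": 1},
    {"owner": "A2", "debt_to_revenue": 0.9, "years_in_business": 1, "repaid": 0},
]
cdfi_b = [
    {"owner": "B1", "debt_to_revenue": 0.3, "years_in_business": 4, "repaid": 1},
    {"owner": "B2", "debt_to_revenue": 0.8, "years_in_business": 2, "repaid": 0},
]

local_model = train(cdfi_a)                        # one CDFI's own history only
commons = deidentify(cdfi_a) + deidentify(cdfi_b)  # pooled, owner field dropped
pooled_model = train(commons)                      # trained on all contributions
```

An allowlist is used so that any field not explicitly approved is dropped by default. Removing direct identifiers is only one part of de-identification, since combinations of the remaining fields can still point to a specific borrower.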

Underneath the lending and the research is the idea of a good job. What does that mean, and why small businesses?

Gupta: Our affordable capital and our mentorship are for small business owners who are largely lower and moderate income, so that they and their workers have economic mobility through the power of a good quality job. Half of working Americans are employed at small businesses, and they are the hardest to reach. They don’t have big teams or HR resources, and a lot of economic mobility work is focused on medium and larger companies. How do we complement what they don’t have access to and give them a feedback loop, with their consent and their workers’ consent? Then, knowing what’s working and not working, we shape the ecosystem that shows up for small business owners: capital providers, technical assistance providers, policy makers, other funders. We want that amplifier effect. It is meant to shape an ecosystem with research-driven insights.

Shenoy: For over a decade, PCV has been a leader in our field on worker voice and on what it means when we say good jobs—really getting at the definitions of a good job and the policy implications. Those are the audiences we have in mind when we put out this kind of work.

You take this work beyond PCV, too. Who else are you building for?

Shenoy: The Radiant Data Hub is one of the programs I oversee at PCV, and its mission is to augment the data and AI capabilities of other mission-driven investors. We focus on peer CDFIs, but if others are doing similar, mission-aligned work, we are open to working with them as well. A recent example is an organization called Sheconomy. The founder, Janine, wanted to model what today’s world would look like if, back in 1925, women had earned just as much as men and been just as represented in the economy and politics. We used Claude to help tie historical economics research together into the data-backed headlines behind their national campaign.

What’s the larger goal behind a campaign like that?

Gupta: The activation is getting people who have never seen themselves as an investor to reimagine what the world could look like if they used the economic power they already have. The work Janine does, and that several of us do in our own ways, is to activate women to see themselves as investors. In 2017, for the first time in U.S. history, women owned 51% of the assets in this country. With the $53 trillion wealth transfer happening from boomers to Gen X and millennials, women control more and more. Janine runs a national network called Invest for Better, and there are so many other circles of women investing in women.

What’s next on your list?

Shenoy: One thing I’d love to build with Claude is our own internal knowledge base. Like any nonprofit, we’re sitting on so much information, and much of it in our staff’s heads in different shapes and forms. I’d love to wrap that all up into something rich enough that everyone at PCV can self-serve when they need a historical data point or a stat for a report. I know we can get there.

Gupta: The bigger thing we are building toward is a national financial model designed for underserved entrepreneurs and communities, built from the data of CDFIs across the country rather than borrowed from anyone else.