Case study | Claude Platform

Palo Alto Networks accelerates secure software development with Claude and Google Cloud

Industry: Cybersecurity
Company size: Large
Product: Claude Platform
Partner: Google
Location: North America

20-30% increase

in feature development velocity

3,500 developers

onboarded and ramping up

Palo Alto Networks, the world’s largest cybersecurity company, uses Claude on Google Cloud to enhance developer productivity across its global engineering organization while maintaining stringent security standards.

With Claude on Google Cloud, Palo Alto Networks achieved:

  • A 20-30% increase in feature development velocity
  • A reduction in new developer onboarding time from months to weeks
  • A rollout to 2,500 developers, ramping up to 3,500 in the coming months

Meeting the opportunity for AI-accelerated cybersecurity

Palo Alto Networks saw a powerful opportunity: using generative AI to stay ahead of both competitors and bad actors in the rapidly evolving cybersecurity landscape. As the world’s largest cybersecurity company, it recognized that the technology could help it deliver secure, high-quality software faster without relaxing its strict security standards.

Before evaluating AI solutions, the engineering team at Palo Alto Networks mapped the entire software delivery process to identify where developers spent most of their time and where errors were most likely to occur. The analysis revealed that initial development took 30-35% of developers’ time and was also the phase where the most critical issues emerged. “If a bug is found later, that’s what costs money and reputation and customers are not happy,” said Gunjan Patel, Director of Engineering at Palo Alto Networks. This insight led the team to focus its AI implementation on the early development stages, where it would have the most impact.

Why Claude on Google Cloud

After evaluating multiple AI solutions, Patel’s team chose Claude on Google Cloud for several key reasons. Claude consistently demonstrated superior performance in coding tasks while maintaining high accuracy and security standards. “Anthropic prioritized safety and security a lot more than other LLMs. They discuss security and safety implications in every meeting. As the largest cybersecurity company, that’s a big deal for us,” said Patel.

Using Google Cloud provided significant advantages. Patel said, “Google has nailed the unit measurement with GSU (Generative Service Units). They’re granular, usage-based, with flexible commitment periods and pricing structures.” Combined with provisioned throughput capabilities, this enabled Palo Alto Networks to scale their AI implementation efficiently. The seamless SDK integration was crucial for deployment. “The SDK to integrate provision throughput was seamless. We just changed the endpoint and it just worked,” said Patel.
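
To see why granular units matter, consider a minimal sketch of how a team might size a throughput commitment. It assumes that output tokens are weighted more heavily than input tokens and that each unit supplies a fixed token rate. The function, its parameters, and every number below are hypothetical; they are not Google Cloud’s published rates or Palo Alto Networks’ actual usage.

```python
import math


def units_needed(requests_per_sec: float, input_tokens: int, output_tokens: int,
                 output_weight: float, tokens_per_sec_per_unit: float,
                 increment: int = 1) -> int:
    """Hypothetical helper: estimate how many throughput units to reserve."""
    # Assumption: one output token costs `output_weight` input-token equivalents.
    weighted_tokens = input_tokens + output_tokens * output_weight
    demand = requests_per_sec * weighted_tokens  # weighted tokens per second
    raw_units = demand / tokens_per_sec_per_unit
    # Round up to the smallest purchasable multiple that covers the demand.
    return math.ceil(raw_units / increment) * increment


# Illustrative workload only: 2 requests/s, 1,000 tokens in, 200 tokens out,
# an output weight of 5, and 500 weighted tokens/s per unit.
print(units_needed(2, 1000, 200, 5, 500))               # 8
print(units_needed(2, 1000, 200, 5, 500, increment=5))  # 10
```

With these made-up numbers, the same workload needs 8 units when they can be bought one at a time and 10 when they come in blocks of five, so finer increments leave less reserved capacity idle.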

Transforming the developer experience with specialized Claude models

Palo Alto Networks employs different Claude models for specific development tasks: Claude 3.5 Haiku for real-time code completion, and Claude 3.5 Sonnet in IDE code chat for more demanding work like explaining architecture and generating complex code. Integrating development, explanation, and debugging tools into the IDE helps developers stay in a flow state and reduces context switching.
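
One way to picture this split is a small routing table that maps each kind of IDE request to a model. The sketch below is not Palo Alto Networks’ tooling: the task names, the route_request helper, and the token limits are all hypothetical placeholders. Only the pairing of Haiku with completion and Sonnet with chat tasks comes from the case study.

```python
from dataclasses import dataclass
from enum import Enum, auto


class Task(Enum):
    """Hypothetical categories of IDE requests."""
    COMPLETION = auto()
    EXPLAIN_ARCHITECTURE = auto()
    GENERATE_CODE = auto()


@dataclass(frozen=True)
class Route:
    model: str       # Claude API model ID
    max_tokens: int  # assumed response budget


# Assumption: completions get a short budget because they run as the developer types.
FAST = Route(model="claude-3-5-haiku-20241022", max_tokens=256)
DEEP = Route(model="claude-3-5-sonnet-20241022", max_tokens=4096)

ROUTES = {
    Task.COMPLETION: FAST,
    Task.EXPLAIN_ARCHITECTURE: DEEP,
    Task.GENERATE_CODE: DEEP,
}


def route_request(task: Task) -> Route:
    """Hypothetical helper: look up the model settings for a task."""
    return ROUTES[task]


print(route_request(Task.COMPLETION).model)     # claude-3-5-haiku-20241022
print(route_request(Task.GENERATE_CODE).model)  # claude-3-5-sonnet-20241022
```

Keeping the mapping in one table means a team could change the model behind a task without touching the editor integration that calls it.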

For new developers, Claude:

  • Reduces onboarding time from months to weeks
  • Enables understanding of complex codebases without extensive senior developer support
  • Facilitates faster contribution to production code

For experienced developers, Claude:

  • Acts as an always-available pair programmer
  • Assists with complex debugging and architectural decisions
  • Provides instant feedback on code quality and performance optimization

Measurable impact across the organization

Adopting Claude has transformed software development at Palo Alto Networks. New developers now contribute meaningfully to complex codebases within weeks, where it once took months to fully understand them. In the pilot program, junior developers with no prior knowledge of a complex product completed integration tasks 70% faster with Claude’s assistance.

Looking toward an AI-enhanced future

Palo Alto Networks envisions AI fundamentally transforming the software development lifecycle. Patel and his team are mapping out how AI will reshape development processes that have remained unchanged for decades. “Software development lifecycle was designed before the AI era, and our CEO’s hypothesis is that it’s going to change. We probably won’t have all these stages and complicated software development processes,” said Patel.

The company is already pioneering new uses of Claude, including an AI post-processing system that improves code quality and security in the CI/CD pipeline. The system automatically improves variable names, adds code comments for readability, and generates unit tests, all while maintaining Palo Alto Networks’ rigorous security standards.
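
The case study does not describe how that system works internally, but a minimal sketch can show one safeguard a pipeline like it might use. Assuming Python source files, a pass that only adds comments should leave the parsed syntax tree unchanged, so the pipeline can reject any model suggestion that alters it. The helper names and the two stand-in rewriters are hypothetical; in practice the rewriter would call a model.

```python
import ast
from typing import Callable


def same_syntax_tree(before: str, after: str) -> bool:
    # The parser drops comments, and ast.dump omits line numbers by default.
    return ast.dump(ast.parse(before)) == ast.dump(ast.parse(after))


def apply_comment_pass(source: str, rewrite: Callable[[str], str]) -> str:
    """Hypothetical CI step: keep a rewrite only if the code itself is unchanged."""
    candidate = rewrite(source)
    try:
        is_safe = same_syntax_tree(source, candidate)
    except SyntaxError:
        return source  # code that does not parse is never accepted
    return candidate if is_safe else source


# Hypothetical stand-ins for a model call.
def adds_comment(source: str) -> str:
    return "# Add up all values.\n" + source


def changes_logic(source: str) -> str:
    return source.replace("sum", "max")


original = "def total(xs):\n    return sum(xs)\n"
print(apply_comment_pass(original, adds_comment) != original)   # True (accepted)
print(apply_comment_pass(original, changes_logic) != original)  # False (rejected)
```

This check covers only the comment pass, and it treats a new docstring as a code change. Renamed variables and generated tests do alter the tree, so they would need other gates, such as the existing test suite, security scans, and human review.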

Palo Alto Networks is creating a new paradigm for secure, efficient software development by combining Claude’s advanced AI capabilities with Google Cloud’s enterprise-grade infrastructure and unified AI development platform. Their implementation shows how enterprises can leverage AI to transform development practices while maintaining high security standards. As they scale to thousands more developers, Palo Alto Networks is showing how AI can enhance human capabilities rather than replace them—enabling teams to build better, more secure software that protects organizations worldwide.