Case study | Claude Platform

Panorama unlocks student success with Claude in Amazon Bedrock

Industry: Education
Company size: Small
Product: Claude Platform
Partner: AWS
Location: North America

25% of U.S. student population served

11 states with AI platform implementation

Panorama empowers K-12 educators with Claude-powered AI tools that transform fragmented student data into actionable insights while maintaining strict privacy standards for sensitive educational information.

With Claude in Amazon Bedrock, Panorama delivers:

  • Service to over 25% of the U.S. student population
  • AI platform implementation across 11 states
  • Integration of data from multiple disconnected school systems into unified student profiles
  • Secure processing that protects sensitive student information

Breaking down educational data silos for better student outcomes

School districts struggle to see the full picture of student needs because critical data is spread across many disconnected systems. “One of the biggest challenges for school districts is that their data is fragmented across different systems. Student grades, assessment results, and screening data all exist in separate places, making it nearly impossible to get a complete view of how students are performing,” explains John Kennedy, founder and former CEO of Mesa (acquired by Panorama in 2023).

This fragmentation makes it harder to identify struggling students and support them in time. The pandemic worsened these challenges. Kennedy notes, “About 20% of students nationwide are now chronically absent, missing over 10% of school days, making coordinated support even more crucial.” With 14,400 districts operating independently, there’s no centralized approach to addressing these widespread problems.
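
The chronic absence threshold Kennedy cites is simple to compute once attendance data is in one place. Here is a minimal sketch, assuming each student is reduced to a pair of days absent and days enrolled. The function names and sample numbers are hypothetical and do not come from Panorama.

```python
def is_chronically_absent(days_absent: int, days_enrolled: int) -> bool:
    """Return True when a student missed over 10% of enrolled days."""
    if days_enrolled <= 0:
        raise ValueError("days_enrolled must be positive")
    # Integer form of days_absent / days_enrolled > 0.10
    return days_absent * 10 > days_enrolled


def chronic_absence_rate(records: list[tuple[int, int]]) -> float:
    """Return the share of students who are chronically absent."""
    if not records:
        return 0.0
    flagged = sum(is_chronically_absent(a, e) for a, e in records)
    return flagged / len(records)


# Hypothetical (days_absent, days_enrolled) pairs, for illustration only
sample = [(18, 180), (19, 180), (4, 180), (2, 90), (10, 90)]
print(chronic_absence_rate(sample))  # prints 0.4
```

The sketch follows the quoted wording (“over 10%”), so a student at exactly 10% is not flagged. Many official definitions use “10% or more,” which would change `>` to `>=`.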

Selecting Claude for education-grade security and performance

Panorama chose Claude for its performance and for the security capabilities needed to handle sensitive student information. Kennedy explains, “Claude outperformed alternatives in our internal evaluations while meeting our strict security requirements.” Security was critical because, in his words, “Standard AI tools that improve by learning from user interactions simply cannot be used with sensitive student data due to privacy concerns.”

Running Claude in Amazon Bedrock on Amazon Web Services (AWS) allowed Panorama to build an AI solution that works with student-specific data as context while maintaining strict data privacy standards.

“Using Claude in Amazon Bedrock addresses data security concerns completely, ensuring we fulfill our obligation to protect sensitive student information while still delivering powerful AI capabilities,” Kennedy emphasizes.
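
To illustrate what passing student context to Claude in Amazon Bedrock can look like, here is a minimal sketch using the Bedrock Converse API. The choice of that API, the `summarize_student` function, the prompt, and the token limit are all assumptions, not a description of Panorama’s integration.

```python
import json

# Hypothetical prompt, not Panorama's
SYSTEM_PROMPT = (
    "You assist K-12 educators. Summarize the student data provided "
    "and use only facts that appear in it."
)


def summarize_student(client, model_id: str, student_context: dict) -> str:
    """Send one student's data as request context and return the reply text.

    `client` is assumed to be a boto3 "bedrock-runtime" client.
    """
    response = client.converse(
        modelId=model_id,
        system=[{"text": SYSTEM_PROMPT}],
        messages=[{
            "role": "user",
            "content": [{"text": json.dumps(student_context, sort_keys=True)}],
        }],
        inferenceConfig={"maxTokens": 500},  # assumed limit
    )
    # Join the text blocks of the reply and skip any non-text blocks
    blocks = response["output"]["message"]["content"]
    return "".join(block["text"] for block in blocks if "text" in block)
```

A caller would create the client with `boto3.client("bedrock-runtime")` and pass the ID of a Claude model available to its AWS account. The student data is supplied as context for that single request.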

The true value of AI models in education lies in using detailed student information to create personalized support. The challenge has always been doing so while protecting that data. Amazon Bedrock’s private infrastructure, combined with Claude’s security features, gives Panorama a secure environment in which to analyze student data while complying with district privacy requirements and regulations. Schools can benefit from AI-powered insights without compromising their legal and ethical obligations to protect student information.
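
One common way to balance detail against privacy is to minimize a record before it is analyzed. The case study does not say Panorama works this way. This sketch only shows the general technique: an allowlist of fields plus a keyed pseudonym. The field names, function names, and key are hypothetical.

```python
import hashlib
import hmac

# Hypothetical allowlist: any field not named here is dropped
ALLOWED_FIELDS = ("grade_level", "gpa", "attendance_pct", "reading_score")


def pseudonym(student_id: str, key: bytes) -> str:
    """Derive a stable reference from the ID using HMAC-SHA256."""
    digest = hmac.new(key, student_id.encode("utf-8"), hashlib.sha256)
    return digest.hexdigest()[:16]


def minimize(record: dict, key: bytes) -> dict:
    """Keep allowlisted fields and replace the student ID with a pseudonym."""
    safe = {f: record[f] for f in ALLOWED_FIELDS if f in record}
    safe["ref"] = pseudonym(record["student_id"], key)
    return safe


# Hypothetical record and key; a real key belongs in a secrets manager
record = {"student_id": "S-001", "name": "Example Student",
          "grade_level": 7, "gpa": 2.9}
print(sorted(minimize(record, b"demo-key")))  # prints ['gpa', 'grade_level', 'ref']
```

An allowlist fails safe: a new sensitive column stays out until someone explicitly approves it. Pseudonymization reduces exposure but does not establish regulatory compliance on its own.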

Powering personalized education through AI-enhanced data analysis

Claude powers multiple AI capabilities across Panorama’s educational platform:

  • Solara platform: A purpose-built generative AI tool that processes student data while maintaining privacy compliance
  • Dynamic data summaries: Generation of personalized insights from multiple educational data sources
  • Pattern recognition: Identification of trends and connections across datasets to inform targeted interventions
  • Strategic recommendations: AI-driven guidance for educators developing personalized support plans

These capabilities address what Kennedy describes as a foundational need in education: “By creating a complete view of each student that integrates data from all district systems, we can provide powerful insights while maintaining full compliance with data privacy requirements through Claude’s security protections.”
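
The complete view Kennedy describes amounts to grouping records from separate systems by student. Here is a minimal sketch, assuming every system shares a common `student_id`, which real districts may not have. The function name, field names, and sample rows are hypothetical.

```python
from collections import defaultdict


def build_profiles(sources: dict[str, list[dict]]) -> dict[str, dict]:
    """Group rows from every source system into one profile per student."""
    # Each profile starts with an empty list per source, so gaps stay visible
    profiles = defaultdict(lambda: {name: [] for name in sources})
    for name, rows in sources.items():
        for row in rows:
            # Assumes all systems use the same student_id values
            fields = {k: v for k, v in row.items() if k != "student_id"}
            profiles[row["student_id"]][name].append(fields)
    return dict(profiles)


# Hypothetical exports from three disconnected systems
sources = {
    "grades": [{"student_id": "S-001", "course": "Math", "grade": "C"}],
    "assessments": [{"student_id": "S-001", "test": "Reading", "score": 61}],
    "screening": [{"student_id": "S-002", "screener": "Literacy", "tier": 2}],
}
profiles = build_profiles(sources)
print(profiles["S-002"]["grades"])  # prints []
```

A student who appears in only one system still gets a profile, and the empty lists show which systems have no data for that student.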

Creating AI adoption blueprints for the future of education

Panorama’s Claude implementation has expanded to 11 states, helping districts like Boston Public Schools and Laguna Beach Unified transform student support. The integration enables districts to identify patterns across previously disconnected information, detect at-risk students earlier, and develop tailored support strategies. Rather than burdening educators with another technology, Claude streamlines their work by automatically generating insights that would otherwise require hours of manual analysis.
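
Connecting data sources helps with early detection because modest declines that look harmless in isolation can be meaningful together. The sketch below uses a simple rule-based check as a stand-in to show that idea. It is not how Panorama or Claude detects risk, and the indicator names, thresholds, and sample values are hypothetical.

```python
from statistics import mean

# Hypothetical minimum drops that count as a decline for each indicator
MIN_DROP = {"gpa": 0.3, "attendance_pct": 5.0, "assessment_pct": 5.0}


def declining_signals(history: dict[str, list[float]]) -> list[str]:
    """List indicators whose latest value fell well below their prior average."""
    signals = []
    for name, min_drop in MIN_DROP.items():
        series = history.get(name, [])
        if len(series) < 2:
            continue  # not enough terms to compare
        if mean(series[:-1]) - series[-1] >= min_drop:
            signals.append(name)
    return signals


def needs_review(history: dict[str, list[float]]) -> bool:
    """Flag a student when at least two indicators decline together."""
    return len(declining_signals(history)) >= 2


# Hypothetical per-term values, oldest first
history = {
    "gpa": [3.4, 3.3, 2.8],
    "attendance_pct": [96, 95, 88],
    "assessment_pct": [71, 70, 69],
}
print(declining_signals(history))  # prints ['gpa', 'attendance_pct']
```

A flag like this is best treated as a prompt for an educator to take a closer look, not as a decision about the student.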

Panorama envisions AI as a transformative force for building more responsive learning environments. Kennedy says, “We’re creating implementation models based on real educational data that districts can share, establishing clear pathways for responsible AI adoption.”

Panorama aims to “increase capacity in K-12 education when it’s most needed—reducing teacher burnout while enabling personalized learning experiences” by developing education-specific AI implementations. This helps districts embrace AI’s potential in ways that complement existing practices, positioning educators and students for success in an AI-influenced world.
