Case study | Claude Platform

Panther launches AI security teams can trust, powered by Claude in Amazon Bedrock

Industry: Cybersecurity
Company size: Small
Product: Claude Platform
Partner: AWS
Location: North America

Up to 70% reduction in alert fatigue through automated triage

Up to 60% faster alert triage and response times

Panther, the security monitoring platform for the cloud, has launched new AI capabilities powered by Claude in Amazon Bedrock. With this integration, security teams can apply Claude’s reasoning directly to their detection and response workflows to speed up investigations, sharpen signal clarity, and make faster, more accurate decisions.

Working with Anthropic and Amazon Web Services (AWS), Panther enables customers to:

  • Create trusted, tailored security alerts with low latency
  • Normalize and centralize logs in a security data lake
  • Identify and prioritize critical security signals through AI analysis
  • Reduce alert fatigue by up to 70% through automated triage
  • Decrease mean time to resolution for security incidents
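
Normalizing logs is what makes signals from different tools comparable. The following is a minimal sketch of that step, assuming two hypothetical log sources (idp and cloud_audit) and an invented four-field schema. None of the names reflect Panther’s actual schemas or pipeline.

```python
from dataclasses import dataclass
from datetime import datetime, timezone


@dataclass(frozen=True)
class NormalizedEvent:
    """Hypothetical common schema, not Panther's actual schema."""
    source: str
    event_time: datetime
    actor: str
    action: str


# Assumption: source names and raw field names are invented for illustration.
FIELD_MAP = {
    "idp": {"time": "ts", "actor": "user", "action": "event"},
    "cloud_audit": {"time": "epoch", "actor": "principal", "action": "api_call"},
}


def parse_time(value):
    """Accept epoch seconds or an ISO 8601 string and return a UTC datetime."""
    if isinstance(value, (int, float)):
        return datetime.fromtimestamp(value, tz=timezone.utc)
    parsed = datetime.fromisoformat(value)
    if parsed.tzinfo is None:
        # Assumption: timestamps without an offset are already in UTC.
        parsed = parsed.replace(tzinfo=timezone.utc)
    return parsed.astimezone(timezone.utc)


def normalize(source, raw):
    """Map one raw log record onto the common schema."""
    fields = FIELD_MAP[source]
    return NormalizedEvent(
        source=source,
        event_time=parse_time(raw[fields["time"]]),
        actor=str(raw[fields["actor"]]).lower(),  # lowercase so actors match across sources
        action=str(raw[fields["action"]]),
    )
```

With time and actor in one consistent form, a single query can follow the same user across every source in the data lake.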

Transforming security operations: Panther’s AI-driven approach

Security teams face a challenge that goes beyond alert volume: triage is nuanced and context-dependent, and it demands close attention to detail across disconnected systems. “While detection engineering helped tame the noise, we still have a fundamental challenge: analyzing massive volumes of security signals at human speed,” said Jack Naglieri, Panther’s founder. “Traditional automation follows predetermined paths, while AI agents can adapt, learn, and make informed decisions based on the broader context and history of your environment.”

Panther’s AI agent, powered by Claude in Amazon Bedrock, addresses this by recognizing patterns that analysts might miss and by removing the context-switching cost of pivoting between tools. It works at machine speed with transparent, human-like reasoning, so security teams can focus on strategic threat hunting and incident response, where human intuition and creativity remain irreplaceable.
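
One way to spare analysts the pivot between tools is to collect context from each tool up front and hand the model a single bundle. This is a minimal sketch under that assumption; gather_context, the lookup functions, and the bundle fields are hypothetical and do not describe Panther’s agent.

```python
from concurrent.futures import ThreadPoolExecutor


def gather_context(alert, lookups):
    """Hypothetical helper: query every tool in parallel for one alert.

    lookups maps a tool name to a function that takes the alert.
    """
    # Leaving the with-block waits for all submitted lookups to finish.
    with ThreadPoolExecutor(max_workers=max(1, len(lookups))) as pool:
        futures = {name: pool.submit(fn, alert) for name, fn in lookups.items()}

    context, gaps = {}, []
    for name, future in futures.items():
        try:
            context[name] = future.result()
        except Exception as exc:
            # Record the failure so missing evidence stays visible.
            gaps.append(f"{name}: {exc}")
    return {"alert": alert, "context": context, "gaps": gaps}
```

Listing the gaps explicitly supports transparent reasoning: both the model and the analyst can see which evidence was unavailable.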

Why Panther chose Claude

After evaluating multiple AI models for its security monitoring platform, Panther selected Claude for its superior reasoning capabilities. “We selected Claude for its unmatched creativity and reasoning abilities in security rule writing, alert triage, and analysis,” said Naglieri. “The model’s contextual understanding and ability to process complex security scenarios stood out in our evaluation. The flexibility to choose smaller models like Haiku for simpler summarization tasks helps us optimize costs, while leveraging Claude 3.5 Sonnet for more sophisticated analysis provides the perfect balance of performance and efficiency.”
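
The cost trade-off Naglieri describes can be sketched as a simple routing function. The task names, the signal-count threshold, and the placeholder model IDs are assumptions for illustration, not Panther’s routing logic.

```python
# Placeholders: substitute the Bedrock model IDs enabled in your account.
SMALL_MODEL = "<haiku-model-id>"
LARGE_MODEL = "<claude-3.5-sonnet-model-id>"

# Assumption: hypothetical task names considered simple enough for the small model.
SIMPLE_TASKS = {"summarize_alert", "summarize_context"}

# Assumption: hypothetical cutoff above which even a summary uses the large model.
MAX_SIMPLE_SIGNALS = 10


def choose_model(task, signal_count=1):
    """Use the small model only for simple tasks over few signals."""
    if task in SIMPLE_TASKS and signal_count <= MAX_SIMPLE_SIGNALS:
        return SMALL_MODEL
    # Unknown or complex tasks default to the more capable model.
    return LARGE_MODEL
```

Defaulting to the larger model means a new or unrecognized task costs more rather than receiving a weaker analysis.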

Delivering rapid AI innovation with privacy and security

Panther’s integration with Amazon Bedrock lets customers use AI for security monitoring without sacrificing data privacy or security controls. The architecture uses Amazon Bedrock’s enterprise-grade infrastructure to deliver Claude’s capabilities within a customer’s own secure environment.

Panther’s decision to implement Claude in Amazon Bedrock was driven by security and privacy. “The biggest thing is privacy and the single tenancy nature of Panther,” said Naglieri. “It gives customers a way to access Claude foundation models directly through Amazon Bedrock.” This means each customer’s security data stays within their own AWS environment, never traversing the public internet or being exposed to shared infrastructure.
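
To make the data path concrete, here is a minimal sketch of calling Claude from inside an AWS account with boto3 and the Bedrock Converse API. It assumes the account has model access and an interface VPC endpoint for the Bedrock runtime; the function names and prompt are hypothetical, and the source does not say which Bedrock API Panther uses.

```python
import json


def make_client(region, endpoint_url=None):
    """Create a Bedrock runtime client with the account's own credentials."""
    import boto3  # imported here so the rest of the sketch loads without it

    # Assumption: traffic goes through a VPC endpoint, either via private DNS
    # (endpoint_url=None) or via an explicit endpoint URL.
    return boto3.client("bedrock-runtime", region_name=region, endpoint_url=endpoint_url)


def analyze_alert(client, model_id, alert):
    """Hypothetical helper: send one alert to the model and return its text."""
    response = client.converse(
        modelId=model_id,
        system=[{"text": "You are a security analyst. Explain the risk of this alert."}],
        messages=[{"role": "user", "content": [{"text": json.dumps(alert)}]}],
        inferenceConfig={"maxTokens": 512},
    )
    blocks = response["output"]["message"]["content"]
    # Keep only text blocks; the response may contain other block types.
    return "".join(block["text"] for block in blocks if "text" in block)
```

Passing the client in as an argument keeps credentials and network settings with each tenant’s deployment instead of in shared code.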

“Amazon Bedrock and Claude have fundamentally changed the way we build and ship AI at Panther,” said William Lowe, Panther’s CEO. “It lets us focus on what matters most: solving real customer problems while keeping their data private and secure. Our AI agents triage alerts, write queries, summarize context, and add compliance-ready comments within the customer’s own trusted environment. This leads to faster response times, less manual toil, and stronger security outcomes.”

Through Amazon Bedrock’s single-tenant deployment model, each customer benefits from:

  • Complete data isolation within their own Amazon Web Services (AWS) environment
  • Direct integration with existing AWS security tools and services
  • Granular control over data handling for compliance requirements
  • Secure proxy access to Claude’s capabilities without exposing sensitive data
  • Up to 60% faster alert triage and response times

The deployment architecture enables rapid scaling and seamless updates. “Accessing the service through account-level integration really speeds things up,” said Lowe. “Each new Panther instance deploys in its own AWS account, providing true isolation while maintaining consistent security controls.”
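
As a sketch, the function below generates a VPC endpoint policy that allows model invocation only by principals from the instance’s own account. The function name and policy scope are illustrative, not Panther’s configuration.

```python
import re


def bedrock_endpoint_policy(account_id, region):
    """Hypothetical template: same controls, scoped to one tenant account."""
    if not re.fullmatch(r"[0-9]{12}", account_id):
        raise ValueError("AWS account IDs are 12 digits")
    return {
        "Version": "2012-10-17",
        "Statement": [
            {
                "Effect": "Allow",
                "Principal": "*",
                "Action": [
                    "bedrock:InvokeModel",
                    "bedrock:InvokeModelWithResponseStream",
                ],
                # Covers inference profiles and the underlying foundation models.
                "Resource": [
                    f"arn:aws:bedrock:{region}:{account_id}:inference-profile/*",
                    "arn:aws:bedrock:*::foundation-model/*",
                ],
                # Matches only requests from principals in this account.
                "Condition": {"StringEquals": {"aws:PrincipalAccount": account_id}},
            }
        ],
    }
```

Only the account ID and Region vary, so a change to the template applies the same control to every instance.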

Claude powers intelligent security operations

Panther uses Claude predominantly for agentic tasks, focusing on interactive analysis, correlation, and resolution of security alerts. “Claude is especially great at reasoning when several data points are presented that provide context for why a behavior is happening and who is involved,” said Naglieri.
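
Presenting several data points together implies grouping related alerts first. A minimal sketch, assuming alerts carry hypothetical actor and time fields, groups them by actor and starts a new group after a quiet gap. The 30-minute window is an arbitrary assumption, and this time-gap grouping is a stand-in rather than Panther’s correlation method.

```python
from collections import defaultdict
from datetime import timedelta


def correlate(alerts, window=timedelta(minutes=30)):
    """Hypothetical correlation: cluster alerts per actor by time gap."""
    by_actor = defaultdict(list)
    for alert in sorted(alerts, key=lambda a: a["time"]):
        groups = by_actor[alert["actor"]]
        if groups and alert["time"] - groups[-1][-1]["time"] <= window:
            # Close enough to this actor's previous alert: same cluster.
            groups[-1].append(alert)
        else:
            groups.append([alert])
    # Flatten into one list of clusters, each in chronological order.
    return [group for groups in by_actor.values() for group in groups]
```

Each cluster can then go to the model as one timeline, showing who was involved and in what order events occurred.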

The platform uses Claude to power key security functions:

  • Interactive analysis and correlation of security alerts
  • Automated alert triage at the level of a junior to mid-level analyst
  • Recommendations for refining security rules
  • Detection-as-code feedback loops
  • Novel pattern detection across enterprise data
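
A detection-as-code feedback loop treats rules as code and checks them against triage outcomes. The sketch below replays a rule over labeled events and flags it for refinement when it is noisy or misses true threats. The sample rule, event fields, review_rule helper, and precision threshold are all hypothetical.

```python
def rule(event):
    """Hypothetical detection: console login without MFA."""
    return event.get("action") == "console_login" and not event.get("mfa_used", False)


def review_rule(rule_fn, labeled_events, min_precision=0.5):
    """Replay a rule over (event, is_malicious) pairs from past triage.

    min_precision is an arbitrary assumption for illustration.
    """
    fired = [(event, bad) for event, bad in labeled_events if rule_fn(event)]
    false_positives = [event for event, bad in fired if not bad]
    missed = [event for event, bad in labeled_events if bad and not rule_fn(event)]

    # Precision is undefined when the rule never fired.
    precision = (len(fired) - len(false_positives)) / len(fired) if fired else None
    noisy = precision is not None and precision < min_precision
    return {
        "precision": precision,
        "false_positives": false_positives,
        "missed": missed,
        "needs_refinement": noisy or bool(missed),
    }
```

The false positives and misses give a model concrete examples to base a recommendation on, and the same replay can check a proposed change before a human merges it.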

“Security teams are best served to create signals relevant to them, while Claude can be our first line of defense in judging the overall risk level,” said Naglieri. “This pattern is very scalable and high fidelity versus always putting a human on the receiving end.”
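
The first-line-of-defense pattern can be sketched as a gate between the model’s risk judgment and the analyst queue. This assumes the model is prompted to return JSON with a risk field; the risk levels and route names are hypothetical, not Panther’s workflow.

```python
import json

# Assumption: hypothetical risk levels and destinations.
ROUTES = {
    "low": "close_with_comment",
    "medium": "analyst_queue",
    "high": "page_on_call",
}
FALLBACK = "analyst_queue"


def route_alert(model_output):
    """Turn the model's verdict into a route, defaulting to human review."""
    try:
        verdict = json.loads(model_output)
    except json.JSONDecodeError:
        return FALLBACK
    risk = verdict.get("risk") if isinstance(verdict, dict) else None
    if not isinstance(risk, str):
        return FALLBACK
    # Unrecognized risk levels also go to a person instead of being closed.
    return ROUTES.get(risk.strip().lower(), FALLBACK)
```

Only an explicit low-risk verdict bypasses a person, so malformed output adds work for analysts instead of hiding an alert.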

Building the future of AI-powered security

“We believe a multi-agent security monitoring platform can reduce the overall mental load of running a security operations program while improving alert quality, triage time, and proactive identification of suspicious patterns across your enterprise,” said Naglieri. Panther plans to incorporate Claude into more vertical use cases for security teams, including rule writing.

This vision goes beyond automation and changes how security teams protect organizations. By handling the repetitive, time-intensive tasks that previously consumed analysts’ bandwidth, AI frees human experts to focus on what matters most: staying one step ahead of attackers and preventing threats before they materialize.