Case study | Claude Platform
How Parcha built a universal customer diligence agent in two weeks with Claude Agent SDK
“The world’s leading fintechs and banks use Parcha to scale their customer due diligence processes with AI. But one of the challenges we’ve always faced is how to scale our product to capture all the unique workflows of every fintech or bank, which has limited the types of customers we could serve. By adding the Agent SDK to our platform, our product can now adapt to each of our customers’ unique needs on the fly, without the need to use a complex workflow editor, which means we can unlock more use cases and customers than ever before.”
—Miguel Rios Berrios, CTO
Parcha empowers banks and fintechs to onboard customers efficiently with stronger compliance. The company serves some of the world’s largest fintech companies, including Airwallex, Pipe, Flutterwave, and Alloy, helping them navigate complex regulatory requirements while maintaining rapid growth.
With Claude, Parcha:
- Builds generalizable customer due diligence agents that pass rigorous model governance evaluations while meeting the unique needs of every customer
- Serves more types of customers by adapting its workflows dynamically
- Developed fully agentic open-source intelligence research capabilities in just two weeks
The problem
Financial institutions face a paradox: they all need to monitor transactions and conduct customer due diligence, but each does it differently. Traditional approaches led engineering teams to build rigid, customer-specific workflows that were nearly impossible to adapt for anyone else. Parcha had spent two years developing its own workflow engine but needed it to work more naturally and flexibly across its entire customer base.
Beyond its enterprise clients, Parcha recognized that compliance analysts at every institution spend hours using Google to conduct open-source research on businesses and individuals. That work is time-consuming, unauditable, and difficult to standardize.
Why Claude Agent SDK
After two years of building with Claude models, Parcha selected the Agent SDK based on proven results and deep familiarity with its capabilities. “Our bank-grade compliant tools are built and certified using Claude models, passing some of the most challenging model governance evaluations in the industry,” explains CTO Miguel Rios Berrios. The team chose Claude specifically for its extended reasoning capabilities and reliability, both critical for compliance applications where errors have regulatory consequences.
The Agent SDK gave Parcha’s existing product new flexibility. Rather than building a separate workflow for each customer’s unique requirements, Parcha now lets the product adapt to those requirements on the fly.
Building adaptive compliance systems
“Before the Agent SDK, a significant part of our energy was spent on dealing with edge cases and building rigid workflows that, while they solved the problem for most of our current customers, were very hard to generalize to a broader set of use cases,” the team explains.
With the Agent SDK as a key component of their agentic engine, Parcha’s engineers now focus on building tools and LLM applications that solve real problems while strengthening regulatory programs. Transaction monitoring illustrates the shift: every bank needs to monitor transactions, but the criteria vary widely. One institution flags transactions over $10,000 to certain countries, while another monitors velocity patterns or merchant categories. Previously, each variation required custom code. Now, Parcha’s Agent SDK-powered system adapts to these requirements through configuration rather than new code.
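The idea of handling these variations through configuration can be illustrated with a minimal sketch: a shared set of checks, plus one policy per institution that selects and parameterizes them. This is not Parcha’s implementation and it does not use the Agent SDK. Apart from the $10,000 threshold, everything here is a hypothetical assumption, including the field names, rule names, placeholder country codes, velocity window, and merchant category.

```python
from dataclasses import dataclass
from datetime import datetime, timedelta


@dataclass(frozen=True)
class Transaction:
    # Hypothetical schema, for illustration only.
    account: str
    amount: float
    country: str
    merchant_category: str
    timestamp: datetime


def amount_to_country(txn, history, cfg):
    # Flag amounts strictly above the threshold that go to a listed country.
    return txn.amount > cfg["threshold"] and txn.country in cfg["countries"]


def velocity(txn, history, cfg):
    # Count earlier transactions on the same account inside the window,
    # plus the current one, and flag when the total exceeds the limit.
    start = txn.timestamp - timedelta(hours=cfg["window_hours"])
    recent = [t for t in history
              if t.account == txn.account and start <= t.timestamp <= txn.timestamp]
    return len(recent) + 1 > cfg["max_count"]


def merchant_category(txn, history, cfg):
    # Flag transactions in a watched merchant category.
    return txn.merchant_category in cfg["categories"]


RULES = {
    "amount_to_country": amount_to_country,
    "velocity": velocity,
    "merchant_category": merchant_category,
}


def flags(txn, history, policy):
    # Run only the rules this institution's policy enables; return those that fire.
    return [name for name, cfg in policy.items() if RULES[name](txn, history, cfg)]


# Hypothetical policies. "XA" and "XB" are placeholder country codes.
BANK_A = {"amount_to_country": {"threshold": 10_000, "countries": {"XA", "XB"}}}
BANK_B = {
    "velocity": {"window_hours": 24, "max_count": 3},
    "merchant_category": {"categories": {"gambling"}},
}

now = datetime(2025, 1, 1, 12)
history = [Transaction("acct-1", 200.0, "US", "retail", now - timedelta(hours=h))
           for h in (1, 2, 3)]
txn = Transaction("acct-1", 12_500.0, "XA", "retail", now)

print(flags(txn, history, BANK_A))  # ['amount_to_country']
print(flags(txn, history, BANK_B))  # ['velocity']
```

The same transaction is flagged for a different reason at each bank, and supporting a third bank that uses these checks means writing a new policy rather than new code.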
Parcha built a service that extends the Agent SDK’s functionality to any fintech standard operating procedure. The system monitors transactions across multiple dimensions, evaluates counterparties through complex decision trees, analyzes businesses and individuals in depth with bank-grade accuracy, and handles varying compliance requirements without rebuilding core systems.
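One way to evaluate counterparties through a decision tree without rebuilding the core system is to store each institution’s tree as data and walk it with a generic evaluator. The minimal sketch here assumes the research step has already produced yes/no findings about the counterparty. It is not Parcha’s implementation and does not use the Agent SDK; the check names, outcomes, and tree shape are all hypothetical.

```python
def evaluate(tree, findings):
    # Walk the tree until a leaf (a plain string outcome) is reached,
    # recording every check and answer so the decision can be reviewed later.
    node, path = tree, []
    while isinstance(node, dict):
        answer = bool(findings[node["check"]])
        path.append((node["check"], answer))
        node = node["yes"] if answer else node["no"]
    return node, path


# Hypothetical procedure for one institution.
COUNTERPARTY_TREE = {
    "check": "sanctions_match",
    "yes": "reject",
    "no": {
        "check": "registration_verified",
        "yes": {"check": "adverse_media", "yes": "manual_review", "no": "approve"},
        "no": "manual_review",
    },
}

# Hypothetical findings from an earlier research step.
findings = {"sanctions_match": False, "registration_verified": True, "adverse_media": True}
outcome, path = evaluate(COUNTERPARTY_TREE, findings)

print(outcome)  # manual_review
for check, answer in path:
    print(check, answer)
```

Returning the path alongside the outcome gives a reviewer the exact sequence of checks behind a decision, and a different institution’s procedure becomes a different tree passed to the same function.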
Universal agent for compliance analysts
Parcha’s enterprise solution required lengthy sales cycles, deep integrations, and custom implementations for each institution. When the team started using the Agent SDK for their own engineering workflows, they realized this agentic framework could power customer-facing compliance workflows that reach analysts directly.
With the Agent SDK, Parcha developed a fully agentic open-source intelligence research product in just two weeks: essentially a “Perplexity for AML compliance,” where AML stands for anti-money laundering. “The Agent SDK unlocked this capability; we literally would not have built this product without it,” Miguel notes. “It allows us to reach every compliance person with a solution out of the box, in the same way that coding agents put power into every engineer’s hands.”
The outcome
Parcha delivers workflows that adapt to each financial institution’s unique requirements while maintaining rigorous standards. Compliance processes that previously required months of custom development now deploy rapidly with institution-specific configurations. Engineering teams have shifted their focus away from chasing edge cases and maintaining rigid workflows.
For Parcha’s clients, this means faster onboarding, stronger security, and the ability to innovate without regulatory friction. Because its product adapts dynamically to each customer’s due diligence process, Parcha can serve more types of customers and offer them a more self-serve experience.
“We look forward to working with Anthropic on changing how large fintechs and banks use AI to modernize and automate their operations,” Miguel says. By building on the Agent SDK’s capabilities, Parcha aims to enable banks to scale faster, serve customers more effectively, and continue accelerating innovation in financial services.

