Case Study
Scaling AI for over 12K employees
Results
- 12,000+: Claude Enterprise monthly active users
- 45 min: Average time saved per sales team member per week
Background
PayPal operates one of the world’s largest digital payments networks, trusted by hundreds of millions of consumers and merchants. As a globally regulated financial institution, it builds and ships technology that meets a heightened, complex set of compliance requirements.
Impact
Claude and other tools now shape both how many of PayPal’s employees work and the intelligence the company delivers to its customers. More than 12,000 PayPal employees use Claude across product, technology, and sales, and Claude Code is among the most-used AI tools on the technology team.
Teams in PayPal’s product organization can now run their own product analysis and create their own dashboards through Claude. The product team built a custom Model Context Protocol (MCP) server for data queries and retrieval, reducing its reliance on engineering and data analysts.
Claude supports merchant underwriting, compliance review, and deal cycles by making reviews more efficient and consolidating data previously spread across multiple siloed tools. Reviews that once took hours now take a fraction of the time. Since August 2025, PayPal’s sales team has used a plugin custom-built for pipeline management and account risk review, saving an average of 45 minutes per user per week.
Account management teams use AMOS (Account Management Operating System), an AI-powered analytics platform built on Claude, to get portfolio insights, merchant health diagnostics, and pipeline intelligence in minutes instead of days. The platform replaces manual dashboarding with conversational access to live data. AMOS has cut report preparation time to 5–10 minutes and surfaces weekly merchant growth signals, some of which previously went undetected. As a result, account managers can spend more time with merchants.
PayPal is also a partner on Anthropic’s AI Fluency for Small Business course, which helps small business staff build practical collaboration skills, whether they work in customer interactions, back-office management, supply chain operations, or leadership.
“In 2025, we gave our employees access to the leading AI tools and let the results speak for themselves. What tells me Claude has become a trusted collaborator at PayPal is that our people now turn to it as an everyday thought and execution partner.”

