Case study | Claude Platform

Pelanor delivers instant cloud cost insights with Claude

Industry: Software
Company size: Small
Product: Claude Platform
Location: Europe

10x growth from 5 to 50 customers in 6 months

40-50% of new business from Claude-powered features

Pelanor, an AI-powered FinOps platform, uses Claude to help enterprises instantly understand their cloud spending through real-time natural language conversations instead of manual analysis.

With Claude, Pelanor:

  • Achieved 10x customer growth in 6 months (from 5 to 50 customers)
  • Shipped features that drive 40-50% of new business
  • Delivers cost insights in seconds that previously took weeks of analysis
  • Enables cost attribution down to individual customers, features, and code changes
  • Launched Agent Composer for creating custom cost monitoring in plain English

When cloud costs become impossible to understand

Enterprise cloud costs have become a black box. Companies spend millions on shared Kubernetes clusters, databases, and AI workloads but can’t determine which teams, products, or customers are actually driving the costs. Traditional FinOps tools show only billing summaries, so they can’t connect a $50,000 spike to the specific feature launch or customer surge that caused it.

This leaves finance teams making budget decisions blind, engineers deploying code without understanding cost impact, and executives unable to tie infrastructure spending to business outcomes. As AI reshapes cloud usage and infrastructure becomes more complex, manual cost allocation becomes impossible.

Why Pelanor chose Claude as their reasoning engine

After evaluating multiple AI models, Pelanor selected Claude as the foundation for their platform. In that evaluation, Claude 3 Opus outperformed other leading models in instruction following, schema comprehension, tool usage, and integration with structured enterprise workflows. Since then, Pelanor has continued to adopt Anthropic’s most advanced releases, including Claude 4 Opus, to stay ahead as the platform scales.

The team has integrated Claude throughout their operations. They have used Claude.ai across the organization since launch, and their entire development team adopted Claude Code within days of its release.

Turning cost data into conversational insights

Pelanor built their platform to make Claude an expert in each customer’s specific cloud environment. Instead of just showing billing data, the platform maps the relationships between infrastructure costs and business activities, connecting spending to applications, features, teams, and even individual users.
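
One common way to connect shared spending to business activity is proportional allocation: split a shared bill by each party’s share of measured usage. The following is a minimal sketch of that idea, not Pelanor’s implementation. The function name, the record fields, the choice of CPU-seconds as the usage metric, and all figures are hypothetical.

```python
from collections import defaultdict


def allocate(total_cost, records, dimension):
    """Split total_cost across values of `dimension` in proportion to usage.

    Hypothetical helper. Assumes CPU-seconds is a fair proxy for cost.
    """
    total_usage = sum(r["cpu_seconds"] for r in records)
    if total_usage <= 0:
        raise ValueError("no usage to allocate against")
    shares = defaultdict(float)
    for r in records:
        # Each record receives its fraction of the shared bill.
        shares[r[dimension]] += total_cost * r["cpu_seconds"] / total_usage
    return dict(shares)


# Hypothetical usage records for one shared Kubernetes cluster.
records = [
    {"customer": "cust-a", "feature": "search", "cpu_seconds": 600},
    {"customer": "cust-a", "feature": "export", "cpu_seconds": 300},
    {"customer": "cust-b", "feature": "search", "cpu_seconds": 100},
]

print(allocate(9000, records, "customer"))  # {'cust-a': 8100.0, 'cust-b': 900.0}
print(allocate(9000, records, "feature"))   # {'search': 6300.0, 'export': 2700.0}
```

Because each record carries several labels, the same bill can be viewed by customer or by feature without reprocessing the billing data.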

This enables Claude to answer questions like “why did our database costs spike 40% last Tuesday?” by tracing the increase through specific microservices, identifying the code changes that triggered it, and even finding the engineer responsible. Users can then dig deeper with follow-up questions, replacing weeks of manual investigation with an immediate conversation in natural language.
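
A rough sketch of that tracing step, assuming per-service database costs and a deploy log are already available: find the service whose cost rose the most, then look up its most recent deploy on or before the spike. The names, fields, dates, and figures are hypothetical, and this simple heuristic stands in for whatever method Pelanor actually uses.

```python
from dataclasses import dataclass
from datetime import date


@dataclass(frozen=True)
class Deploy:  # Hypothetical deploy-log entry.
    service: str
    commit: str
    author: str
    day: date


def trace_spike(baseline, current, deploys, spike_day):
    """Return (service, cost increase, latest deploy on or before spike_day or None)."""
    deltas = {
        s: current.get(s, 0.0) - baseline.get(s, 0.0)
        for s in baseline.keys() | current.keys()
    }
    service = max(deltas, key=deltas.get)  # Largest cost increase.
    candidates = [d for d in deploys if d.service == service and d.day <= spike_day]
    latest = max(candidates, key=lambda d: d.day, default=None)
    return service, deltas[service], latest


# Hypothetical daily database cost per service: 1000 in total rising to 1400 (+40%).
baseline = {"checkout": 500.0, "search": 300.0, "reports": 200.0}
current = {"checkout": 510.0, "search": 300.0, "reports": 590.0}
deploys = [
    Deploy("reports", "c1", "dev-a", date(2025, 6, 2)),
    Deploy("reports", "c2", "dev-b", date(2025, 6, 9)),
    Deploy("checkout", "c3", "dev-c", date(2025, 6, 10)),
    Deploy("reports", "c4", "dev-a", date(2025, 6, 12)),
]

service, delta, deploy = trace_spike(baseline, current, deploys, date(2025, 6, 10))
print(service, delta, deploy.commit, deploy.author)  # reports 390.0 c2 dev-b
```

Timing alone only makes the deploy a candidate cause, which is where follow-up questions come in.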

Beyond answering questions, Claude automatically monitors for cost anomalies and generates detailed explanations without being asked. When costs spike, customers receive clear reports explaining exactly what happened, why, and who to contact, eliminating the need for manual root cause analysis.
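
Unprompted reports need a trigger that decides when a cost counts as a spike. One simple option is a trailing z-score, sketched here as an assumption because Pelanor’s detection method is not described. The function name, the 7-day window, the threshold of 3, and the cost series are all hypothetical.

```python
from statistics import mean, stdev


def find_spikes(daily_costs, window=7, threshold=3.0):
    """Return indices of days far above the mean of the preceding `window` days.

    Hypothetical helper; the window and threshold defaults are assumptions.
    """
    spikes = []
    for i in range(window, len(daily_costs)):
        history = daily_costs[i - window:i]
        mu, sigma = mean(history), stdev(history)
        # Equivalent to z > threshold, written without dividing by sigma so a
        # flat history (sigma == 0) flags any increase instead of crashing.
        if daily_costs[i] - mu > threshold * sigma:
            spikes.append(i)
    return spikes


costs = [100, 102, 98, 101, 99, 100, 103, 160]  # Hypothetical daily spend.
print(find_spikes(costs))  # [7]
```

A flagged day could then be passed to the model, along with the related services and deploys, to draft the explanation.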

The upcoming Agent Composer takes this further. It lets users create custom monitoring by describing what they want in plain English: “alert me if any customer’s costs exceed 30% of revenue” or “watch for new service adoption across engineering teams.”
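
To show what those two requests could reduce to once translated into checks, here is a minimal sketch. Agent Composer’s actual output format is not described, so the function names, data shapes, and sample values are hypothetical, and “revenue” is assumed to mean the revenue from that same customer.

```python
def over_revenue_share(costs, revenue, limit=0.30):
    """Customers whose cost exceeds `limit` times their own revenue (assumed meaning)."""
    # Multiplying instead of dividing also flags customers with cost but no revenue.
    return sorted(c for c, cost in costs.items() if cost > limit * revenue.get(c, 0.0))


def newly_adopted(previous, current):
    """Per team, the services used now that were not used in the previous period."""
    added = {t: sorted(s - previous.get(t, set())) for t, s in current.items()}
    return {t: s for t, s in added.items() if s}  # Drop teams with nothing new.


# Hypothetical inputs.
costs = {"cust-a": 4000.0, "cust-b": 2000.0}
revenue = {"cust-a": 10000.0, "cust-b": 10000.0}
previous = {"platform": {"compute"}, "data": {"storage"}}
current = {"platform": {"compute", "queue"}, "data": {"storage"}}

print(over_revenue_share(costs, revenue))  # ['cust-a']
print(newly_adopted(previous, current))    # {'platform': ['queue']}
```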

From manual analysis to instant understanding

The transformation for Pelanor’s customers has been dramatic. Finance teams can now attribute costs to specific business outcomes, engineers see the real cost impact of their code, and executives make informed decisions about infrastructure investments through conversations with Claude.

This shift from static dashboards to intelligent analysis has fueled Pelanor’s rapid growth. In just six months, the company grew 10x, from 5 to 50 customers across enterprises, government agencies, and public companies.

Claude-powered features account for 40-50% of their new business, based on what prospects prioritize during evaluations.

Building the future of autonomous cost management

Pelanor envisions a future where cost management happens automatically through intelligent agents. Their Agent Composer, launching in August, will let customers define monitoring goals in plain English and have Claude create the complete automation.

As Pelanor continues to scale, Claude will become even more critical. Agent Composer will use Claude Opus to create complex workflows, then faster models like Haiku to execute them in real time. This partnership has been foundational to Pelanor’s growth and will deepen as they transform how enterprises understand and manage cloud costs.
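
The split between Opus and Haiku can be pictured as a plan-once, run-many pattern. This is a minimal sketch under that assumption: the class, the tier labels, the prompts, and call_model are hypothetical stand-ins, not Anthropic API names or Pelanor’s design.

```python
class MonitoringAgent:
    """Hypothetical agent: builds a workflow once, then reuses it on every check."""

    def __init__(self, goal, call_model):
        self.call_model = call_model  # Hypothetical callable: (tier, prompt) -> str.
        # One call to the more capable tier (the role described for Opus).
        self.workflow = call_model("planner", f"Write a workflow for: {goal}")

    def check(self, snapshot):
        # Each check goes to the faster tier (the role described for Haiku).
        prompt = f"Workflow: {self.workflow}\nData: {snapshot}"
        return self.call_model("executor", prompt)


calls = []


def fake_model(tier, prompt):
    """Offline stub that records which tier was called instead of calling a model."""
    calls.append(tier)
    return f"{tier} response"


agent = MonitoringAgent("watch for new service adoption", fake_model)
for snapshot in ("hour 1", "hour 2", "hour 3"):
    agent.check(snapshot)

print(calls)  # ['planner', 'executor', 'executor', 'executor']
```

Under this arrangement the larger model is called once per monitoring goal, while the recurring checks run on the faster one.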
