Q&A | Claude

Pendo closes the gap between shipping fast and shipping well with Claude Managed Agents

Industry: Software
Company size: Medium
Product: Claude Managed Agents, Claude Code
Location: North America

90% success rate

On PM-reviewed evaluation sets for Claude-powered agent tasks

3 months to build an AI-native product

Processing billions of data points using Claude Managed Agents and Claude Code

Pendo provides product analytics and AI tools that help companies understand user behavior and act on it to drive product adoption. Over the past few months, the company has been building Novus, a product that detects and fixes usability issues in customer applications. The system runs on Claude Managed Agents. We spoke with Zain Lakhani, Pendo’s Chief AI Officer, about how Managed Agents powers the company’s AI-native product.

What is Pendo building with Claude?

Zain Lakhani, Pendo: Our users used to be product managers looking at dashboards. Now they’re product engineers shipping code. That changed everything about what we needed to build. Most of what we’re building now is around detecting what’s going on inside your application, then cross-referencing that with your codebase to suggest fixes. A sample use case: we see a drop-off in a funnel, look at the code, and say, “This button is positioned below the fold. There’s a lot of drop-off here. Here’s a fix.” The underpinnings of all that are deployed with Managed Agents.
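To make the detection half of that use case concrete, here is a minimal sketch (not Pendo’s code) that finds the steepest drop in a funnel and points back to the file an agent would read first. The `FunnelStep` fields, the `worst_dropoff` helper, the file paths, and the user counts are all hypothetical, as is the simplifying assumption that each step maps to one source file.

```python
from dataclasses import dataclass


@dataclass(frozen=True)
class FunnelStep:
    """One funnel step. Hypothetical fields, not a Pendo schema."""
    name: str
    users: int        # users who reached this step
    source_file: str  # assumption: a single file renders this step


def worst_dropoff(steps: list[FunnelStep]) -> tuple[FunnelStep, FunnelStep, float]:
    """Return the adjacent pair of steps that loses the largest share of users."""
    # Skip pairs whose first step has no users, to avoid dividing by zero.
    drops = [
        (before, after, 1 - after.users / before.users)
        for before, after in zip(steps, steps[1:])
        if before.users > 0
    ]
    if not drops:
        raise ValueError("need at least two steps, with traffic on the earlier one")
    return max(drops, key=lambda drop: drop[2])


# Made-up funnel for illustration only.
FUNNEL = [
    FunnelStep("landing", 500, "src/Landing.tsx"),
    FunnelStep("pricing", 400, "src/Pricing.tsx"),
    FunnelStep("signup", 100, "src/Signup.tsx"),
]

if __name__ == "__main__":
    before, after, rate = worst_dropoff(FUNNEL)
    print(f"{rate:.0%} drop after {before.name}; inspect {before.source_file}")
    # prints "75% drop after pricing; inspect src/Pricing.tsx"
```

Ranking by share lost rather than by raw count keeps a high-traffic early step from hiding a worse problem later in the funnel.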

Tell me about Novus. What problem is it solving?

Lakhani: Product managers are becoming developers now. They’re coding, they’re shipping fast, and quite frankly, a lot of what’s going out is difficult-to-use software that struggles to meet its adoption and retention goals. And it’s not just PMs. Even developers using AI coding tools are shipping faster and doing so many multi-threaded tasks, four tickets at once, that a lot of code is hitting production without the user acceptance testing it would have received before. The velocity is there, but the feedback loop isn’t keeping up.

Novus is our answer to that. The idea is: you’ve shipped something, but you don’t know what to ship next. You know something is broken, but you don’t know what. Our approach isn’t to slow anyone down. It’s: keep going fast and we’ll fix it right after. Let’s see how users are responding and try to optimize within minutes.

We’re building this for what we call “product engineers.” If we were building a tool from scratch for that persona, this is what it would look like.

You tried building this before Managed Agents. What did that look like?

Lakhani: We learned pretty quickly that we’re not a coding agent company. We don’t want to be a coding agent company. The bulk of our intelligence, we want to offload onto a cloud agent and inject our own expertise: how do you instrument product analytics for a rapidly evolving product, what’s the best way to use that data and what does good product usage look like. Then we lean on Claude’s intelligence for the heavy lifting.

We spent about three months trying to get there on our own. We tried different homegrown solutions and it didn’t work for us. Without Managed Agents, we were responsible for all the infrastructure around the agent itself. Session management, for example: sessions were stored on disc, and we had to locate them, retrieve them, upload them, and re-download them for every interaction. The shared memory layer required the same kind of manual work.
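That per-interaction round trip might look roughly like the sketch below, which is an illustration rather than Pendo’s implementation. It assumes sessions are JSON files, uses a second directory as a stand-in for remote storage, and replaces the model call with a placeholder reply. The `run_turn` function and file layout are hypothetical.

```python
import json
import shutil
import tempfile
from pathlib import Path


def run_turn(session_id: str, message: str, remote: Path, local: Path) -> list[dict]:
    """Handle one interaction, moving session state by hand (hypothetical helper)."""
    remote_file = remote / f"{session_id}.json"  # assumption: one JSON file per session
    local_file = local / f"{session_id}.json"

    # Locate the stored session and download it, or start an empty one.
    history: list[dict] = []
    if remote_file.exists():
        shutil.copy2(remote_file, local_file)
        history = json.loads(local_file.read_text(encoding="utf-8"))

    # Placeholder for the agent call; a real harness would invoke a model here.
    history.append({"role": "user", "content": message})
    history.append({"role": "assistant", "content": f"ack: {message}"})

    # Save locally, upload, then drop the working copy so the next turn re-downloads.
    local_file.write_text(json.dumps(history), encoding="utf-8")
    shutil.copy2(local_file, remote_file)
    local_file.unlink()
    return history


if __name__ == "__main__":
    with tempfile.TemporaryDirectory() as r, tempfile.TemporaryDirectory() as w:
        run_turn("s1", "Why is checkout failing?", Path(r), Path(w))
        print(len(run_turn("s1", "Suggest a fix.", Path(r), Path(w))))  # prints 4
```

Only two lines here concern the conversation itself; the rest is state transfer, and it still omits locking, retries, and cleanup after failures.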

How quickly did Managed Agents get you to production?

Lakhani: About three days. We’d been asking for the things Managed Agents provide. Session management, shared memory, sandboxing. Those were all gaps we had to fill ourselves before. Now every time we start a customer workflow, we spin up a Managed Agents session on the cloud. We don’t route through our own infrastructure for the intelligence anymore. We go directly to Claude. We give it a copy of the customer’s question, the intelligence insights, what we learned from past sessions, and we pair that with our Pendo data. Then it returns results.

Three days versus months of trying to build it ourselves.
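The four inputs Lakhani lists (the question, insights, past learnings, and Pendo data) can be pictured as one context bundle handed to a new session. This is a minimal sketch under that assumption: `build_context`, `run_workflow`, the section labels, and the injected `start_session` callable are hypothetical and do not represent the Managed Agents API.

```python
import json
from typing import Callable


def build_context(question: str, insights: list[str],
                  past_learnings: list[str], analytics: dict) -> str:
    """Join the four inputs into one labeled text block (labels are assumptions)."""
    def bullets(items: list[str]) -> str:
        return "\n".join(f"- {item}" for item in items) or "- none"

    return "\n\n".join([
        f"Customer question:\n{question}",
        f"Insights:\n{bullets(insights)}",
        f"Learned in past sessions:\n{bullets(past_learnings)}",
        f"Analytics data:\n{json.dumps(analytics, sort_keys=True)}",
    ])


def run_workflow(question: str, insights: list[str], past_learnings: list[str],
                 analytics: dict, start_session: Callable[[str], str]) -> str:
    """Start one session per workflow and return whatever it produces."""
    # start_session is a hypothetical stand-in for the hosted session call.
    return start_session(build_context(question, insights, past_learnings, analytics))


if __name__ == "__main__":
    # An echo function replaces the hosted agent so the sketch runs offline.
    print(run_workflow("Why did checkout conversion fall?",
                       ["Drop between checkout and confirmation"], [],
                       {"daily_clicks": 1000}, start_session=lambda context: context))
```

In this shape the caller only assembles domain context; storing and resuming the session is left to whatever sits behind `start_session`.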

“We don’t route through our own infrastructure for the intelligence anymore. We go directly to Claude.”
Zain Lakhani, Chief AI Officer, Pendo

Walk me through how Novus works when it finds an issue.

Lakhani: A user links their codebase on GitHub and installs a Novus snippet that detects clicks and records session replays. Novus surfaces insights continuously. It might say, “We noticed a drop in this funnel from checkout to order confirmation. There are a bunch of flags. Here’s a PR.” That pull request is generated by Managed Agents.

Behind the scenes, every time the agent runs on top of a customer’s codebase, we give it MCP tools to talk to the underlying Novus data. So if it’s looking at the checkout page, it also knows that page gets a thousand clicks a day but the funnel conversion to order confirmation is only 3%. It looks at the click data, the session replays, the funnel metrics, and then reviews the code files between those steps to find fixes.
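As a rough picture of how such tools could be exposed, the sketch below builds MCP-style tool listings (`name`, `description`, `inputSchema`) and call results (`content`, `isError`) in process, without a transport or SDK. The thousand clicks and 3% conversion come from the example above; the tool names, parameters, and file paths are hypothetical and are not Novus’s actual tools.

```python
import json

# Click and conversion figures follow the interview; file paths are invented.
PAGE_CLICKS = {"checkout": 1000}
FUNNELS = {
    ("checkout", "order_confirmation"): {
        "conversion": 0.03,
        "files": ["src/Checkout.tsx", "src/api/orders.ts"],
    }
}


def get_page_clicks(page: str) -> dict:
    return {"page": page, "daily_clicks": PAGE_CLICKS[page]}


def get_funnel(start: str, end: str) -> dict:
    return FUNNELS[(start, end)]


# Hypothetical registry: tool name -> (handler, description, string parameters).
TOOLS = {
    "get_page_clicks": (get_page_clicks, "Daily clicks on a page", ["page"]),
    "get_funnel": (get_funnel, "Conversion and code files between two steps",
                   ["start", "end"]),
}


def list_tools() -> list[dict]:
    """Describe each tool with a JSON Schema for its inputs."""
    return [
        {
            "name": name,
            "description": description,
            "inputSchema": {
                "type": "object",
                "properties": {param: {"type": "string"} for param in params},
                "required": params,
            },
        }
        for name, (_, description, params) in TOOLS.items()
    ]


def call_tool(name: str, arguments: dict) -> dict:
    """Run a tool; report missing data in the result so the agent can react."""
    handler = TOOLS[name][0]
    try:
        text, is_error = json.dumps(handler(**arguments)), False
    except KeyError as missing:
        text, is_error = f"no data for {missing}", True
    return {"content": [{"type": "text", "text": text}], "isError": is_error}


if __name__ == "__main__":
    print(call_tool("get_page_clicks", {"page": "checkout"}))
    print(call_tool("get_funnel", {"start": "checkout", "end": "order_confirmation"}))
```

With both results in hand, an agent can see heavy traffic alongside weak conversion and narrow its code review to the returned files.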

We also expose everything in Novus as an audit trail. When developers are looking at a ticket that says “checkout page is broken,” they can talk to Novus to figure out the exact details: where were the rage clicks, where did the session replay go blank, what’s happening in the funnel. When you call our MCP from Claude Code, we spin up a managed agent session behind the scenes to do that research and return results.
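Rage clicks are rapid, repeated clicks on the same element. One simple way to spot them is a sliding window over click timestamps, sketched below. The interview does not say how Novus detects them, so the event shape, the `find_rage_clicks` helper, and the thresholds (three clicks within one second) are all assumptions.

```python
from collections import defaultdict


def find_rage_clicks(clicks: list[tuple[str, str, int]],
                     min_clicks: int = 3,
                     window_ms: int = 1000) -> list[tuple[str, str]]:
    """Return (session, element) pairs with a burst of clicks.

    Each click is assumed to be (session_id, element, timestamp_ms).
    The default thresholds are illustrative, not Novus settings.
    """
    times_by_target: dict[tuple[str, str], list[int]] = defaultdict(list)
    for session, element, timestamp in clicks:
        times_by_target[(session, element)].append(timestamp)

    flagged = []
    for target, times in times_by_target.items():
        times.sort()
        # Check every run of min_clicks consecutive clicks against the window.
        if any(times[i + min_clicks - 1] - times[i] <= window_ms
               for i in range(len(times) - min_clicks + 1)):
            flagged.append(target)
    return sorted(flagged)


# Made-up events: s1 hammers the pay button, s2 clicks it at a normal pace.
CLICKS = [
    ("s1", "#pay", 0), ("s1", "#pay", 200), ("s1", "#pay", 450),
    ("s2", "#pay", 0), ("s2", "#pay", 3000), ("s2", "#pay", 9000),
]

if __name__ == "__main__":
    print(find_rage_clicks(CLICKS))  # prints [('s1', '#pay')]
```

Returning the session ID alongside the element is what makes the result auditable: a developer can open that exact replay.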

Over 90% of our customers who use the MCP and skills are using them inside Claude Code. We found that skills are really important, because otherwise you’re kind of guessing on how to use the MCP effectively.
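A skill removes that guesswork by writing down when to reach for the tools and in what order. In Claude Code, a project skill is a `SKILL.md` file with `name` and `description` frontmatter under `.claude/skills/`. The sketch below writes one; the skill’s name, its steps, and the `install_skill` helper are hypothetical and are not Pendo’s published skill.

```python
import tempfile
from pathlib import Path

# Hypothetical skill text; the steps paraphrase the workflow in the interview.
SKILL_NAME = "investigate-broken-page"
SKILL_TEXT = f"""\
---
name: {SKILL_NAME}
description: Use when a ticket reports that a page is broken or converting poorly.
---

1. Ask the analytics MCP server for funnel metrics around the page.
2. Check for rage clicks and blank session replays on that page.
3. Read the code files between the affected funnel steps.
4. Summarize the evidence before proposing a fix.
"""


def install_skill(project_root: Path, name: str, text: str) -> Path:
    """Write SKILL.md into the project's skills directory and return its path."""
    skill_dir = project_root / ".claude" / "skills" / name
    skill_dir.mkdir(parents=True, exist_ok=True)
    path = skill_dir / "SKILL.md"
    path.write_text(text, encoding="utf-8")
    return path


if __name__ == "__main__":
    # Use a temporary directory so the demo leaves no files behind.
    with tempfile.TemporaryDirectory() as root:
        print(install_skill(Path(root), SKILL_NAME, SKILL_TEXT).relative_to(root))
```

The MCP server supplies the capabilities; the skill supplies the procedure for using them.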

What made you confident enough to use Managed Agents for Novus?

Lakhani: We actually started with a different provider and tried to build our own harness. Then we noticed that internally, nobody on our engineering team was using that provider for their own coding. So we looked at Claude Code, and then we found Claude Managed Agents.

A few things stood out. The sub-agent architecture lets us define agents in plain language. We tried other frameworks where you have to write a ton of code, construct your own graphs and nodes. With Claude, our designers and PMs are the ones defining the sub-agents and how the intelligence should work. They don’t need to be engineers to do it.
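To show the idea rather than any real file format, here is a minimal sketch in which sub-agents are just short blocks of prose and a small loader turns them into a roster for a coordinating agent. The three-field format, the agent names, and both helpers are hypothetical; Claude’s own sub-agent definitions use a different syntax.

```python
from dataclasses import dataclass

# Hypothetical plain-language definitions, separated by blank lines.
DEFINITIONS = """
Name: funnel-analyst
Use when: conversion between two steps drops
Instructions: Compare click data and replays, then name the likely cause.

Name: fix-author
Use when: a cause has been identified
Instructions: Read the affected files and draft a pull request.
"""


@dataclass(frozen=True)
class SubAgent:
    name: str
    use_when: str
    instructions: str


def parse_subagents(text: str) -> dict[str, SubAgent]:
    """Parse 'Label: value' blocks into SubAgent records keyed by name."""
    agents = {}
    for block in text.strip().split("\n\n"):
        fields = dict(line.split(": ", 1) for line in block.splitlines())
        agents[fields["Name"]] = SubAgent(
            fields["Name"], fields["Use when"], fields["Instructions"])
    return agents


def roster(agents: dict[str, SubAgent]) -> str:
    """List each agent and its trigger, for a coordinator to choose from."""
    return "\n".join(f"{a.name}: use when {a.use_when}" for a in agents.values())


if __name__ == "__main__":
    print(roster(parse_subagents(DEFINITIONS)))
```

There are no edges or nodes to wire: adding a sub-agent means adding a paragraph, which is why a designer or PM can own it.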

We also have a very large tool set. We collect billions of data points daily, trillions total. We needed the agent to manage its own tool searching and routing across more than 150 tools without us defining every decision path. With other providers, we had to build that routing logic ourselves. With Claude, we gave it 150 tools and said, “Here’s what to call when.” It handled it. We know what we do best, which is product analysis. We leave the coding and reasoning to Claude.
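Tool search means narrowing a large catalog to a few candidates by matching the task against tool descriptions instead of hard-coding a decision path. The sketch below uses plain keyword overlap as a swapped-in scoring method to show the mechanic; it is not how Claude selects tools. The catalog entries, stopword list, and `search_tools` helper are hypothetical.

```python
import re

STOPWORDS = {"a", "for", "of", "on", "the"}  # tiny illustrative list

# Hypothetical catalog standing in for a set of 150+ tools.
CATALOG = {
    "funnel_conversion": "Conversion rate between two funnel steps",
    "session_replays": "Session replays recorded on a page",
    "click_counts": "Daily click counts for a page element",
}


def keywords(text: str) -> set[str]:
    """Lowercase alphabetic words, minus stopwords; underscores split words."""
    return set(re.findall(r"[a-z]+", text.lower())) - STOPWORDS


def search_tools(query: str, catalog: dict[str, str], limit: int = 2) -> list[str]:
    """Return up to `limit` tool names ranked by keywords shared with the query."""
    wanted = keywords(query)
    scored = [(len(wanted & keywords(f"{name} {description}")), name)
              for name, description in catalog.items()]
    # Drop non-matches, sort by score descending, and break ties by name.
    ranked = sorted((pair for pair in scored if pair[0] > 0),
                    key=lambda pair: (-pair[0], pair[1]))
    return [name for _, name in ranked[:limit]]


if __name__ == "__main__":
    print(search_tools("conversion for the checkout funnel", CATALOG))
    # prints ['funnel_conversion']
```

Under this approach a new tool becomes reachable as soon as it has a good description, with no routing code to update.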

And then the evaluation results made the decision clear. Our eval sets are a little different from traditional evals. Rather than running against synthetic benchmarks, we have actual product managers going through the results line by line and saying yes or no. That’s a much harder bar than a benchmark score because these are the same people who would reject the output in production. The agent had a 90%+ success rate against that standard.
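Scoring this kind of eval reduces to the share of “yes” verdicts. The sketch below computes that rate and, as an addition not mentioned in the interview, a 95% Wilson score interval to show how much a hand-reviewed sample can be trusted. The 50-item sample and the `score_review` helper are made up; Pendo’s eval set size is not given.

```python
from math import sqrt


def score_review(verdicts: list[bool], z: float = 1.96) -> tuple[float, float, float]:
    """Return (success rate, Wilson lower bound, Wilson upper bound).

    Each verdict is one reviewer's yes (True) or no (False); z=1.96 gives ~95%.
    """
    n = len(verdicts)
    if n == 0:
        raise ValueError("no verdicts to score")
    rate = sum(verdicts) / n
    denominator = 1 + z**2 / n
    center = (rate + z**2 / (2 * n)) / denominator
    margin = z * sqrt(rate * (1 - rate) / n + z**2 / (4 * n**2)) / denominator
    return rate, center - margin, center + margin


if __name__ == "__main__":
    # Invented sample: 45 approvals out of 50 reviewed outputs.
    rate, low, high = score_review([True] * 45 + [False] * 5)
    print(f"{rate:.0%} accepted, interval {low:.0%} to {high:.0%}")
    # prints "90% accepted, interval 79% to 96%"
```

The interval narrows as more outputs are reviewed, which is the trade-off of relying on human reviewers: each verdict is more meaningful but slower to collect.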

We looked at that number and said, why would we switch? Right now all of our tasks use the most capable model. We’re OK with burning token spend in exchange for intelligence. Whatever is the smartest, all the time. We’ll figure out optimization later.

The benchmarks blew us away to the point where even the naysayer PMs couldn’t tell if it was a human that did it or the agent.

How did Novus go from idea to product?

Lakhani: Novus started as me and our CEO building together. Just the two of us were able to ship production software with the Agent SDK. That’s what convinced us this was real. If two people, one of whom is also running a company, can build and launch a product, the barrier to entry is much lower than people think.

Beyond the product, how is Pendo using Claude internally?

Lakhani: All of our engineers are on Claude Code. But it goes well beyond engineering. We’ve got an in-house package of skills that we distribute to employees: finance skills, Excel skills, some from the public library and some custom. We’ve set it up so everyone can code inside Claude Code through a virtual desktop.

Our finance and people analytics teams use it for everyday work. They’re querying financial data, building board memos, creating dashboards. One thing we found is that Claude Code produces higher fidelity outputs than alternatives for presentations and internal tools. People are building web pages and dashboards that get deployed and shared internally. These aren’t one-off analyses. They stick around.

The pace of progress for our strongest adopters is stunning. It makes our people feel powerful. You don’t need a full dev team to build something useful. Build like an engineer. Think like a team of ten.

For Pendo, building Novus was more than a product decision. It was a signal about where software development is heading. As teams ship faster with AI, the gap between what’s deployed and what’s understood grows. Novus exists to close that gap automatically. With Claude handling the infrastructure, reasoning, and tool routing, Pendo’s team can focus on what they know best: turning real user behavior into better products.
