Case study | Claude Platform

Pensive offers personalized AI teaching assistants for higher ed with Claude

Industry: Education
Company size: Small
Product: Claude Platform
Location: North America

60x faster feedback cycle: grading in minutes vs. days

7% increase in student midterm scores

Pensive uses Claude to build AI teaching assistants for higher education at top universities: an AI Grader that cuts grading time in half and an AI Tutor that gives students a personalized learning experience 24/7.

With Claude, Pensive delivers measurable results:

  • 50% reduction in grading time
  • 7% increase in student midterm scores in large intro CS courses
  • 5x increase in student questions during discussion sections
  • 15-20% higher accuracy in grading and in converting PDFs to interactive worksheets after switching to Claude 3.5 Sonnet
  • Additional 5% accuracy improvement with Claude 3.7 Sonnet

Meeting the challenges of modern higher education

Yoonseok Yang founded Pensive during his undergraduate years at UC Berkeley after experiencing the limitations of large university settings firsthand. Yang said, “UC Berkeley is a huge public school where the student-to-teaching assistant ratio and support are limited compared to private or smaller schools.” This experience highlighted how difficult it is for students to get personalized help in large educational environments.

Pensive aims to build an AI Teaching Assistant (AI TA) that supports a team of human TAs and provides personalized learning experiences to students. Having seen instructors dismiss many student-facing AI products as cheating tools, Yang wanted to build an AI TA that advances students’ critical thinking skills. Yang said, “We wanted to become an AI TA endorsed by institutions and loved by educators rather than being viewed as a cheating tool.” This approach led to partnerships with instructors at top institutions like Columbia University, Harvey Mudd, and Yang’s alma mater, UC Berkeley.

Why Pensive chose Claude for its AI teaching assistant

After evaluating multiple AI models, Pensive now uses Claude for most of its product features because of how the model performs in educational contexts.

“Claude is consistently the most accurate and reliable model in quality and cost,” said Yang. Switching to Claude 3.5 Sonnet produced a 20% increase in grading accuracy and a 15% increase in the accuracy of converting PDFs to interactive worksheets, the conversion step Pensive relies on to build an accurate AI tutoring experience.

Beyond performance metrics, Claude’s instruction-following capabilities were essential for maintaining academic integrity. Yang noted, “Claude models follow instructions better than other models.” This matters for enforcing educational policies, like requiring students to show their work before receiving help.

Pensive’s platform includes instructor-controlled AI policy settings. “Instructors can require students to explain their thought process before getting hints,” explained Yang. When a policy is enabled, Claude enforces it reliably. “If students press the hint button repeatedly without explaining their approach, Claude insists they show their work first,” said Yang. This feature helps students develop critical thinking skills, addressing a key concern for educators adopting AI tools.
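One way such a setting could reach the model is as an instruction in the system prompt. The minimal sketch that follows assumes that design; Pensive has not described its implementation here, and `CoursePolicy`, its field, `build_system_prompt`, and the prompt wording are all hypothetical.

```python
from dataclasses import dataclass


@dataclass(frozen=True)
class CoursePolicy:
    """Hypothetical instructor-controlled setting for one course."""
    require_explanation: bool = False


# Assumed wording, for illustration only.
BASE_PROMPT = "You are a teaching assistant for a university course."
EXPLAIN_RULE = (
    "Before giving a hint, ask the student to explain their approach. "
    "If they request a hint again without explaining, repeat the request "
    "instead of giving the hint."
)


def build_system_prompt(policy: CoursePolicy) -> str:
    """Hypothetical helper: turn instructor settings into model instructions."""
    parts = [BASE_PROMPT]
    if policy.require_explanation:
        # The rule is added only when the instructor has enabled it.
        parts.append(EXPLAIN_RULE)
    return "\n\n".join(parts)


prompt = build_system_prompt(CoursePolicy(require_explanation=True))
print(prompt)
```

In a design like this, nothing but the model’s instruction-following stands between the student and the hint.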

How Claude powers personalized education at scale

Pensive uses Claude across a set of tools that address pain points for both students and instructors.

With Claude, Pensive offers instructors:

  • AI-powered grading that halves review time
  • Calibration systems that align AI grading with instructor preferences
  • Classroom analytics providing real-time visibility into student progress
  • Interactive PDF transformation, converting static assignments into dynamic worksheets
  • Customizable AI policies that enforce academic integrity standards

The AI Grader’s calibration process addresses a common problem. “Often instructors start grading without a clear rubric,” said Yang. Pensive’s system processes all submissions, clusters them by common mistakes, and presents representative samples with preliminary AI grades. Instructors then modify the rubric and provide feedback, effectively teaching the AI to grade as they would.
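The calibration loop can be sketched as follows, assuming a model has already tagged each submission with its mistakes and that a rubric is a table of point deductions. Grouping by identical tag sets stands in for whatever clustering method Pensive actually uses. The names, tags, and point values are hypothetical.

```python
from collections import defaultdict
from dataclasses import dataclass


@dataclass(frozen=True)
class Submission:
    """Hypothetical record; mistakes are assumed to be tagged upstream."""
    student_id: str
    mistakes: frozenset


def grade(sub, rubric, max_points=10):
    """Subtract the rubric's deduction for each mistake, never going below 0."""
    return max(0, max_points - sum(rubric.get(m, 0) for m in sub.mistakes))


def calibration_samples(subs, rubric):
    """Return (student_id, cluster size, preliminary grade) per cluster."""
    clusters = defaultdict(list)
    for sub in subs:
        # Assumed stand-in for clustering: same mistakes, same group.
        clusters[sub.mistakes].append(sub)
    # Largest clusters first; the first member serves as the representative.
    ordered = sorted(clusters.values(), key=len, reverse=True)
    return [(c[0].student_id, len(c), grade(c[0], rubric)) for c in ordered]


# Made-up submissions and deductions, for illustration only.
subs = [
    Submission("s1", frozenset({"off_by_one"})),
    Submission("s2", frozenset({"off_by_one"})),
    Submission("s3", frozenset()),
    Submission("s4", frozenset({"off_by_one", "no_base_case"})),
]
draft = {"off_by_one": 1, "no_base_case": 3}
samples = calibration_samples(subs, draft)
print(samples)  # [('s1', 2, 9), ('s3', 1, 10), ('s4', 1, 6)]

# The instructor reviews the samples and raises one deduction.
revised = {**draft, "off_by_one": 2}
final = {s.student_id: grade(s, revised) for s in subs}
print(final)  # {'s1': 8, 's2': 8, 's3': 10, 's4': 5}
```

In this sketch, the instructor reviews one sample per cluster rather than every submission, and a single rubric change carries over to every student who made the same mistake.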

By adopting Pensive as a course’s official AI Teaching Assistant, instructors can offer students:

  • Interactive practice on past exams and assignments with an AI tutor available 24/7
  • Lecture note support with cited answers from course materials
  • Real-time assistance during classroom discussion sections

Transforming education with measurable results

Pensive’s Claude-powered platform has improved outcomes for both instructors and students.

For instructors, Pensive changes how a course is managed. It saves time, since instructors now grade hundreds of student exams in half the time, and it gives them new insight into learning patterns. “Pensive allows instructors to see each group’s activity and where they’re getting stuck,” said Yang. “This enables targeted intervention exactly where students need assistance.” This visibility helps instructors identify struggling students who might otherwise remain silent and focus their teaching energy where it matters most.
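A rough sketch of how activity data might surface stuck groups, assuming “stuck” simply means spending longer than a threshold on one unsolved problem. The event format, the `stuck_groups` helper, and the 10-minute threshold are hypothetical and are not drawn from Pensive’s product.

```python
from typing import NamedTuple


class Event(NamedTuple):
    """Hypothetical activity record from a discussion section."""
    group: str
    problem: str
    minute: int
    solved: bool


def stuck_groups(events, now, threshold=10):
    """Return (group, problem, minutes spent), longest first.

    The default threshold is an assumed value.
    """
    current = {}  # group -> (problem, minute the group started on it)
    for e in sorted(events, key=lambda e: e.minute):
        if e.solved:
            current.pop(e.group, None)  # solving clears the group's timer
        elif e.group not in current or current[e.group][0] != e.problem:
            current[e.group] = (e.problem, e.minute)  # new problem, new timer
    flagged = [
        (group, problem, now - start)
        for group, (problem, start) in current.items()
        if now - start >= threshold
    ]
    return sorted(flagged, key=lambda row: row[2], reverse=True)


# Made-up activity, for illustration only.
events = [
    Event("A", "Q1", 0, False),
    Event("B", "Q1", 0, False),
    Event("B", "Q1", 5, True),
    Event("A", "Q1", 12, False),
    Event("B", "Q2", 14, False),
]
print(stuck_groups(events, now=15))  # [('A', 'Q1', 15)]
```

Because the signal comes from activity rather than raised hands, a quiet group can be flagged without ever asking for help.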

The impact for students is also clear: a 7% increase in midterm scores in large intro CS courses and a fivefold increase in questions during discussion sections. “Students appreciate being able to ask questions 24/7,” said Yang. “With the AI tutor, they get immediate help instead of waiting for their turn to ask questions of the TA.”

Yang and UC Berkeley researchers recently published a paper at SIGCSE 2025, a top conference in CS education, reporting the results of deploying Pensive’s AI TA in an 800-student CS1 course at UC Berkeley. “Pensive significantly increased student satisfaction, collaboration, and question volume,” said Yang.

Building the future of AI-enhanced education

Pensive envisions AI teaching assistants as integral partners in higher education. Yang emphasized the company’s aim to “supplement areas human TAs can’t cover: answering questions at 2 AM or quickly grading hundreds of submissions.”

Pensive aims to build a comprehensive learning record system. Yang explained, “The best tutor should understand a student’s complete assessment history.” This would enable personalized guidance based on each student’s demonstrated strengths and weaknesses.

In partnership with Anthropic, Pensive is working toward a future where AI enhances education without replacing essential learning skills. “We view AI as a powerful technology that amplifies human creativity and motivation,” said Yang. “Our mission is to design AI systems that advance students’ critical thinking, not do the work for them.”

“Claude is consistently the most accurate and reliable model in quality and cost.”
Yoonseok Yang, Co-founder, Pensive