Perplexity, a conversational answer engine, uses the Claude model family to deliver factual and relevant search results. By combining Claude 3.5 Sonnet, Claude 3 Opus, and Claude 3 Haiku, Perplexity balances cost, performance, and accuracy for both its free and paid users.
- 2x faster response times with Claude 3.5 Sonnet than with Claude 3 Opus
- 2x more accurate results with Claude 3 Opus than with Claude 2.1
- Less than 3 seconds for Claude 3 Haiku to read a data-dense research paper
Using Claude to help generate answers
Perplexity is on a mission to use generative artificial intelligence to change the way we seek and discover information online. Founded in 2022, the startup combines large language models (LLMs) with information from the internet to give users comprehensive, contextually relevant answers to their queries. These responses include citations so that users can check the chatbot’s sources and verify its claims.
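One way to picture citation-backed answers is a small step that links each marker in the generated text to the source it points at. This is a minimal sketch, assuming citations appear as 1-based markers such as `[1]`. The marker format, the `Source` type, the `resolve_citations` function, and the example URLs are all hypothetical and are not drawn from Perplexity’s system.

```python
import re
from dataclasses import dataclass


@dataclass(frozen=True)
class Source:
    """Hypothetical record for one retrieved web page."""
    title: str
    url: str


# Assumption: citations are written as [1], [2], ... and are 1-based.
CITATION = re.compile(r"\[(\d+)\]")


def resolve_citations(
    answer: str, sources: list[Source]
) -> tuple[dict[int, Source], list[int]]:
    """Hypothetical helper: map markers to sources and collect unmatched ones."""
    cited: dict[int, Source] = {}
    dangling: list[int] = []
    for match in CITATION.finditer(answer):
        number = int(match.group(1))
        if 1 <= number <= len(sources):
            cited[number] = sources[number - 1]
        elif number not in dangling:
            # The marker points at a source that was never retrieved.
            dangling.append(number)
    return cited, dangling


# Placeholder sources for illustration only.
sources = [
    Source("First page", "https://example.com/a"),
    Source("Second page", "https://example.com/b"),
]
cited, dangling = resolve_citations("Claim A [1]. Claim B [2][3].", sources)
print(sorted(cited), dangling)  # [1, 2] [3]
```

A check like this only confirms that each marker resolves to a real source. Whether the source actually supports the claim is what the reader verifies by following the link.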
The team at Perplexity strives to provide the best possible AI-powered search experience while balancing cost and performance. Since its launch, Perplexity has offered Claude models to power users’ searches. As new Claude models have come to market, Perplexity has quickly updated its AI workflows to integrate them, including Claude 3.5 Sonnet.
With the capabilities of Claude 3.5 Sonnet, Claude 3 Opus, and Claude 3 Haiku, the team has added new features to its platform while keeping costs under control.
Improving accuracy and performance
Perplexity’s infrastructure is built on AWS. The company uses AWS for foundational cloud services such as databases and containers, and Amazon Bedrock for AI development. Through Amazon Bedrock, Perplexity serves Claude models on both the free and paid versions of its search engine, alongside its internally developed LLMs. Claude plays a pivotal role in helping the platform give users relevant, concise answers.
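For a sense of what serving Claude through Amazon Bedrock can look like, here is a minimal sketch using the Bedrock Converse API in the AWS SDK for Python (`boto3`). The choice of API and SDK, the region, the system prompt, the inference settings, and the `make_client` and `ask_claude` helpers are assumptions for illustration. Model IDs and availability vary by region, so the ID shown should be checked against the Bedrock documentation.

```python
from typing import Any

# Assumption: this Bedrock model ID is enabled for your account and region.
HAIKU_MODEL_ID = "anthropic.claude-3-haiku-20240307-v1:0"


def make_client(region: str = "us-east-1") -> Any:
    """Hypothetical helper: build a Bedrock runtime client (region is assumed)."""
    import boto3  # Imported here so ask_claude can be used with a stub client.

    return boto3.client("bedrock-runtime", region_name=region)


def ask_claude(client: Any, question: str, model_id: str = HAIKU_MODEL_ID) -> str:
    """Hypothetical helper: send one question and return the reply text."""
    response = client.converse(
        modelId=model_id,
        # Illustrative prompt and settings, not Perplexity's configuration.
        system=[{"text": "Answer concisely and stay relevant to the question."}],
        messages=[{"role": "user", "content": [{"text": question}]}],
        inferenceConfig={"maxTokens": 512},
    )
    # The reply is a list of content blocks; keep only the text blocks.
    blocks = response["output"]["message"]["content"]
    return "".join(block["text"] for block in blocks if "text" in block)
```

With AWS credentials configured, `ask_claude(make_client(), "What is Amazon Bedrock?")` would return the model’s reply. Passing the model ID as a parameter means a newer Claude model can be swapped in without changing the calling code.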
Each Claude model serves a different use case. In its free tier, Perplexity uses Claude 3 Haiku, the fastest and most cost-effective model in its intelligence category. Haiku can read a data-dense research paper with charts and graphs in less than 3 seconds. That combination of speed and low cost lets Perplexity offer free users a high-quality experience while remaining financially sustainable.
For paid users, Perplexity offers a choice between Claude 3 Opus and Claude 3.5 Sonnet. These models cater to users who need the most advanced reasoning capabilities and top performance. Claude 3 Opus outperforms its peers on most of the common evaluation benchmarks for AI systems and is 2x more accurate than Claude 2.1. Claude 3.5 Sonnet offers similar intelligence and is 2x faster than Claude 3 Opus. This speed, combined with cost-effective pricing, makes Claude 3.5 Sonnet ideal for complex, context-sensitive tasks. Together, these models give paid users a premium experience.
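The split between tiers amounts to a simple routing rule: free users get Haiku, and paid users choose between Sonnet and Opus. A minimal sketch of that rule follows. The `Tier` enum, the `select_model` function, the short model labels, and the default of Sonnet for paid users with no stated preference are all hypothetical, and Perplexity’s internally developed LLMs are left out for brevity.

```python
from enum import Enum
from typing import Optional


class Tier(Enum):
    """Hypothetical subscription tiers."""
    FREE = "free"
    PAID = "paid"


# Illustrative labels, not real API model IDs.
FREE_MODEL = "claude-3-haiku"
PAID_MODELS = ("claude-3.5-sonnet", "claude-3-opus")


def select_model(tier: Tier, preference: Optional[str] = None) -> str:
    """Hypothetical helper: pick a model label for a user's request."""
    if tier is Tier.FREE:
        # Free traffic goes to the fastest, lowest-cost model.
        return FREE_MODEL
    if preference is None:
        # Assumption: default paid users to Sonnet, the faster option.
        return PAID_MODELS[0]
    if preference not in PAID_MODELS:
        raise ValueError(f"unsupported model: {preference}")
    return preference


print(select_model(Tier.FREE))                   # claude-3-haiku
print(select_model(Tier.PAID, "claude-3-opus"))  # claude-3-opus
```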
“Claude has consistently demonstrated a remarkable capacity for reasoning and provides well-balanced answers,” says Aarash Heydari, infrastructure engineer at Perplexity. “Our users like the tone in which Claude delivers responses. We’ve customized Claude so that we can align these outputs with our ideal vision of how an answer should be presented. But even out of the box, the answers from Claude 3 Opus are excellent, and our users are happy with them.”
Looking to the future
Using the family of Claude models, Perplexity can continue to provide users with a search experience that is accurate, comprehensive, and trustworthy. “Our goal is to consistently deliver an exceptional question-answering service to our users,” says Heydari. “By integrating Anthropic’s most advanced Claude models with our RAG system, we’ve found a winning formula that helps us meet the needs of our free and paid users.”
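RAG, or retrieval-augmented generation, retrieves relevant passages first and then asks the model to answer from them. The sketch here shows that general pattern rather than Perplexity’s own pipeline. Plain keyword overlap stands in for a real search or embedding index, and the function names, the prompt wording, and the `generate` callback (a placeholder for a call to Claude) are all hypothetical.

```python
import re
from typing import Callable


def tokenize(text: str) -> set[str]:
    """Lowercase the text and return its distinct alphanumeric words."""
    return set(re.findall(r"[a-z0-9]+", text.lower()))


def retrieve(query: str, passages: list[str], k: int = 3) -> list[str]:
    """Hypothetical retriever: rank passages by words shared with the query."""
    terms = tokenize(query)
    scored = [(len(terms & tokenize(p)), p) for p in passages]
    scored.sort(key=lambda pair: pair[0], reverse=True)
    # Drop passages that share no words with the query.
    return [p for score, p in scored[:k] if score > 0]


def build_prompt(query: str, context: list[str]) -> str:
    """Number the passages so the model can cite them (assumed wording)."""
    numbered = "\n".join(f"[{i}] {p}" for i, p in enumerate(context, start=1))
    return (
        "Answer using only these sources and cite them by number.\n"
        f"{numbered}\n"
        f"Question: {query}"
    )


def answer(query: str, passages: list[str], generate: Callable[[str], str]) -> str:
    """Retrieve, build the prompt, then call the hypothetical model callback."""
    return generate(build_prompt(query, retrieve(query, passages)))


passages = [
    "Claude 3 Haiku reads a data-dense research paper in less than 3 seconds.",
    "Perplexity was founded in 2022.",
    "Claude 3.5 Sonnet is 2x faster than Claude 3 Opus.",
]
print(retrieve("When was Perplexity founded?", passages))
# ['Perplexity was founded in 2022.']
```

Keeping retrieval separate from generation means the same retrieved context can be sent to whichever Claude model suits the user’s tier.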
Looking ahead, Perplexity will continue to work with Anthropic to push the boundaries of AI-powered search. The company will explore new ways to build on Claude’s capabilities and help users discover factual and contextually relevant information more efficiently.
“We want to serve the best AI and make sure that we give such a good experience to our users that they feel like they can’t get it anywhere else,” says Heydari. “We’re excited to work with Anthropic to further customize the Claude 3 models to behave in ways that are tailored specifically to our service. There is immense potential in using Claude as a base model so that we can serve our users in the best possible way.”
