Case study | Claude Enterprise

The Patrick J. McGovern Foundation standardizes grant evaluation with Claude

Industry: Government, Beneficial Deployments
Company size: Small
Product: Claude Enterprise
Location: North America

Hundreds of grants processed since launching Grant Guardian

100+ philanthropies using Grant Guardian across the US

The Patrick J. McGovern Foundation (PJMF), a global philanthropy focused on AI and data for good, uses Claude to change how grant makers evaluate nonprofits. Its Grant Guardian tool turns financial due diligence from inconsistent manual work into standardized analysis, delivering accurate results for hundreds of organizations while saving hours of document review.

Key results with Claude

  • Processed hundreds of grants since launching Grant Guardian
  • Eliminated hours of manual work transcribing and cross-checking financial documents
  • Achieved consistent evaluation standards across all grant reviews
  • Replaced inefficient spreadsheet processes prone to manual error

Grant evaluation becomes a guessing game without proper tools

The philanthropy sector faces a persistent challenge with financial due diligence, the process of reviewing a nonprofit's finances before awarding a grant. This critical step is not standardized across the industry, which creates inefficiencies and inconsistencies that hurt both funders and applicants. Many organizations rely on staff without specialized financial training to analyze complex documents that arrive in various formats, so the work is slow, manual, and prone to error.

PJMF faced these problems firsthand in its own grant-making process. Nick Cain, the Foundation’s Vice President of Strategy & Innovation, said, "Documents come in different formats, so you're left doing inefficient work hunting through them to find the right numbers. You might transcribe things incorrectly."

PJMF recognized that this broken process wastes time for funders and applicants alike. As one of only a few private foundations with an in-house team of engineers and data scientists, it decided to build a solution for the whole philanthropic sector, and it chose Claude to power it.

“Philanthropy has often worked at a disadvantage—navigating complex and important decisions with technology that's not fit for purpose,” says PJMF President Vilas Dhar. “Grant Guardian is an early example of how AI systems like Claude can support a different kind of practice that helps foundations engage more thoughtfully, understand more deeply, and better align their work with the needs of partners at the frontlines of social change.”

Without such tools, nonprofits spend hours reformatting documents while grant makers struggle with inconsistent analysis. PJMF set out to standardize financial review while preserving the human judgment essential to thoughtful philanthropy.

Selecting Claude for secure financial document processing

PJMF evaluated multiple AI models for Grant Guardian and ultimately chose Claude for reasons that aligned with its mission as a philanthropy focused on responsible AI.

A main driver of the decision was the foundation’s alignment of values with Anthropic. PJMF particularly valued Claude's commitment to data privacy, a crucial consideration when processing sensitive financial information from nonprofits.

Because Grant Guardian would handle confidential financial documents and grant applications, PJMF needed full confidence in its AI partner's data-handling practices. Claude's approach to privacy made it the clear choice for processing that information while maintaining the trust essential to philanthropic relationships.

How Claude powers smarter grant evaluation

Grant Guardian uses Claude to review and analyze financial documents. When nonprofits submit their financial materials, in whatever format they have them, Claude extracts key metrics and organizes them into standardized profiles that match each funder's criteria and values.
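
The case study does not describe Grant Guardian's internals. This minimal sketch is separate from the tool and maps figures given as JSON onto one fixed schema; the FinancialProfile fields, the helper functions, and the sample figures are all hypothetical.

```python
import json
from dataclasses import dataclass, fields
from typing import Optional


@dataclass(frozen=True)
class FinancialProfile:
    # Hypothetical metrics for this sketch.
    total_revenue: Optional[float]
    total_expenses: Optional[float]
    cash_on_hand: Optional[float]


def to_amount(value) -> Optional[float]:
    """Convert 1200000, "$1,200,000" or "(5,000)" to a float; keep None as None."""
    if value is None:
        return None
    text = str(value).strip().replace("$", "").replace(",", "")
    # Accounting notation writes negative amounts in parentheses.
    if text.startswith("(") and text.endswith(")"):
        return -float(text[1:-1])
    return float(text)


def parse_profile(model_output: str) -> FinancialProfile:
    """Map JSON text onto one fixed schema."""
    raw = json.loads(model_output)
    # A field missing from the JSON becomes None rather than a guess.
    values = {f.name: to_amount(raw.get(f.name)) for f in fields(FinancialProfile)}
    return FinancialProfile(**values)


# Made-up output, with amounts written in mixed styles and one field missing.
sample = '{"total_revenue": "$1,200,000", "total_expenses": 1150000}'
profile = parse_profile(sample)
print(profile)
```

Leaving a missing figure empty keeps the gap visible to a reviewer, who can then ask the nonprofit for it.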

Each organization can configure the evaluation parameters to fit its grant-making philosophy. For example, funders focused on supporting emerging organizations can adjust settings so that newer nonprofits with shorter financial histories aren't automatically flagged as high-risk. Claude identifies the relevant financial indicators across varying document formats, so nonprofits don't have to reformat their materials.
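
One way to picture this kind of configuration is a small set of per-funder thresholds applied to the same figures. In the sketch here, the setting names, the threshold values, and the months-of-cash metric are illustrative assumptions rather than Grant Guardian's actual options.

```python
from dataclasses import dataclass


@dataclass(frozen=True)
class FunderCriteria:
    # Hypothetical settings with assumed default values.
    min_years_of_history: int = 3
    min_months_of_cash: float = 3.0


def risk_flags(years_of_history, cash, annual_expenses, criteria):
    """Return a label for each of this funder's thresholds that is not met."""
    flags = []
    if years_of_history < criteria.min_years_of_history:
        flags.append("short financial history")
    # Months of average spending that current cash would cover.
    months_of_cash = cash / (annual_expenses / 12)
    if months_of_cash < criteria.min_months_of_cash:
        flags.append("low cash reserve")
    return flags


# A made-up one-year-old nonprofit with five months of cash.
default_flags = risk_flags(1, 50_000, 120_000, FunderCriteria())
emerging_flags = risk_flags(1, 50_000, 120_000, FunderCriteria(min_years_of_history=0))
print(default_flags)   # ['short financial history']
print(emerging_flags)  # []
```

The applicant's numbers are identical in both calls; only the funder's settings change what gets flagged.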

Instead of producing a simple yes-or-no decision, Grant Guardian helps grant makers identify areas needing further conversation or clarification. "We do not position or expect the tool to be used as the deciding factor," said Cain. "We're not trying to spit out a single composite score that says yes or no. We're trying to standardize the process of identifying areas where you need to clarify or have deeper conversations with the nonprofit you're considering supporting."

This approach enables direct comparison across grant applications while keeping human judgment at the center of funding decisions.
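
As a rough illustration of surfacing conversations rather than verdicts, the following sketch runs every applicant through the same checks and returns questions instead of a score. The checks, the 50% funder-concentration cutoff, the question wording, and the applicant data are all assumptions made for the example.

```python
# Hypothetical checks: each pairs a condition with a question for the nonprofit.
CHECKS = [
    (lambda p: p["expenses"] > p["revenue"],
     "What drove the operating deficit?"),
    # The 50% cutoff is an assumed value.
    (lambda p: p["largest_funder"] / p["revenue"] > 0.5,
     "How would you manage losing your largest funder?"),
]


def discussion_points(profile):
    """Return follow-up questions only; no score or yes/no decision is computed."""
    return [question for condition, question in CHECKS if condition(profile)]


# Made-up applicants.
applicants = {
    "Org A": {"revenue": 500_000, "expenses": 540_000, "largest_funder": 100_000},
    "Org B": {"revenue": 300_000, "expenses": 280_000, "largest_funder": 200_000},
}
report = {name: discussion_points(p) for name, p in applicants.items()}
for name, questions in report.items():
    print(name, questions)
```

Because every applicant faces the same checks, the results are comparable, and a person still decides what the answers mean.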

Building confidence through consistency and accuracy

Grant Guardian, now used by over 100 philanthropies across the United States, has transformed PJMF’s internal processes while delivering measurable benefits to the broader philanthropic community. The tool eliminates the variability of the foundation’s earlier evaluation process, in which different staff members might interpret the same financial information differently.

Previously, PJMF trained staff to extract specific financial metrics through an Excel-based process, but they frequently ran into edge cases that required individual judgment calls. Cain explained, "People would add comments saying they pulled in a number but noticed the date cutoff was different, so they did some back-of-the-envelope math to adjust it. That was reasonable, but the next person wouldn't necessarily make the same decision." Now the foundation applies the same standardized logic to every financial review, producing consistent analysis across all applications.
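
The case study does not say how Grant Guardian handles mismatched date cutoffs. As one possible rule, this minimal sketch prorates a partial-period figure to 365 days and records a note, so every reviewer gets the same adjustment. Day-count proration, the annualize helper, and the sample amount are assumptions.

```python
from datetime import date


def annualize(amount, start, end):
    """Hypothetical fixed rule: scale a reporting period to a 365-day year."""
    days = (end - start).days + 1  # count both the first and last day
    if days <= 0:
        raise ValueError("end must not be before start")
    if days in (365, 366):
        return amount, None  # already a full year, so no adjustment
    # Assumes the amount accrues evenly across the year.
    note = f"Scaled from a {days}-day period to 365 days"
    return amount * 365 / days, note


# Made-up revenue covering January through June 2023 (181 days).
value, note = annualize(181_000, date(2023, 1, 1), date(2023, 6, 30))
print(value)  # 365000.0
print(note)   # Scaled from a 181-day period to 365 days
```

Even accrual is a weak assumption for nonprofits with seasonal giving, which is why the note travels with the adjusted number.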

The impact extends beyond PJMF’s internal efficiency to the other funders that use the tool. United Way affiliates and other grant makers, for example, report significant time savings and greater confidence in their processes. “Compared to our previous manual financial due diligence process, Grant Guardian has made everything simpler, saving us significant time and money,” said Sabra Williams, IT Manager at the United Way of Greater Philadelphia and Southern New Jersey. “In the past, we’d relied on volunteers and consultants because our internal team couldn’t manage the entire due diligence workload of our portfolio alone. With Grant Guardian, we were able to handle it quickly ourselves, freeing up time across our entire staff. You simply upload a nonprofit’s financial documents, and Grant Guardian automatically generates a financial report that’s easily interpretable to all, even those without an extensive finance background.”

Expanding AI's role in democratizing philanthropy

PJMF envisions AI transforming philanthropy along two critical dimensions over the next several years. First, operational tools like Grant Guardian will enable greater transparency and strategic consistency across an industry that often lacks standardized processes, helping foundations scale their impact while maintaining rigorous evaluation standards.

Second, the foundation is focused on helping grantees use AI in their mission-driven work. PJMF trains other funders to evaluate grant proposals that incorporate AI, so the philanthropic sector can confidently support innovative approaches to social challenges. Its Learning Hub provides workshops and other materials to help nonprofits advance their use of AI.

PJMF’s approach centers on keeping humans in the loop and building AI tools that augment rather than replace human expertise. The goal is to make sophisticated analytical capabilities accessible to organizations of all sizes, not just those with large technical teams.

By positioning AI as both an operational enabler and a programmatic lever, PJMF is working toward a future in which all philanthropic organizations, regardless of size or resources, can make more informed decisions and support innovative solutions to the world's most pressing challenges.