Case study | Claude Platform

Postman automates the API development lifecycle with Claude for 40 million developers

Industry: Software
Company size: Medium
Product: Claude Platform
Partner: AWS
Location: North America

Up to 1,150 hours saved per year

for developers using Agent Mode on average

Hours to production via Amazon Bedrock

Postman moved from model evaluation to a production-ready integration in hours

More than 40 million developers and 500,000 organizations, including 98% of the Fortune 500, use Postman to build, test, and manage APIs. As AI agents become primary consumers of APIs alongside human developers, Postman is building AI-native tooling that automates the design, testing, and maintenance of APIs end to end. Claude models power Agent Mode, Postman’s AI assistant for automating API workflows, as well as a growing set of integrations that bring Postman’s API context directly into Claude Code and Claude.ai.

With Claude, Postman:

  • Selected Claude Opus 4.6 as the default model in Agent Mode after its evaluation found it performed best on development and coding tasks
  • Integrated via Amazon Bedrock in hours, with no infrastructure rebuild required
  • Created an AI assistant that understands APIs and can read, write, and reason across collections, tests, specs, and code
  • Built a Claude Code plugin, Claude connector, and Claude skill enabling developers to test APIs, generate client code, and sync workspaces from within Claude
  • Adopted Claude Code across Postman’s own engineering teams for daily API collaboration and testing

The challenge

Fragmented APIs at enterprise scale

APIs sit at the center of modern software, but the lifecycle of building, testing, documenting, and maintaining them remains manual and fragmented. A developer working with an API endpoint typically needs to write tests, generate documentation, update the OpenAPI spec, and keep everything in sync with Git. Each step is a separate task, and any change upstream can ripple through the rest. At enterprise scale, across thousands of endpoints, this manual workflow creates drift: documentation falls out of date, tests don’t match, and standards get applied inconsistently.
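
One narrow form of this drift can be sketched in a few lines: operations the OpenAPI spec documents but no test covers, and operations the tests call but the spec omits. This is a minimal illustration, not Postman’s tooling; the function names, the sample endpoints, and the representation of tests as (method, path) pairs are all assumptions.

```python
# Keys under an OpenAPI path item that denote operations.
HTTP_METHODS = {"get", "put", "post", "delete", "options", "head", "patch", "trace"}


def spec_operations(spec: dict) -> set:
    """Return every (METHOD, path) pair the spec documents."""
    return {
        (key.upper(), path)
        for path, item in spec.get("paths", {}).items()
        for key in item
        if key in HTTP_METHODS  # skip non-operation keys such as "parameters"
    }


def find_drift(spec: dict, tested: set) -> tuple:
    """Hypothetical helper: return (untested, undocumented) operations."""
    documented = spec_operations(spec)
    return sorted(documented - tested), sorted(tested - documented)


# Assumption: made-up endpoints, for illustration only.
spec = {
    "paths": {
        "/orders": {"get": {}, "post": {}},
        "/orders/{id}": {"parameters": [], "get": {}},
    }
}
tested = {("GET", "/orders"), ("GET", "/orders/{id}"), ("DELETE", "/orders/{id}")}

untested, undocumented = find_drift(spec, tested)
print(untested)      # [('POST', '/orders')]
print(undocumented)  # [('DELETE', '/orders/{id}')]
```

A check like this only reports the gap; someone still has to write the missing test and update the spec for each endpoint it flags.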

Postman’s 2025 State of the API report found that 69% of developers spend more than 10 hours a week on API-related work, with testing, development, and documentation taking the most time. Rather than bolt AI onto individual tasks, Postman wanted to build an AI-native experience that had full context of a developer’s workflow and could act across the entire platform.

The solution

Selecting Claude for coding performance and enterprise trust

Postman evaluated multiple model providers, measuring output quality on development and coding tasks. Claude consistently delivered the best results, particularly for code generation, a core capability in the latest version of Postman. The team also found that Claude’s single-shot performance stood out: developers preferred working with a model that delivered complete, usable outputs rather than one that repeatedly asked for confirmation. “Our customers are developers and engineering leaders who have high standards for coding tools,” said Abhinav Asthana, CEO at Postman. “Claude consistently performs at the top for development tasks.”

Beyond raw performance, the decision came down to trust and fit. Anthropic’s approach to information usage and organizational governance aligned with what Postman’s customers expect. And Postman’s products are often introduced by individual developers before expanding to enterprise-wide deployment. “The fact that Claude is available through Amazon Bedrock and that Anthropic has a mature enterprise governance story matters a lot when we’re talking to Fortune 500 teams,” Asthana added.

Integrating Claude through Amazon Bedrock was fast. “We were already using Opus 4.6, and Sonnet shares much of the same capability profile, so adding it didn’t require rebuilding anything,” said Asthana. “Once we made the call, getting up and running was a matter of hours, not weeks.”
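
Bedrock’s Converse API uses the same request shape across the models it supports, so switching models can come down to a model ID. The sketch below uses that API; the case study does not say which Bedrock interface Postman uses. The MODEL_IDS table, its placeholder values, and the ask helper are hypothetical.

```python
from typing import Any

# Placeholders; substitute the IDs enabled in your AWS account.
MODEL_IDS = {
    "opus": "<opus-model-id>",
    "sonnet": "<sonnet-model-id>",
}


def ask(client: Any, model: str, prompt: str, max_tokens: int = 1024) -> str:
    """Hypothetical helper: send one user turn and return the text reply."""
    response = client.converse(
        modelId=MODEL_IDS[model],  # the only argument that varies by model
        messages=[{"role": "user", "content": [{"text": prompt}]}],
        inferenceConfig={"maxTokens": max_tokens},
    )
    # The reply is a list of content blocks; keep only the text ones.
    blocks = response["output"]["message"]["content"]
    return "".join(block["text"] for block in blocks if "text" in block)
```

Here client would be a boto3.client("bedrock-runtime") instance with valid AWS credentials. In this sketch, supporting another model means adding one entry to the table.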

Introducing Claude Opus 4.6

We’re upgrading our smartest model. The new Claude Opus 4.6 improves on its predecessor’s coding skills. It plans more carefully, sustains agentic tasks for longer, and features a 1M token context window.

The outcome

AI with full context of API workflows

Agent Mode is Postman’s AI-native assistant, and it runs on Claude models by default. “Agent Mode is an entirely new way of interfacing with the Postman platform,” said Asthana. “Given developers’ trust of Claude, it was a natural fit for Claude to be the brains behind this product.” Unlike a generic chatbot bolted onto a developer tool, Agent Mode operates with full context of the developer’s workspace: collections, environments, tests, API history, and the underlying code in native Git and filesystem workflows.

In practice, a developer can point Agent Mode at an API endpoint and have it carry out a complete workflow: creating a Postman collection, writing tests, updating the OpenAPI spec, and keeping everything versioned in Git. With that workspace context, it can also generate a full-stack CRUD app, frontend and backend, from a team’s APIs without the developer switching tools. When debugging, Agent Mode can identify a failed request, locate the error in backend code, fix the test, and rerun the request to confirm a successful response.

“It connects model reasoning to real Postman operations like creating collections, updating tests, modifying specs, and working with Git and the filesystem. By using context from your existing collections, developers reduce manual work while maintaining organizational standards and quality,” explained Asthana.
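
The artifacts in that endpoint workflow can be pictured as one operation that writes a request, its test, and its spec entry together. This is a minimal sketch assuming the Postman Collection v2.1 format and OpenAPI 3.0, not a view of how Agent Mode works internally; add_endpoint, the baseUrl variable, and the orders API are hypothetical.

```python
import json


def add_endpoint(collection: dict, spec: dict, method: str, path: str,
                 status: int, summary: str) -> None:
    """Hypothetical helper: update the collection and the spec in one step."""
    # Postman test scripts are JavaScript, stored as a list of source lines.
    test_script = [
        f'pm.test("status is {status}", function () {{',
        f"    pm.response.to.have.status({status});",
        "});",
    ]
    collection["item"].append({
        "name": summary,
        # Assumption: baseUrl is defined in a Postman environment.
        "request": {"method": method.upper(), "url": "{{baseUrl}}" + path},
        "event": [{
            "listen": "test",
            "script": {"type": "text/javascript", "exec": test_script},
        }],
    })
    # Record the same operation and status code in the OpenAPI document.
    spec["paths"].setdefault(path, {})[method.lower()] = {
        "summary": summary,
        "responses": {str(status): {"description": summary}},
    }


# Assumption: a made-up orders API, for illustration only.
collection = {
    "info": {
        "name": "Orders",
        "schema": "https://schema.getpostman.com/json/collection/v2.1.0/collection.json",
    },
    "item": [],
}
spec = {
    "openapi": "3.0.3",
    "info": {"title": "Orders", "version": "1.0.0"},
    "paths": {},
}

add_endpoint(collection, spec, "POST", "/orders", 201, "Create an order")
print(json.dumps(collection, indent=2))
```

Because the test and the spec entry come from the same inputs, they agree on the expected status code and can be committed to Git as a single change. The sketch ignores path parameters, request bodies, and schemas.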

Postman estimates that Agent Mode can save individual developers up to 1,150 hours per year, translating to nearly $1 million in annual cost savings for a 10-person team.
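
The estimate does not state an hourly cost, but one can be backed out as a rough check, assuming the dollar figure is simply hours saved times an hourly rate and that all ten developers reach the upper bound. The symbol r for that rate is introduced here for illustration.

$$
10 \times 1{,}150\ \text{h} = 11{,}500\ \text{h per year}, \qquad
r \approx \frac{\$1{,}000{,}000}{11{,}500\ \text{h}} \approx \$87\ \text{per hour}
$$

Since the savings are “nearly” $1 million, the implied rate would sit slightly below that figure.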

Beyond Agent Mode, Postman released a Claude Code plugin, a Claude connector, and a Claude skill that bring API context into developers’ agentic workflows. Among other tasks, developers working in Claude Code or Claude.ai can use these integrations to test APIs by running collections, generate idiomatic client code, and keep Postman workspaces in sync with their codebase, all without leaving their preferred environment.

Looking ahead

Postman will continue expanding AI-assisted capabilities for engineers building APIs for internal, external, and agentic use. The team is also eager to see how Claude Sonnet and Opus perform in more complex, hands-on engineering scenarios. Early signals are promising. “Postman sits at the center of how enterprises manage their APIs,” Asthana said. “By bringing Postman directly into Claude, developers and enterprise teams can move faster at every stage of API development, all without switching tools or losing context.”
