Case study | Claude Platform

How Pratham delivers personalized assessment feedback to thousands of students across India with Claude

Industry: Beneficial Deployments
Company size: Large
Product: Claude Platform
Location: India

Pratham is one of the world’s largest education nonprofits. Founded 30 years ago in India, the organization reaches millions of children annually through programs ranging from early literacy to vocational training. Its methods have been validated through more than 10 randomized controlled trials, including studies by MIT’s J-PAL. The World Bank has also recognized the Pratham method as one of the best investments in global education. Today, Pratham’s programs operate in nearly every Indian state and have been adopted in more than 30 countries.

With Claude, Pratham achieved:

  • 1,500+ student assessments completed across 20 schools
  • 30% → 80% grading accuracy through iterative prompt engineering with Anthropic
  • 90% accuracy in generating questions aligned to Bloom’s Taxonomy, a widely used educational framework for assessing everything from basic factual recall to complex, higher-order reasoning

The challenge: Thousands of practice exams, no way to give individual feedback

In classrooms across India, assessments tend to tell students their results but not how to improve. A teacher managing 60 or more students has little time to provide individualized feedback on each practice exam, and the students who need that feedback most, those in under-resourced schools and communities, are the least likely to get it. Their answers already show what they have and haven’t understood; the hard part is turning that into something a student can act on.

Pratham has spent 30 years working on exactly these kinds of gaps. But even with a track record of large-scale impact, the organization kept running into a fundamental constraint: there were never enough people to grade the volume of practice exams students needed for repetition and feedback.

The issue became especially clear in Pratham’s Second Chance program, which helps young women who dropped out of school prepare for India’s 10th-grade board exam, a credential required for many jobs. The program serves women without access to trained subject-matter instructors. “These women didn’t get a chance to practice the exam enough times because we didn’t have enough people to grade all those answers,” said Nishant Baghel, Director of Technology Innovations at Pratham and a visiting scientist at MIT Media Lab. The bottleneck wasn’t curriculum or motivation. It was grading.

Pratham’s ATM had already reached more than 4,000 learners and auto-graded roughly 8,000 assessments across six Indian states through the Second Chance Program. But the system was challenging to scale: grading could be inconsistent, and there was no structured way to measure accuracy against curriculum standards.

The solution: Designing an automated assessment and feedback engine for real classroom conditions

That constraint led Pratham to create the Anytime Testing Machine, or ATM: an end-to-end practice assessment system that uses Claude to generate curriculum-aligned questions, digitize handwritten student answers, grade them against structured rubrics, and deliver personalized feedback. The system is designed for the conditions Pratham actually works in. Students write answers by hand on paper and photograph them. The system converts those images to text, then Claude evaluates the responses for content, accuracy, and expression.
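
As a rough illustration of that flow, the sketch below chains the three answer-side steps: photo to text, text to rubric scores, and scores to feedback. It is not Pratham’s code. Every name, the point values, and the choice to score one rubric criterion at a time are assumptions, and the model calls are replaced with stubs.

```python
from dataclasses import dataclass
from typing import Callable


@dataclass(frozen=True)
class Criterion:
    """One rubric line (hypothetical structure)."""
    name: str
    max_points: int


@dataclass(frozen=True)
class Result:
    transcript: str
    scores: dict[str, int]
    feedback: str


def assess(
    photo: bytes,
    question: str,
    rubric: list[Criterion],
    transcribe: Callable[[bytes], str],
    score: Callable[[str, str, Criterion], int],
    explain: Callable[[str, str, dict[str, int]], str],
) -> Result:
    """Hypothetical pipeline; the three callables stand in for model calls."""
    text = transcribe(photo)  # handwriting image to text
    scores = {}
    for criterion in rubric:
        raw = score(question, text, criterion)
        # Clamp so an out-of-range model score cannot break the rubric.
        scores[criterion.name] = max(0, min(raw, criterion.max_points))
    return Result(text, scores, explain(question, text, scores))


# Assumed point values; the criterion names come from the description above.
rubric = [Criterion("content", 3), Criterion("accuracy", 3), Criterion("expression", 2)]

# Stubs with made-up outputs replace the real transcription and grading steps.
result = assess(
    b"photo bytes",
    "Why do leaves look green?",
    rubric,
    transcribe=lambda photo: "Chlorophyll reflects green light.",
    score=lambda question, answer, criterion: 3,
    explain=lambda question, answer, scores: "Next, review which colors chlorophyll absorbs.",
)
print(result.scores)  # {'content': 3, 'accuracy': 3, 'expression': 2}
```

Keeping the stages separate would let a team check whether a wrong grade came from misread handwriting or from the scoring step.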

Pratham chose Claude after running evaluations across multiple models. “Claude did consistently well across tasks including question generation, checking the quality of generated questions, grading, and feedback,” said Sravana Chandra, AI Lead at Pratham. “This, along with Anthropic’s focus on safety and responsible AI, led us to choose Claude over other LLMs.”

The collaboration was hands-on. Anthropic and Pratham teams met one to two times per week over several months, not just to integrate the model but to calibrate every stage of the pipeline. Grading accuracy started at around 30% when measured against expert-reviewed benchmarks. Through iterative prompt refinement and evaluation design, the teams brought that number to roughly 80%. “We implemented an LLM-as-a-judge framework, benchmarking model evaluations against internally developed golden datasets that were manually validated by subject matter experts,” Chandra explained.
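
One plausible way to compute such an accuracy figure is to run the model grader over the golden dataset and count how often its score matches the expert’s. The minimal sketch below assumes integer scores and defines accuracy as agreement within a tolerance; the case study does not specify the metric. All names and data are hypothetical, and a lookup table stands in for the model.

```python
from dataclasses import dataclass
from typing import Callable


@dataclass(frozen=True)
class GoldenItem:
    """A hypothetical expert-validated example."""
    question: str
    answer: str
    expert_score: int


def benchmark(
    golden: list[GoldenItem],
    judge: Callable[[str, str], int],
    tolerance: int = 0,
) -> tuple[float, list[tuple[GoldenItem, int]]]:
    """Return the agreement rate and the items where judge and expert differ."""
    if not golden:
        raise ValueError("golden dataset is empty")
    misses = []
    for item in golden:
        predicted = judge(item.question, item.answer)
        # Assumed metric: a match means within `tolerance` points of the expert.
        if abs(predicted - item.expert_score) > tolerance:
            misses.append((item, predicted))
    return (len(golden) - len(misses)) / len(golden), misses


# Made-up data for illustration only.
golden = [
    GoldenItem("q1", "a1", 3),
    GoldenItem("q2", "a2", 1),
    GoldenItem("q3", "a3", 2),
    GoldenItem("q4", "a4", 0),
]
stub_scores = {"a1": 3, "a2": 2, "a3": 2, "a4": 2}


def stub_judge(question: str, answer: str) -> int:
    """Placeholder for a model call that returns a rubric score."""
    return stub_scores[answer]


print(benchmark(golden, stub_judge)[0])               # 0.5
print(benchmark(golden, stub_judge, tolerance=1)[0])  # 0.75
```

The list of disagreements is the useful part for iteration: each one points to a case the next prompt revision could address before the benchmark is run again.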

On the feedback generation side, Claude’s multilingual fluency was a key advantage. “Given Claude’s linguistic capabilities, it was readily able to handle feedback generation in a mix of Hindi and English, using English terms where relevant (such as for scientific terms) while keeping most of the text in Hindi,” Chandra said.
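
A team could request this mixed style in the prompt and then spot-check the output automatically. The sketch below is hypothetical: the prompt wording and function names are assumptions rather than Pratham’s, and it assumes the Hindi is written in Devanagari script.

```python
def build_feedback_prompt(question: str, answer: str, english_terms: list[str]) -> str:
    """Hypothetical prompt: mostly Hindi, with listed terms kept in English."""
    return (
        "Write feedback for the student in Hindi, using Devanagari script.\n"
        f"Keep these terms in English: {', '.join(english_terms)}.\n"
        f"Question: {question}\n"
        f"Student answer: {answer}"
    )


def hindi_word_share(text: str) -> float:
    """Fraction of words containing a character from the Devanagari block."""
    # Skip tokens with no letters, such as bare numbers or punctuation.
    words = [w for w in text.split() if any(ch.isalpha() for ch in w)]
    if not words:
        return 0.0
    hindi = sum(any("\u0900" <= ch <= "\u097f" for ch in w) for w in words)
    return hindi / len(words)


# Made-up sample: "Plants make their own food through photosynthesis."
sample = "पौधे photosynthesis से अपना भोजन बनाते हैं।"
print(hindi_word_share(sample) > 0.5)  # True: six of the seven words are Hindi
```

A script check like this only flags output that drifts into English; it says nothing about whether the feedback is correct.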

The approach: Keeping teachers at the center

One design principle runs throughout the system: teachers review, and can refine, AI-generated feedback before it reaches students. This reflects Pratham’s belief that the teacher’s role becomes more important, not less, when AI enters the classroom.
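
In software terms, that principle amounts to a gate: the AI draft cannot be shown to a student until a teacher signs off. The minimal sketch below shows one way to enforce it; the class, fields, and method names are hypothetical and not taken from the ATM.

```python
from dataclasses import dataclass
from typing import Optional


@dataclass
class Feedback:
    """Hypothetical record holding an AI draft and the teacher's final text."""
    ai_draft: str
    final_text: Optional[str] = None
    reviewer: Optional[str] = None

    def approve(self, teacher: str, edited: Optional[str] = None) -> None:
        """Accept the draft as is, or replace it with the teacher's edit."""
        self.reviewer = teacher
        self.final_text = self.ai_draft if edited is None else edited

    def release(self) -> str:
        """Return text for the student, refusing if no teacher has reviewed it."""
        if self.final_text is None:
            raise PermissionError("feedback has not been reviewed by a teacher")
        return self.final_text


item = Feedback("Review how to add fractions.")
item.approve("teacher-01", edited="Review finding a common denominator first.")
print(item.release())  # Review finding a common denominator first.
```

Storing the draft alongside the final text would also leave a record of where teachers tend to correct the model.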

The response from educators has borne that out. Teachers report that automated grading frees them to focus on targeted instruction rather than administrative work. “Teachers feel empowered because they remain the final evaluators who validate AI feedback before it reaches the student,” Chandra noted. The system acts as a capacity multiplier: instead of replacing teachers’ judgment, it gives them better information with which to exercise it.

For students, the shift is about dignity as much as scores. In these settings, receiving a grade without explanation can be discouraging. Claude’s feedback gives learners something specific to work with. Rather than seeing a wrong answer with no context, a student receives a concrete explanation of the concept they missed, with a clear direction for what to study next.

“Human agency is something we focus on,” Baghel said. “Instead of asking what AI can do without teachers, we ask: how can AI help our teachers and students exactly where they’re stuck?”

The results: Personalized feedback reaching learners across six states

With Claude, the ATM now delivers 90% accuracy in generating questions aligned to Bloom’s Taxonomy. On grading, it reaches roughly 80% agreement with content experts on rubric-based scoring. The Claude-powered system has completed more than 1,500 student assessments across 20 schools, with plans to expand to hundreds of thousands of students across India. Separately, the Second Chance program, which currently serves 15,000 women preparing for the grade 10 exam, plans to migrate fully to the Claude-powered pipeline by the end of 2026.
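
The case study does not say how question alignment is scored. One way to score it, sketched below, is the share of generated questions whose reviewed Bloom’s level matches the level that was requested, broken down per level. The sketch uses the six levels from the revised taxonomy; the function name and the sample data are placeholders.

```python
from collections import Counter

# The six levels of the revised Bloom's Taxonomy.
LEVELS = ("remember", "understand", "apply", "analyze", "evaluate", "create")


def alignment(records: list[tuple[str, str]]) -> tuple[float, dict[str, float]]:
    """Hypothetical metric over (requested level, reviewed level) pairs."""
    if not records:
        raise ValueError("no records to score")
    hits, totals = Counter(), Counter()
    for requested, reviewed in records:
        if requested not in LEVELS or reviewed not in LEVELS:
            raise ValueError(f"unknown level in {(requested, reviewed)}")
        totals[requested] += 1
        hits[requested] += int(requested == reviewed)
    overall = sum(hits.values()) / len(records)
    # Report only the levels that were actually requested.
    per_level = {lvl: hits[lvl] / totals[lvl] for lvl in LEVELS if totals[lvl]}
    return overall, per_level


# Made-up data for illustration only.
records = [
    ("remember", "remember"),
    ("apply", "apply"),
    ("apply", "understand"),
    ("evaluate", "evaluate"),
]
print(alignment(records))
# (0.75, {'remember': 1.0, 'apply': 0.5, 'evaluate': 1.0})
```

A per-level view would show whether misses cluster in higher-order questions, which a single overall number can hide.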

“AI tools like Claude give us a way to reimagine learning for students who do not have access to advanced educational resources,” said Madhav Chavan, Pratham’s co-founder. “In addition to providing personalized support to understand the textbook, the ATM innovation will help children verify and authenticate their knowledge beyond the textbooks.”

What’s next: Flipping the education system

Chavan sees assessment as just the starting point for something larger: a system where students can eventually be tested on any topic, not only what the curriculum prescribes, and receive a credential for what they actually know.

“Instead of asking children questions about the curriculum, ask them what they know,” Chavan said. “If we flip that, we can flip the education system from being a filtration mechanism to one that offers differentiated pathways based on a child’s interests and background knowledge. Before AI, this was not possible.”

The partnership is already expanding. Anthropic will support Pratham’s Tech in TaRL (Teaching at the Right Level) initiative, an AI-powered teacher support system with a randomized controlled trial planned for several thousand students. The two organizations are also exploring educational digital public infrastructure (including knowledge graphs), as well as geographic expansion to Kenya, Rwanda, and communities across the Global South. Pratham’s three-year goal is to evolve the ATM into a learning and credentialing engine that recognizes competencies gained through non-linear pathways, available to learners worldwide.

“AI tools like Claude give us a way to reimagine learning for students who do not have access to advanced educational resources.”
Madhav Chavan, Co-founder, Pratham International
