Case study | Claude Platform

Praxis AI pioneers AI-driven education with Claude in Amazon Bedrock

Industry: Education
Company size: Small
Product: Claude Platform
Partner: AWS
Location: North America

Under 8 weeks from prototype to full private preview

Complex dashboards created using natural language prompts

Praxis AI is transforming higher education by using Claude in Amazon Bedrock to create AI-powered digital twins of professors. These virtual teaching assistants provide personalized, round-the-clock support to students, improving engagement and performance while alleviating the burden on faculty.

With Claude, Praxis has achieved:

  • 15x increase in platform usage across higher education
  • 75% student engagement with digital twins, compared to 14% for generic AI tools
  • Full letter grade improvement in class averages after implementing professor digital twins

Solving the capacity crisis in higher education

Today’s college students face unprecedented challenges as they balance academics with work, mental health concerns, and mounting financial pressures. Professors, especially at under-resourced institutions, are stretched too thin to provide the additional support these students need.

“Students are struggling more than ever before. Many are working multiple jobs to afford tuition, dealing with pandemic learning gaps, and navigating complex personal challenges,” said David James Clarke IV, CEO of Praxis. “For example, at many universities, professors are teaching six classes, coaching sports teams, and don’t have time for research. Not every student can afford private tutors. It can be an impossible situation.”

This lack of individualized support has dire consequences. Clarke explained, “There’s a clear link between a student’s access to tutoring and a student’s success. Students with tutors graduate faster and get better jobs. We wanted to make that level of personalized guidance available to everyone.”

Why Praxis chose Claude

Praxis chose Claude for its performance and security features. “When we tested different models, Claude stood out for its ability to maintain context and provide nuanced, educational responses,” explained Clarke. The platform’s ability to anonymize student information while still delivering personalized support was also crucial for maintaining academic integrity.
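Anonymizing a student while still personalizing support may sound contradictory, so here is a minimal sketch of one common way to do both: keyed pseudonymization, which swaps known identifiers for a stable alias before the text reaches the model. Praxis has not described its method here; the function names, alias format, secret key, and sample student are all hypothetical.

```python
import hashlib
import hmac
import re

# Simplified email pattern (an assumption, not a full address parser).
EMAIL_RE = re.compile(r"[\w.+-]+@[\w-]+(?:\.[\w-]+)+")


def pseudonym(student_id: str, secret: bytes) -> str:
    """Hypothetical helper: derive a stable alias with HMAC-SHA256."""
    digest = hmac.new(secret, student_id.encode("utf-8"), hashlib.sha256).hexdigest()
    return f"student-{digest[:12]}"


def anonymize(text: str, student_id: str, name: str, secret: bytes) -> str:
    """Hypothetical helper: mask emails, then replace the name and ID with the alias."""
    alias = pseudonym(student_id, secret)
    text = EMAIL_RE.sub("[email]", text)
    # One pass over both identifiers, matched as whole words.
    pattern = rf"\b(?:{re.escape(name)}|{re.escape(student_id)})\b"
    return re.sub(pattern, alias, text, flags=re.IGNORECASE)


SECRET = b"demo-key"  # hypothetical; a real key would live in a secrets manager
message = "I'm Jane Doe (ID S12345, jane@example.edu). Why did I lose points on lab 3?"
safe_message = anonymize(message, "S12345", "Jane Doe", SECRET)
print(safe_message)
```

Because the same student always maps to the same alias, conversation history can be linked across sessions without exposing a name. This sketch only catches identifiers it is told about, so a production system would need broader detection.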

Leveraging Claude through Amazon Bedrock

Praxis discovered Claude through the Amazon Web Services (AWS) Generative AI Accelerator program, and its availability through the Amazon Bedrock API made the move simple. “We developed an LLM switcher, and all we had to do was switch our default from OpenAI’s GPT-4 to Claude 3.5 Sonnet and it worked like a charm,” recalled Clarke.
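A switcher like the one Clarke describes could be as small as a registry of interchangeable backends behind one interface. The following is a minimal sketch under that assumption, not Praxis’s code; the LLMSwitcher class, its methods, and the backend names are hypothetical, and stub functions stand in for real provider calls.

```python
from typing import Callable, Dict, Optional

# Assumption: every backend takes a prompt and returns the reply text.
Backend = Callable[[str], str]


class LLMSwitcher:
    """Hypothetical router that sends prompts to the current default backend."""

    def __init__(self) -> None:
        self._backends: Dict[str, Backend] = {}
        self._default: Optional[str] = None

    def register(self, name: str, backend: Backend) -> None:
        self._backends[name] = backend

    def set_default(self, name: str) -> None:
        # Reject unknown names here rather than failing on a student's request.
        if name not in self._backends:
            raise KeyError(f"unknown backend: {name}")
        self._default = name

    def complete(self, prompt: str) -> str:
        if self._default is None:
            raise RuntimeError("no default backend set")
        return self._backends[self._default](prompt)


switcher = LLMSwitcher()
# Stubs: real backends would call the provider APIs.
switcher.register("gpt-4", lambda prompt: f"[gpt-4] {prompt}")
switcher.register("claude-3.5-sonnet", lambda prompt: f"[claude] {prompt}")

switcher.set_default("gpt-4")
before = switcher.complete("Explain recursion.")
switcher.set_default("claude-3.5-sonnet")  # the only change needed to swap models
after = switcher.complete("Explain recursion.")
print(before)  # [gpt-4] Explain recursion.
print(after)   # [claude] Explain recursion.
```

Application code only ever calls complete, so changing providers does not touch the rest of the product.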

The move accelerated Praxis’s growth. “The fact that we can deliver the industry’s best LLM from within our AWS infrastructure via Amazon Bedrock has improved our middleware performance, allowed us to scale our business faster (15x usage in 6 months), enhanced security, and decreased costs,” explained Clarke. Housing all key services within the same AWS cloud instance made this growth possible. Just as important is the immediate access to new Claude models that Amazon Bedrock provides. “When new Claude models launch, we can seamlessly switch to them in Bedrock with zero downtime,” noted Clarke. “In education, where AI improvements directly impact student outcomes, having day-one access to Claude’s latest capabilities is invaluable.”
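One plausible route to a zero-downtime upgrade is to read the model ID from live configuration on every request instead of fixing it at startup. This minimal sketch uses the request and response shape of Bedrock’s Converse API. The ask_twin function, the settings dictionary, the model IDs, and the fake client are hypothetical.

```python
def ask_twin(client, settings: dict, persona: str, question: str) -> str:
    """Hypothetical helper: send one question to a professor's digital twin."""
    response = client.converse(
        modelId=settings["model_id"],  # looked up per request, so no restart is needed
        system=[{"text": persona}],
        messages=[{"role": "user", "content": [{"text": question}]}],
        inferenceConfig={"maxTokens": 16000},  # leaves room for thinking and the answer
    )
    blocks = response["output"]["message"]["content"]
    # The first block isn't always the answer, so pick the text block.
    return next(block["text"] for block in blocks if "text" in block)


class FakeBedrockClient:
    """Offline stand-in that reports which model ID it was asked to use."""

    def converse(self, **request):
        text = f"answered by {request['modelId']}"
        return {"output": {"message": {"role": "assistant", "content": [{"text": text}]}}}


client = FakeBedrockClient()
settings = {"model_id": "old-model-id"}  # placeholder ID
persona = "You are a teaching assistant for a bioinformatics course."

first = ask_twin(client, settings, persona, "What is a codon?")
settings["model_id"] = "new-model-id"  # placeholder ID; simulates a config update
second = ask_twin(client, settings, persona, "What is a codon?")
print(first)   # answered by old-model-id
print(second)  # answered by new-model-id
```

Against AWS, the fake client would be replaced by boto3.client("bedrock-runtime") and the placeholders by real Bedrock model IDs.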

Security remains paramount in educational technology. “We deliver one of the most secure AI solutions in Higher Education, and our customers demand that. Rightfully so,” said Clarke. Amazon Bedrock enables Praxis to protect user privacy and institutional intellectual property (IP) in secure instance “vaults,” and it provides enterprise-grade controls including API authentication, single sign-on (SSO) authorization, and protected data processing.
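To illustrate the idea behind a “vault,” here is a minimal in-memory sketch of per-institution isolation, assuming the institution and role come from an already verified SSO login. It is not a Bedrock feature or Praxis’s design; the Session and VaultStore classes, the roles, and the institution names are hypothetical.

```python
from dataclasses import dataclass
from typing import Dict, Optional


@dataclass(frozen=True)
class Session:
    """Hypothetical claims, assumed to be verified by the SSO layer."""
    institution: str
    role: str


class VaultStore:
    """Hypothetical store that keeps one separate vault per institution."""

    def __init__(self) -> None:
        self._vaults: Dict[str, Dict[str, str]] = {}

    def put(self, session: Session, doc_id: str, text: str) -> None:
        if session.role != "faculty":  # assumed rule: only faculty upload content
            raise PermissionError("only faculty may add course material")
        self._vaults.setdefault(session.institution, {})[doc_id] = text

    def get(self, session: Session, doc_id: str) -> Optional[str]:
        # The vault is chosen by the session, never by a request parameter.
        return self._vaults.get(session.institution, {}).get(doc_id)


store = VaultStore()
store.put(Session("college-a", "faculty"), "syllabus", "Week 1: introduction")
own = store.get(Session("college-a", "student"), "syllabus")
other = store.get(Session("college-b", "student"), "syllabus")
print(own)    # Week 1: introduction
print(other)  # None
```

Deriving the vault from the session means a caller has no way to name another institution’s data, even with a valid document ID.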

That protection extends to both students and course content. As Clarke noted, “All our student identity information is anonymized, and all institutional IP, including the content we use for retrieval-augmented generation, is protected. It’s delivered to the user in a cohesive conversation, in one secure place that’s also fast and portable.” Praxis has also seen cost benefits: Amazon Bedrock’s pay-as-you-go pricing helps optimize token costs as usage grows, and the managed service reduces infrastructure overhead.
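Under pay-as-you-go pricing, spend scales with the tokens sent and received. The minimal sketch here shows that arithmetic, assuming separate per-million-token rates for input and output. The token_cost function and every price and token count are hypothetical round numbers, not Bedrock’s rates or Praxis’s usage.

```python
def token_cost(requests: int, input_tokens: int, output_tokens: int,
               input_price: float, output_price: float) -> float:
    """Hypothetical helper: total cost, with prices given per million tokens."""
    per_request = input_tokens * input_price + output_tokens * output_price
    return requests * per_request / 1_000_000


# Made-up prices for illustration only; consult current Bedrock pricing.
INPUT_PRICE, OUTPUT_PRICE = 1.0, 5.0

# Assumed workload: 1,000 questions with 400-token answers.
full_context = token_cost(1_000, 2_000, 400, INPUT_PRICE, OUTPUT_PRICE)
trimmed_context = token_cost(1_000, 1_000, 400, INPUT_PRICE, OUTPUT_PRICE)
print(full_context)     # 4.0
print(trimmed_context)  # 3.0
```

Course content retrieved for a prompt counts as input tokens, so sending fewer, more relevant passages is one direct way to lower the bill.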

With less infrastructure to manage, Praxis can spend more time on its product. “This agility has allowed the Praxis AI engineering team to focus on application-level innovation, releasing new features such as multi-agent workflows, real-time conversational voice, proactive trigger APIs, and data insight dashboards,” explained Clarke.

Empowering students and faculty with real-world results

Claude-powered digital twins have delivered results across Praxis’s partner institutions. At Clemson University, a bioinformatics professor struggled to provide timely feedback to his 125 students. After he introduced his digital twin, student engagement soared and average grades rose significantly. At another university, a social sciences professor’s digital twin answered 2,000 student questions per week, and the average grade rose from a C to a B.

These results demonstrate the power of providing personalized, on-demand support at scale. Clarke said, “By handling repetitive queries, the AI frees up professors to focus on high-value interactions with students. We’ve seen up to 70% time savings for faculty, and when students get the help they need, we see improvements in everything from grades to graduation rates.”

Praxis’s AI-powered solutions not only improve academic outcomes but also help institutions serve more students effectively. Clarke explained, “That’s the promise of this technology: making quality education more accessible and affordable for all.” Engagement reflects this: 75% of students regularly interact with their AI teaching assistants, compared to just 14% for generic chatbots.

Expanding impact through strategic partnerships

Praxis is partnering with leading institutions like Alabama State University, Clemson University, and the American Indian Higher Education Consortium (AIHEC) to bring AI benefits to diverse learners. Clarke said, “We’re committed to leveling the education playing field. By partnering with Historically Black Colleges and Universities (HBCUs), tribal colleges, and community colleges, we can empower historically underserved students.”

Praxis is also developing corporate training solutions in collaboration with Fortune 500 companies. Clarke noted, “The technology applications are boundless. From onboarding to upskilling, AI can personalize learning at every stage of an employee’s career.”

Leading the AI revolution in education

Praxis believes AI will be pivotal in tackling the most pressing challenges in education. Clarke warned, “The current system is not sustainable. If institutions don’t embrace AI to transform how they operate, they risk becoming obsolete. But if we harness this technology thoughtfully, we can create an educational experience that empowers every student to reach their full potential.”

Through its partnership with Anthropic and AWS, Praxis is working to expand access to world-class instruction, enable institutions to serve more students effectively, and give learners the personalized support they need to succeed. “What Anthropic has created with Claude is extraordinary. Students can now have meaningful, personalized learning interactions anytime, at scale, which is magical. We’re excited to build on that foundation to redefine what’s possible in education,” said Clarke.

As Praxis scales its AI platform, its collaboration with Anthropic and AWS will be crucial. With Claude’s conversational capabilities, Anthropic’s commitment to beneficial AI, and secure, scalable infrastructure from AWS, Praxis is poised to lead a new era of AI-powered, universally accessible education in which every student can unlock their full potential.