Case study | Claude Platform

Presien reduces critical safety events on construction sites by 70%+ with Claude

Industry: Software
Company size: Startup
Product: Claude Platform
Location: Asia Pacific

Over 70% reduction in critical safety events within the first three months of deployment

From hours of manual review to proactive site briefings

Safety managers receive actionable AI-generated risk and site analysis

Presien is a physical AI company that runs its own computer vision models directly on heavy machinery in construction and mining, detecting safety hazards in real time. After six years of building its proprietary data infrastructure, the company connected that infrastructure to Claude through the Model Context Protocol (MCP) to extend /loop, an agentic intelligence platform that reasons over live worksite data around the clock and surfaces risks before they become incidents.

With Claude, Presien achieved:

  • Over 70% reduction in critical safety events within the first three months of deployment
  • Safety managers shifted from hours of daily video review to starting each day with an AI-generated risk briefing, enabling them to act immediately on issues
  • 24/7 autonomous monitoring across thousands of machines and millions of data points, with no manual review required
  • Compliance monitoring moved from periodic manual checks to continuous, policy-aware analysis
  • Supervisor briefings generated from real incidents observed hours earlier, replacing generic templates
  • MCP server integration built in weeks on top of Presien’s existing data infrastructure

The challenge

A flood of data with no way to reason over it

Construction and mining operators collect enormous volumes of video and sensor data for incident prevention and site management, but less than 5% of it is ever acted on. Meanwhile, the U.S. Bureau of Labor Statistics estimates that a worker in the country dies from a preventable injury every 104 minutes.

Presien spent six years building computer vision models that run directly on heavy machinery, detecting hazards and blind spots in real time from dusk to dawn. That foundation gave them something rare: a continuous stream of real-world physical data from active sites worldwide.

Before Presien created /loop with Claude, safety workflows were manual and reactive. Managers sifted through dashboards and video clips to assess risk, a process that didn’t scale: machines kept collecting thousands of data points while teams were already buried in review. There was no way to draw insights across a whole project, cross-reference alerts against regulations, or catch compliance issues before they became incidents. Reports were compiled by hand, and safety briefings were often generic.

“That’s what led us to Claude,” said Mark Richards, CEO of Presien. “Not as a chatbot layer sitting on top of our data, but as the reasoning engine at the heart of our intelligence platform.”

The solution

Selecting Claude for orchestration across complexity

When Presien evaluated models, two things mattered most: reasoning quality across complex, multi-source data, and reliable multi-step agentic workflows that the team could trust and explain to enterprise customers.

During testing against real worksite data, Presien gave Claude a prompt: “Identify recent high-risk trenching detection events, then create a toolbox talk for site crews, save a draft email to site leads, and block tomorrow morning in my calendar to review before sending.” Claude executed the full sequence, reasoning across video, events, telemetry, and policy documents.
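
The four steps in that prompt depend on one another, and a minimal sketch makes the chain visible. This is not Presien’s code: every name, field, threshold, and sample event below is hypothetical, and the steps are hard-coded here, whereas in the test Claude knew which of Presien’s tools to call without explicit instruction.

```python
from dataclasses import dataclass, field
from datetime import date, timedelta


@dataclass
class Workspace:
    """Hypothetical in-memory stand-in for email and calendar systems."""
    drafts: list = field(default_factory=list)
    calendar: list = field(default_factory=list)


def run_trenching_workflow(events, workspace, today, min_risk=0.8, days=7):
    # Step 1: keep recent, high-risk trenching events (assumed 0..1 risk score).
    since = today - timedelta(days=days)
    risky = [
        e for e in events
        if e["activity"] == "trenching" and e["risk"] >= min_risk and e["date"] >= since
    ]
    if not risky:
        return None

    # Step 2: build the toolbox talk. A template stands in for model-written text.
    talk = "Toolbox talk: trenching\n" + "\n".join(
        f"- {e['site']}: {e['summary']}" for e in risky
    )

    # Step 3: save the email as a draft only; nothing is sent automatically.
    workspace.drafts.append({"to": "site-leads", "body": talk, "sent": False})

    # Step 4: reserve tomorrow morning for human review.
    workspace.calendar.append(
        {"date": today + timedelta(days=1), "slot": "morning", "title": "Review draft email"}
    )
    return talk


# Hypothetical sample data.
today = date(2025, 1, 10)
events = [
    {"site": "A", "activity": "trenching", "risk": 0.9,
     "date": date(2025, 1, 9), "summary": "worker near trench edge"},
    {"site": "B", "activity": "trenching", "risk": 0.4,
     "date": date(2025, 1, 9), "summary": "minor boundary alert"},
]
workspace = Workspace()
talk = run_trenching_workflow(events, workspace, today)
print(talk)
```

The workflow stops at a draft and a calendar hold, so a person still approves the message before it reaches site leads.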

“Other models struggled orchestrating complicated tool calls, or produced output that required significant human rework,” said Richards. “With Claude, the adherence to instruction was precise, the generated content was genuinely usable, and it did all of this through our MCP server architecture, knowing which of Presien’s tools to call, without explicit instruction.”
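
A model can choose tools without being told because an MCP server advertises each tool with a name, a description, and an input schema. The minimal sketch below follows the shape of MCP’s tools/list and tools/call messages but leaves out transport, initialization, and input validation. The search_detections tool, its parameters, and its data are hypothetical, not Presien’s actual tools.

```python
import json

# Hypothetical detection store.
DETECTIONS = [
    {"id": "e1", "activity": "trenching", "risk": 0.9},
    {"id": "e2", "activity": "reversing", "risk": 0.5},
]


def search_detections(activity, min_risk=0.0):
    """Hypothetical tool: filter detections by activity and risk score."""
    return [d for d in DETECTIONS if d["activity"] == activity and d["risk"] >= min_risk]


# The description and schema are what the model reads when picking a tool.
TOOLS = [{
    "name": "search_detections",
    "description": "Find site detection events by activity and minimum risk score.",
    "inputSchema": {
        "type": "object",
        "properties": {
            "activity": {"type": "string"},
            "min_risk": {"type": "number"},
        },
        "required": ["activity"],
    },
}]
HANDLERS = {"search_detections": search_detections}


def handle(request):
    """Answer one JSON-RPC request for tool discovery or a tool call."""
    reply = {"jsonrpc": "2.0", "id": request["id"]}
    if request["method"] == "tools/list":
        reply["result"] = {"tools": TOOLS}
    elif request["method"] == "tools/call":
        params = request["params"]
        output = HANDLERS[params["name"]](**params.get("arguments", {}))
        # Return the tool output as a text content item.
        reply["result"] = {"content": [{"type": "text", "text": json.dumps(output)}]}
    else:
        # -32601 is the JSON-RPC code for an unknown method.
        reply["error"] = {"code": -32601, "message": "Method not found"}
    return reply


listing = handle({"jsonrpc": "2.0", "id": 1, "method": "tools/list"})
call = handle({
    "jsonrpc": "2.0", "id": 2, "method": "tools/call",
    "params": {"name": "search_detections",
               "arguments": {"activity": "trenching", "min_risk": 0.8}},
})
print(call["result"]["content"][0]["text"])
```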

Presien provides end users with starter instructions and pre-built Skills, which they add to their own Claude Project connected to Presien’s MCP server. Customers using /loop also get pre-built agents that speed up adoption further. Each interaction reflects the customer’s own business: their fleet, sites, and risk thresholds. “Skills let us build repeatable workflows, like generating a branded safety report or drafting a site escalation, that anyone on the team can trigger in seconds,” Richards said. “Together, it’s less like using an AI tool and more like having a team member who already knows the business.”
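
One simple way to carry fleet, sites, and risk thresholds into every interaction is to render them into the starter instructions. This is a sketch under that assumption; the BusinessContext type, its fields, the wording, and the values are all hypothetical.

```python
from dataclasses import dataclass


@dataclass(frozen=True)
class BusinessContext:
    """Hypothetical customer profile used to tailor instructions."""
    fleet: tuple
    sites: tuple
    risk_thresholds: dict  # activity name -> assumed 0..1 escalation score


def render_instructions(ctx):
    # Sort thresholds so the same profile always yields the same text.
    rules = [
        f"Escalate {activity} events scoring {score:.2f} or higher."
        for activity, score in sorted(ctx.risk_thresholds.items())
    ]
    header = [f"Fleet: {', '.join(ctx.fleet)}", f"Sites: {', '.join(ctx.sites)}"]
    return "\n".join(header + rules)


# Hypothetical customer values.
ctx = BusinessContext(
    fleet=("excavator", "bulldozer"),
    sites=("A", "B"),
    risk_thresholds={"trenching": 0.8, "reversing": 0.6},
)
instructions = render_instructions(ctx)
print(instructions)
```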

How /loop uses Claude and MCP to monitor sites and detect issues

Presien’s computer vision models run on the machines themselves, generating a continuous stream of detection events: a worker in a blind spot, an excavator operating too close to a boundary, a vehicle moving without a spotter. Those events flow to the cloud, where Presien’s vision-language model processes them and stores them alongside machine telemetry, company safety policies, and government regulations.

Claude connects to this data through MCP servers. When /loop identifies a cluster of high-risk detections on a site, Claude pulls the relevant events, cross-references them against the company’s documentation, and determines what action is needed. A safety manager can also query /loop directly: “Where are my highest-risk activities across all sites this week, and what should I do about it?”

/loop runs 24 hours a day, reviewing events as they happen. Critical detections are flagged for immediate attention; the rest are queued for morning review. By the time the safety manager starts their day, the analysis is ready.
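
That split between immediate and queued handling can be sketched as a small triage step. It assumes a numeric risk score and a single cutoff; the Triage class, the 0.9 threshold, and the alert callback are hypothetical.

```python
class Triage:
    """Hypothetical router: alert now on critical events, queue the rest."""

    def __init__(self, alert, critical_at=0.9):
        self.alert = alert              # Callback for immediate attention.
        self.critical_at = critical_at  # Assumed cutoff on a 0..1 risk score.
        self.queue = []

    def handle(self, event):
        if event["risk"] >= self.critical_at:
            self.alert(event)
        else:
            self.queue.append(event)

    def morning_review(self):
        # Return queued events, highest risk first, and empty the queue.
        ranked = sorted(self.queue, key=lambda e: e["risk"], reverse=True)
        self.queue = []
        return ranked


# Hypothetical overnight stream; alerts are collected in a list here.
alerts = []
triage = Triage(alert=alerts.append)
for event in [{"id": "e1", "risk": 0.3}, {"id": "e2", "risk": 0.95}, {"id": "e3", "risk": 0.7}]:
    triage.handle(event)

review = triage.morning_review()
print([e["id"] for e in alerts])  # ['e2']
print([e["id"] for e in review])  # ['e3', 'e1']
```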

The outcome

Over 70% fewer critical safety events in three months

Across early deployments, critical safety events dropped by over 70% in the first three months. Freed from hours of daily video review, safety managers and site supervisors spend their time onsite with their teams, having the conversations that actually change behavior rather than sitting at a desk watching clips.

The biggest leap is the end-to-end agentic workflow. A safety manager can issue a single instruction for a complex, multi-step task, and Claude executes the full sequence. That instruction can also be saved as a repeatable agent that runs continuously, recognizes when the same scenario recurs, and launches the workflow.
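
A saved agent of this kind might be modeled as a trigger paired with an ordered list of steps. In this minimal sketch a plain predicate stands in for recognizing the scenario, and the SavedAgent type, the step functions, and the threshold are all hypothetical.

```python
from dataclasses import dataclass
from typing import Callable


@dataclass(frozen=True)
class SavedAgent:
    """Hypothetical reusable workflow: a trigger plus ordered steps."""
    name: str
    trigger: Callable[[dict], bool]
    steps: tuple

    def run(self, event):
        if not self.trigger(event):
            return None
        # Each step receives the shared state and returns an updated copy.
        state = {"event": event}
        for step in self.steps:
            state = step(state)
        return state


def summarize(state):
    event = state["event"]
    return {**state, "summary": f"{event['activity']} risk at site {event['site']}"}


def draft_escalation(state):
    # Uses the summary produced by the previous step.
    return {**state, "draft": f"Please review: {state['summary']}"}


agent = SavedAgent(
    name="trenching-escalation",
    trigger=lambda e: e["activity"] == "trenching" and e["risk"] >= 0.8,
    steps=(summarize, draft_escalation),
)

result = agent.run({"activity": "trenching", "site": "A", "risk": 0.9})
print(result["draft"])  # Please review: trenching risk at site A
```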

“I used to spend the first two hours of every day watching videos and filling in reports,” one site safety manager said. “Now I walk the site instead. The AI tells me where the problems are, and I focus on fixing them.”

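“In a safety-critical industry, a hallucinated insight is potentially dangerous,” Richards said. MCP gave the team the architecture to guard against that: Claude works from the events, telemetry, and policy documents it retrieves through Presien’s MCP servers.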
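
One possible safeguard against hallucinated insights, offered as an assumption rather than as Presien’s method, is a citation check: accept an insight only if it cites at least one record and every cited record was actually returned by a tool call. The function, field names, and IDs below are hypothetical.

```python
def split_grounded(insights, retrieved_ids):
    """Separate insights whose citations all match retrieved records."""
    known = set(retrieved_ids)
    accepted, rejected = [], []
    for insight in insights:
        cited = set(insight["evidence"])
        # Require at least one citation, and no citation to an unseen record.
        if cited and cited <= known:
            accepted.append(insight)
        else:
            rejected.append(insight)
    return accepted, rejected


# Hypothetical IDs returned by earlier tool calls.
retrieved = ["e1", "e2", "policy-x"]
insights = [
    {"text": "Repeated spotter violations at site A", "evidence": ["e1", "policy-x"]},
    {"text": "Boundary breach at site C", "evidence": ["e9"]},  # Unknown record.
    {"text": "Night shift is riskier", "evidence": []},         # No evidence.
]
accepted, rejected = split_grounded(insights, retrieved)
print(len(accepted), len(rejected))  # 1 2
```

This check only confirms that the cited records exist. It does not prove they support the claim, so human review would still matter.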

What’s next

Presien is expanding /loop toward fully proactive operations, where safety and operations managers begin each day not by logging in, but by receiving a briefing built for their role. For safety managers, that means identified risks, drafted escalations, and the compliance trends that need attention. For operations managers, it means machine utilization, earthworks progress, productivity trends, and costly idle time.
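
Role-specific briefings could be assembled from one shared pool of findings by mapping each role to the sections it needs. The section lists mirror the paragraph above, while the keys, the build_briefing helper, and the sample findings are hypothetical.

```python
# Sections per role, in display order (hypothetical keys).
SECTIONS = {
    "safety": ["risks", "drafted_escalations", "compliance_trends"],
    "operations": ["utilization", "earthworks_progress", "productivity_trends", "idle_time"],
}


def build_briefing(role, findings):
    lines = [f"{role.capitalize()} briefing"]
    for section in SECTIONS[role]:
        items = findings.get(section, [])
        if items:  # Skip sections with nothing to report.
            title = section.replace("_", " ").capitalize()
            lines.append(f"{title}: {'; '.join(items)}")
    return "\n".join(lines)


# Hypothetical findings shared by both roles.
findings = {
    "risks": ["blind-spot alerts at site A"],
    "idle_time": ["two excavators idle at site B"],
}
safety = build_briefing("safety", findings)
operations = build_briefing("operations", findings)
print(safety)
print(operations)
```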

Through MCP, Presien is also offering OEM partners—the manufacturers of excavators, mining trucks, bulldozers and other heavy machinery—the ability to embed its intelligence directly inside their own platforms, so they get a native experience without switching tools.

“The shift is from a tool you query to an intelligence that monitors, interprets, and surfaces what matters without being asked,” Richards said.
