Case study | Claude Platform

How Pressmaster turns a 10-minute conversation into a content strategy

Industry: Software
Company size: Startup
Product: Claude Platform
Location: North America

90%+ reduction in content production time

15-25 clients managed per independent operator, opening a category of work that wasn’t economically viable before

Most AI writing tools address the wrong bottleneck. They produce more content, faster, but the output sounds like everyone else’s. For founders and executives trying to build credibility through published ideas, generic output is worse than no output at all. Pressmaster.ai was built around a different bet: that the valuable part was never the writing itself, but the thinking behind it, and that the right AI system could extract that thinking and render it faithfully across every channel a leader needs to show up on.

With Claude, Pressmaster achieved:

  • 90%+ reduction in content production time, compressing a one-to-three-week workflow into a 10-minute interview session
  • 15 to 25 clients managed per independent operator, opening a category of work that previously wasn’t economically viable
  • Thought leadership for founders and executives at a lower cost than traditional production
  • Same-day turnaround for corporate executive thought leadership, down from one to two months
  • User reports of posts reaching hundreds of thousands of impressions, along with speaking invitations and new business generated by their published perspectives
  • A growing share of the Pressmaster codebase now produced with Claude Code

The challenge

Getting expert thinking out of people’s heads and into print

Founders and executives generally have opinions worth publishing. What they don’t have is time. The traditional thought leadership process demanded weekly hour-long interviews, multiple rounds of editing, approval cycles, then separate repurposing for LinkedIn, newsletters, and other channels. A single long-form piece could run $500 to $2,000 before anyone touched distribution. The full content stack took one to three weeks.

When Pressmaster launched, the first version used a static questionnaire that turned answers into copy. It was functional but flat: generic prompts produced generic output, and generic output was exactly what the market didn’t need. “More and more users were asking for tools to help them create first-person content,” said Raoul Plickat, CEO and co-founder. The team needed something that would get sharper the more it learned about a person.

That insight drove a pivot toward a more dynamic system. It builds a personalized model of how a user thinks about their domain, refined over time through interviews, voice recordings, uploaded materials, and platform interactions. It then uses that model to generate content that reflects not just what someone knows but how they’d say it.

The solution

Selecting Claude for narrative and creative context

Pressmaster was an early Claude adopter, using the models in 2023, before API access was even available. “Even in those very early stages, we noticed that Claude had something unique when it came to content quality and depth,” Plickat said. “It gave us a level of confidence in AI-generated content that we had not experienced with other models at the time.” For a product whose value depends entirely on output that reads as authentically human, that quality gap mattered more than any other consideration.

Today the team splits its workload across two models. Claude Sonnet 4.6 handles the bulk of content generation and reasoning because “it provides a strong balance between quality, speed, and cost efficiency, and it performs extremely well in creative and narrative contexts,” Plickat said. Claude Opus 4.6 takes on the heavier reasoning tasks: research agents, workflows that combine multiple datasets, and any task where structured analysis of complex material is the limiting factor.

“We primarily use Claude for content creation because it consistently produces outputs that feel closer to human reasoning and expression,” said Plickat. “The depth, structure, and nuance make it particularly well-suited for thought leadership and long-form material.”
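
A division of labor like this can be pictured as a small routing rule: default to Sonnet, and escalate to Opus for research agents, multi-dataset workflows, and structured analysis. The snippet is a minimal sketch, not Pressmaster’s code. The Task fields, the task-kind labels, and the route function are hypothetical, and the model values are display names rather than API identifiers.

```python
from dataclasses import dataclass
from enum import Enum


class Model(Enum):
    # Display names only; these are not API model identifiers.
    SONNET = "Claude Sonnet 4.6"
    OPUS = "Claude Opus 4.6"


@dataclass(frozen=True)
class Task:
    """Hypothetical description of one unit of work."""
    kind: str
    dataset_count: int = 1


# Hypothetical labels for the heavier reasoning tasks.
HEAVY_KINDS = {"research_agent", "structured_analysis"}


def route(task: Task) -> Model:
    """Send heavy or multi-dataset work to Opus, everything else to Sonnet."""
    if task.kind in HEAVY_KINDS or task.dataset_count > 1:
        return Model.OPUS
    return Model.SONNET


print(route(Task("linkedin_post")).value)               # Claude Sonnet 4.6
print(route(Task("research_agent")).value)              # Claude Opus 4.6
print(route(Task("briefing", dataset_count=3)).value)   # Claude Opus 4.6
```

Making Sonnet the default keeps the high-volume drafting work on the model chosen for its balance of quality, speed, and cost.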

How Claude extracts and amplifies individual expertise

The user experience is deliberately simple: complete a short interview, review the drafts, approve, then schedule. At the center of this is what Pressmaster calls the Twin: a personalized knowledge model that builds up over time through interviews, voice recordings, uploaded materials, and every interaction with the platform. Claude reasons across it to produce outputs that match not just a user’s facts but their specific angle on those facts.
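
One way to see why the Twin matters is to store each fact next to the user’s angle on it and pass both to the model. What follows is a rough sketch under that assumption; Pressmaster’s actual data model isn’t described here. The Entry fields, the exact-match topic lookup, the prompt wording, and the sample entries are all hypothetical.

```python
from dataclasses import dataclass, field


@dataclass(frozen=True)
class Entry:
    """Hypothetical record: one fact plus the user's angle on it."""
    source: str  # e.g. interview, voice recording, upload
    topic: str
    fact: str
    angle: str


@dataclass
class Twin:
    """Hypothetical per-user knowledge store that grows over time."""
    entries: list[Entry] = field(default_factory=list)

    def learn(self, entry: Entry) -> None:
        self.entries.append(entry)

    def context_for(self, topic: str) -> list[Entry]:
        # Exact topic match is a simple stand-in for real retrieval.
        return [e for e in self.entries if e.topic == topic]


def build_prompt(twin: Twin, topic: str, channel: str) -> str:
    """Assemble a drafting prompt carrying both facts and angles."""
    lines = [f"Write a first-person {channel} draft about {topic}."]
    for e in twin.context_for(topic):
        lines.append(f"- Fact ({e.source}): {e.fact} | Angle: {e.angle}")
    return "\n".join(lines)


# Placeholder entries, invented for illustration.
twin = Twin()
twin.learn(Entry("interview", "regulation",
                 "Reporting rules are changing", "Treat it as a data problem"))
twin.learn(Entry("upload", "hiring",
                 "The team is remote", "Hire strong writers"))
prompt = build_prompt(twin, "regulation", "newsletter")
print(prompt)
```

Two users who supply the same fact but different angles would get different prompts, which is what separates this approach from a static questionnaire.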

Claude also drives what Plickat calls the ideation ecosystem: a background layer combining audience intelligence, real-time trends, and each user’s accumulated knowledge. Every user interaction with the platform triggers an agent that reasons across those signals and surfaces content ideas matching where that specific person would naturally take the conversation. The team is also expanding toward autonomous agent capabilities, using Claude to handle edge cases that would otherwise require human intervention.
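
The trigger-and-combine pattern can be sketched in a few lines. In the product an agent reasons across the three signals; here a simple multiplicative score is swapped in so the example runs on its own. The class, the scoring formula, the audience boost of 2.0, and the sample values are assumptions for illustration.

```python
from collections import Counter


class Ideation:
    """Hypothetical background layer joining three signals."""

    def __init__(self, knowledge: Counter, audience: set[str],
                 trends: dict[str, float]) -> None:
        self.knowledge = knowledge  # topic -> times the user has covered it
        self.audience = audience    # topics the audience cares about
        self.trends = trends        # topic -> current momentum

    def on_interaction(self, topics: list[str], limit: int = 3) -> list[str]:
        """Record the interaction, then re-rank content ideas."""
        self.knowledge.update(topics)
        scored = []
        for topic, momentum in self.trends.items():
            depth = self.knowledge[topic]
            if depth == 0:
                continue  # skip trends the user has never spoken about
            fit = 2.0 if topic in self.audience else 1.0  # assumed boost
            scored.append((depth * momentum * fit, topic))
        scored.sort(reverse=True)  # highest score first
        return [topic for _, topic in scored[:limit]]


# Placeholder signals, invented for illustration.
layer = Ideation(
    knowledge=Counter({"regulation": 3, "hiring": 1}),
    audience={"regulation", "ai tooling"},
    trends={"regulation": 0.5, "ai tooling": 0.9, "hiring": 0.8, "sports": 1.0},
)
ideas = layer.on_interaction(["ai tooling"])
print(ideas)  # ['regulation', 'ai tooling', 'hiring']
```

The hottest trend in the sample, sports, never surfaces because this user has nothing on record about it: an idea has to fit the person as well as the moment.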

The outcome

90%+ time reduction for long-form content

A 10-minute interview session now yields what used to take a one-to-three-week traditional engagement: long-form pieces plus native content for multiple channels. Plickat puts the time reduction at well over 90 percent.
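
A back-of-the-envelope check shows how much room that figure leaves. The sketch assumes a 40-hour working week, which is not a number from Pressmaster, and the helper functions are hypothetical. It computes the reduction if only the interview is counted, and the total time the new workflow could take while still clearing 90 percent.

```python
WORK_WEEK_MINUTES = 40 * 60  # assumption: a 40-hour working week


def reduction(new_minutes: float, old_weeks: int) -> float:
    """Fractional time saved relative to the old workflow."""
    return 1 - new_minutes / (old_weeks * WORK_WEEK_MINUTES)


def budget_minutes(old_weeks: int, reduction_pct: int) -> float:
    """Longest the new workflow can take and still meet the reduction."""
    return old_weeks * WORK_WEEK_MINUTES * (100 - reduction_pct) / 100


for weeks in (1, 3):
    print(weeks, f"{reduction(10, weeks):.1%}", budget_minutes(weeks, 90))
# 1 99.6% 240.0
# 3 99.9% 720.0
```

Under that assumption, even against the shortest one-week baseline, the interview, review, and approval together could take four hours and the saving would still be 90 percent.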

That compression also changes who can participate. One Pressmaster user works on the technology side of wealth management and always had opinions worth publishing on regulatory shifts and emerging trends, but no consistent way to get them out. Now he logs in once a week, completes a short session, and within minutes has authentic content across his channels.

The change in scale is most visible for agencies and freelancers. Independent operators now manage 15 to 25 clients through the platform by sending interview prompts, collecting insights, and letting the system handle generation and repurposing. Teams of three handle as many as 50 clients.

Corporate marketing teams face a different version of the same problem. Getting a single thought leadership piece through the full cycle (scheduling executive interviews, collecting input, drafting, revising, and securing approvals) could take one to two months. “In today’s fast-moving environment, that timeline is no longer practical,” Plickat said. “Companies need to respond in real time.” Marketing teams now use Pressmaster to interview leadership, generate a first draft, and send it for approval in a single pass, fast enough to respond to policy changes, market shifts, and industry developments as they happen.

Looking to the future

The product roadmap points toward autonomy. Pressmaster is moving beyond a tool that helps produce content and toward outcome-driven workflows in which the system identifies opportunities on its own: discovering a relevant podcast, generating a pitch briefing from a user’s knowledge and perspective, then coordinating the outreach. Advances in Claude’s agent orchestration and multi-step reasoning make that direction possible.
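
The podcast example breaks into three chained steps: discover, brief, reach out. This is a speculative sketch of that shape, not the roadmap’s design. Topic overlap and a text template stand in for the agent’s reasoning, the approval gate is an added assumption, and every name and sample value is hypothetical.

```python
from dataclasses import dataclass
from typing import Callable, Optional


@dataclass(frozen=True)
class Podcast:
    """Hypothetical outreach opportunity."""
    name: str
    topics: frozenset[str]


def discover(shows: list[Podcast], views: dict[str, str]) -> Optional[Podcast]:
    """Pick the show sharing the most topics with the user, if any overlap."""
    best = max(shows, key=lambda s: len(s.topics & set(views)), default=None)
    if best is None or not best.topics & set(views):
        return None
    return best


def brief(show: Podcast, views: dict[str, str]) -> str:
    """Template stand-in for a model-written pitch briefing."""
    shared = sorted(show.topics & set(views))
    points = "; ".join(f"{t}: {views[t]}" for t in shared)
    return f"Pitch for {show.name}. {points}"


def run(shows: list[Podcast], views: dict[str, str],
        approve: Callable[[str], bool], send: Callable[[str], None]) -> bool:
    """Discover, brief, then send only if approved. Returns True if sent."""
    show = discover(shows, views)
    if show is None:
        return False
    pitch = brief(show, views)
    if not approve(pitch):  # assumed human approval gate
        return False
    send(pitch)
    return True


# Placeholder data, invented for illustration.
shows = [Podcast("Show A", frozenset({"sports"})),
         Podcast("Show B", frozenset({"regulation", "fintech"}))]
views = {"regulation": "treat it as a data problem"}
outbox: list[str] = []
run(shows, views, approve=lambda pitch: True, send=outbox.append)
print(outbox)  # ['Pitch for Show B. regulation: treat it as a data problem']
```

Because the pitch is built only from the user’s recorded views, the automation handles the legwork while the perspective stays the person’s own.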

“Humans have unique perspectives, structured reasoning, and original insights that cannot be replaced,” Plickat said. “How far can we push efficiency through AI while still protecting authentic human insight?”
