Case study | Claude for Nonprofits

Prosper Global accelerates global humanitarian response to community feedback with Claude

Industry: Beneficial Deployments
Company size: Large
Location: North America

From a week to an hour to analyze community feedback in CARM pilot testing

88% average time reduction across tracked tasks in the 13-team pilot midline survey

Prosper Global is a global humanitarian organization running more than 200 programs across 30+ countries. Its Community Accountability Reporting Mechanism, CARM, offers the people it serves a pathway to speak up, whether that means asking a question, making a suggestion, or reporting that something has gone wrong. Claude now helps CARM teams translate, tag, and grade that feedback in a fraction of the time it once took.

With Claude, Prosper Global:

  • Cut community feedback analysis from a week to about an hour
  • Reduced time on tracked tasks by an average of 88% across a 13-team pilot
  • Reached 75% agreement between Claude's proposed severity grades and trained human graders in controlled testing
  • Saved more than 540 hours in a single month across 29 tracked tasks
  • Completed vendor security review and a formal privacy impact assessment with a single provider

The challenge

When a serious report waits in a queue

Community feedback mechanisms are a baseline expectation across humanitarian work, part of the sector's accountability to the people it serves. CARM is Prosper Global’s answer. It gives program participants and the people living around them a way to tell the organization what is working, what is not, and when something has gone wrong. Reports range from questions about assistance to safeguarding concerns and complaints about staff conduct. They arrive through hotlines, forms, help desks, and in-person conversations, very often in one of dozens of local languages, from Burmese and Ukrainian to Spanish and French. Before Claude, someone had to transcribe each report, translate it, read it, decide which theme it fell under, grade its severity against the organization's guidance, and route it for action.

Most reports are ordinary program feedback. Some are not. "The whole point of accountability is that the person who raised the concern trusts that we hear it, act on it and report back in a timely manner," said Nayid Orozco, AI Solutions and Delivery Manager at Prosper Global. "If a serious report sits in a queue unread or gets logged as routine when it should have been escalated, we have not just missed a data point. We have let down someone who took a risk to speak up, and we may have left a protection issue unaddressed."

The strain showed up in three places: volume, language, and consistency. Teams had more feedback than they could process quickly, local dialects were hard to translate and respond to, and two people could grade the same case differently. The cost was staff time and delay. "Speed and correct severity grading are the difference between a mechanism that protects people and one that just collects forms," Orozco said.

The solution

Criteria that could disqualify a model

For triage that could touch safeguarding, the first questions "were not about speed," Orozco recalled. "They were about data, responsibility and control." Prosper Global needed a provider that would not train on its data, would hold inputs for as short a window as possible, and could show real certifications rather than promises. Anthropic's commercial terms met the first two requirements, and those terms, together with ISO 27001, ISO 42001, and SOC 2 certifications, "are what let us even start the conversation," Orozco said.

"What would have disqualified a model was any ambiguity on data use, or any sign that it would confidently invent things on sensitive content," Orozco explained. "We tested by running real cases through it and checking the output, not by taking it on trust."

A CARM colleague had Claude grade 20 real feedback cases against the team's standard guidance, then compared the results to the original human grades. Claude agreed about 75% of the time. "The most useful part was the disagreements," Orozco noted. Some traced to genuine ambiguity in the rubric, and a few prompted the team to look again at whether the original human grade was right. "It gave us a baseline for automated grading, and it worked as an audit of our own consistency," he said. "The reason it gave us confidence to continue was that the divergences were explainable and instructive, not random." Early on, Claude sometimes changed its grade when the same case was run again. After the team refined the grading definitions and guidance it provided, Claude's classifications became more consistent and more accurate.
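
The two checks described here, agreement with human graders and consistency across repeated runs, come down to a little counting. This is a minimal sketch, not the team's actual tooling. It assumes grades are integers and that "agreement" means an exact match. The function names, case IDs, and grades are all hypothetical.

```python
from collections import Counter


def compare_grades(human, model):
    """Hypothetical helper: exact-match rate plus the cases that differ."""
    if not human or human.keys() != model.keys():
        raise ValueError("both graders must cover the same, non-empty set of cases")
    # Keep both grades for each mismatch so a person can review why they differ.
    disagreements = {
        case: (human[case], model[case])
        for case in human
        if human[case] != model[case]
    }
    agreement = 1 - len(disagreements) / len(human)
    return agreement, disagreements


def repeat_stability(runs):
    """Hypothetical helper: share of repeat runs returning the most common grade."""
    top_count = Counter(runs).most_common(1)[0][1]
    return top_count / len(runs)


# Invented example grades, not CARM data.
human_grades = {"case-a": 1, "case-b": 2, "case-c": 5, "case-d": 3}
model_grades = {"case-a": 1, "case-b": 2, "case-c": 4, "case-d": 3}

print(compare_grades(human_grades, model_grades))  # (0.75, {'case-c': (5, 4)})
print(repeat_stability([4, 4, 5, 4, 4]))  # 0.8
```

Returning the mismatched cases alongside the rate keeps attention on the disagreements, the part Orozco found most useful. On a 20-case sample, 75% corresponds to 15 matches and 5 cases to review.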

Trust also had to be earned on the procurement side, not just in the model's answers. Prosper Global uses the Claude Enterprise interface for day-to-day work and the Claude API for production tasks such as automated grading, both under one set of commercial terms and one Data Processing Agreement. The team completed its vendor forms and a formal privacy impact assessment from Anthropic's published documentation. "For a nonprofit that does not have a large procurement or security team, that consolidation genuinely shortened the review," Orozco added.

How it works: A person still owns the decision

In the current test flow, a report comes in, often in a local language. Direct identifiers and the most sensitive content are screened and redacted, then Claude translates it into clear English, tags it by theme, and proposes a severity grade against the team's six-level grading matrix with a short rationale. A CARM staff member reviews that output against the original and confirms or adjusts the grade. The work runs through the Claude Enterprise interface with grading guidance loaded as shared project knowledge.
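
The test flow runs through the Claude Enterprise interface rather than through code, but its order of operations can be sketched in a few lines. This is only an illustration: every name is hypothetical, numbering the six levels 1 to 6 is an assumption, the two patterns stand in for a much more thorough screening step, and fixed stubs take the place of both Claude and the reviewer.

```python
import re
from dataclasses import dataclass
from typing import Callable

# Assumption: two toy patterns. Real screening must also cover names,
# locations, and sensitive content.
EMAIL = re.compile(r"[\w.+-]+@[\w-]+(?:\.[\w-]+)+")
PHONE = re.compile(r"\+?\d[\d\s-]{6,}\d")


def redact(text: str) -> str:
    """Replace email addresses and phone numbers with placeholders."""
    return PHONE.sub("[PHONE]", EMAIL.sub("[EMAIL]", text))


@dataclass(frozen=True)
class Proposal:
    """Hypothetical shape of the model's first pass."""
    translation: str
    theme: str
    grade: int  # assumption: levels are numbered 1 to 6
    rationale: str


@dataclass(frozen=True)
class Decision:
    """Hypothetical record of the outcome, tied to a named reviewer."""
    proposal: Proposal
    final_grade: int
    reviewer: str


def triage(
    report: str,
    propose: Callable[[str], Proposal],
    review: Callable[[str, Proposal], int],
    reviewer: str,
) -> Decision:
    proposal = propose(redact(report))  # the model sees redacted text only
    final_grade = review(report, proposal)  # the person sees the original too
    if not 1 <= final_grade <= 6:
        raise ValueError("grade must be between 1 and 6")
    return Decision(proposal, final_grade, reviewer)


def stub_model(text: str) -> Proposal:
    """Stand-in for Claude: echoes the text and returns a fixed suggestion."""
    return Proposal(text, "program feedback", 2, "placeholder rationale")


def stub_review(original: str, proposal: Proposal) -> int:
    """Stand-in for a staff member who adjusts the suggested grade to 3."""
    return 3


decision = triage(
    "Call me on +00 555 010 0199, my aid did not arrive.",  # invented report
    stub_model,
    stub_review,
    "reviewer-1",
)
print(decision.proposal.translation)  # Call me on [PHONE], my aid did not arrive.
print(decision.proposal.grade, decision.final_grade)  # 2 3
```

In this sketch the suggested grade and the final grade are stored separately, and the final grade can only come from the review step.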

"Claude never makes the final call," Orozco said. "It speeds up translation, tagging and a first-pass grade, but a trained staff member always reviews the output and owns the decision. Communities can trust the process because accountability still rests with a person, not a model."

"We are still in a testing phase here, not a fully integrated production system," Orozco emphasized. "CARM is deliberately piloting Claude and checking its results case by case before we trust it with anything live." The team is working toward a shared Claude Project that holds the CARM grading guidance and standard prompts. With it, a focal point (Prosper Global's term for the staff member who handles feedback in a given country) can get consistent translation, theme tagging, and a suggested grade without building the setup themselves. In the coming months, Prosper Global plans to connect this to Zendesk, its CARM feedback management system.

"The rollout is less about the technology and more about people," he noted. "It means training focal points on how to prompt and, just as importantly, how to sanity check what comes back." The team is expanding only as the testing gives it confidence.

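As a rough picture of what a standard prompt and a first sanity check could look like, here is a minimal sketch. The prompt wording, theme list, JSON reply format, 1 to 6 numbering, and function names are all assumptions made for illustration, not CARM's actual setup.

```python
import json
from string import Template

# Hypothetical theme list and reply format.
THEMES = ("program feedback", "safeguarding", "staff conduct")
REQUIRED_KEYS = {"translation", "theme", "grade", "rationale"}

# One hypothetical template shared by every country team.
SHARED_PROMPT = Template(
    "Grading guidance:\n$guidance\n\n"
    "Translate the report into English, tag it with one of: $themes. "
    "Suggest a grade from 1 to 6 with a short rationale. "
    "Reply as JSON with keys translation, theme, grade, rationale.\n\n"
    "Report:\n$report"
)


def build_prompt(guidance: str, report: str) -> str:
    """Fill the shared template so only the report text varies between users."""
    return SHARED_PROMPT.substitute(
        guidance=guidance, themes=", ".join(THEMES), report=report
    )


def check_reply(reply: str) -> list:
    """Return a list of format problems; an empty list means none were found."""
    try:
        data = json.loads(reply)
    except json.JSONDecodeError:
        return ["reply is not valid JSON"]
    if not isinstance(data, dict):
        return ["reply is not a JSON object"]
    problems = [f"missing {key}" for key in sorted(REQUIRED_KEYS - set(data))]
    if "theme" in data and data["theme"] not in THEMES:
        problems.append("unknown theme")
    # type(...) is int rejects booleans, which Python otherwise treats as ints.
    if "grade" in data and not (type(data["grade"]) is int and 1 <= data["grade"] <= 6):
        problems.append("grade out of range")
    return problems


# Invented reply with an out-of-range grade and no rationale.
sample = '{"translation": "text", "theme": "safeguarding", "grade": 9}'
print(check_reply(sample))  # ['missing rationale', 'grade out of range']
```

A check like this only catches malformed replies. Whether the translation is faithful and the grade is right remains the focal point's call.
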
"The work that Claude has enabled just wouldn't have been possible before."
Emily Joy, Director, Prosper Global corporate partnerships

The outcome

A week of analysis in about an hour

CARM team members report that feedback analysis that used to take up to a week now takes about an hour, and a report that took 8 hours to produce now takes 30 minutes. The speed ensures serious reports no longer sit unread in a queue, and the people who raised them hear back sooner.

The gains extend well beyond one team. Emily Joy, a director on Prosper Global’s corporate partnerships team, pointed to "the work that Claude has enabled that just wouldn't have been possible before." On the monitoring, evaluation, and learning (MEL) side, a research design estimated at roughly 280 person-hours was completed in about 20, and a market dataset analysis for Prosper Global’s Sudan research went from about a week to a day and a half, with its processing script now in production. Staff without developer skills, she said, "are now able to run reports and get those questions answered that they would not have been able to self-serve before."
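
For a sense of scale, these before-and-after times can be expressed as a share of time saved. This is a back-of-the-envelope calculation, assuming the usual definition of a reduction; the symbol r is introduced only for illustration, and the inputs are the rough figures quoted for the research design and the 8-hour report.

```latex
r = \frac{t_{\text{before}} - t_{\text{after}}}{t_{\text{before}}}, \qquad
r_{\text{design}} = \frac{280 - 20}{280} \approx 0.93, \qquad
r_{\text{report}} = \frac{8 - 0.5}{8} \approx 0.94
```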

In Prosper Global’s pilot midline survey of 42 users across 13 teams, 98% reported faster workflows, the average time reduction across tracked tasks was 88%, and more than 540 hours were saved across 29 tracked tasks in a single month.
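
The survey figures do not spell out how the average was formed, and there is more than one reasonable way to do it. This minimal sketch shows two, assuming each task has a before and an after time in hours. The function name and the task times are hypothetical, not survey data.

```python
def summarize(tasks):
    """Hypothetical helper. tasks is a list of (hours_before, hours_after) pairs."""
    hours_saved = sum(before - after for before, after in tasks)
    # Every task counts equally, however long it took.
    mean_reduction = sum((before - after) / before for before, after in tasks) / len(tasks)
    # Long tasks weigh more, because hours are totaled before dividing.
    pooled_reduction = hours_saved / sum(before for before, _ in tasks)
    return hours_saved, mean_reduction, pooled_reduction


# Invented task times for illustration only.
saved, mean, pooled = summarize([(10, 1), (100, 40)])
print(f"{saved} hours saved, mean {mean:.0%}, pooled {pooled:.0%}")
# 69 hours saved, mean 75%, pooled 63%
```

The two percentages can diverge when task sizes vary, so the hours-saved total is a useful companion figure: 540 hours over 29 tasks works out to roughly 18.6 hours per task.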

"The reaction that stuck with me was a MEL colleague saying their biggest worry was that Claude might go away after the pilot," Orozco recalled. "When the loudest complaint is fear of losing the tool, that tells you something about how embedded it had become."

Next comes moving CARM from testing into a real rollout, taking the shared project to feedback staff in more countries. "Underneath all of it, we are building an AI adoption and governance framework so that expansion stays deliberate and responsible rather than ad hoc," Orozco said. Moving the heavier production work onto the Claude API is, in his words, what makes that scale "realistic rather than theoretical."