Q&A | Claude for Nonprofits

Prosper Global on what AI makes possible in humanitarian work

Industry: Beneficial Deployments
Company size: Large
Location: North America

200 programs in 35+ countries

98% of pilot users report faster workflows with Claude

Prosper Global is a global humanitarian organization running more than 200 programs across 35+ countries. Nayid Orozco is its AI Solutions and Delivery Manager, responsible for the organization’s Claude deployment, from administering the Enterprise workspace to setting the guidelines that govern what data can be used. We spoke with Orozco about Prosper Global’s 13-team pilot, what changes when field teams hold the tools themselves, and where AI fits in the future of humanitarian work.

Anthropic: With 13 teams in the mix, what has AI actually changed for an organization like yours?

Nayid Orozco, Prosper Global: In a lot of sectors, the debate is whether AI competes with people, or whether it just helps teams do what they already did a bit faster. In ours, it is different: AI lets us do things we simply could not do before or were never going to be resourced to do—even though we knew they mattered. Synthesizing and drawing insight from large bodies of evidence and learning used to be out of reach for us in most cases. Claude puts it within reach, and it does it at the speed our work moves at, which on the humanitarian side is fast. That is what lets an organization like ours take a real step toward being a learning organization rather than just aspiring to one.

Anthropic: You’re the one running this deployment day to day. What does that involve, and who uses Claude most?

Orozco: I work in our Technology for Development group and serve as a link between the teams using Claude and our legal and data protection colleagues. The teams that use Claude most heavily are our Community Accountability team and our monitoring, evaluation, and learning (MEL) team.

“AI lets us do things we simply could not do before or were never going to be resourced to do, even though we knew they mattered.”
Nayid Orozco, AI Solutions and Delivery Manager, Prosper Global

Anthropic: What does the MEL team’s work with Claude look like?

Orozco: MEL is the cornerstone for measuring the effectiveness and outcomes of our programs; it is core to helping us understand if we are improving the lives of people. A core challenge has been establishing consistent analytical frameworks not in just one program, but across our portfolio of more than 200 programs. That includes building and refining the logic models that are key to program and strategy design, indicator frameworks that establish the metrics by which we measure outcomes, processing datasets and running statistical analysis in real time, and turning messy source material into program evidence summaries, often across English, Spanish, and French, ready for donor reporting and for data-driven decision making. One advisor described Claude working through a full indicator framework, across an impact statement, four outcomes, and fourteen outputs, as a genuine thought partner rather than just a formatter.
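
The impact, outcome, and output hierarchy Orozco describes can be pictured as a small tree with indicators attached at each level. This is a minimal sketch, not Prosper Global’s framework: the class names, the progress formula, the sample statements, and every number are hypothetical placeholders.

```python
from dataclasses import dataclass, field


@dataclass
class Indicator:
    """Hypothetical metric with a baseline, a target, and a current value."""
    name: str
    baseline: float
    target: float
    actual: float

    def progress(self) -> float:
        # Assumed formula: share of the baseline-to-target distance covered.
        if self.target == self.baseline:
            raise ValueError("target must differ from baseline")
        return (self.actual - self.baseline) / (self.target - self.baseline)


@dataclass
class Result:
    """Hypothetical logic model node: an impact, outcome, or output."""
    level: str
    statement: str
    indicators: list[Indicator] = field(default_factory=list)
    children: list["Result"] = field(default_factory=list)


def missing_indicators(node: Result) -> list[str]:
    """Walk the tree and list every result that has no indicator."""
    gaps = [] if node.indicators else [f"{node.level}: {node.statement}"]
    for child in node.children:
        gaps.extend(missing_indicators(child))
    return gaps


# Placeholder statements and values, for illustration only.
trained = Indicator("people trained", baseline=20, target=60, actual=50)
income = Indicator("income index", baseline=100, target=120, actual=110)
model = Result("impact", "Households are more resilient", [income], [
    Result("outcome", "Incomes are more stable", [], [
        Result("output", "Training delivered", [trained]),
    ]),
])

print(trained.progress())         # 0.75
print(missing_indicators(model))  # ['outcome: Incomes are more stable']
```

Holding every program in one shared structure like this is one way the same consistency check could run across a whole portfolio.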

Anthropic: Can you give us a concrete example or two of work that wasn’t realistic before?

Orozco: A market dataset analysis for our Sudan research that would have taken a very different and less rigorous form, if it was possible at all, was compressed from about a week into a day and a half. The processing script that came out of it is now in production, allowing for repeated analysis that will build a larger understanding of market disruption and shifts in one of the most vulnerable places in the world.

In Pakistan, Claude helped our team diagnose a complex failure in the DHIS2 health information system we support for the national TB program, across 7 provinces and more than 15,000 facilities, in a single conversation that would normally take a senior developer several days, if not weeks. And on the research side, a design we estimated at roughly 280 hours was completed in about 20. It is not only the hours saved. The depth of work has expanded significantly, allowing teams to conduct more in-depth analysis and modeling than was previously possible.

In Kenya, our JobTech Alliance team offers another example: its members, who do not come from a software engineering background, built their own MCP server to query a million-row SQL database. That’s the kind of technical capability that used to require dedicated engineering support.
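
At the heart of a server like that is usually a query function exposed to the model as a tool. The sketch below shows only that function, without the MCP wiring, and is not the JobTech Alliance team’s code: the choice of SQLite, the `jobs` table and its rows, the function names, the read-only rule, and the row cap are all assumptions.

```python
import sqlite3

# Assumption: the tool should only ever read data.
ALLOWED_ACTIONS = {
    sqlite3.SQLITE_SELECT,
    sqlite3.SQLITE_READ,
    sqlite3.SQLITE_FUNCTION,
}


def read_only(action, arg1, arg2, db_name, trigger):
    """SQLite authorizer callback that denies any action not listed above."""
    return sqlite3.SQLITE_OK if action in ALLOWED_ACTIONS else sqlite3.SQLITE_DENY


def run_query(conn, sql, max_rows=100):
    """Hypothetical tool body: run one query and cap the rows returned."""
    cursor = conn.execute(sql)
    try:
        # Fetch one extra row to detect whether the result was cut short.
        rows = cursor.fetchmany(max_rows + 1)
        columns = [col[0] for col in cursor.description]
    finally:
        cursor.close()
    return {
        "columns": columns,
        "rows": rows[:max_rows],
        "truncated": len(rows) > max_rows,
    }


# Placeholder table and rows standing in for a much larger database.
conn = sqlite3.connect(":memory:")
conn.execute("CREATE TABLE jobs (sector TEXT)")
conn.executemany(
    "INSERT INTO jobs VALUES (?)",
    [("delivery",), ("delivery",), ("retail",)],
)
conn.commit()
conn.set_authorizer(read_only)  # Writes are refused from this point on.

summary = run_query(
    conn, "SELECT sector, COUNT(*) AS n FROM jobs GROUP BY sector ORDER BY sector"
)
print(summary["rows"])  # [('delivery', 2), ('retail', 1)]
```

The row cap matters at a million rows: the database does the aggregation, and only a small summary travels back to the model.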

Anthropic: Some of this work now sits with country teams rather than at headquarters. How do you think about that shift?

Orozco: That shift is immense. Country teams hold the deepest knowledge of the contexts they work in, and giving them Claude lets them build on that contextual knowledge and do their own analysis instead of waiting on the center. We’ve learned critical lessons about bringing field teams on board in new contexts. They need persistent context, so they are not rebuilding background every session. They need version-aware accuracy on technical systems, a low-bandwidth option for remote districts, and short practical training rather than long sessions. The result is more direct program action, more data-driven decision making, and a more organic approach to adaptive management, one that moves away from traditional top-down models toward locally led action. More than any single efficiency gain, that is what we think matters most about expanding Claude to the field.

Anthropic: How do you think about data protection and human oversight?

Orozco: Two things protect the communities behind the reports. First, on data: we screen and redact direct identifiers and the most sensitive content before anything goes into Claude. Inputs and outputs are retained for a default period for abuse detection and are then deleted. Under our Enterprise commercial terms, customer data is never used to train the models. We documented all of this in a formal privacy impact assessment. Second, on oversight: we kept a human in every loop that mattered.
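
The screen-and-redact step could look something like the following. This is a minimal pattern-matching sketch, not Prosper Global’s process: the regular expressions, the sensitive-term list, the function name, and the sample text are all hypothetical.

```python
import re
from typing import Iterable, Optional

# Hypothetical patterns for two kinds of direct identifier.
EMAIL = re.compile(r"[\w.+-]+@[\w-]+(?:\.[\w-]+)+")
PHONE = re.compile(r"\+?\d[\d\s().-]{7,}\d")

# Hypothetical terms that route a record to a person instead of the model.
SENSITIVE_TERMS = ("abuse", "assault")


def screen_and_redact(text: str, known_names: Iterable[str]) -> Optional[str]:
    """Return redacted text, or None if the record is held for human review."""
    lowered = text.lower()
    if any(term in lowered for term in SENSITIVE_TERMS):
        return None

    # Emails go first so that a name inside an address is removed with it.
    text = EMAIL.sub("[EMAIL]", text)
    text = PHONE.sub("[PHONE]", text)
    for name in known_names:
        pattern = rf"\b{re.escape(name)}\b"
        text = re.sub(pattern, "[NAME]", text, flags=re.IGNORECASE)
    return text


# Placeholder record with made-up contact details.
sample = "Contact Jane Doe at jane@example.org or +1 555 010 0199."
redacted = screen_and_redact(sample, ["Jane Doe"])
print(redacted)  # Contact [NAME] at [EMAIL] or [PHONE].
```

Patterns like these miss unlisted names and indirect identifiers, and the phone pattern also catches some dates, so a filter of this kind supports human review rather than replacing it.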

Anthropic: Was there anything in how staff responded that you didn’t expect going in?

Orozco: What surprised me most was how often people stopped describing Claude as a productivity tool and started calling it a thought partner. One person said it asks them the right questions to get to a better answer, which is not what I expected to hear about software.

“The way we most want to influence where AI goes in humanitarian work is pushing the benefits outward to local actors, rather than keeping them inside large organizations.”
Nayid Orozco, AI Solutions and Delivery Manager, Prosper Global

Anthropic: What would you tell another humanitarian organization that wants to use AI responsibly but isn’t sure where to start?

Orozco: Start small and bounded, and put data protection first rather than last. Do a privacy impact assessment for each real use case before you scale it, because the risk lives in the use case, not in the tool. Pick tasks that are high volume or have a high cognitive load, because that is where the value shows up fastest. Keep a human in the loop for anything that affects a person’s safety or dignity. And invest in training and shared prompts early, because the difference between people who love the tool and people who bounce off it is almost always whether someone showed them how to use it well.

Anthropic: Where does this go next for Prosper Global?

Orozco: We work with a wide range of mostly local partners, and we see real opportunity in helping them access and use AI too, not only using it ourselves. Much of the sector is focused on its own use of AI. We think the bigger prize is improving the performance of local and hyper-local actors, because that is where impact is actually made.

Some of this is already taking shape across the Impact Alliance, a collaborative effort across three leading NGOs to work in a more connected, efficient, and locally led way. The alliance includes Prosper Global, Save the Children, and CARE. In that group we have a CommunityInsights Engine workstream, where community feedback will be analyzed using Claude. That points to where this can go beyond Prosper Global alone.

Our Innovation Catalyst platform is another effort taking shape, weaving AI for social impact through our impact investing, innovation, and market-facing capabilities.

Anthropic: Where does AI take the humanitarian sector from here?

Orozco: AI can move us from a sector that consistently underutilizes the learning from its own work to one that uses it consistently and efficiently. That change feeds better design, better implementation, and greater impact for people in the places where we work. Claude in particular is well suited to this, because it is strong at operational research, learning work, and analyzing qualitative datasets. That’s exactly the kind of data learning our work depends on. The way we most want to influence where AI goes in humanitarian work is pushing the benefits outward to local actors, rather than keeping them inside large organizations.