Case study | Claude Platform

Pulpit AI turns sermons into multiple pieces of content with Claude

Industry: Entertainment
Company size: Small
Product: Claude Platform
Location: North America

200% increase in customer base within 3 months

80% cost savings overnight when switching to Claude Sonnet

Pulpit AI, a tool that turns sermons into shareable content, uses Claude to help pastors reach and communicate with their congregations. Key results include:

  • 80% reduction in operational costs while maintaining high-quality output
  • 200% increase in customer base within three months of Claude integration
  • 20+ pieces of content from one sermon to increase reach and engagement

Competing for attention in a digital world

Pulpit AI helps pastors and church teams reach both their congregation and the local community. A pastor uploads a sermon, and the platform uses AI to quickly return 20+ pieces of content.

Pastors put hours into their weekly sermons but have limited resources to amplify them. “The average church has about 100 people, with just one pastor and an admin on staff. Pastors spend 30 hours a week preaching to 100 people, but lack the means to extend that message’s reach,” notes Michael Whittle, Founder and CEO of Pulpit AI.

Whittle, a former pastor, created Pulpit AI to maximize the reach and impact of sermons. With Claude, Pulpit AI transforms sermons into shareable content, empowering churches to amplify their message beyond Sunday service.

Transforming sermons into multi-format content

Pulpit AI originally used a different LLM that didn’t fully meet the unique needs of faith-based content creation. It struggled to parse complex theological ideas and often produced robotic-sounding content.

Andy Waters, Pulpit AI’s CTO, suggested trying Claude. “We chose Claude for its superior ability to parse theological ideas without sounding robotic or obviously written by AI,” Waters said. “Our customers noticed the improvement, noting that Claude sounds human and can adopt the ‘voice’ of the preacher.”

The integration process was smooth and efficient. According to Waters, “Integrating Claude into our platform was quick, required minimal prompt engineering and had high-quality outputs.”

With Claude, Pulpit AI offers features that serve both pastors and congregation members:

  • Video clip selection: Claude analyzes sermon transcripts to identify impactful moments, creating video clips with appropriate titles and categories.
  • Multi-format content: A single sermon can be transformed into devotionals, social media posts, e-books, and discipleship materials.
  • Improved sermons: Pastors can get AI-powered feedback on their sermons, with suggestions for clearer introductions or ideas for future sermons.
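
The video clip selection step can be sketched as a prompt-and-validate routine. This is a minimal illustration, not Pulpit AI’s actual implementation: the Segment and Clip types, the JSON reply format, the sample transcript, and the ask_model callable (a stand-in for whatever code sends a prompt to Claude and returns its text) are all hypothetical.

```python
import json
from dataclasses import dataclass
from typing import Callable


@dataclass(frozen=True)
class Segment:
    """Hypothetical transcript segment with timestamps in seconds."""
    start: float
    end: float
    text: str


@dataclass(frozen=True)
class Clip:
    """Hypothetical clip: a time range plus a title and category."""
    start: float
    end: float
    title: str
    category: str


def build_prompt(segments: list[Segment], max_clips: int) -> str:
    # Number each segment so the model can refer to it by index.
    numbered = "\n".join(f"[{i}] {s.text}" for i, s in enumerate(segments))
    # Assumed reply format: a JSON list of index ranges with labels.
    return (
        f"Pick up to {max_clips} impactful moments from this sermon. "
        "Reply with only a JSON list of objects with keys "
        '"first", "last", "title", and "category".\n\n' + numbered
    )


def select_clips(
    segments: list[Segment],
    ask_model: Callable[[str], str],  # hypothetical wrapper around the model
    max_clips: int = 3,
) -> list[Clip]:
    picks = json.loads(ask_model(build_prompt(segments, max_clips)))
    clips = []
    for pick in picks:
        first, last = pick["first"], pick["last"]
        # Skip ranges that are reversed or fall outside the transcript.
        if 0 <= first <= last < len(segments):
            clips.append(Clip(segments[first].start, segments[last].end,
                              pick["title"], pick["category"]))
    return clips[:max_clips]


# Made-up transcript and a canned reply in place of a real model call.
transcript = [
    Segment(0.0, 12.0, "Good morning, everyone."),
    Segment(12.0, 40.0, "Hope is not wishful thinking."),
    Segment(40.0, 75.0, "It changes how we treat our neighbors."),
]


def fake_model(prompt: str) -> str:
    return json.dumps([
        {"first": 1, "last": 2, "title": "Real hope", "category": "Hope"},
        {"first": 5, "last": 6, "title": "Out of range", "category": "Other"},
    ])


for clip in select_clips(transcript, fake_model):
    print(f"{clip.start}-{clip.end}s: {clip.title} ({clip.category})")
# 12.0-75.0s: Real hope (Hope)
```

Asking for segment indices rather than raw timestamps keeps every cut aligned to the transcript, and the bounds check drops any suggestion that points outside it.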

[Image: Pulpit AI product screenshot]

Expanded reach, empowered pastors, engaged congregations

Integrating Claude paid off immediately. “When we integrated Claude Sonnet into our platform, our costs went down 80% overnight,” Whittle said. This cost reduction fueled rapid growth, and Pulpit AI saw a 200% increase in its customer base within three months.

Pulpit AI drastically reduces pastors’ content creation time, turning hours into minutes. Waters explained, “We’re increasing pastors’ reach and scaling their ability to engage with their congregations.”

Though designed for pastors, Pulpit AI has also had a significant impact on congregations. By turning a single sermon into multiple pieces of content, it provides “spiritual nourishment” throughout the week and caters to diverse learning styles and preferences. “Our goal is for the local church pastor’s voice to be the loudest in a Christian’s life,” says Whittle. “Pulpit AI helps extend the impact of sermons beyond Sunday.”

The future of faith-based content

Pulpit AI is excited to use Claude’s expanding capabilities for sermon analysis and personalized content creation. The team envisions a personalized AI model, based on a pastor’s body of work, that could revolutionize the multibillion-dollar Christian publishing industry.

“We’re excited to continue our partnership with Anthropic to help pastors connect with their congregations. With 5 million sermons delivered worldwide to 2 billion Christians every week, the impact is enormous!”

– Michael Whittle, Founder and CEO, Pulpit AI