Q&A | Claude Code

How PwC trained 400 consultants on Claude Code in a single session

Industry: Professional services
Company size: Large
Location: North America

6 weeks → 2.5 days

Legacy code analysis compressed

30,000-person training rollout

underway across PwC

PricewaterhouseCoopers, or PwC, is a global professional services firm offering audit, tax, and consulting services to businesses and organizations worldwide. PwC and Anthropic recently announced an expanded alliance covering both client work and the firm itself. Partner Ussama Baggili leads legacy and mainframe modernization at PwC, where he built systemized Claude Code workflows that have grown into a firm-wide training initiative. We spoke with Baggili about why PwC puts business users on Claude Code from day one, how a single training session got 400 leaders and consultants building apps in under an hour, and what that means for the firm.

Anthropic: You’ve been one of the more active Claude Code users inside PwC. What were you trying to solve when you started?

Ussama Baggili, PwC: Everybody’s trying to figure out how to get ahead with AI, but not everybody is able to use AI effectively. Claude is giving us the ability to re-energize the AI mindset in our people. It’s a lot more relatable. People feel that they’re getting to results faster that are both higher fidelity and also more in tune with where they’re going.

We have these blind spots in our organization that we weren’t able to connect. Claude Code is how we started connecting those.

What we’re trying to do is get people thinking differently by treating Claude as a capable colleague. We started with coding, which is the obvious entry point. But I discovered that a lot of what Claude Code is really good at is analysis: working through the problem before you even get to the coding part. The early realization was that the analysis itself was the deliverable. You could take it and then make it polished. And once I saw that, it changed how I thought about who should be using it.

Anthropic: What do you mean by that? There’s a common assumption that Claude Code is for developers and that non-technical users should start somewhere simpler.

Baggili: People say, “Maybe we’ll start with chat and then graduate to Claude Code. It’s too complicated for people to want to use it right away” But I think that’s very limited. I think starting with Claude Code at the beginning is actually a more optimal and natural segway for continued progress into more technical realms. When we were first planning our internal training, the thought was that it’s best to use the Claude chat version. However, believing in choice and not assuming we know best how the Claude products set will be used, we decided to run the training in Claude Code CLI within VS Code to start building muscle memory on more technical usage from which point the trainees can decide which one they preferred for their regular usage.

Anthropic: That’s a bold bet with a non-technical audience. How did you set that up to succeed?

Baggili: Installing Claude Code can be complex if there are restrictions on package installations. We managed to get it down to a single-line script that people could run to get everything installed.

Then the question become, how do we get 400 people to pace through a real training in about an hour and walk out energized? If things go wrong on the install, if they stumble on their prompting, they may not feel the benefit of using Claude Code.

So I thought, couldn’t we build a skill or plugin within the training itself that helps people pace forward as they type their prompts? Think of it as a coach plugin within Claude Code. It tells people: great, here’s what we’re going to take you through in this training and helps set the training structure.

Then, the second most notable thing is to coach on how to work with Claude with the outcome in mind first, and then working backwards from there. The Claude Code coach plugin is wired into a project distribution that has a CLAUDE.md that points to a coaching workflow for Claude. It is triggered upon session start and is visible to the user upon first interaction. It walks them through the steps to ‘here’s your first prompt.’
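PwC’s plugin is not published here, so what follows is only a minimal sketch of the pattern Baggili describes, not his implementation. It generates a project folder whose CLAUDE.md pulls in a coaching workflow using Claude Code’s `@path` import syntax, so the instructions are loaded when a session starts. The path `coach/workflow.md`, the function names, and all of the prompt wording are hypothetical; the three stages and their timings come from the training agenda described in this interview.

```python
from pathlib import Path

# Hypothetical location for the coaching workflow inside the project.
WORKFLOW_PATH = "coach/workflow.md"

# Deliverables and time budgets taken from the training agenda.
STAGES = [
    ("Draft RFP response", "15 to 20 minutes"),
    ("Functional and technical specs", "15 to 20 minutes"),
    ("Application or mobile app", "rest of the hour"),
]


def render_claude_md() -> str:
    """Build a CLAUDE.md that imports the workflow (wording is assumed)."""
    return (
        "# Training session\n\n"
        "Act as a coach for this session and follow the workflow below.\n\n"
        f"@{WORKFLOW_PATH}\n"
    )


def render_workflow() -> str:
    """Build outcome-first coaching instructions (wording is assumed)."""
    lines = [
        "# Coaching workflow",
        "",
        "In your first reply, outline the stages and suggest a first prompt.",
        "At each stage, ask what outcome the trainee wants, then work backwards.",
        "",
    ]
    for number, (deliverable, budget) in enumerate(STAGES, start=1):
        lines.append(f"{number}. {deliverable} ({budget})")
    return "\n".join(lines) + "\n"


def scaffold(root: Path) -> None:
    """Write both files under root, creating folders as needed."""
    workflow = root / WORKFLOW_PATH
    workflow.parent.mkdir(parents=True, exist_ok=True)
    workflow.write_text(render_workflow(), encoding="utf-8")
    (root / "CLAUDE.md").write_text(render_claude_md(), encoding="utf-8")
```

Calling `scaffold(Path("training"))` would produce a folder to hand to trainees. Keeping the workflow in its own file means the agenda can be revised without touching CLAUDE.md.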

Anthropic: What did the training actually walk people through?

Baggili: It simulates a day in the life of three key tasks we do often. One, we respond to proposals. Two, we produce functional and technical specs for the things we’re going to build. And three, we build applications or mobile applications.

The coach plugin walks them through their first prompt. And within 15 to 20 minutes, people had their initial draft RFP responses ready for their review. Within another 15 to 20 minutes, they had their functional and technical draft specs. By the time we finished the hour, people were posting screenshots of the mobile apps they had built with Claude Code in the team chat.

Regardless of whether it was perfect, people walked out positive and optimistic about Claude Code and why they needed it.

“Claude is giving us the ability to re-energize the AI mindset in our people.”
Ussama Baggili, Partner, PwC

Anthropic: What was the reaction after the session?

Baggili: People were already planning what to do next. We did a round of Q&A at the end, and people said things like, “Monday, this is what we’re doing.” Or, “Tonight I’m going to talk to my teams. I need everybody on this.”

My thinking was: how do I get this to be enticing enough for people to be yearning for it, so that they could do more with it immediately? Not tomorrow, not next week. We had already taken down the barriers to installation, dealt with the security hurdles, and made it as frictionless as possible.

Anthropic: You mentioned that the shift from coding to analysis was a turning point for you. What does that look like in your day-to-day practice?

Baggili: Once I started producing decks and HTML deliverables with Claude Code, clients gravitated toward them. They were no longer shelfware. Clients could click through them quickly. So what started as 100% coding work shifted toward a non-coding output that was actually more valuable for our clients.

Anthropic: Can you walk through a specific example?

Baggili: I lead our legacy and mainframe modernization practice. We often get these projects last minute where a client says, “We run AS400,” or they have an ERP system for supply chain, or a healthcare TPA system. Systems that don’t have documentation or code that nobody can read anymore because the people who wrote it are retired.

With Claude Code, if they give us access to their code, we know how to run the analysis and give you a point of view very quickly in a package that’s deliverable-worthy. We can show them previous examples and say, “Don’t worry, you don’t have to spend a fortune to get there. We’ll help you see what you need to know.” You’re going to have documentation now.

The crazy part is what used to be six weeks’ worth of engagements is now about two and a half days of doing that. The typical discovery process required significant effort towards collecting, manually reviewing documentation, interviewing stakeholders, reviewing findings, iterating over interim-deliverables and shaping the recommendation. With Claude Claude, the majority of these activities can be performed by the agent. That’s made us very credible with clients.
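As a rough check on the scale of that change, assume a five-day working week and that both figures are counted in working days (the interview does not specify either):

$$
\text{speedup} \approx \frac{6 \times 5 \ \text{days}}{2.5 \ \text{days}} = 12, \qquad \text{time saved} \approx 1 - \frac{2.5}{30} \approx 92\%
$$

Under those assumptions, the analysis runs about 12 times faster in elapsed time; the figures say nothing about total staff hours.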

Anthropic: Where did you take it from there?

Baggili: That’s when I started to see other use cases. If it can do this, can it also produce all this daunting work that we don’t care to do? We started systemizing our proposals and offerings with Claude skills and Claude plugins. By packaging them into a systemized way of working, we built what’s essentially an executive assistant in Claude Code. If you give me any question, I give it to my executive assistant and it spits out a deck with our branding, diagrams, workflows, and content—in minutes. We also started providing it to our leaders so they could use it across the organization.
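The interview does not show PwC’s skills, so this is only a sketch of how a repeatable task could be packaged as one. It writes a project-level skill to `.claude/skills/<name>/SKILL.md`, with `name` and `description` in YAML front matter followed by instructions. The skill name `branded-deck`, its steps, the `brand/` folder, and the helper functions are all hypothetical.

```python
import json
import re
from pathlib import Path


def render_skill(name: str, description: str, steps: list[str]) -> str:
    """Return SKILL.md text: YAML front matter plus numbered instructions."""
    # Accept only lowercase letters and digits joined by single hyphens.
    if not re.fullmatch(r"[a-z0-9]+(-[a-z0-9]+)*", name):
        raise ValueError(f"invalid skill name: {name!r}")
    # JSON quoting yields a double-quoted YAML string, so colons are safe.
    quoted = json.dumps(description, ensure_ascii=False)
    body = "\n".join(f"{i}. {step}" for i, step in enumerate(steps, start=1))
    return f"---\nname: {name}\ndescription: {quoted}\n---\n\n# Steps\n\n{body}\n"


def install_skill(root: Path, name: str, description: str, steps: list[str]) -> Path:
    """Write the skill into the project's skills folder and return its path."""
    text = render_skill(name, description, steps)
    path = root / ".claude" / "skills" / name / "SKILL.md"
    path.parent.mkdir(parents=True, exist_ok=True)
    path.write_text(text, encoding="utf-8")
    return path


# Hypothetical skill definition; none of this wording comes from PwC.
DECK_SKILL = {
    "name": "branded-deck",
    "description": "Use when asked to answer a question as a branded slide deck.",
    "steps": [
        "Restate the question and confirm the intended audience.",
        "Outline the slides, marking where diagrams and workflows belong.",
        "Apply the colors, fonts, and logo stored in the brand/ folder.",
    ],
}
```

Calling `install_skill(Path("."), **DECK_SKILL)` would add the skill to the current project. The description deserves care, since it is what signals to Claude when the skill applies.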

Anthropic: What’s next?

Baggili: Now the idea is becoming global and the question is: how do we keep this going? How do we take this across all of our offerings for our 400,000 people and repeat the success we are witnessing in the US?

“What used to be six weeks’ worth of analysis is now about two and a half days.”
Ussama Baggili, Partner, PwC