As AI coding tools help developers write code much faster, a new challenge has emerged: most of this AI-generated code isn’t properly reviewed, tested, or checked against company standards before deployment. Qodo addresses this gap by using Claude not just to generate code, but to automatically review and test it, validating that all code, whether written by humans or AI, meets production requirements.
With Claude, Qodo:
- Reviews 1 million pull requests per quarter across enterprise customers
- Achieves a top 5 placement on the SWE Bench Verified benchmark with its CLI agent, Qodo Command
- Detects complex security vulnerabilities that syntax analysis tools miss
- Generates clear PR descriptions to help developers understand AI-generated code
- Enables Fortune 500 enterprises to adopt AI while maintaining code integrity
Bridging the gap between AI speed and enterprise quality
As agentic coding tools transformed how quickly developers generate code, Qodo recognized a growing crisis in software development. Teams can now create features at unprecedented speed, but the flood of AI-generated code doesn’t always receive proper review or testing before it is deployed. The result is a dangerous paradox: the very tools meant to accelerate code generation can introduce quality risks that could cost enterprises millions if their output goes unreviewed.
“The core goal was to eliminate the speed-quality tradeoff in software development,” said Avishay Bikowsky, Product Manager at Qodo. “[As agentic coding tools became increasingly popular], we saw a growing risk: much of that code wasn’t being properly reviewed, tested, or aligned with architectural standards. We weren’t just looking to accelerate development—we wanted to ensure that AI could help teams move fast and ship reliable, production-grade software.”
For everyone from solo developers to Fortune 500 companies, the challenge went deeper than productivity metrics. In high-risk environments like payment systems or large-scale customer platforms, a single unreviewed bug could cascade into massive financial losses or security breaches.
Selecting Claude for enterprise-grade code intelligence
Qodo’s evaluation process centered on finding an AI model that could match the rigor of human code review while operating at machine speed. When the team tested multiple models across real-world developer workflows (code generation, test creation, refactoring, and issue resolution), Claude consistently delivered superior results.
“For SWE Bench, we tested multiple models and Claude consistently outperformed,” noted Bikowsky.
The technical benchmarks aligned with user feedback. Teams found Claude’s responses more thoughtful, reliable, and aligned with how they actually build software. This human-like understanding proved essential for catching the subtle behavioral issues and security vulnerabilities that traditional static analysis tools miss.
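To make “behavioral issue” concrete, here is a minimal sketch, assuming a hypothetical payment system. The `Order` type, both refund functions, and the rule that total refunds must not exceed the amount paid are illustrative assumptions, not code from Qodo or its customers. Both functions are syntactically valid and type-correct, yet one of them violates the assumed business rule.

```python
from dataclasses import dataclass


@dataclass
class Order:
    """Hypothetical order record; amounts are in cents."""
    owner_id: int
    paid_cents: int
    refunded_cents: int = 0


def refund_flawed(order: Order, user_id: int, amount_cents: int) -> bool:
    """Hypothetical refund with a behavioral bug."""
    if user_id != order.owner_id:
        return False
    # Bug: compares against the full payment and ignores earlier refunds,
    # so repeated calls can refund more than the customer ever paid.
    if not 0 < amount_cents <= order.paid_cents:
        return False
    order.refunded_cents += amount_cents
    return True


def refund_fixed(order: Order, user_id: int, amount_cents: int) -> bool:
    """Hypothetical refund enforcing the assumed rule: refunds <= paid."""
    if user_id != order.owner_id:
        return False
    # Compare against the balance that is still refundable.
    remaining = order.paid_cents - order.refunded_cents
    if not 0 < amount_cents <= remaining:
        return False
    order.refunded_cents += amount_cents
    return True


# Request the same 800-cent refund twice on a 1000-cent order.
for refund in (refund_flawed, refund_fixed):
    order = Order(owner_id=7, paid_cents=1000)
    results = [refund(order, 7, 800), refund(order, 7, 800)]
    print(refund.__name__, results, order.refunded_cents)
# refund_flawed [True, True] 1600
# refund_fixed [True, False] 800
```

A syntax-level check has little to flag in the flawed version, because spotting the bug requires knowing what the code is supposed to do across repeated calls.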
Transforming code quality across the entire development lifecycle
Qodo deploys Claude across the entire development lifecycle. Qodo Aware helps teams navigate unfamiliar codebases by explaining complex dependencies, so developers can contribute right away. During development, Qodo Gen, an IDE extension with 40,000 monthly active users, automatically generates tests and identifies bugs before code review, catching edge cases early.
At the pull request stage, where delays often bottleneck releases, Qodo Merge processes approximately 1 million pull requests quarterly, providing instant reviews that catch issues humans miss. “This issue was very hard to catch for engineers after hours of investigating,” one customer noted after Qodo identified a critical security vulnerability. For complex bugs, Qodo Command, which reached the top 5 on SWE Bench Verified, traces intricate code paths to identify fixes that would take engineers hours to find manually.
Together, these tools change how teams work with code, shortening review cycles while catching behavioral issues that traditional static analysis tools miss.
Delivering measurable impact for enterprise development teams
Integrating Claude into Qodo’s products has transformed how the company’s customers approach software development.
Teams using the platform see shorter review cycles thanks to actionable recommendations they can apply directly, which prevents the stale and abandoned pull requests that plague traditional workflows. Claude’s accurate descriptions of code changes help reviewers understand them faster, while its consistent performance across all programming languages ensures quality regardless of tech stack.
“Claude Sonnet 4 enables Qodo to deliver exceptional results by identifying high-impact code suggestions aligned with company engineering policies and accurately describing code changes in ways that accelerate reviewer comprehension,” said Bikowsky. The model’s speed, reliability and consistency provide the optimal balance for enterprise code review, where both accuracy and performance are critical.
This impact extends beyond metrics to fundamental changes in how teams work. With Claude, Qodo maintains code quality across the entire software development lifecycle, from planning and code generation in Qodo Gen or Qodo Command through pull request review in Qodo Merge. By automating initial reviews, catching behavioral issues, and ensuring that code complies with ticket requirements at every stage, Qodo helps enterprises maintain velocity without sacrificing the quality standards their customers depend on.
Pioneering the future of AI-driven software quality
Qodo’s vision extends beyond traditional AI pair programming to reimagining how quality is maintained across entire codebases.
“Our focus moving forward is expanding how we ensure code quality—not just in newly generated code, but across the entire codebase, including legacy and existing systems,” explained Bikowsky.
Looking ahead, the company sees further opportunities to use Claude for continuous validation of architectural patterns, automated refactoring at scale, and proactive detection of quality risks before they reach production. “Claude’s ability to reason deeply and respect organizational constraints makes it a strong foundation for enterprise-grade development,” said Bikowsky. By putting code quality at the center of AI-assisted development, Qodo and Claude are ensuring that the future of software is both fast and reliable, proving that enterprises no longer need to choose between speed and quality.
