Case study | Claude Platform

How Qonto delegates financial admin for small businesses with Claude on Amazon Bedrock

Industry: Financial services
Company size: Medium
Partner: AWS
Location: EMEA

2X faster bank transfers

with no manual beneficiary search, amount entry, or reference copying

3X less time to create client invoices

with Qonto’s AI agents drafting them and the customer confirming before they’re sent

More than 600,000 businesses across eight European markets run their banking and bookkeeping on Qonto. In late 2025, its 15-person AI Lab built agents into the app to take over the repetitive parts of that work: preparing payroll transfers, drafting invoices, answering questions about the numbers. The agents’ most complex work runs on Claude.

With Claude, Qonto:

  • Sends bank transfers 2X faster, with no manual beneficiary search, amount entry, or reference copying, and no money moving until the customer gives final approval
  • Creates client invoices 3X faster, with its AI agents drafting every invoice and the customer confirming before it’s sent
  • Runs payroll 5X faster: agents prepare a transfer for every pay slip, the customer approves before anything sends, and a 15-to-20-slip run becomes one drag-and-drop bulk transfer
  • Sees customers delegate transfers as large as €100,000 to Qonto AI agents, with the final approval always theirs by design
  • Generated one customer’s 500-plus monthly invoices in a single batch

The challenge

Admin remains the hidden tax

Qonto’s customers run their own businesses: solopreneurs, freelancers, newly created companies, and small teams. Few have a finance team behind them, and financial admin has become a hidden tax on their time, taking up to 8 hours every month on average. “They are not finance experts and they don’t want to be,” said Sophie Cornay, Business Unit Manager, AI Lab. “The manual, repetitive part of managing their finances takes too much time away from running the business.”

Before Qonto launched its agents, using the platform meant learning it: finding the right action at the right time, then doing the work manually. An owner running payroll ended each month with 15 or 20 pay slips and made one manual transfer per slip, attaching the slip to each transfer for the accountant. Invoicing worked the same way: client lists lived in a CRM or spreadsheet, and invoices were re-keyed into Qonto one at a time.

“When you do one transfer, it’s okay, it’s a few minutes, everyone can manage,” Cornay explained. “When you have 10 transfers to do, that’s where the repetitive aspect of the task starts to be a big pain. It’s not only the action, it’s the volume of actions.” That volume cost customers up to 8 hours each month, according to Forrester’s analysis for Qonto’s customers. The other loss was insight: with no finance expertise in-house, cash flow lived in hand-built spreadsheets while account data went unused for decisions.

The solution

A compliance-first path to Claude

Agents that take over that work have to operate inside customers’ bank accounts, touching real money and real financial data. That set a bar most software never faces. “Since we are a financial institution, we need to work with providers that are compliant,” Cornay said. “Security is the foundational layer, and then it’s about performance.”

Performance meant how well a model does the agents’ actual jobs: pulling accurate answers out of a customer’s transaction data, calling Qonto’s systems to prepare a transfer or draft an invoice, and responding fast enough for an in-app conversation. Qonto routes by complexity, matching each step to the right model based on latency, performance, and cost. The agents’ complex missions run on Claude Opus 4.5 and Sonnet, while simpler steps go to smaller models, including Haiku. Access runs through Amazon Bedrock, with GDPR and EU AI Act compliance handled at the provider level. Claude also stood out for how well it integrates with Bedrock, from structured outputs and prompt caching to quota management. Every new model release triggers fresh evals so each use case stays on the best model.
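
One way to picture eval-driven routing is a rule that picks, for each step, the cheapest model that clears a quality bar and a latency budget. The sketch below is a minimal illustration under that assumption, not Qonto’s router: the selection rule, step names, model labels, thresholds, and every number are hypothetical placeholders.

```python
from dataclasses import dataclass


@dataclass(frozen=True)
class EvalResult:
    """Hypothetical eval record for one model on one type of step."""
    model: str
    accuracy: float       # share of eval cases passed, 0 to 1
    p95_latency_s: float  # 95th-percentile response time in seconds
    cost_per_call: float  # relative cost units


def pick_model(results, min_accuracy, max_latency_s):
    """Assumed rule: cheapest model that meets both thresholds."""
    eligible = [
        r for r in results
        if r.accuracy >= min_accuracy and r.p95_latency_s <= max_latency_s
    ]
    if not eligible:
        raise ValueError("no model meets the bar for this step")
    return min(eligible, key=lambda r: r.cost_per_call).model


# Placeholder figures for illustration only, not measured results.
EVALS = {
    "classify_request": [
        EvalResult("small", 0.97, 0.8, 1.0),
        EvalResult("medium", 0.98, 1.5, 3.0),
        EvalResult("large", 0.99, 3.0, 5.0),
    ],
    "analyze_cash_flow": [
        EvalResult("small", 0.80, 1.0, 1.0),
        EvalResult("medium", 0.91, 2.0, 3.0),
        EvalResult("large", 0.97, 4.0, 5.0),
    ],
}

routes = {step: pick_model(rs, 0.95, 5.0) for step, rs in EVALS.items()}
print(routes)  # {'classify_request': 'small', 'analyze_cash_flow': 'large'}
```

In a design like this, a new model release only adds rows to the eval table; rerunning the selection is what moves a step to a different model.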

None of that rigor slowed the build: the project started in November 2025, and the first agent launched six weeks later to several thousand beta customers. Cornay credits that speed partly to Qonto’s legal, risk, and security teams co-building the solution. The lab itself also runs on Claude: engineers work in Claude Code daily, while product and design teammates work mainly in Claude Cowork, along with Claude Design.

An operator for the busywork, an analyst for the insight

The lab aimed Claude at two goals: saving users time on admin and finance tasks, and turning their Qonto data into insight. Each goal became an agent that lives in the Qonto app and runs on Claude.

The operator agent takes the high-frequency work, routing each request to a specialized agent that is scoped to that task and handles it end to end. A customer running payroll drags 15 or 20 pay slips into Qonto; the agent prepares all the payments as what Qonto calls a bulk transfer, ready for one final review before everything sends. The same flow covers invoicing: drop in a CSV of clients and the operator agent drafts every invoice with the right customer and the right amount.
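
The route-then-batch pattern can be sketched as a dispatcher that hands a request to a task-specific handler and returns drafts for a single review. This is a rough sketch, not Qonto’s code: plain functions stand in for the model-backed agents, the task is assumed to be already classified, and all names, fields, and CSV columns are hypothetical.

```python
import csv
import io
from dataclasses import dataclass
from decimal import Decimal


@dataclass(frozen=True)
class Draft:
    """Hypothetical prepared action; nothing here is sent."""
    kind: str
    counterparty: str
    amount: Decimal


def invoice_agent(csv_text):
    # Assumed columns: "client" and "amount".
    rows = csv.DictReader(io.StringIO(csv_text))
    return [Draft("invoice", r["client"], Decimal(r["amount"])) for r in rows]


def payroll_agent(slips):
    # Assumes each pay slip was already parsed into these two fields.
    return [Draft("transfer", s["employee"], Decimal(s["net_pay"])) for s in slips]


AGENTS = {"invoicing": invoice_agent, "payroll": payroll_agent}


def operator(task, payload):
    """Route to the specialized handler and bundle its drafts for one review."""
    drafts = AGENTS[task](payload)
    total = sum((d.amount for d in drafts), Decimal("0"))
    return {"status": "awaiting_review", "drafts": drafts, "total": total}


batch = operator("invoicing", "client,amount\nClient A,1200.00\nClient B,350.50\n")
print(len(batch["drafts"]), batch["total"], batch["status"])
# 2 1550.50 awaiting_review
```

Whether the input holds two rows or 500, the customer faces one batch to review rather than one form per item.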

The analyst agent answers questions about past and present transactions. “From a single conversation, one of our users was able to rebuild four years of cash flow,” said Allison Pianpanya, Staff Product Marketing Manager for the AI Lab. “He identified tax credits, categorized grants, and got a detailed breakdown of his expenses without even opening a spreadsheet.”

Beyond the agents Qonto builds, its Model Context Protocol (MCP) server lets customers connect their own Qonto data to Claude directly and build their own tools. Some have made subscription-audit dashboards to cut what they don’t use; within weeks of launch, one user pulled his transactions, balances, labels, and invoices into Claude, sorted flows across eleven business categories, and built live cash, burn, and runway indicators. “This morning I was on a call with a user who told me: I do a meeting, the meeting transcript is sent directly to Claude, and based on the transcript it creates a quote on Qonto, sent directly to my client,” Cornay added.
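
To show what cash, burn, and runway indicators might compute once the data is in hand, here is a minimal sketch. It assumes the common definitions (net burn as average monthly net outflow, runway as cash divided by net burn) and a hypothetical record shape of date, category, and signed amount. It does not reflect the MCP server’s actual schema or that user’s tool, and the figures are made up for illustration.

```python
from collections import defaultdict
from datetime import date
from decimal import Decimal


def indicators(cash, transactions):
    """Assumed input: (date, category, amount), inflows positive, outflows negative."""
    by_month = defaultdict(Decimal)
    by_category = defaultdict(Decimal)
    for day, category, amount in transactions:
        by_month[(day.year, day.month)] += amount
        by_category[category] += amount

    # Averages only over months that contain at least one transaction.
    burn = -sum(by_month.values()) / len(by_month) if by_month else Decimal("0")
    # Runway is undefined when the business is not losing cash.
    runway = cash / burn if burn > 0 else None
    return {
        "cash": cash,
        "burn": burn,
        "runway_months": runway,
        "by_category": dict(by_category),
    }


# Hypothetical sample data.
sample = [
    (date(2025, 1, 10), "sales", Decimal("5000")),
    (date(2025, 1, 28), "payroll", Decimal("-8000")),
    (date(2025, 1, 30), "software", Decimal("-1000")),
    (date(2025, 2, 12), "sales", Decimal("6000")),
    (date(2025, 2, 27), "payroll", Decimal("-8000")),
]

result = indicators(Decimal("30000"), sample)
print(result["burn"], result["runway_months"])  # 3000 10
```

The two sample months net to -4,000 and -2,000, so burn averages 3,000 a month and 30,000 in cash lasts 10 months.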

All of these flows touch money. “Regulation is our moat,” Cornay said. “From day one, control, transparency and trust were built-in by design. We have always believed that the agent can prepare, the agent can recommend, the agent can give the insights, but the user makes the decision. AI doesn’t reduce responsibility, it changes where it sits.”

Any action with a financial or customer-relationship impact requires user confirmation. The review screen shows just enough for the user to approve a transfer or judge whether the data behind an insight is accurate. For the most sensitive use cases, deterministic checks sit alongside the model in the architecture.
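
A minimal sketch of that gate, assuming the model’s proposed transfer must pass rule-based checks and then an explicit user approval before anything executes. Qonto does not list its checks, so the three used here (the standard IBAN mod-97 checksum, an amount match against the invoice, and a balance test) are illustrative choices, and every name is hypothetical.

```python
from dataclasses import dataclass
from decimal import Decimal


@dataclass(frozen=True)
class ProposedTransfer:
    """Hypothetical output of the model: a proposal, not an action."""
    iban: str
    amount: Decimal


def iban_checksum_ok(iban):
    # Move the first four characters to the end, map A-Z to 10-35, test mod 97.
    # Country-specific length and format rules are not checked.
    s = iban.replace(" ", "").upper()
    if len(s) < 5 or not (s.isascii() and s.isalnum()):
        return False
    digits = "".join(str(int(c, 36)) for c in s[4:] + s[:4])
    return int(digits) % 97 == 1


def failed_checks(transfer, invoice_amount, balance):
    """Assumed deterministic rules; no model is involved."""
    checks = {
        "iban": iban_checksum_ok(transfer.iban),
        "amount": transfer.amount > 0 and transfer.amount == invoice_amount,
        "balance": transfer.amount <= balance,
    }
    return [name for name, ok in checks.items() if not ok]


def submit(transfer, invoice_amount, balance, user_confirmed, send):
    if failed_checks(transfer, invoice_amount, balance):
        return "blocked"
    if not user_confirmed:
        return "awaiting_confirmation"
    send(transfer)  # reached only after the checks pass and the user approves
    return "sent"


sent = []  # stand-in for the payment system
proposal = ProposedTransfer("DE89 3704 0044 0532 0130 00", Decimal("250.00"))
print(submit(proposal, Decimal("250.00"), Decimal("1000"), False, sent.append))
# awaiting_confirmation
```

Keeping the confirmation flag outside the model’s output means the agent can prepare and recommend but has no way to approve its own proposal.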

The outcome

When customers trust, they delegate

Transfers now go out 2X faster: the user uploads an invoice and the operator agent prepares the transfer for approval, with no beneficiary search, no amount entry, and no reference copying. Client invoices are created 3X faster, drafted by the agents and confirmed by the customer before sending. One pattern surfaced across users: they never had to learn the platform first. The onboarding barrier, as Pianpanya put it, “is disappearing entirely.”

“Users need to trust your agent,” Cornay said. “Otherwise they don’t delegate, and the value is when they start delegating. We were quite surprised to see transfers of 100,000 euros with agents. We were thinking maybe people would start with a very low amount, and no: when they trust, they just do it.”

One solo entrepreneur hands the operator agent two or three new clients a day; it creates each client and drafts the invoice in one go, giving him back half a day of admin every month. Another manages 500-plus invoices a month for 550 clients. He tried the operator on his whole billing file to see if it could produce the batch in one shot. It could. He’s now weighing whether to move his entire client base to Qonto.

Bank reconciliation, one of customers’ most painful tasks, is next on the roadmap. The medium-term ambition is to change who starts the conversation. “The next step is moving to proactivity,” Cornay said. “We start to pull the user when their attention is required, when there is an alert, versus having the user go into the app to perform tasks. This, we believe, at some point may disappear.”
