Case study | Claude Platform

Qualified Health and the University of Texas System use Claude to identify patients who need life-saving care

Industry: Healthcare
Company size: Large
Product: Claude Platform
Location: North America

4–6 million patients per year in Texas qualify for evidence-based interventions but never get identified

1 million+ patient population at The University of Texas Medical Branch now being screened by protocols built on Claude to identify candidates for intervention

Qualified Health is a healthcare-native AI platform that identifies patients who qualify for life-saving treatments and improved evidence-based management but who would otherwise go undetected. The University of Texas System is one of the largest public university systems in the United States, with health institutions serving patients across Texas.

With Claude, Qualified Health and the UT System:

  • Screen a 2 million patient population to identify candidates for life-saving interventions
  • Route eligible patients directly into clinicians’ workflows with supporting documentation
  • Complete chart reviews in minutes that previously required extensive manual abstraction
  • Identify patients who would benefit from medication optimization, therapeutic intervention, or further discussion
  • Plan to expand from cardiology to primary care, vascular, GI, rheumatology, and neurology by the end of 2026

The problem

In Texas, almost every county faces a critical physician shortage of some kind. Healthcare providers know that catching diseases earlier leads to better outcomes, but the information needed to identify at-risk patients is buried in fragmented clinical data that no human could reasonably review at scale.

“People both want and deserve a level of access to healthcare that our workforce can’t realistically deliver without AI augmentation,” said Dr. Peter McCaffrey, Chief Digital and AI Officer at the University of Texas Medical Branch (UTMB).

Healthcare systems spent years digitizing their records, but digitization didn’t make the data usable. “The problem we face is literally one of search, retrieval, and comprehension,” McCaffrey said. “It’s 90% of what we do. It’s where so much of our workforce gets burned out and it’s where most care gaps accumulate. The size and scope of that data are only growing, the breadth of our responsibility to patients is only growing, but our workforce is not keeping pace.”

Organizations ended up with vast amounts of unstructured clinical notes, imaging reports, and test results scattered across disconnected systems. A patient may receive a new diagnosis of heart failure and start therapy, but the medications and dosages may not align with the latest guidelines. Meanwhile, a cardiology team, even one at the same hospital, may know the latest guidelines but have no way of knowing whether newly diagnosed patients are receiving guideline-directed care, even though that care reduces mortality. In Texas, an estimated 4–6 million patients qualify for evidence-based interventions each year and never get identified. The result is preventable deaths, avoidable complications, and growing strain on the healthcare system.

Claude powers population-scale patient identification

Qualified Health built an AI platform with Claude Sonnet 4.5 to help health systems identify patients who qualify for proven, evidence-based interventions at population scale. The company selected Claude after a structured evaluation of multiple models, based on how well it extracted clinical information accurately, minimized hallucinations, and produced outputs fully traceable to source data. Safe use in clinical settings requires all three capabilities.

The platform integrates fragmented clinical data, such as notes, laboratory results, imaging, and procedural records, and applies precise, guideline-based clinical criteria to determine patient eligibility across a broad set of cardiology practices.

Patients who meet those criteria are surfaced directly into clinicians’ existing workflows for review, with supporting documentation generated to trace each finding back to source data. This approach shortens the path from identification to treatment while preserving clinician oversight, enabling health systems to deliver evidence-based care more consistently and at a scale that was previously infeasible.
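
One way to picture this pattern (apply explicit criteria, keep each finding tied to its source, hand the result to a clinician) is the minimal sketch below. It is not Qualified Health's implementation: the data model, the function names, the quote-matching check, and the deliberately simplified heart failure rule are all assumptions for illustration. It also assumes a model has already extracted structured facts from the chart.

```python
from dataclasses import dataclass
from typing import Optional

# Assumption: simplified, illustrative criteria, not clinical guidance.
LVEF_MAX = 40
EXPECTED_MED_CLASSES = {"raas_inhibitor", "beta_blocker", "mra", "sglt2_inhibitor"}


@dataclass(frozen=True)
class Fact:
    """Hypothetical extracted fact plus the record and text it came from."""
    name: str
    value: object
    source_id: str
    quote: str


@dataclass(frozen=True)
class ReviewItem:
    """Hypothetical worklist entry: a prompt for review, never a decision."""
    patient_id: str
    missing_classes: list
    evidence: list
    status: str = "pending_clinician_review"


def is_traceable(fact: Fact, records: dict) -> bool:
    # A fact counts only if its quote appears verbatim in the cited record.
    return bool(fact.quote) and fact.quote in records.get(fact.source_id, "")


def screen(patient_id: str, facts: list, records: dict) -> Optional[ReviewItem]:
    verified = [f for f in facts if is_traceable(f, records)]
    low_ef = [f for f in verified if f.name == "lvef" and f.value <= LVEF_MAX]
    if not low_ef:
        return None  # The rule does not apply to this patient.
    meds = [f for f in verified if f.name == "med_class"]
    missing = EXPECTED_MED_CLASSES - {f.value for f in meds}
    if not missing:
        return None  # No documented gap to surface.
    return ReviewItem(patient_id, sorted(missing), low_ef + meds)


# Synthetic example data.
records = {"echo-1": "LVEF estimated at 35%.", "med-1": "Continue carvedilol."}
facts = [
    Fact("lvef", 35, "echo-1", "LVEF estimated at 35%"),
    Fact("med_class", "beta_blocker", "med-1", "carvedilol"),
]
item = screen("patient-001", facts, records)
print(item.missing_classes)  # ['mra', 'raas_inhibitor', 'sglt2_inhibitor']
```

In this sketch, a medication that cannot be traced to its record is treated as undocumented, so the case goes to a clinician instead of being silently cleared. Contraindications and dosing are left out entirely, which is one reason the output is a review item and not a recommendation.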

From reactive care to proactive intervention

Justin Norden, MD, a physician and computer scientist, co-founded Qualified Health to help health systems deploy AI safely and at scale across clinical and administrative operations, so that clinicians can find and treat patients who would otherwise fall through the cracks. His previous company focused on algorithm safety and trust in high-risk environments before being acquired for autonomous vehicle applications. That background shaped Qualified Health’s approach: building the infrastructure needed to monitor, validate, and govern AI performance in high-risk healthcare settings.

“If we caught patients earlier and intervened, that would be better for everyone. That’s very well known,” said Norden. “What is not yet well known is that today, we have the potential to do that.”

The partnership with the UT System began when Dr. McCaffrey was expanding his AI leadership role at UTMB. The institution needed a partner who could help them move fast and demonstrate real value, not just run interesting experiments. “We’re not so much interested in, oh, you did something that looks cool on a poster,” Dr. McCaffrey explained. “At this stage, we need true examples where AI is deployed in practice and it brings value to care because that is our mandate.”

For cardiologists at UTMB’s Sealy Heart and Vascular Institute, the workflow is straightforward. They log into Qualified Health’s platform and see a census of patients, pre-screened by AI, whose management could be optimized in areas like heart failure and valvular disease. The system then presents relevant medical and historical context alongside evidence-based appropriateness criteria, highlighting patients who might otherwise go unnoticed but would benefit from improved management. The Claude-powered platform extracts and synthesizes these details from each patient’s chart, work that would be impossible to do manually across a patient population.

“I could spend hours looking through charts and find things to worry about,” Norden said. “But you can’t do that on 10,000 patients.” The system doesn’t replace clinical judgment, he added. It amplifies it, enabling clinicians to apply their expertise at a scope that was previously impossible.

Choosing Claude for clinical accuracy

Qualified Health continuously evaluates multiple large language models through a rigorous internal benchmarking process that combines automated testing with structured review by practicing physicians. Models are assessed on their ability to accurately extract structured clinical information from complex source data, minimize failure modes such as hallucinations, and provide traceable citations back to underlying records.
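
The automated side of such a benchmark could be scored along those three dimensions roughly as follows. This is a minimal sketch, assuming physicians supply a reference set of correct facts for each chart. The metric definitions, the tuple format, and the function name are hypothetical, not Qualified Health's actual benchmark.

```python
def score_extraction(predictions, reference, records):
    """Score one chart. The format and metrics are illustrative assumptions.

    predictions: list of (field, value, source_id, quote) from a model
    reference:   set of (field, value) pairs confirmed by physicians
    records:     dict mapping source_id to the record's text
    """
    correct = cited = hallucinated = 0
    for field, value, source_id, quote in predictions:
        is_correct = (field, value) in reference
        # A citation is valid if the quote appears verbatim in the record.
        is_cited = bool(quote) and quote in records.get(source_id, "")
        correct += is_correct
        cited += is_cited
        # Assumption: "hallucinated" means both wrong and absent from the source.
        hallucinated += (not is_correct) and (not is_cited)

    found = {(field, value) for field, value, _, _ in predictions} & reference
    total = len(predictions) or 1  # Avoid dividing by zero on empty output.
    return {
        "precision": correct / total,
        "recall": len(found) / (len(reference) or 1),
        "citation_rate": cited / total,
        "hallucination_rate": hallucinated / total,
    }


# Synthetic example data.
records = {"echo-1": "LVEF estimated at 35%.", "med-1": "Continue carvedilol."}
reference = {("lvef", "35"), ("med", "carvedilol"),
             ("med", "spironolactone"), ("dx", "heart failure")}
predictions = [
    ("lvef", "35", "echo-1", "LVEF estimated at 35%"),
    ("med", "carvedilol", "med-1", "carvedilol"),
    ("med", "digoxin", "med-1", "digoxin"),  # Not in the cited record.
]
scores = score_extraction(predictions, reference, records)
print(scores["recall"])  # 0.5
```

Tracking these numbers separately keeps a missed finding distinct from an invented one, since the two fail patients in different ways.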

“Our focus is on precision and reliability,” Norden said. “We need models that can consistently identify the right clinical signals, avoid introducing errors, and make every output fully referenceable to the source data. In our evaluations for this work, Claude demonstrated the strongest performance across those dimensions.”

“Safety is non-negotiable in healthcare,” Norden added. “Anthropic has been a clear leader in building models with strong safety foundations, and that was an important factor in our decision-making.”

The validation process reflects Qualified Health’s roots in algorithmic safety and clinical rigor. Each deployment follows a staged approach that includes retrospective back-testing on historical data, automated evaluations, structured physician review, and controlled rollouts prior to broader use with partners.
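
A staged approach like this can be sketched as a sequence of gates. The stage names follow the process described here, while the strict ordering, the pass/fail sign-offs, and the function name are assumptions for illustration.

```python
# Stage names follow the text; treating them as ordered gates is an assumption.
STAGES = [
    "retrospective_backtest",
    "automated_evaluation",
    "physician_review",
    "controlled_rollout",
]


def current_stage(signoffs):
    """Hypothetical helper: return the first stage that has not passed.

    signoffs maps a stage name to True once that stage is approved.
    A missing entry counts as not approved.
    """
    for stage in STAGES:
        if not signoffs.get(stage, False):
            return stage
    return "broader_use"


# A later sign-off does not let a deployment skip an earlier gate.
signoffs = {"retrospective_backtest": True, "physician_review": True}
print(current_stage(signoffs))  # automated_evaluation
```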

“There are no fully automated clinical decisions being made,” Norden emphasized. “Every output is reviewed by clinicians, with direct validation against source data. Human oversight is built into the system by design.”

The outcome

In the first month of deployment, the platform revealed that as many as a third of patients with heart failure have opportunities to optimize their guideline-directed medical therapy. In the initial wave of review, this translated into dozens of patients with opportunities for evidence-based improvement in medication management, which cardiologists could then validate before notifying care teams. “This is a great example of AI actively augmenting the clinical workforce,” McCaffrey said. “It’s well known that many patients with heart failure can benefit from improved pharmacologic management but examining this adherence and medication practice across a population just isn’t feasible; we don’t have the clinician bandwidth for that.”

The approach extends beyond cardiology. “We started in cardiology, but this isn’t just a cardiology tool,” McCaffrey noted. “It’s the same problem everywhere—there’s a patient in GI with early cirrhosis, there’s someone in vascular with an aneurysm that’s never been flagged. The information is there. We just haven’t had a scalable way to surface it. The need isn’t for AI to make medical decisions; instead, the need is to bring buried issues to the foreground so that clinicians can make medical decisions.”

Cardiology was a deliberate starting point: the specialty has well-established diagnostic criteria, clear clinical guidelines, and proven interventions with life-saving potential.

Building on UTMB’s success, the initiative is now expanding system-wide. By the end of 2026, new deployments will help health systems across Texas identify patients eligible for evidence-based treatments in primary care, vascular, gastrointestinal, rheumatology, and neurology specialties. Dr. McCaffrey chairs AI work across all UT System health institutions, and the system views itself as responsible for all Texans across its exceptional geographic, medical, and socioeconomic diversity.

Dr. McCaffrey added: “Being able to scale that intelligence, that clinical reasoning, to everyone, everywhere is a really inherent social good.”

“Safety is non-negotiable in healthcare. Anthropic has been a clear leader in building models with strong safety foundations.”
Justin Norden, MD
Co-Founder, Qualified Health