Case study | Claude Platform

Quantium drives company-wide AI adoption with Claude

Industry: Professional services
Company size: Small
Product: Claude Platform
Location: Asia Pacific

89% of team use AI daily in their work

Complex proposals now take hours vs weeks

Quantium, a global leader in data analytics and AI consulting, uses Claude to power company-wide AI adoption for its 1,200+ team members, raising productivity and helping teams deliver higher-quality work faster.

With Claude, Quantium saw the following impact:

  • 89% of team members use AI daily in their work
  • Engineering teams save significant time on specific coding tasks
  • Complex client proposals now take hours instead of weeks
  • Teams deliver higher-quality work more quickly
  • Leadership coaching now scales across the organization

Quantium’s AI evolution

For over twenty years, Quantium has helped the world’s leading businesses solve their biggest strategic challenges through data analytics and AI. It is now putting best-in-class generative AI tools in the hands of its team members to amplify that expertise.

Last year, Quantium launched its ‘ALL IN on AI’ strategy, a company-wide commitment to put AI at the center of everything it does. The strategy goes beyond building AI into products and solutions. It means having every team member use AI daily, training them to get the most out of it, and setting clear goals for adoption. Most importantly, it means creating an environment where the brightest minds in data and AI can innovate with these new tools and free up time for more strategic work.

“Clients partner with us to turn data into decisions that matter,” says Adam Driussi, Co-founder and CEO of Quantium. “For over two decades, we’ve used AI to extract real value from data. When generative AI emerged, we recognized it would completely reshape how businesses operate and make decisions. That’s why we’ve embedded AI into every role at Quantium. It’s not a separate initiative; it’s how we work. This hands-on experience means we’re not theorizing about AI with our clients – we’re sharing practical insights from our own transformation.”

Finding the right AI partner

Quantium set a high bar in its search for an enterprise AI platform. Its teams tackle diverse challenges, from strategic consulting to advanced analytics and software development. Any AI partner needed to match this range of expertise while meeting strict requirements for security and ethics.

Claude Enterprise stood out by offering:

  • Exceptional performance on complex analytical problems
  • Advanced reasoning for technical challenges
  • Industry-leading data privacy protections
  • Strong commitment to responsible AI development
  • Versatility across business and technical work

“Claude combines industry-leading powerful analytical capabilities with careful attention to security and ethics,” says Ben Chan, Chief Operating Officer at Quantium. “It processes complex information quickly while protecting sensitive data. The alignment between Anthropic’s focus on responsible AI development and our own ethical standards was crucial in our decision.”

Implementation and impact

Quantium developed a practical implementation strategy focused on clear guidelines and hands-on training:

  1. Clear vision and expectations: Set “every person, every day, powered by AI” as the standard, with leaders actively demonstrating useful AI applications
  2. Practical guardrails: Created guidelines that enable rather than restrict AI use
  3. Skills development: Introduced a capability program that blended hands-on practice with structured education and tutorials
  4. Use case development: Encouraged each business unit to build specific AI applications that improve core workflows, giving teams room to experiment and innovate within their domains

The results have already started to transform how teams across Quantium work:

  • Coding: Quantium’s technical teams have embraced Claude for coding tasks. Top-performing teams now have the majority of their code written by AI, and tasks that previously took days are completed in hours. Adoption is expanding rapidly across teams, and Quantium is targeting AI-driven development for the vast majority of its coding work. The quality and speed of code production continue to improve, raising the standard for engineering efficiency and innovation.
  • Writing and analysis: AI has transformed how team members handle complex documentation. For example, the team built an AI system to help write business proposals and bid responses, cutting the time required by up to 90%.
  • Training development: Claude has made creating training materials much faster. When developing a new leadership program, the team used AI to help plan the curriculum and create content. This cut development time from 64 days to 32 days while maintaining high quality standards.
  • Leadership coaching: Quantium has created digital twins of its leadership team to scale coaching throughout the organization. These AI twins give team members consistent, high-quality feedback before they present work to executives, so the work improves and senior leaders’ coaching reaches more people.
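The time savings above are reported in two forms, days for training development and a percentage for proposals. The minimal sketch below puts them on the same footing. The 64-day, 32-day, and 90% figures come from Quantium; the function names and the 80-hour proposal baseline are assumptions chosen only for illustration.

```python
def time_reduction(before: float, after: float) -> float:
    """Return the fraction of the original time that was saved."""
    if before <= 0:
        raise ValueError("before must be positive")
    return (before - after) / before


def remaining_time(before: float, reduction: float) -> float:
    """Return the time still needed after a fractional reduction."""
    return before * (1 - reduction)


# Leadership program: 64 days down to 32 days (reported figures).
training_saving = time_reduction(64, 32)
print(f"Training development: {training_saving:.0%} less time")  # 50% less time

# Proposals: "up to 90%" applied to a hypothetical 80-hour baseline (assumption).
proposal_hours = remaining_time(80, 0.90)
print(f"Proposal best case: {proposal_hours:.0f} hours")  # 8 hours
```

Because 90% is an upper bound, the second result is a best case rather than a typical one.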

“What’s been incredible is seeing how Claude has fundamentally changed our approach to coaching and development,” says Chan. “Teams are getting more frequent, consistent feedback, and our leaders can focus on deeper strategic conversations instead of basic review cycles.”
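One simple way a coaching twin could produce consistent feedback is to pair a fixed leader profile with each draft under review. The following is a minimal sketch of that idea, assuming a prompt-based persona; it is not Quantium’s implementation. LeaderProfile, build_review_prompt, the prompt wording, and the sample profile are all hypothetical, and the sketch only assembles the prompt text without calling a model.

```python
from dataclasses import dataclass


@dataclass(frozen=True)
class LeaderProfile:
    """Hypothetical description of what one leader looks for in a draft."""
    role: str
    priorities: tuple[str, ...]


def build_review_prompt(profile: LeaderProfile, draft: str) -> dict[str, str]:
    """Hypothetical helper: return system and user text for one review."""
    if not draft.strip():
        raise ValueError("draft must not be empty")
    # Number the priorities so every review follows the same checklist.
    checklist = "\n".join(
        f"{i}. {item}" for i, item in enumerate(profile.priorities, start=1)
    )
    system = (
        f"You review work the way a {profile.role} would before an executive meeting.\n"
        f"Comment on each priority in order and suggest one fix for each:\n{checklist}"
    )
    # The draft goes in the user turn, separate from the fixed instructions.
    return {"system": system, "user": f"Draft for review:\n{draft.strip()}"}


# Sample profile and draft (assumptions, not real leadership data).
reviewer = LeaderProfile(
    role="senior consulting leader",
    priorities=("Lead with the recommendation", "Quantify the client impact"),
)
prompt = build_review_prompt(reviewer, "Our analysis covers three options.")
print(prompt["system"])
```

Keeping the profile fixed while only the draft changes means every team member is reviewed against the same priorities, in the same order.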

Building for the future

Quantium’s approach pairs talented people with sophisticated AI tools, creating an environment where data scientists and analysts can tackle increasingly complex client challenges. By combining Claude’s capabilities with decades of expertise in AI and analytics, Quantium is setting new standards for what businesses can achieve in the age of AI.

“Claude has fundamentally changed how we approach complex problems,” says Driussi. “The combination of our deep analytical expertise with powerful AI capabilities lets us tackle more ambitious challenges. Our teams can explore solutions in ways that weren’t feasible before. We’re now taking these practical insights to our enterprise clients globally, helping them move beyond AI experimentation to create genuine competitive advantage that will determine which businesses thrive in the coming decade.”