Q&A | Claude Enterprise

Quantium scales Claude across Australia’s largest enterprises

Industry: Professional services
Company size: Large
Location: Asia Pacific

1,200+ Claude Enterprise users across Quantium
91% weekly usage across global workforce

Quantium is an AI and data analytics company headquartered in Australia, with more than 23 years of experience building AI and data solutions for retail, consumer, financial services, government, and health organizations. The firm designs, builds, and deploys AI agents for a portfolio of large enterprise clients. We sat down with Justin Spratt, Executive, AI Partnerships at Quantium, to talk about how enterprises are deploying Claude, what’s blocking them, and how Quantium’s own development culture has shifted.

Anthropic: There’s a lot of noise about AI disrupting consulting. What’s your read on what’s actually changing?

Justin Spratt, Quantium: Firms do face a workforce-retooling challenge. We believe there is still significant skills uplift required from the consulting firms and systems integrators to build full agentic workloads. On our side, demand for AI-native engineers and the consultants who can pair with them is increasing, not decreasing. Traditional software engineering is giving way to AI-native engineering, where engineers can spec, build, and deploy agents in days. The demand for agents over the next two to three years appears to be exponential, and someone must build and manage them to ensure economic value is delivered to the client. That’s a much bigger opportunity space than the one we were operating in two years ago. The constraint isn’t demand. It’s change management.

Quantium has over twenty years of data science work behind it. How does that legacy show up in your AI consulting today, and where do you see the biggest pull right now?

Spratt: The data science work is what gets us into the room. We’ve spent two decades building data assets for banks, governments, retailers, and health organizations. When AI showed up as a real category, we had the data foundation, the customer relationships, and the operational track record already in place. That mattered, because the conversations we’re having now are about acting on data that we in many cases architected, built or managed.

The pull is across more verticals than people assume. Retail and financial services are the usual suspects, but mining is a meaningful growth area too. The operational safety work in remote sites is checklist-heavy and investment-rich, and it’s the kind of work where careful augmentation can move the needle. The bottleneck today is actually hiring. We’re bringing on roughly 100 new AI-skilled people into a 1,200+ person organization just to keep pace with what’s in front of us.

“The demand for Cowork is enormous. Every CIO and CISO we talk to is asking about it.”
Justin Spratt, Head of Executive Partnerships, Quantium

Walk us through your internal Claude footprint. Where is it deployed across the company?

Spratt: We’ve rolled Claude Enterprise out to all our 1,200 employees, with 91% weekly usage. Six hundred of those are on Claude Code covering data scientists, engineers, consultants, and back office team members. Our development lifecycle is now spec-driven rather than waterfall, and that shift has come directly from how our engineers work with Claude day to day. I use Cowork myself for research summaries, automated data flows, and to run a pass across my inbox to flag what I’m missing. It means I drop fewer balls.

A lot of enterprises came out of 2025 worried about the AI investments they’d already made. What did you see, and what’s the underlying issue?

Spratt: There is a lot of C-level anxiety about pilots that didn’t translate into value. In some cases, big deals landed inside enterprises without execution plans or transformation roadmaps attached. The technology arrived, but the people on the other side haven’t been brought along far enough to extract the economic value.

We’ve spent 23 years building production systems in regulated environments, and one of the things you learn doing that work is that AI moves at the speed of culture. It can only go as fast as you can get people to use it. The rate-limiting factor at scale is change management, not technology. We saw that early, which is why we rolled Claude across our own organization first. That level of adoption isn’t an accident. It’s what happens when leadership uses the tools themselves and the rest of the organization follows.

That’s why leadership role-modeling and training sit at the centre of how we work with clients. Without it, you end up with another set of pilots that look good on a slide but don’t show up in the P&L.

You’ve developed a specific workshop format for first conversations with CEOs, C-suite, and board executives that’s been a deliberate answer to that pilot-fatigue problem. How does it work?

Spratt: We run a C-suite GenAI training masterclass called AI Executive Edge. It’s peer-to-peer. Our leadership team runs in-person sessions for other CEOs and executives. Successful organization-wide AI adoption is led from the top. If a CEO, their leadership team, and the board aren’t using the tools themselves, they can’t credibly drive the agenda, and the organization slows down behind them.

AI Executive Edge came out of a pattern we kept seeing. The organizations moving the fastest, and getting the most economic value from AI, had their leadership using it for their own executive work, not just sponsoring it for others. You only see the real value when you take on the more advanced skills yourself, and then share that with your team. That’s where real change and adoption start.

Our own CEO, Adam Driussi, spent significant time building his own digital twin and a digital advisory board, and that’s some of the teaching material. In a session, our leadership team runs three hours of practical training directly for C-suite executives. The conversation that produces is different from the one you’d have in a pilot review. It moves from “should we invest in AI?” to “where do we deploy this next quarter?”

We’ve also extended AI Executive Edge to our clients, training their leadership teams to use generative AI in their own roles.

What does a Claude Code rollout look like at enterprise scale? Where does it land cleanly, and where does it get hard?

Spratt: It gets hard for the same reason Claude Cowork does: governance. You can’t deploy Claude Code inside a listed enterprise and let an engineer use it against production data without identity mapping and access controls in place. Smaller organizations have fewer constraints, which is why pilots often happen there first. The work we’re focused on is at enterprise scale, where the change management challenge is greatest.

We’re in conversations right now about enterprise rollouts at scale. This work is helping the client redesign how they build software with AI in the loop. Their existing delivery cycles weren’t designed for it. Once you do that strategy work, the adoption follows.

How are you thinking about agent infrastructure for those enterprise deployments?

Spratt: We’ve moved to building agents natively on hyperscaler platforms like Amazon Bedrock and Google Agent Platform, where we hit a model garden and deploy Claude models from there. Part of that is pragmatic: enterprises default to whatever cloud they’re already in, and the hyperscalers are putting real funding behind making agent workloads easy to spin up on their infrastructure.

The thing most enterprises don’t realize yet is that the agent layer doesn’t technically have to be tethered to the infrastructure layer. They treat it as a single decision. It isn’t. Your data has to hit a model to produce value, but interoperability between the hyperscalers is real, and the more sophisticated digital-native customers we work with treat the agent layer as a separable choice. That’s where data-platform partnerships matter. We have a Snowflake and Databricks relationship for that reason: the governance layer and pipelines are strong, and for those customers, data governance is a gating issue.
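
One way to picture an agent layer that is a separable choice is an agent that depends only on small interfaces for the model and the data. The sketch below is illustrative, not Quantium’s implementation. Every name in it (`ModelBackend`, `DataSource`, `StubBackend`, `GovernedData`, `Agent`, and the sample data) is hypothetical, and the stub backends stand in for real cloud SDK calls.

```python
from dataclasses import dataclass
from typing import Protocol


class ModelBackend(Protocol):
    """Hypothetical interface: anything that turns a prompt into text."""

    def complete(self, prompt: str) -> str: ...


class DataSource(Protocol):
    """Hypothetical interface: governed access to rows of data."""

    def fetch(self, user: str, table: str) -> list[str]: ...


@dataclass
class StubBackend:
    """Assumption: stands in for a model hosted on some cloud platform."""

    name: str

    def complete(self, prompt: str) -> str:
        # Echo the prompt with a label instead of calling a real model.
        return f"[{self.name}] {prompt}"


@dataclass
class GovernedData:
    """Assumption: stands in for a data platform that enforces its own grants."""

    tables: dict[str, list[str]]
    grants: dict[str, set[str]]

    def fetch(self, user: str, table: str) -> list[str]:
        # Access is checked here, independently of which model is used.
        if table not in self.grants.get(user, set()):
            raise PermissionError(f"{user} may not read {table}")
        return self.tables[table]


@dataclass
class Agent:
    """Agent logic that knows only the two interfaces, not any vendor."""

    model: ModelBackend
    data: DataSource

    def summarize(self, user: str, table: str) -> str:
        joined = "; ".join(self.data.fetch(user, table))
        return self.model.complete(f"Summarize: {joined}")


# Hypothetical sample data and grants.
data = GovernedData(
    tables={"sales": ["Q1 up", "Q2 flat"]},
    grants={"analyst": {"sales"}},
)

# The same agent logic and data layer, pointed at two different backends.
for backend in (StubBackend("cloud-a"), StubBackend("cloud-b")):
    print(Agent(backend, data).summarize("analyst", "sales"))
```

Because the access check lives in the data layer, swapping the model backend leaves both the agent logic and the governance rules unchanged.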

Claude Cowork is the newest piece of this picture. Where does it fit for you, and what’s holding broader enterprise rollout back?

Spratt: With the increased capability of Cowork, we’re carefully weighing how we balance this with our trust obligations. Identity management is one of the major components we’re thinking about. Rolling out Cowork well requires admins to actually set up their roles for knowledge workers so agents can act autonomously.Once that mapping exists, the information security guardrails fall into place. The demand for Cowork is enormous. Every CIO and CISO we talk to is asking about it.
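
The role mapping described here can be sketched as a simple role-based access check. This is a minimal illustration, not Cowork’s admin model or Quantium’s setup. It assumes an agent acts on behalf of one user and may perform only actions that both the user’s roles and an agent allowlist permit. The users, roles, action names, and functions are all hypothetical.

```python
# Hypothetical identity mapping an admin would maintain: user -> roles.
USER_ROLES: dict[str, set[str]] = {
    "alice": {"analyst"},
    "bob": {"analyst", "finance"},
}

# Hypothetical role definitions: role -> permitted actions.
ROLE_ACTIONS: dict[str, set[str]] = {
    "analyst": {"read:reports", "read:inbox"},
    "finance": {"read:ledger", "write:ledger"},
}

# Assumption: a ceiling on what any agent may do without a human step.
AGENT_ALLOWLIST: set[str] = {"read:reports", "read:inbox", "read:ledger"}


def agent_permissions(user: str) -> set[str]:
    """Return the actions an agent may take on behalf of `user`."""
    granted: set[str] = set()
    # Union the actions of every role the user holds; unknown users hold none.
    for role in USER_ROLES.get(user, set()):
        granted |= ROLE_ACTIONS.get(role, set())
    # Keep only actions that are also allowed for autonomous agents.
    return granted & AGENT_ALLOWLIST


def can_agent_act(user: str, action: str) -> bool:
    """Deny by default: allow only actions in the computed permission set."""
    return action in agent_permissions(user)


print(can_agent_act("bob", "read:ledger"))    # True
print(can_agent_act("bob", "write:ledger"))   # False: outside the allowlist
print(can_agent_act("carol", "read:inbox"))   # False: no identity mapping
```

Under these assumptions, an unmapped user gives the agent no permissions at all, which is one reason identity mapping has to come before an autonomous rollout.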