Case study | Claude Platform

Quillit eliminates 80% of the time-consuming tasks of qualitative research using Claude

Industry: Professional services
Company size: Small
Product: Claude Platform
Location: North America

Up to 80% reduction in report writing time

89-98% citation accuracy with Claude 3.5

Quillit®, a product developed by Civicom®, uses Claude to transform the qualitative research process for market researchers. It cuts the time spent writing research reports by up to 80%, keeps data secure, and uncovers nuanced insights.

With Claude, Quillit:

  • Reduces report writing time by up to 80% for clients
  • Achieves 89-98% citation accuracy with Claude 3.5, up from 60-70% with previous models
  • Processes more interview data simultaneously with Claude’s expanded context window
  • Implemented its MVP in 3 months and adds new features every 1-2 months

Streamlining the qualitative research process

For qualitative market researchers, conducting in-depth interviews and focus groups, then transcribing, analyzing, and reporting on the data, is immensely time-consuming. Critical insights risk getting buried in transcripts and notes.

Jason Deniega, Product Manager at Quillit, explains, “Our vision is to simplify and accelerate research: to eliminate the time-consuming parts, so our clients can focus on finding nuances in their data.”

Quillit serves qualitative market researchers seeking to understand the “whys” behind business and consumer behavior. These researchers’ workflow spans pre-research, respondent recruitment, data collection, analysis, and reporting. Quillit set out to streamline this entire process while maintaining high data privacy and security standards.

Why Quillit chose Claude

After extensive evaluation, Quillit selected Claude for several reasons. Anthropic’s emphasis on data ethics and governance matched the strict content analysis requirements of Quillit’s clients. Claude’s performance on multi-task learning and reasoning benchmarks also proved superior for Quillit’s use cases.

“Accuracy and peace of mind around data concerns are top priorities for our clients, and we wanted Quillit to deliver on that promise,” says Deniega. “Anthropic’s emphasis on data ethics and governance for Claude models aligned with our clients’ expectations.”

Implementation was also straightforward, and Quillit’s team quickly learned to work with Claude. “We’re very satisfied with Claude’s performance and the support from our Anthropic account manager,” notes Deniega.

How Claude powers qualitative research insights

Quillit harnesses Claude for key aspects of the qualitative research process:

  • Summarizing interview transcripts: Quickly distilling key points from lengthy conversations
  • Querying qualitative data: Enabling researchers to ask specific questions about their data
  • Generating contextual citations: Creating precise references to transcripts and video recordings
  • Conversation threading: Allowing researchers to explore specific insights
  • Research overview: Providing a bird’s-eye view of every research question and response across all interviews

This approach allows researchers to gain deeper insights in significantly less time.
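
To make contextual citations concrete, here is a minimal sketch of one common way to build them: label each transcript segment, ask the model to cite those labels, then map each label back to a timestamp in the recording. This is not Quillit’s implementation. The Segment type, the [S1] label format, both helper functions, and the sample data are hypothetical, and a hard-coded string stands in for the model’s reply.

```python
import re
from dataclasses import dataclass


@dataclass(frozen=True)
class Segment:
    """Hypothetical transcript unit: one speaker turn in one interview."""
    interview: str
    start_s: int  # offset into the recording, in seconds
    text: str


def build_prompt(question, segments):
    """Hypothetical helper: label each segment so the model can cite it."""
    labeled = "\n".join(
        f"[S{i}] {seg.text}" for i, seg in enumerate(segments, start=1)
    )
    return (
        "Answer using only the excerpts below. "
        "Cite each claim with its label, for example [S1].\n\n"
        f"{labeled}\n\nQuestion: {question}"
    )


def resolve_citations(answer, segments):
    """Hypothetical helper: return (timestamped references, unknown labels)."""
    resolved, unknown = [], []
    # dict.fromkeys drops repeated labels while keeping first-seen order
    for label in dict.fromkeys(re.findall(r"\[S(\d+)\]", answer)):
        index = int(label) - 1
        if 0 <= index < len(segments):
            seg = segments[index]
            minutes, seconds = divmod(seg.start_s, 60)
            resolved.append(f"{seg.interview} @ {minutes:02d}:{seconds:02d}")
        else:
            unknown.append(f"S{label}")  # label matches no supplied excerpt
    return resolved, unknown


# Made-up sample data, for illustration only
segments = [
    Segment("Interview A", 754, "The price put me off at first."),
    Segment("Interview B", 95, "Setup took longer than I expected."),
]
prompt = build_prompt("What slowed adoption?", segments)

# Stand-in for the model's reply; [S7] is a deliberately bad citation
answer = "Price was a barrier [S1], and so was setup effort [S2][S7]."
print(resolve_citations(answer, segments))
# (['Interview A @ 12:34', 'Interview B @ 01:35'], ['S7'])
```

Resolving labels in code, rather than asking the model to write timestamps itself, means a citation to a nonexistent excerpt can be caught mechanically. It does not confirm that a valid excerpt actually supports the claim; that still needs a separate check.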

Delivering measurable impact for researchers

Since integrating Claude, Quillit has transformed the research experience for clients. The most dramatic benefit has been time savings, with report writing time reduced by over 80%.

Deniega explains, “Before using Claude 3.5 Sonnet, our accuracy rating for citations was around 60-70%. After that, it was between 89-98%. This level of precision is crucial for our clients’ confidence in the insights they receive.”
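
These figures are easier to weigh as error rates. The sketch below assumes citation accuracy means the share of citations judged correct, since Quillit’s exact definition is not given here. The function name is hypothetical; only the percentage ranges come from Deniega’s quote.

```python
def error_range(low_pct, high_pct):
    """Hypothetical helper: convert an accuracy range (percent) into the
    matching range of incorrect citations per 100.

    Assumes accuracy = correct citations / all citations.
    """
    # The highest accuracy gives the fewest errors, so the bounds swap
    return 100 - high_pct, 100 - low_pct


before = error_range(60, 70)  # before Claude 3.5 Sonnet
after = error_range(89, 98)   # with Claude 3.5 Sonnet
print(before, after)
# (30, 40) (2, 11)
```

Under that assumption, incorrect citations fall from 30-40 per 100 to 2-11 per 100. Even the least favorable comparison (11 versus 30) leaves fewer than half as many errors.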

Researchers have embraced these improvements. One client shared, “Creating the AI reports was so easy. My client was extremely happy with the results, and it looks like this may be the only deliverable from now on!”

Another highlighted, “Once oriented, Quillit is very easy to use. I like the ability to segment responses in an easy way and with a single file. I like that it will accommodate multiple file types.” Quillit can combine all types of research data, regardless of the platform used to capture it.

Building the future of AI-powered research

Quillit plans to use Claude to streamline the entire research lifecycle. The team is exploring an AI moderator for interviews and seamless PowerPoint generation from Quillit reports.

“Our work with Anthropic is just starting,” says Deniega. “We’ve had success using Claude for the market research industry, and we’d like more people to know about that!”

By combining Claude’s capabilities with its deep understanding of qualitative research workflows, Quillit is transforming how researchers uncover insights, making the process faster, more thorough, and more accessible while maintaining the highest standards of data security and privacy.