Q&A | Claude

RAINN brings crisis support to encrypted messaging platforms with Claude

Industry: Beneficial Deployments
Company size: Small
Location: North America

Signal Messenger integration in 30 days, extending encrypted, anonymous access to RAINN’s services

Full crisis support deployed for a higher education institution in one week, via WhatsApp, text, and phone services

RAINN, the Rape, Abuse & Incest National Network, has connected survivors of sexual violence with confidential support for over 30 years through its National Sexual Assault Hotline and online services. As CTO, William Bondurant leads the engineering work that extends RAINN’s reach to new channels, including building the hotline interface on encrypted messaging platforms like Signal. We spoke with William about how RAINN’s engineering team uses Claude Code to build infrastructure for crisis support while keeping the support itself fully human. As RAINN has adopted Claude across its operations, its guiding principle has been that AI’s role is to connect survivors with human support faster, not to replace people. The following conversation has been edited for length and clarity.

Anthropic: You’re CTO of an organization that has supported survivors of sexual violence for over 30 years. What is the role of technology and AI in that mission?

William Bondurant, RAINN: The mission has been the same for 30 years: connect survivors with confidential, anonymous support. What’s changed is how people reach out, and that’s where technology comes in. Every channel we build has to be anonymous, confidential, and encrypted, because the people reaching out are navigating a crisis and need to trust us completely. And the efficiency matters as much as the reach: when we don’t have to spend on building a channel by hand, that funding can go to supporting RAINN’s victim services. RAINN support specialists are highly trained, trauma-informed professionals who staff the National Sexual Assault Hotline. They provide free, confidential, 24/7 crisis interventions and support for survivors of sexual violence and their loved ones. That’s how I think about technology here. It’s always in service of the mission to stop sexual violence and get support to more people, more of the time.

Anthropic: RAINN has expanded from the traditional phone, online, and text hotline to encrypted messaging platforms like Signal. For survivors specifically, why does the choice of channel matter so much?

Bondurant: For a survivor, there can be real fear of repercussions in reaching out for help. When a survivor works up the courage to make contact, maybe they’re ready and maybe they’re not, and they need to know they can trust the channel completely. We have an obligation, from a safety and a trust perspective, to be completely anonymous and completely confidential. That’s why we’ve been adding ways for survivors to reach us through Signal, WhatsApp, and, coming soon, Telegram. You don’t have to give us any information about who you are. When you’re ready, we’re here.

Anthropic: What’s the standard you hold yourselves to for any new channel you bring online?

Bondurant: Your privacy and your anonymity. These conversations are 100% encrypted. I don’t know who you are. You don’t know who you’re talking to on the other end. But we’re here to provide that support. That’s the standard. It has to be like that for the medium to be aligned with our mission.

That trust has to extend to the platform itself, not just our promise to the survivor. Platforms like Signal, WhatsApp, and Telegram work because no one, whether employees or bad actors, can see the messages.

Anthropic: RAINN runs on AWS and uses Claude Code through Amazon Bedrock. Walk us through how your engineering team uses Claude Code to build new integrations.

Bondurant: We’re an AWS shop, so we go through Amazon Bedrock. What Claude Code changes is how much my engineers can take on, and how fast. They can spin up a council of agents to cut code for an integration like Signal, with Telegram next, working from a clear spec and reviewing everything before it ships. An integration like that used to be months of engineering work. Now our small team can stand it up in a fraction of the time. That speed is the whole point for us: the faster we can build a channel, the sooner survivors have one more safe way to reach a support specialist. We’re not a large engineering organization. We have to move fast and do more with what we have.
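
For readers unfamiliar with this setup, routing Claude Code through Amazon Bedrock is largely a matter of environment variables. The sketch below is an illustration, not RAINN’s configuration. It assumes the `claude` executable is on the PATH and that AWS credentials and Bedrock model access are already in place; the helper names, region, and profile name are hypothetical.

```python
import os
import subprocess
from typing import Optional


def bedrock_env(region: str, profile: Optional[str] = None) -> dict:
    """Hypothetical helper: copy the environment and point Claude Code at Bedrock."""
    env = dict(os.environ)  # copy, so the parent process is left unchanged
    env["CLAUDE_CODE_USE_BEDROCK"] = "1"
    env["AWS_REGION"] = region
    if profile is not None:
        env["AWS_PROFILE"] = profile  # select a named AWS credentials profile
    return env


def launch_claude_code(repo_dir: str) -> int:
    """Hypothetical helper: start an interactive session and return its exit code."""
    # Assumption: region and profile are placeholders, not RAINN's values.
    env = bedrock_env("us-east-1", profile="example-dev")
    return subprocess.run(["claude"], cwd=repo_dir, env=env).returncode
```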

Anthropic: Tell us about the Signal Messenger integration. What did it take to build, and what does it look like for the survivor and the support specialist?

Bondurant: Signal provides a command-line interface that developers can use to build connectors into support platforms. The work is taking that CLI, wiring it into AWS, piping the conversation into our victim services console, and implementing the redaction logic. In our particular case, everything has to be anonymous and confidential. If a survivor puts in “I live at 123 Maple Lane,” we have to redact that and wipe it to make sure it’s not transmitted, logged, or stored. That’s not a small thing to get right.

When you reach out, it’s anonymous and confidential. We’re not looking at your IP address, and we’re not looking at the content of why you reached out. Keeping messages from being logged or stored, and redacting personal details in real time, took real engineering, and we built that pipeline ourselves, with Claude Code’s help. The redaction runs entirely in our own system; the survivor’s message is never sent to or stored by Claude. Claude Code let us build to our anonymity and confidentiality standards without compromising them.
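
To make the redaction step concrete, here is a minimal sketch, not RAINN’s implementation. It assumes simple pattern matching for US-style addresses, phone numbers, and email addresses; the patterns, placeholder labels, and `redact` function are all hypothetical. What it shows is the shape of the step: it runs locally, with no network call and no logging.

```python
import re

# Assumption: illustrative patterns only, far from complete PII coverage.
PATTERNS = [
    ("EMAIL", re.compile(r"\b[\w.+-]+@[\w-]+(?:\.[\w-]+)+\b")),
    ("PHONE", re.compile(
        r"(?<!\d)(?:\+?1[\s.-]?)?\(?\d{3}\)?[\s.-]?\d{3}[\s.-]?\d{4}(?!\d)"
    )),
    # House number, one to three words, then a common street suffix.
    ("ADDRESS", re.compile(
        r"\b\d{1,6}\s+(?:[A-Za-z]+\s+){1,3}"
        r"(?:Street|St|Avenue|Ave|Road|Rd|Lane|Ln|Drive|Dr|Boulevard|Blvd)\b",
        re.IGNORECASE,
    )),
]


def redact(text: str) -> str:
    """Hypothetical helper: replace each match with a label, entirely in memory."""
    for label, pattern in PATTERNS:
        text = pattern.sub(f"[{label}]", text)
    return text


print(redact("I live at 123 Maple Lane"))  # I live at [ADDRESS]
```

Patterns like these miss names, landmarks, and misspelled addresses, so a real pipeline would likely need more than regular expressions.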

From the survivor’s side, you’re messaging on Signal. You can find RAINN there the same way you’d find anyone else on the app. From the victim services side, the message comes into the same console that support specialists already use. They’re not logged into Signal. They’re not switching between tools. The conversation just shows up where they work. End-to-end encrypted, no survivor PII retained in our system, no break in anonymity.
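
One way to picture this flow is a bridge that hands the console a random session ID and redacted text, while the sender’s address lives only in memory for as long as the conversation is open. This is a sketch under stated assumptions, not RAINN’s design: the class names, the JSON fields `sender` and `text`, and the `redact` and `send` callbacks are hypothetical and do not reflect any real Signal CLI format.

```python
import json
import secrets
from dataclasses import dataclass
from typing import Callable, Dict


@dataclass(frozen=True)
class ConsoleMessage:
    """Hypothetical record the console receives; it has no sender field."""
    session_id: str
    channel: str
    text: str


class ChannelBridge:
    """Hypothetical bridge between one messaging channel and the console."""

    def __init__(self, channel: str,
                 redact: Callable[[str], str],
                 send: Callable[[str, str], None]) -> None:
        self._channel = channel
        self._redact = redact
        self._send = send
        # Held in memory only, so replies can be routed back to the sender.
        self._session_by_sender: Dict[str, str] = {}
        self._sender_by_session: Dict[str, str] = {}

    def inbound(self, raw_line: str) -> ConsoleMessage:
        # Assumption: one JSON object per line, with "sender" and "text" keys.
        event = json.loads(raw_line)
        sender = event["sender"]
        session_id = self._session_by_sender.get(sender)
        if session_id is None:
            session_id = secrets.token_hex(8)  # random, not derived from sender
            self._session_by_sender[sender] = session_id
            self._sender_by_session[session_id] = sender
        return ConsoleMessage(session_id, self._channel,
                              self._redact(event["text"]))

    def reply(self, session_id: str, text: str) -> None:
        """Route a specialist's reply without exposing the sender to the console."""
        self._send(self._sender_by_session[session_id], text)

    def close(self, session_id: str) -> None:
        """Drop the mapping, so a later contact gets an unrelated session ID."""
        sender = self._sender_by_session.pop(session_id)
        del self._session_by_sender[sender]
```

A random ID is used here instead of a hash of the sender because phone numbers are few enough to enumerate, so a plain hash could be matched back to its number.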

With Claude Code, we shipped the full Signal integration in roughly 30 days. We’re one of the first crisis hotlines where people can actually reach out directly to us over Signal.

Anthropic: You also recently stood up a full WhatsApp, text, and phone service suite with a higher education institution in one week. How did Claude Code make that possible?

Bondurant: This university approached us as they were expanding services for students affected by sexual violence on campus. But the timing shifted. They weren’t sure when exactly they’d be ready. Normally that’s a problem because development timelines don’t bend to moving deadlines. With Claude Code, we could move on their schedule. When they said go, my principal engineers tasked Claude Code with building out the connectors, and we deployed a full WhatsApp, text, and phone service within a week. That velocity is not something I could have delivered otherwise.

Anthropic: Beyond engineering, you run much of RAINN’s operations on Claude. What made it the right fit across the whole organization?

Bondurant: Claude is our connector. It enables us to run one suite instead of a stack of separate solutions, integrated with the applications we already use. Our finance team works inside Excel with connectors Claude provides to our accounting and personnel management tools.

The communications team uses Claude connectors for fast-tracking everything from presentations to creative briefs. Having Claude help with administrative tasks allows you to free up resources to focus on your core services. For my own day-to-day, I don’t schedule my own meetings anymore. Cowork does it.

Anthropic: You’ve come up through AOL, AWS, and Facebook. What’s different about the AI shift, and how have you helped your team navigate it?

Bondurant: I came up through America Online in the late nineties and early 2000s, then Amazon Web Services, then I built out the AI network for Facebook. So I’d already seen the leap from dial-up, broadband, on-prem to virtualization to cloud, and the leap to AI inside AWS and Facebook. By the time I came over to RAINN, I didn’t need any convincing to implement AI.

Every efficiency on the tech side is capacity we can put back into people. Every new channel we add, like Signal or WhatsApp, means more contacts coming in, which means we need to scale our support specialists staffing appropriately. Solutions like Claude Code allow us to scale rapidly from a tech perspective, while we are cost efficient to ensure our contact agents can scale appropriately as we expand our reachability.

Anthropic: How do you address concerns from stakeholders about AI in a sensitive domain like crisis support?

Bondurant: The headlines around AI are usually about layoffs or replacing people, and in the crisis support world that overlaps with the documented and dire danger of using AI to replace humans in crisis intervention. Both are very real concerns. My approach as the builder of the tech infrastructure that makes human engagement possible has been to keep the framing on automation, not replacement. The tech does more so the mission can have more human connection, not less.

We’ve also been clear philosophically: AI is not going in front of the survivor. We’re not putting a bot up to triage people. Our mission is to put a survivor in contact with a trained human. Everything Claude does at RAINN is on the way to that connection, not in place of it.

Anthropic: RAINN’s work extends beyond direct support into policy. Does that shape how you approach building AI tools in this domain?

Bondurant: It does. We have a policy team that works on legislation like the Take It Down Act, so we understand tech-enabled sexual abuse (TESA) from the legislative side, not just the support side. That perspective shapes how we build. We know what survivors are up against, and we build survivor-facing tools accordingly: every channel is encrypted end to end, and survivor conversations stay inside our own environment. They’re never sent to the AI tools we build with.

Anthropic: RAINN has been firm that AI will not replace your victim services staff. Why is that line so important?

Bondurant: We are not going to replace our victim services staff with AI. How we’re going to use AI is to automate and get that human being to a human being quicker, faster, and better.

The hotline has been around for 32 years, and what’s made it work is that on the other end of the line, when someone finds the courage to call, there’s a person. A trained person who knows what they’re doing. The role of the technology is to clear the path between the survivor and that human being.

Anthropic: What’s next on your roadmap?

Bondurant: The next build I want to do is a real-time search sidebar for our support specialists. Think about how the Claude plugin appears in Excel, Word or PowerPoint. I want that for the support specialists. It would surface what the support specialist needs, right when they need it, without storing anything, and without Claude ever reading the survivor’s side of the conversation. The specialist asks a question; the sidebar answers from our own information database.

As an example: what’s the statute of limitations in a given state? Today, the support specialist has to swivel over to the information database we maintain internally, look it up, and come back to the conversation. Same thing with local resources. The goal is if someone needs to know where the nearest shelter is in a given city, the sidebar would surface the address. The survivor doesn’t wait.
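
The sidebar is still a plan, so the following is only a rough sketch of its lookup step. It assumes an in-memory list in place of RAINN’s database and plain keyword matching in place of whatever search method the team would choose; the names and entries are hypothetical placeholders. The point is the boundary: the function receives the specialist’s question and vetted entries, never the survivor’s messages, and keeps no state.

```python
from dataclasses import dataclass
from typing import List, Sequence


@dataclass(frozen=True)
class Entry:
    """Hypothetical row from an internal information database."""
    topic: str
    place: str
    answer: str


# Assumption: placeholder data only, not real legal or shelter information.
ENTRIES = [
    Entry("statute of limitations", "Example State", "<vetted statute summary>"),
    Entry("shelter", "Example City", "<vetted shelter address>"),
]


def lookup(specialist_question: str, entries: Sequence[Entry]) -> List[str]:
    """Return answers whose topic and place both appear in the question."""
    question = specialist_question.casefold()  # case-insensitive comparison
    return [
        entry.answer
        for entry in entries
        if entry.topic.casefold() in question
        and entry.place.casefold() in question
    ]


print(lookup("Nearest shelter in Example City?", ENTRIES))
# ['<vetted shelter address>']
```

When nothing matches, the sketch returns an empty list instead of a guess, which seems the safer default for legal deadlines and addresses.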

Anthropic: What advice would you give to other nonprofit leaders thinking about adopting AI for mission-critical work?

Bondurant: Two things. First, don’t let the headlines convince you AI is just about cutting headcount. If you approach it that way internally, you’ll lose your team. Instead, approach it as automation that frees your people to do more of what they’re trained to do. That’s a different conversation.

Second, take your encryption and confidentiality requirements seriously when you pick platforms. The technology has to be aligned with your mission. For us, that meant going with platforms where the privacy story is end-to-end. If you skip that step, the rest of what you build doesn’t matter.