Case study | Claude Code

Rakuten accelerates development with Claude Code

Industry: Ecommerce
Company size: Large
Product: Claude Code
Location: Asia Pacific

79% reduction in time to market (from 24 days to 5 days)

7 hours of sustained autonomous coding on complex refactoring

Case Study: Rakuten

Rakuten uses Claude Managed Agents to turn every employee into a builder, shipping major releases every two weeks instead of quarterly and cutting critical errors by 97%.

Rakuten, a leading Japanese technology company, is using Claude Code to transform software development. Its engineering teams automate coding tasks to shorten time to market while reliably powering AI features for millions of customers.

Key results with Claude Code:

  • Achieved 7 hours of sustained autonomous coding on a complex open-source refactoring project
  • Reduced time to market for new features by 79% (from 24 days to 5 days)
  • Delivered 99.9% accuracy on complex code modifications
  • Deployed Claude Managed Agents across product, sales, marketing, finance within one week

Empowering every team to innovate at speed

With over 70 businesses spanning e-commerce, travel, fintech, digital content and communications, Rakuten is using AI to better serve its customers, business partners and employees. “We want to give all our teams the power to innovate quickly and drive greater impact for customers faster,” said Yusuke Kaji, General Manager of AI for Business at Rakuten. “It’s about multiplying what each team can achieve, not just automating existing tasks.”

The scale of Rakuten’s ambition presented unique challenges. With thousands of developers serving millions of customers, the company needed AI that could accelerate time to market while maintaining enterprise-grade quality and security standards. “Speed and ROI are our key metrics,” Kaji explained. “We measure success by how quickly we can deliver value to customers, not just how fast AI can write code.”

Rakuten is weaving AI throughout its business operations as part of its “AI-nization” strategy. This includes building AI agents and large language models, both on top of the best open models and from the ground up, which gives the company a unique understanding of the technology’s potential. That foundational approach, coupled with a commitment to giving employees the best tools available, inspired the team to push the boundaries of AI-assisted software development.

When Anthropic released Claude Managed Agents, Rakuten shipped enterprise agents across product, sales, marketing, and finance. The agents plug into Slack and Teams, letting employees assign tasks and get back deliverables like spreadsheets, slides, and apps. Each specialist agent was deployed within a week.

“With Managed Agents, our power users become like Galileo, contributing across domains far beyond a single specialty or discipline,” Kaji said. “We deploy each specialist agent within a week, managing long-running tasks across engineering, product, sales, marketing, and finance, generating apps, proposal decks, and spreadsheets in sandboxed environments. As agents become more capable, Managed Agents lets us scale safely without building agentic infrastructure ourselves, so we can focus entirely on democratizing innovation across the company.”

Selecting Claude Code for enterprise-scale development

Rakuten’s evaluation of existing AI coding tools revealed a consistent problem: most required constant human guidance and couldn’t navigate complex, multi-language codebases. Claude Code solved both issues, delivering genuine autonomous development at enterprise scale.

This autonomy has started to multiply engineering capacity across Rakuten. “You can have five tasks running in parallel by delegating four to Claude Code while focusing on the remaining one,” Kaji explained.

An inflection point came when Kenta Naruse, Machine Learning Engineer, tested Claude Code with a complex technical task: implement a specific activation vector extraction method in vLLM, an open-source library with 12.5 million lines of code in multiple programming languages. Claude Code finished the entire job in a single seven-hour autonomous run. “I didn’t write any code during those seven hours,” Naruse recalled. “I just provided occasional guidance.” The implementation achieved 99.9% numerical accuracy compared to the reference method, confirming that Claude Code could handle Rakuten’s advanced engineering challenges.
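
Rakuten has not said here how numerical accuracy was measured, so the following is only one plausible way to compare extracted activations with a reference. It is a minimal sketch that assumes both outputs are flattened to lists of floats and counts the share of elements that agree within a tolerance. The function name, tolerances and sample values are hypothetical.

```python
import math
from typing import Sequence


def match_rate(
    candidate: Sequence[float],
    reference: Sequence[float],
    rel_tol: float = 1e-3,  # assumed tolerance, not from Rakuten's test
    abs_tol: float = 1e-6,  # needed for comparisons against values near zero
) -> float:
    """Hypothetical metric: fraction of elements close to the reference."""
    if len(candidate) != len(reference) or not reference:
        raise ValueError("vectors must be non-empty and equal in length")
    matches = sum(
        math.isclose(c, r, rel_tol=rel_tol, abs_tol=abs_tol)
        for c, r in zip(candidate, reference)
    )
    return matches / len(reference)


if __name__ == "__main__":
    # Made-up values: the third element is outside the tolerance.
    reference = [0.50, -1.25, 2.00, 0.00]
    candidate = [0.5001, -1.25, 2.10, 0.00]
    print(match_rate(candidate, reference))  # prints 0.75
```

A tolerance is used instead of exact equality because two correct floating-point implementations can differ slightly when they order operations differently.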

This breakthrough, together with an Anthropic commitment to responsible AI that matched Rakuten’s own values, convinced leadership that Claude Code could transform the company’s development process.

Transforming development workflows across the organization

Instead of retrofitting existing processes with AI, Rakuten redesigned its development workflows around Claude Code’s capabilities.

Engineers use Claude Code throughout the development lifecycle: writing unit tests, mocking APIs, building components, fixing bugs and generating documentation. New team members use Claude to understand complex codebases and architectural decisions, so they start contributing to projects much sooner.

Faster development benefits Rakuten and its customers alike. Teams ship features in days instead of weeks with augmented workflows:

  • AI-powered code review: Provides instant feedback on pull requests, improving code quality and development speed
  • Parallel development: Runs multiple Claude Code sessions simultaneously to eliminate bottlenecks and accelerate feature delivery
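
One way parallel sessions could avoid overwriting each other’s files is to give each task its own Git worktree. This is an assumption for illustration, not a description of Rakuten’s setup. The sketch below assumes it runs inside a Git repository with the claude CLI installed and uses its non-interactive -p mode; the helper names, task names, branch prefix and directory are hypothetical.

```python
import subprocess
from pathlib import Path


def session_commands(task: str, prompt: str, root: Path):
    """Hypothetical helper: build the commands for one isolated session."""
    workdir = root / task
    # A new branch checked out in its own directory (assumed "task/" prefix).
    setup = ["git", "worktree", "add", "-b", f"task/{task}", str(workdir)]
    run = ["claude", "-p", prompt]
    return setup, run, workdir


def launch(tasks: dict, root: Path) -> list:
    """Start every session, then wait for all of them; returns exit codes."""
    procs = []
    for task, prompt in tasks.items():
        setup, run, workdir = session_commands(task, prompt, root)
        subprocess.run(setup, check=True)  # create the worktree first
        procs.append(subprocess.Popen(run, cwd=workdir))  # does not block
    return [p.wait() for p in procs]


if __name__ == "__main__":
    # Dry run with made-up tasks: print the commands instead of executing them.
    tasks = {
        "unit-tests": "Add unit tests for the cart module",
        "docs": "Document the public API",
    }
    for name, text in tasks.items():
        print(session_commands(name, text, Path("../worktrees")))
```

Because each session ends up on its own branch, results can go through ordinary pull request review. Unattended sessions would also need tool permissions configured in advance.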

The transformation extends to how individual developers work. Diego Mateos, Senior Machine Learning Engineer at Rakuten, found that Claude Code changed his approach to coding: “I wasn’t naturally using test-driven development before, but Claude Code makes it so easy. It generates comprehensive tests instantly, then builds features that pass them. It’s completely changed how I develop and made me a much more efficient engineer.”
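
The tests-first order Mateos describes might look like this on a small scale. The example is a sketch built around a hypothetical discount feature; the function name, the round-down rule and the prices are assumptions, not Rakuten code.

```python
# Step 1: write tests that pin down the behavior before the feature exists.
def test_basic_discount():
    assert apply_discount(1000, 10) == 900


def test_rounds_down_to_whole_yen():
    assert apply_discount(999, 10) == 899  # 899.1 rounded down (assumed rule)


def test_rejects_invalid_percent():
    try:
        apply_discount(1000, 150)
    except ValueError:
        return
    raise AssertionError("expected ValueError")


# Step 2: implement just enough to make the tests pass.
def apply_discount(price_yen: int, percent: int) -> int:
    """Hypothetical feature: discounted price in whole yen."""
    if not 0 <= percent <= 100:
        raise ValueError("percent must be between 0 and 100")
    return price_yen * (100 - percent) // 100  # integer math avoids float error


if __name__ == "__main__":
    # Step 3: run the tests; any failure raises AssertionError.
    test_basic_discount()
    test_rounds_down_to_whole_yen()
    test_rejects_invalid_percent()
    print("all tests passed")
```

Written first, the tests give both the engineer and the coding agent a concrete definition of done.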

Achieving measurable business impact

The results show up in both Rakuten’s business and its employees’ work. Engineering teams saw their average time to market for new features drop from 24 working days to 5 days, a 79% reduction that changed how Rakuten delivers innovation. “Our time to market has been significantly brought down because Claude Code gives us those super powers to make executions much, much faster,” said Manoj Desai, Manager at Rakuten’s AI Empowerment Section.

The seven-hour autonomous coding session became a turning point for Rakuten. “After the announcement, teams from across the company were asking about it,” Naruse shared. “When I explained that Claude Code did it with minimal human input, people were stunned. They realized this could transform how we build software.”
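
The 79% figure can be checked from the two reported averages, assuming both are counted in working days. The symbols T_before and T_after are introduced here only for the calculation.

$$
\frac{T_{\text{before}} - T_{\text{after}}}{T_{\text{before}}} = \frac{24 - 5}{24} = \frac{19}{24} \approx 0.79,
\qquad
\frac{T_{\text{before}}}{T_{\text{after}}} = \frac{24}{5} = 4.8
$$

Under that assumption, features reach the market about 4.8 times faster.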

Beyond speed, Claude Code has opened development work to more people across Rakuten. “We asked non-engineers to use Claude Code as well,” said Kaji. “Thanks to the terminal interface, colleagues from non-technical roles can contribute to coding projects without directly editing code. With appropriate context and coding guidelines, Claude Code acts as a safety guardrail.” This wider pool of contributors has increased innovation velocity, one of Rakuten’s key metrics alongside test coverage and “AI-nization ratio.”

The success has inspired even more ambitious projects. Naruse is now building an “ambient agent” that breaks complex tasks into 24 parallel Claude Code sessions, each handling a different aspect of updating Rakuten’s massive monorepo. Done manually, this work would typically take over a month.
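
The ambient agent’s design is not described in detail, but the general fan-out pattern can be sketched. This minimal version assumes the work splits by package directory, dealt round-robin into at most 24 groups. The helper names and package paths are hypothetical, and run_session is a placeholder for whatever actually starts a Claude Code session.

```python
from concurrent.futures import ThreadPoolExecutor
from typing import Callable, List

MAX_SESSIONS = 24  # the number of parallel sessions mentioned for the agent


def shard(paths: List[str], n: int) -> List[List[str]]:
    """Deal paths round-robin into at most n non-empty groups (assumed split)."""
    groups = [paths[i::n] for i in range(n)]
    return [g for g in groups if g]


def fan_out(
    goal: str,
    paths: List[str],
    run_session: Callable[[str, List[str]], str],
    n: int = MAX_SESSIONS,
) -> List[str]:
    """Run one session per group concurrently; results keep group order."""
    groups = shard(paths, n)
    if not groups:
        return []
    with ThreadPoolExecutor(max_workers=len(groups)) as pool:
        return list(pool.map(lambda g: run_session(goal, g), groups))


def fake_session(goal: str, group: List[str]) -> str:
    # Hypothetical stand-in: a real version would launch an agent session.
    return f"{goal}: {len(group)} packages"


if __name__ == "__main__":
    packages = [f"packages/pkg{i}" for i in range(60)]  # made-up layout
    results = fan_out("update", packages, fake_session)
    print(len(results))  # prints 24
```

Threads are enough here because each worker would mostly wait on an external session. Splitting by directory works only when the groups can be changed independently.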

Rakuten and Anthropic: Building the future of AI-powered development

Following successful pilot implementations, Rakuten’s leadership is committed to scaling Claude Code access across its developer organization. The company is expanding its use of Claude Code from quick tasks to complex, multi-hour workflows that will become a routine part of development.

“Claude Code is not just a tool—it’s part of our AI journey,” said Desai. This journey, built on shared values between Rakuten and Anthropic around developing helpful, honest and harmless AI, aims to responsibly transform how software is created and delivered to customers.

Rakuten’s AI-nization offers a blueprint for enterprise transformation. By giving thousands of employees access to AI that can code autonomously and significantly augment engineers’ capabilities, Rakuten is creating an organization where technical barriers no longer limit innovation. Complex technical challenges become manageable, non-engineers can contribute to development and customer features ship in days instead of months.

Claude Code

Anthropic's agentic coding tool. Claude Code understands your codebase, edits files, runs commands, and helps you ship faster.
