Q&A | Claude Managed Agents

Inside Rakuten’s plan to turn every employee into a builder with Claude Managed Agents

Industry: Ecommerce
Company size: Large
Product: Claude Managed Agents, Claude Platform
Location: Asia Pacific

Major releases every two weeks, down from once a quarter

97% reduction in initial critical errors

Claude Managed Agents: Get to production 10x faster

We're launching Claude Managed Agents, a suite of composable APIs for building and deploying cloud-hosted agents at scale.

Rakuten is a global technology company with over 70 businesses spanning e-commerce, travel, fintech, digital content, and communications. As part of its company-wide “AI-nization” strategy, the company first used Claude Code to accelerate software development, then moved on to building AI agents that work alongside employees in every business function. Yusuke Kaji, General Manager of AI for Business at Rakuten, spoke with Anthropic about why the team adopted Claude Managed Agents, what it took to go from experiment to production, and what changes when employees start delegating outcomes, rather than tasks, to agents. The following conversation has been edited for length and clarity.

Your team invested early in building agentic infrastructure from scratch. What changed when you started using Claude Managed Agents?

Yusuke Kaji, Rakuten: When you are at the frontier, you are often solving problems that have no prior art. We had a strong hunch early on that agents would need persistent compute, memory, and storage to move beyond chat-based AI interaction. That turned out to be exactly the right bet. Our engineers invested significant effort into the infrastructure needed to make our agents reliable and scalable. That was the right call at the time, because no one else had done it before.

Now managing the agent execution layer is not our core objective. With Managed Agents now handling scalability and reliability, that same engineering talent can be redirected toward what actually differentiates us: the agentic experience itself, and the safe, governed integration of agents with corporate systems. We see value in accomplishing things in a week rather than a year. The world will not wait for us.

Rakuten’s company-wide AI strategy accelerated with Claude Code. What made agents across the whole company the next step?

Kaji: From day one, we clearly saw the potential of Claude Code as a new way to work beyond engineering. We understand that technical innovation starts with a small group of users and then quickly scales to change the world. We see the agent as the next wave of that pattern.

With Managed Agents, our power users become like Galileo, contributing across domains far beyond a single specialty or discipline. We deploy each specialist agent within a week, managing long-running tasks across engineering, product, sales, marketing, and finance, generating apps, proposal decks, and spreadsheets in sandboxed environments. As agents become more capable, Managed Agents lets us scale safely without building agentic infrastructure ourselves, so we can focus entirely on democratizing innovation across the company.

In practice, we integrate agents with Slack, Microsoft Teams, and our own Kanban-style task system, where users create and assign tasks to agents. The workspace and artifacts are shared with colleagues. Managed Agents’ support for multiple environments lets us create separate workspaces for each of these use cases.

We learned we can get things done anywhere, particularly from our mobile devices. Information density tends to be sparse in written communication. By natively supporting mobile, we use voice to communicate with agents, capturing more detail about the problem we want to solve while assigning tasks on the go. We see this as especially encouraging because we have Rakuten Mobile as a mobile communications business. We democratized the telecom industry, and now, using this mobile network, we can democratize innovation with AI agents.
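
The setup Kaji describes, with several entry points feeding separate shared workspaces, might look roughly like the sketch below. It is a minimal illustration, not Rakuten’s implementation or the Managed Agents API: `Task`, `Workspace`, `Router`, and the choice to key workspaces by a `use_case` field are all hypothetical.

```python
from dataclasses import dataclass, field

# The three entry points named in the interview; the labels are assumptions.
SOURCES = {"slack", "teams", "kanban"}


@dataclass
class Task:
    """Hypothetical task record, normalized from any entry point."""
    source: str
    use_case: str
    objective: str


@dataclass
class Workspace:
    """Hypothetical stand-in for one isolated environment."""
    name: str
    queue: list = field(default_factory=list)


class Router:
    """Hypothetical router: one workspace per use case (an assumption)."""

    def __init__(self):
        self.workspaces = {}

    def submit(self, task):
        if task.source not in SOURCES:
            raise ValueError(f"unknown source: {task.source}")
        # Create the workspace on first use, then reuse it.
        ws = self.workspaces.setdefault(task.use_case, Workspace(task.use_case))
        ws.queue.append(task)
        return ws


router = Router()
router.submit(Task("slack", "sales", "Draft a proposal deck"))
router.submit(Task("kanban", "sales", "Update the pricing spreadsheet"))
router.submit(Task("teams", "finance", "Summarize monthly spend"))

print({name: len(ws.queue) for name, ws in router.workspaces.items()})
# {'sales': 2, 'finance': 1}
```

Normalizing tasks at the edge means a new channel, such as transcribed voice input, would only need its own adapter and source label.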

Walk us through how the task system works in practice. What does a typical workflow look like?

Kaji: In one of our products, we collect user feedback through an agent. The agent chats with users to understand their needs and pain points, then creates tickets. Another agent or our human colleagues triage the tickets. If we decide to take it, we work with agents to finalize the PRD, wireframe, or prototype. We run the iteration quickly until we meet our success criteria.
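
The triage-then-iterate loop Kaji outlines can be sketched as follows. This is only an illustration under assumptions: the `Ticket` fields, the status names, the iteration cap, and the stub callbacks standing in for agents or humans are all hypothetical.

```python
from dataclasses import dataclass


@dataclass
class Ticket:
    """Hypothetical ticket created by the feedback agent."""
    summary: str
    status: str = "new"
    draft: str = ""
    iterations: int = 0


def process(ticket, triage, revise, meets_criteria, max_iterations=5):
    """Triage a ticket, then revise its draft until the criteria pass.

    max_iterations is an assumed safeguard against endless loops.
    """
    if not triage(ticket):  # decided by an agent or a human
        ticket.status = "rejected"
        return ticket
    while ticket.iterations < max_iterations:
        ticket.draft = revise(ticket)
        ticket.iterations += 1
        if meets_criteria(ticket.draft):
            ticket.status = "done"
            return ticket
    ticket.status = "needs_review"  # cap reached, hand back to a person
    return ticket


# Hypothetical stubs: each revision adds one more required section.
SECTIONS = ["problem", "wireframe", "success metric"]

result = process(
    Ticket("Checkout button is hard to find"),
    triage=lambda t: True,
    revise=lambda t: " | ".join(SECTIONS[: t.iterations + 1]),
    meets_criteria=lambda d: all(s in d for s in SECTIONS),
)
print(result.status, result.iterations)  # done 3
```

Passing `triage` in as a callback reflects the point that either an agent or a colleague can make that decision.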

Our colleagues showcased their leadership skills, managing teams of agents the way a strong leader guides a team. One of our colleagues regularly spawns multiple agents in parallel: one for market research, another for analyzing data, while reviewing outputs generated overnight by long-running agents, sharing concrete feedback in real time, and coordinating the results into a final deck.
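
Running agents in parallel and merging their results is a fan-out/fan-in pattern. A minimal sketch using Python’s `asyncio`, assuming a hypothetical `run_agent` stub in place of any real agent call and a hypothetical `approve` callback for the human review step:

```python
import asyncio


async def run_agent(role, brief):
    """Hypothetical stub: a real version would call a hosted agent."""
    await asyncio.sleep(0.01)  # simulates waiting on remote work
    return f"{role}: notes on {brief}"


async def build_deck(brief, roles, overnight_outputs, approve):
    # Fan out: schedule every agent as a task so they run concurrently.
    tasks = [asyncio.create_task(run_agent(role, brief)) for role in roles]
    # Review step: keep only the overnight outputs the reviewer approves.
    kept = [item for item in overnight_outputs if approve(item)]
    # Fan in: gather returns results in the order the tasks were given.
    fresh = await asyncio.gather(*tasks)
    return [brief, *fresh, *kept]


deck = asyncio.run(
    build_deck(
        "new product launch",
        ["market research", "data analysis"],
        ["competitor scan (final)", "forecast (draft)"],
        approve=lambda item: "(final)" in item,  # hypothetical rule
    )
)
for slide in deck:
    print(slide)
```

Because `asyncio.gather` preserves input order, the deck’s layout stays the same no matter which agent finishes first.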

You’ve called these power users “Galileo”: people who contribute across domains beyond a single specialty. Can you give a specific example?

Kaji: We have a product manager, Shoko Sakamoto, who now operates far beyond her primary role. She uses agents to build FinOps pipelines across multiple public clouds, fetching data from their APIs, building dashboards from scratch to monitor trends, and implementing customized views for various stakeholders. All by herself. She also sets up ambient agents with observability skills to track anomalies in products she manages. The agents notify her when something comes up.

Engineers like Tanapat Ratana made this possible. Leading the Applied AI Group, Tanapat designed an agent that investigates production exceptions, delivers root cause analysis to Slack, and self-improves from feedback. He distributed it across teams so that non-engineers like Shoko can set it up on their own products without depending on the engineering team.

Shoko now scales the products she manages at a speed we have never seen, overseeing major releases every two weeks when it used to take a quarter, while ensuring that growth is financially sustainable. We see her as our “Galileo.”
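
The interview does not say how the FinOps pipelines or ambient agents detect anomalies. As one plausible sketch, the code below merges cost records from several clouds and flags outliers with a trailing-window z-score, a technique chosen here purely for illustration. The function names, record layout, window, threshold, and numbers are all hypothetical.

```python
from collections import defaultdict
from statistics import mean, stdev


def daily_totals(records):
    """Sum (cloud, day, cost) records across clouds, ordered by day."""
    totals = defaultdict(float)
    for _cloud, day, cost in records:
        totals[day] += cost
    return [totals[day] for day in sorted(totals)]


def find_anomalies(series, window=5, threshold=3.0):
    """Return indices far from the trailing mean (assumed z-score rule)."""
    flagged = []
    for i in range(window, len(series)):
        baseline = series[i - window:i]
        mu, sigma = mean(baseline), stdev(baseline)
        # Skip perfectly flat baselines to avoid dividing by zero.
        if sigma > 0 and abs(series[i] - mu) / sigma > threshold:
            flagged.append(i)
    return flagged


# Synthetic data standing in for billing API responses.
costs = {
    "cloud_a": [60, 61, 59, 62, 60, 61, 120],
    "cloud_b": [40, 41, 40, 39, 41, 40, 42],
}
records = [
    (cloud, day, cost)
    for cloud, values in costs.items()
    for day, cost in enumerate(values)
]

totals = daily_totals(records)
alerts = find_anomalies(totals)
print(alerts)  # [6]
```

An ambient agent could run a check like this on a schedule and notify the product manager only when the list is non-empty.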

Some of your agents work for hours at a time. What becomes possible at that timescale, and how does it change what you delegate?

Kaji: Before, we had to break work into well-defined chunks for the agent to execute. Now that an agent can work for hours, we share the objective or end state we want to achieve, and the agent decides what tasks should be done. That’s the biggest change: we delegate goals, not tasks. This allows us to validate more hypotheses without investing as much cost and time.
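
The shift from delegating tasks to delegating goals can be sketched as a loop in which the caller supplies only a test for the end state. In this hypothetical example, a simple dependency lookup stands in for the agent’s planning, and `pursue`, `next_task`, the task names, and the step budget are all assumptions.

```python
def pursue(goal_met, choose, execute, state, max_steps=20):
    """Pick and run tasks until the goal holds (max_steps is an assumed budget)."""
    log = []
    while not goal_met(state):
        if len(log) >= max_steps:
            raise RuntimeError("step budget exhausted before reaching the goal")
        task = choose(state)  # the agent, not the caller, decides what is next
        state = execute(task, state)
        log.append(task)
    return log


# Hypothetical planner knowledge: each task and its prerequisites.
PREREQS = {
    "report": {"analyze"},
    "analyze": {"collect", "clean"},
    "clean": {"collect"},
    "collect": set(),
}


def next_task(done):
    """Return an unfinished task whose prerequisites are all complete."""
    return min(t for t, deps in PREREQS.items() if t not in done and deps <= done)


plan = pursue(
    goal_met=lambda done: "report" in done,  # the only thing the user specifies
    choose=next_task,
    execute=lambda task, done: done | {task},
    state=frozenset(),
)
print(plan)  # ['collect', 'clean', 'analyze', 'report']
```

The task list is now an output of the run rather than an input, which is the change Kaji is pointing to.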

Your agents also use memory to self-improve after each session. What have you observed about quality over time?

Kaji: Our agents with memory remember what went wrong in past sessions and avoid repeating those mistakes. In our pilot, initial critical errors dropped by 97%, with cost and latency down more than 30%, without any loss in output quality. Agents adapt, avoiding mistakes they have already seen.

When agents retain memory at scale, the organization itself learns. Today, institutional knowledge is fragmented across people, documents, and systems. With agent memory, every insight one agent gains becomes available to the entire system. Individual learning becomes organizational learning instantly. That is when we stop thinking about agents as tools that remember and start thinking about Rakuten as an entity that continuously evolves its own intelligence. The new categories of work that open up are not just harder tasks; they are tasks that require the full breadth of what the organization knows.
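
A toy version of that idea, assuming memory is simply a shared record of approaches that failed, might look like this. `SharedMemory`, `run_session`, and the approach names are hypothetical and do not describe how memory works in Managed Agents; the error counts come from the stub and are unrelated to the pilot figures.

```python
from collections import defaultdict


class SharedMemory:
    """Hypothetical store of failed approaches, shared by all agents."""

    def __init__(self):
        self._failures = defaultdict(set)

    def record_failure(self, task_type, approach):
        self._failures[task_type].add(approach)

    def known_failures(self, task_type):
        return self._failures[task_type]


def run_session(memory, task_type, approaches, attempt):
    """Try approaches in order; return (working approach or None, errors)."""
    errors = 0
    for approach in approaches:
        if approach in memory.known_failures(task_type):
            continue  # an earlier session already learned this fails
        if attempt(approach):
            return approach, errors
        memory.record_failure(task_type, approach)
        errors += 1
    return None, errors


def attempt(approach):
    """Hypothetical stub: only one approach succeeds."""
    return approach == "paginated_export"


memory = SharedMemory()
options = ["full_export", "cached_view", "paginated_export"]

first = run_session(memory, "billing", options, attempt)
second = run_session(memory, "billing", options, attempt)  # a different agent
print(first)   # ('paginated_export', 2)
print(second)  # ('paginated_export', 0)
```

Skipping known failures also means fewer attempts per session, one way memory could reduce cost and latency alongside errors.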

What’s the biggest lesson from this journey?

Kaji: Our biggest learning is this hypothesis we validated through our journey: you need to completely transform the way you work to maximize the “marginal returns to intelligence.” AI-nization is tough, but it is a required step to fully realize the potential of agentic systems.

What’s the end state you’re building towards?

Kaji: We do not see AI agents as future colleagues or competitors. They are systems around us. The modern corporation was invented to reduce the cost of coordination. We believe AI agents will do the same for innovation. Our end state is simple: Rakuten becomes an entity that lowers the cost of innovation so we can accelerate our contribution to society.

Case Study: Rakuten

Rakuten uses Claude Code to accelerate software development, achieving 7 hours of autonomous coding and reducing feature delivery time from 24 days to 5 with 99.9% accuracy.
