Ramp, a leading financial operations platform, has built a reputation for development velocity. Almost every other day, it ships new features that help companies control spend and automate manual work.
With Claude Code, Ramp is transforming its software development processes, enabling developers to build applications faster, collaborate more effectively, and deliver greater value to customers.
With Claude Code, Ramp achieved:
- 1+ million lines of AI-suggested code implemented in just 30 days
- 50% weekly active usage across engineering
- Up to 80% reduction in incident investigation time with new internal tooling
Engineering meets AI at Ramp
Ramp helps businesses save time and money through its financial platform, offering spend management features such as merchant-level restrictions, automated approval workflows, and streamlined expense processing. Known for its engineering-first approach, Ramp is now using Claude Code to bring the mindset that drives its customer products to its internal development practices.
Austin Ray, Senior Software Engineer at Ramp, said, “Technology has always been our competitive advantage at Ramp. We’ve built a culture that consistently seeks out and rapidly adopts the most advanced tools available. When we discovered Claude Code, our teams immediately recognized its potential and integrated it into our workflows, continuing the company’s tradition of embracing cutting-edge technology.”
Why Ramp embraced Claude Code
After evaluating multiple AI coding assistants, Ramp’s engineering team found that Claude Code offered unique capabilities that matched its development needs. What began as individual experimentation quickly evolved into a grassroots movement.
“Engineers would try it on their own and have such a transformative experience that they felt compelled to share with their colleagues. That initial experience created enthusiasm that spread further across our organization,” explained Ray.
The rapid spread is backed by compelling metrics: many engineers use Claude Code daily and nearly 50% use it weekly. This high retention rate shows engineers are increasingly adopting and benefiting from Claude Code. The team particularly values Claude Code’s effective tool integration and strong code suggestions, which set it apart from other AI models.
Ramp’s relationship with Anthropic has further accelerated adoption. “Our partnership with the Anthropic team has been exceptional,” explained Ray. “We have direct communication channels where our engineers can flag issues as they arise, and the response has consistently been swift and effective. This level of support has built tremendous trust in both Claude Code and our relationship with Anthropic, making it easier for us to confidently expand our use of the tool.”
A more productive and resilient engineering org
Here’s how Ramp engineers use Claude Code to move even faster:
- Test automation: Ramp has developed extensions that streamline the development-test loop by connecting Claude Code to its testing frameworks through the command-line interface. Like traditional developer tools, Claude Code can be invoked from the terminal and can process standard input/output streams. Ramp engineers pipe data between it and their test runners, building custom abstractions that automate the repetitive cycle of writing code, creating tests, and fixing errors. Claude Code independently analyzes test failures, adjusts the code, and reruns the tests until everything passes, all through familiar interfaces that fit the existing development environment.
- Enhanced documentation: Claude Code automatically generates comprehensive documentation across Ramp’s codebase, giving engineers consistent, contextual information for both current and future development.
- Parallel development workflows: Developers run multiple Claude Code sessions simultaneously on the same codebase, each handling a different task. Because no task has to wait for another to finish, throughput increases significantly.
- AI-powered incident response: Ramp is building specialized incident management tools by connecting Claude Code to its observability stack, including Datadog and Sentry. Through Model Context Protocol (MCP) servers, Claude Code autonomously aggregates logs, error reports, and system metrics when incidents occur, quickly giving engineers a consolidated view of the relevant information. Early observations suggest this integration could reduce initial incident triage time by up to 80%, because on-call engineers can understand complex system issues without manually piecing together data from multiple sources.
- Ticket-to-code automation: Engineers connect project management systems directly to Claude Code, which pulls ticket context, understands requirements, and implements solutions without manual information transfers.
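The test automation loop can be sketched as follows. This is a minimal illustration, not Ramp’s extension: pytest as the test runner, the prompt wording, the retry cap, and all function names are assumptions, and the `claude -p` and `--permission-mode` options should be checked against the installed CLI version.

```python
import subprocess
from typing import Callable


def run_pytest() -> tuple[bool, str]:
    """Run the suite (assumption: pytest) and return (passed, combined log)."""
    result = subprocess.run(["pytest", "-x"], capture_output=True, text=True)
    return result.returncode == 0, result.stdout + result.stderr


def ask_claude_to_fix(failure_log: str) -> None:
    """Pipe the failure log to Claude Code on stdin (assumed flags and prompt)."""
    subprocess.run(
        ["claude", "-p", "Fix the code so these failing tests pass.",
         "--permission-mode", "acceptEdits"],
        input=failure_log, text=True, check=True,
    )


def fix_until_green(
    run_tests: Callable[[], tuple[bool, str]] = run_pytest,
    apply_fix: Callable[[str], None] = ask_claude_to_fix,
    max_attempts: int = 5,  # hypothetical cap so the loop always terminates
) -> bool:
    """Alternate test runs and fixes; return True if the suite ends up passing."""
    for _ in range(max_attempts):
        passed, log = run_tests()
        if passed:
            return True
        apply_fix(log)
    # Check whether the final fix worked.
    return run_tests()[0]
```

Capping the attempts hands stubborn failures back to an engineer instead of looping indefinitely.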
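Parallel sessions on one codebase need a way to avoid overwriting each other’s edits. One possible approach, assumed here rather than confirmed as Ramp’s setup, gives each session its own git worktree. The directory naming, the function names, and the `claude` flags are illustrative assumptions.

```python
import subprocess
from concurrent.futures import ThreadPoolExecutor
from typing import Callable


def create_worktree(name: str) -> str:
    """Create a branch and an isolated checkout for one task (assumed layout)."""
    path = f"../wt-{name}"
    subprocess.run(["git", "worktree", "add", "-b", name, path], check=True)
    return path


def run_claude(path: str, prompt: str) -> str:
    """Run one non-interactive session inside a checkout (assumed flags)."""
    result = subprocess.run(
        ["claude", "-p", prompt, "--permission-mode", "acceptEdits"],
        cwd=path, capture_output=True, text=True, check=True,
    )
    return result.stdout


def run_in_parallel(
    tasks: dict[str, str],
    prepare: Callable[[str], str] = create_worktree,
    session: Callable[[str, str], str] = run_claude,
) -> dict[str, str]:
    """Map each task name to the output of its session."""
    # Prepare checkouts one at a time, then run the slow sessions concurrently.
    paths = {name: prepare(name) for name in tasks}
    with ThreadPoolExecutor(max_workers=max(1, len(tasks))) as pool:
        futures = {
            name: pool.submit(session, paths[name], prompt)
            for name, prompt in tasks.items()
        }
        return {name: future.result() for name, future in futures.items()}
```

Each task ends up on its own branch, so the results can be reviewed and merged independently.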
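For incident response, the core of the aggregation step is merging signals from several sources into one time-ordered view. In this minimal sketch, plain functions stand in for MCP tool calls to systems like Datadog and Sentry; the `Event` fields, the 15-minute window, and the sample events are all hypothetical.

```python
from dataclasses import dataclass
from datetime import datetime, timedelta
from typing import Callable, Iterable


@dataclass(frozen=True, order=True)
class Event:
    """Hypothetical normalized record; sorts by timestamp first."""
    timestamp: datetime
    source: str
    message: str


# Assumption: each source returns its events for a given start and end time.
Fetcher = Callable[[datetime, datetime], Iterable[Event]]


def build_timeline(
    fetchers: list[Fetcher],
    alert_time: datetime,
    window: timedelta = timedelta(minutes=15),  # assumed window on each side
) -> str:
    """Merge events around the alert into one chronological summary."""
    start, end = alert_time - window, alert_time + window
    events = sorted(event for fetch in fetchers for event in fetch(start, end))
    return "\n".join(
        f"{e.timestamp:%H:%M} [{e.source}] {e.message}" for e in events
    )


# Made-up sample data standing in for MCP responses.
def fake_errors(start: datetime, end: datetime) -> list[Event]:
    return [Event(datetime(2025, 1, 1, 9, 3), "errors", "timeout in payments")]


def fake_metrics(start: datetime, end: datetime) -> list[Event]:
    return [Event(datetime(2025, 1, 1, 9, 1), "metrics", "latency rising")]


timeline = build_timeline([fake_errors, fake_metrics], datetime(2025, 1, 1, 9, 5))
print(timeline)
```

A single ordered timeline shows what happened first, which is the context an on-call engineer would otherwise assemble by hand.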
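Ticket-to-code automation depends on turning ticket context into a task Claude Code can act on. A minimal sketch of that handoff, assuming a hypothetical ticket with a title, description, and acceptance criteria (the fields, prompt wording, function names, and `claude` flags are all assumptions):

```python
import subprocess
from dataclasses import dataclass, field


@dataclass
class Ticket:
    """Hypothetical ticket shape; real systems expose different fields."""
    title: str
    description: str
    acceptance_criteria: list[str] = field(default_factory=list)


def ticket_to_prompt(ticket: Ticket) -> str:
    """Flatten the ticket into one prompt so nothing is copied by hand."""
    lines = [f"Implement this ticket: {ticket.title}", ticket.description]
    if ticket.acceptance_criteria:
        lines.append("Acceptance criteria:")
        lines.extend(f"- {item}" for item in ticket.acceptance_criteria)
    return "\n".join(lines)


def implement_ticket(ticket: Ticket) -> None:
    """Hand the prompt to a non-interactive session (assumed flags)."""
    subprocess.run(
        ["claude", "-p", ticket_to_prompt(ticket),
         "--permission-mode", "acceptEdits"],
        check=True,
    )
```

Passing the acceptance criteria along gives the session a concrete definition of done.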
Empowering AI experimentation across teams
Engineers at Ramp have integrated Claude Code deeply into their development practices, processing over one million lines of AI-suggested code monthly, and teams across the organization are adopting it for specialized workflows of their own. “We’re seeing usage across product, design, data teams, and definitely engineering,” said Zack Field, Engineer at Ramp. “The data use cases are particularly interesting, allowing team members to interact with our Snowflake data warehouse using natural language instead of writing complex queries.”
This natural language interface lets non-technical staff in sales, risk, accounting, finance, and recruiting extract insights directly from company data without specialized coding knowledge.
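One common way to build such an interface is to have a model translate the question and schema into SQL, then run that SQL with read-only access. The sketch below is not Ramp’s implementation: SQLite stands in for Snowflake, `translate` is a hypothetical placeholder for the model call, and the `expenses` table and its rows are made up.

```python
import sqlite3
from typing import Callable


def ask(
    conn: sqlite3.Connection,
    question: str,
    translate: Callable[[str, str], str],  # hypothetical: (question, schema) -> SQL
) -> list[tuple]:
    """Translate a question to SQL and run it with writes disabled."""
    rows = conn.execute("SELECT sql FROM sqlite_master WHERE type = 'table'")
    schema = "\n".join(row[0] for row in rows)
    sql = translate(question, schema)
    # Reject data changes from generated SQL.
    conn.execute("PRAGMA query_only = ON")
    return conn.execute(sql).fetchall()


# Made-up sample data (SQLite is a stand-in for the warehouse).
conn = sqlite3.connect(":memory:")
conn.execute("CREATE TABLE expenses (team TEXT, amount INTEGER)")
conn.executemany(
    "INSERT INTO expenses VALUES (?, ?)",
    [("sales", 120), ("sales", 80), ("risk", 50)],
)
conn.commit()


def fake_translate(question: str, schema: str) -> str:
    """Canned answer standing in for the model."""
    return "SELECT team, SUM(amount) FROM expenses GROUP BY team ORDER BY team"


totals = ask(conn, "How much did each team spend?", fake_translate)
print(totals)  # [('risk', 50), ('sales', 200)]
```

In a real warehouse, a read-only role would typically serve the purpose of the `query_only` setting.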
How AI fits into Ramp’s long-term view
Beyond helping engineers work faster, Ramp is focused on making its AI tools more effective through organization-wide process changes. This approach creates a virtuous cycle in which engineers and AI systems improve together, generating compounding benefits over time.
Ramp is excited about the future of building and how software engineering will evolve as AI capabilities advance. Already, Claude Code helps engineers make the most of their skills and focus on work that matters: building and shipping products that save time and money. Ramp sees a future where engineers focus increasingly on high-level architecture, innovation, and customer-centric problem solving, while AI handles more implementation details. By pioneering these workflows today, Ramp is positioning itself at the forefront of AI-powered development, creating new possibilities that benefit both its team and its customers.

