Q&A | Ramp

Office Hours: Building for the model that doesn’t exist yet

Office Hours with Boris Cherny

The best engineering teams are rethinking how they work with AI. Boris Cherny talks with technical leaders to uncover what’s changing for their teams, from how they’re building with Claude Code to organization design and the shifting workflows that come with it.

At Ramp, more agent sessions are now kicked off by automations than by humans. Boris Cherny sat down with CTO Rahul Sengottuvelu and Staff Software Engineer Austin Ray to talk about treating agents like coworkers, loops versus dynamic workflows, and why they refuse to build for the model that exists today.

Read the full transcript:

Rahul Sengottuvelu, Chief Technology Officer, Ramp: One of the first things I tried when I got my hands on Fable was I wanted to find a use case in Ramp that we can empirically verify. So it must be a large piece of code that I haven’t read, that Fable wrote. It must be in a non-product place. So something in CI. So this is for us in our testing suite. And I wanted to empirically verify it. To be able to produce a lot of data and check if the code is acting like it should. It’s been working really well. We’re running it for a few weeks in shadow, and it’s been consistently faster than what our current implementation is. But I threw the deep critical problems in our codebase. So we have this large monolithic Python code base, and I told Fable to fix all our import cycles. I also told it to make our app lazy. So the app boots up, and it’s an enormous amount of Python modules, and Fable made a lot of progress in both of these. A lot of this code was merged. Really understanding what the boundary of where these models break is very important, because those are the problems that we would want our people to try when the next Fable comes out or the next release comes up.
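Running code “in shadow,” as Rahul describes, usually means the trusted version keeps serving results while the new one runs on the same inputs for comparison only. A minimal sketch, assuming both versions are pure functions with comparable outputs; every name here is hypothetical, and this is not Ramp’s CI code.

```python
import time
from dataclasses import dataclass
from statistics import median


@dataclass
class ShadowReport:
    mismatches: list      # inputs where the candidate disagreed or crashed
    current_p50: float    # median seconds per call
    candidate_p50: float


def timed(fn, arg):
    """Return fn(arg) and the elapsed wall-clock seconds."""
    start = time.perf_counter()
    result = fn(arg)
    return result, time.perf_counter() - start


def shadow_run(current, candidate, inputs):
    """Serve results from `current`; run `candidate` only to compare."""
    served, mismatches, current_times, candidate_times = [], [], [], []
    for item in inputs:
        expected, elapsed = timed(current, item)
        served.append(expected)
        current_times.append(elapsed)
        try:
            actual, elapsed = timed(candidate, item)
        except Exception:
            # A crash in shadow is recorded, never propagated to callers.
            mismatches.append(item)
            continue
        candidate_times.append(elapsed)
        if actual != expected:
            mismatches.append(item)
    candidate_p50 = median(candidate_times) if candidate_times else float("nan")
    return served, ShadowReport(mismatches, median(current_times), candidate_p50)


# Hypothetical pair: two ways to deduplicate and order test names.
def current_impl(names):
    unique = []
    for name in names:
        if name not in unique:
            unique.append(name)
    return sorted(unique)


def candidate_impl(names):
    return sorted(set(names))


served, report = shadow_run(current_impl, candidate_impl, [["b", "a", "b"], ["c"]])
print(served, report.mismatches)  # [['a', 'b'], ['c']] []
```

Because only the trusted output is served, unread model-written code can be judged by its mismatch count and timing rather than by line-by-line review.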

Boris Cherny, Creator of Claude Code, Anthropic: I have these tests that I give every model when they come out. And no model ever was able to do all of these things. But this is the first model that just did all the things. And when Fable struggled, I just used a dynamic workflow, you guys have used it. This is where Claude has a bunch of subagents that it orchestrates, and using algebra in the sandbox. But essentially it’s a new form of test time compute. And so you just tell Claude: use a workflow and Fable does it. Just yesterday, it actually reduced our CI time from, I think, 18 minute P50 to 6 minute P50. And just optimization after optimization after optimization. And they just kept profiling it. The code landed, then it waited a day and used a routine to schedule itself to run a day later to get that real production data. And then it just repeated this for days on end until it landed all these wins. And then it showed me a chart when it was done.
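The land, wait, measure cycle Boris describes can be sketched as a loop over the P50 (median) duration. The callbacks, change names, and numbers below are hypothetical; `collect_durations` stands in for the next-day check on production data.

```python
from statistics import median


def optimize_ci(baseline, changes, land, collect_durations):
    """Land each change and record the measured P50."""
    history = [("baseline", median(baseline))]
    for name in changes:
        land(name)
        # Hypothetical hook: in practice this would run a day later.
        p50 = median(collect_durations())
        history.append((name, p50))
    return history


# Invented effects, in minutes, for three made-up changes.
effects = {"cache_deps": -4.0, "bigger_shards": 1.0, "skip_unaffected": -3.0}
landed = []


def simulated_durations():
    center = 10.0 + sum(effects[name] for name in landed)
    return [center - 1.0, center, center + 5.0]  # one slow outlier per sample


history = optimize_ci(
    [9.0, 10.0, 15.0], effects, landed.append, simulated_durations
)
print(history)  # [('baseline', 10.0), ('cache_deps', 6.0), ('bigger_shards', 7.0), ('skip_unaffected', 4.0)]
```

The median is a reasonable yardstick here because a few very slow runs barely move it, whereas they would drag a mean upward.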

Austin Ray, Staff Software Engineer, Ramp: Rahul loves that. He’s a huge CI time minimization advocate.

Rahul: It’s all I think about.

Austin: I just have a follow-up question for you. So when you’re doing these dynamic workflows, I would have to expect that you’ve already built up the familiarity with Fable as a main agent? Like a foreground agent, right? Because there’s a lot of learning from what the 40 or 100 different agents are doing in the background that maybe you’re not seeing, but you do have to have comfort by that point, because that’s a big workload.

Boris: The agents have work translation, they might not, they’re executed, you know, in parallel or serial. You might add more rounds of adversarial verification or whatever it feels this task needs. So yeah, I just trust it. Essentially my mental model for dynamic workflows is the test time compute. It goes from low to medium, to high, to extra high, to max. And essentially the way to think about this is ‘This is the maximum amount of thinking the model can use.’ It won’t always use it, but it’s the maximum.

Austin: That’s why you have it on the thinking dial at the very end, right?

Boris: Exactly. And for me, dynamic workflows are just the next level. It’s another form of test time compute. It’s new.

Austin: How do you think about loops versus dynamic workflows for achieving some sort of long-horizon thing?

Boris: So loops are repetitive work. And dynamic workflows are dynamic work. You don’t exactly know what the steps are ahead of time. I use a loop, for example, for babysitting my pull requests, to fix the CI, and rebase them automatically. But then I use dynamic workflows for things like system optimization, where you don’t necessarily know what the next optimization is.
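The distinction comes down to when the steps get chosen. A toy sketch, not how Claude Code implements either feature: the planner, the worker, and the task names are hypothetical stand-ins for a model and its subagents.

```python
from concurrent.futures import ThreadPoolExecutor


def run_loop(items, steps):
    """Repetitive work: the same fixed steps for every item."""
    return [step(item) for item in items for step in steps]


def run_dynamic(plan, work, max_rounds=10):
    """Dynamic work: each round's tasks depend on the results so far."""
    results = []
    with ThreadPoolExecutor() as pool:
        for _ in range(max_rounds):  # a ceiling, not a quota
            tasks = plan(results)
            if not tasks:
                break
            results.extend(pool.map(work, tasks))  # fan out, keep task order
    return results


# Hypothetical findings: finishing one task reveals which tasks come next.
FOLLOW_UPS = {
    "profile": ["slow_imports", "slow_fixtures"],
    "slow_imports": ["lazy_load"],
}


def planner(results):
    if not results:
        return ["profile"]
    done = set(results)
    return [t for r in results for t in FOLLOW_UPS.get(r, []) if t not in done]


loop_log = run_loop(["pr-a", "pr-b"], [lambda p: f"fix CI {p}", lambda p: f"rebase {p}"])
dynamic_log = run_dynamic(planner, lambda task: task)  # worker echoes the task name
print(loop_log)     # ['fix CI pr-a', 'rebase pr-a', 'fix CI pr-b', 'rebase pr-b']
print(dynamic_log)  # ['profile', 'slow_imports', 'slow_fixtures', 'lazy_load']
```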

Austin: It’s a total mental model shift. It does feel like using Claude Code for the first time, where you have to start relinquishing a lot of the software engineering workflow, including running commands, to this agent, right?

Boris: I feel like, if you have a bunch of engineers doing work, loops are slicing a horizontal off of it. If there’s one task every engineer does every day, you can maybe take that and put it in a loop or in a routine. And this is something like a code review, babysitting a PR, addressing feedback. We just have dozens of these. I have one, for example, for deleting dead code. This is a routine that runs every day. And then on the flip side, you can do this vertical slice. And for us this is Claude Tag. An example of that is I’ll have Tag ship an experiment. It’ll make the experiment, it’ll land the PR, and then it’ll set a reminder for itself, using a routine to monitor and check in the next day, it’ll make sure that the exposures are balanced. It’ll crank up the exposure, make sure the experiment’s running, and maybe a couple weeks later, it’ll be like, all right, I’m going to ship this variant and it puts up another PR for that. And I wasn’t in the loop at all. At the beginning I asked Claude to do this. I stamped the pull request, but the rest was just Claude. Okay, I want to detour a little bit. I want to hear about your coding setups.
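For the experiment check-in Boris mentions, one common way to test that exposures are balanced is a sample ratio mismatch check. The transcript doesn’t say which method Claude Tag uses, so this sketch assumes a two-arm split and a normal approximation; the thresholds and action names are hypothetical.

```python
from math import erfc, sqrt


def srm_p_value(control, treatment, control_share=0.5):
    """Two-sided p-value that the observed split matches the intended one."""
    total = control + treatment
    std = sqrt(total * control_share * (1 - control_share))
    z = (control - total * control_share) / std
    return erfc(abs(z) / sqrt(2))


def next_action(control, treatment, exposure, days_running):
    """Decide what a daily check-in does. All thresholds are assumptions."""
    if srm_p_value(control, treatment) < 0.001:
        return "hold_and_investigate"  # assignment looks broken
    if exposure < 1.0:
        return "increase_exposure"
    if days_running < 14:
        return "check_again_tomorrow"
    return "pick_variant_and_open_pr"


print(next_action(5020, 4980, exposure=0.1, days_running=1))  # increase_exposure
print(next_action(5500, 4500, exposure=0.1, days_running=1))  # hold_and_investigate
```

The balance check comes first because results from a skewed split can’t be trusted, however long the experiment runs.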

“We’ve tried to build for what comes three to six months down the line, because when you’re building for what’s available today, it might already be too late by the time you ship.”
Rahul Sengottuvelu, Chief Technology Officer, Ramp

Austin: So iTerm2, pretty vanilla. No IDE these days. And as many panes as my monitors can handle. Pretty barebones Claude Code setups, so not a lot of plugins or skills or MCPs, pretty simple CLAUDE.md, inspired by your Twitter posts for the vanilla setup. I think it’s the best way to learn the models. And then a good amount of subagent use, adversarial review.

Rahul: Yeah, mine’s gotten increasingly background heavy, and most of my sessions are information gathering. It’s like, why is the memory spiking on the service? Or how can we get this project done faster? And it’s a great way to fan out a lot of sessions and gather a lot of context. When I do things local with Claude Code, it’s usually more hands on programming, closer debugging, or I need more services or context on my computer.

Boris: Has that changed a lot over time? Do you start with an Austin setup of just terminal, terminal, terminal, terminal? And then you move to this?

Rahul: We have so many services, a lot going on: databases and message queues and Reddits and all that. And so having multiple instances of local dev running can become a constraint very quickly. Especially with the latest models, I think they require much less hand-holding. And sometimes you just gotta let them cook, get out of the way. And so I found myself carrying my laptop with the lid open a little bit too much. And so then we decided to move.

Boris: That’s funny. I know exactly what you mean.

Austin: Yeah, make sure Caffeinate is running, right?

Rahul: So we’ve implemented agents at pretty much every part of our business, but especially in the engineering lifecycle. So if you take the process of building and shipping software, everything from coming up with ideas, figuring out where the bugs are, getting notified when there’s problems in our logs and our systems, to writing the code, to reviewing it. And sometimes after they’re deployed, looking for how they’re doing in production and seeing if they’re doing the thing you want. We’ve tried to build systems along this whole stack. We’ve also thought about it from the lens of security, trying to find bugs and other issues.

Boris: Okay, so now you’re at the point where you’re using the model everywhere throughout the whole lifecycle. How did you get there? What was the first place where you started using Claude Code? And then how did agents expand out of that?

Rahul: We slowly realized, clearly this thing’s going to continue to improve and maybe we shouldn’t build for 2.7, maybe we should build for whatever is coming next, or the model after that. And over time as we built these harnesses, we’ve learned to step back and just wait it out. Because a lot of time we end up removing this scaffolding over and over again, because the model has just outgrown the harness. At any given point, when there’s a shortcoming with the harness or the model, we’ve tried and we’re not perfect, we also need to make the product work today because otherwise we won’t have a business, but we’ve tried our best to go the other direction and give the model more tools, more context, more agency with the goal of almost being able to treat our agents like a coworker. So, hey, can you go figure this out? There seems to be some sort of exception that’s popping up. Or maybe this customer is complaining of a certain issue. And we want the models to be able to access the right systems, the right level of access, and produce the right amount of right code. And so just wanting that simple goal allows us to figure out what we need to do to give the model enough access to do these things.

Austin: I think it’s a velocity bet in a lot of ways. Right? Because you’re basically saying, I think the stuff we would put in place to make this work now really well is going to become technical debt really quickly. And that’s going to slow us down. If we aim a little further in the future or sometimes a lot further in the future, we’ll actually make it further with the resources we have.

Boris: I have so many questions. But maybe one direction we can take is, how do you make sure they have the right guardrails? They can access this data, but not this data, or how do you make sure the cost is under control? How do you make sure the code quality is good? And how have you guys thought about this as you scale up the systems?

Rahul: We’ve also, at various levels on the stack, tried to implement safeguards. We also studied the trace a lot. One of the things that I think we’ve tried to focus more on is studying individual traces and less on aggregate level benchmarks. Benchmarks do give us a lot of information cross model, but a lot of the time there’s usually a correct trace. It’s like, what is the command the model should have run in this scenario, and why did it not get there? Is this a context issue? Maybe it does not have access to the right tool? And just following these simple traces for workflows that should work allows us to get there in the right way. We’ve implemented a lot of layers of defense, and we’ll continue to do that. How many layers we have also allows us to move faster and give it more agency and more access. And so again, at every part of the stack, we’ve done everything we can to give the model what it needs, but nothing more.
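Rahul’s “correct trace” idea can be made concrete by checking an actual trace against the steps the agent should have taken. A minimal sketch, assuming a trace is just an ordered list of tool names; the tool names and the two-way diagnosis are hypothetical simplifications.

```python
def first_missed_step(expected, actual):
    """Return the first expected step not taken in order, or None.

    Extra steps in `actual` are allowed: `in` consumes the iterator, so this
    checks that `expected` is a subsequence of `actual`.
    """
    remaining = iter(actual)
    for step in expected:
        if step not in remaining:
            return step
    return None


def diagnose(expected, actual, available_tools):
    """Map the first missed step to a likely cause (a rough heuristic)."""
    missed = first_missed_step(expected, actual)
    if missed is None:
        return "matches the correct trace"
    if missed not in available_tools:
        return f"missing tool: {missed}"
    return f"likely context issue: {missed}"


# Hypothetical tool names for a bug-fix workflow.
correct = ["fetch_error", "query_logs", "read_code", "open_pr"]
observed = ["fetch_error", "read_code", "open_pr"]
print(diagnose(correct, observed, {"fetch_error", "read_code", "open_pr"}))
# missing tool: query_logs
```

An aggregate score would only record a failure; the first missed step points at a specific fix, either granting a tool or improving the prompt.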

Boris: So essentially, you go to BigQuery or Datadog or whatever. And you give it a read-only service key. This is essentially how you think about it?

Rahul: That’s right. Yeah, exactly. I just want to be able to talk to my agent like I talk to my coworker. And so we’re almost focusing on the default experience, the iPhone experience. Where you open it up, there’s a text box. You just say what you need to get done, not how to do it. The prompts must be declarative. We don’t want people to instruct the agent to do it in a certain way. We just want people to say, implement this feature, or fix this bug, or help this person out. And over time, especially when you focus on the correct trace. So what must the agent do? It must first query the source and then it must query these other sources and read the code in these repos. Just by focusing on what the correct trace in your head is, you can then shape the agent trace purely through prompts and tools and skills to get there. And thankfully we’re also on this exponential increase in model capabilities. So maybe if it’s not working right now, you just got to trust that it will get there. With that belief alone, just ship it and wait.

Austin: And the one thing I’ll add is good old-fashioned hard controls on top of that. Like you said, principle-of-least-privilege stuff: the basics of not even giving it the opportunity to do certain things.
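A hard control of the kind Austin means lives outside the prompt, so the model can’t talk its way past it. A minimal deny-by-default sketch; the class, tool names, and grants are hypothetical rather than Ramp’s design.

```python
class ToolGate:
    """Expose and execute only the tools that were explicitly granted."""

    def __init__(self, tools, grants):
        self._tools = dict(tools)
        self._grants = frozenset(grants)

    def visible(self):
        # The agent is never told about tools it may not call.
        return sorted(name for name in self._tools if name in self._grants)

    def call(self, name, *args):
        # Checked again at call time, in case the agent guesses a name.
        if name not in self._grants or name not in self._tools:
            raise PermissionError(f"not granted: {name}")
        return self._tools[name](*args)


# Hypothetical tools standing in for real service clients.
tools = {
    "warehouse.read": lambda query: f"rows for {query}",
    "warehouse.write": lambda query: f"executed {query}",
}
gate = ToolGate(tools, grants={"warehouse.read"})
print(gate.visible())  # ['warehouse.read']
```

A gate like this is one layer among several. A read-only service key still matters, because the backing system then rejects writes even if the gate has a bug.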

Boris: And how do you think about enforcing it? Is it the security team’s job to do this, or are you federating out the design of these sorts of systems? How do you think about that?

Rahul: The really exciting part about this is the infrastructure has been built by the security team, and the security team is very closely related to this. So they helped us set up the network access policies. They helped us get the keys. And they’re also regular users of these agents.

Boris: How do you think about cost controls? How do you think about code quality? What else do you think about as you scale it?

Rahul: We’re continuing to look for cases where, again, we can guarantee we know for sure the worst thing that could happen if, for example, this code has a bug or something like that, the effects are extremely constrained and we do have an upside and we’re finding more problems like that. And we’re trying to use this hammer for that. We’re also expecting a massive increase in the amount of productivity, especially with the next few models coming. And so we’re readying our verification loops, especially with CI and CD.

Austin: I think also changing what our reviewers look for over time because as the models get smarter, they stop making certain classes of mistakes. And so it’s not worth spending your reviewer tokens on that anymore, right?

Rahul: Yeah. We’ve invested in our own code review bot as well, which is also built on Inspect, our background agents API. We pull from some memories of things that we especially want to look for. We have certain teams that write their own skill files that look for certain things so that they can codify the knowledge that they have built up over the years into these files that allow people to move a little bit faster.
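One plausible shape for team-owned review checks is to match them against the files a PR touches and drop the ones newer models no longer need. The transcript doesn’t describe Ramp’s skill file format, so the fields, paths, and rules in this sketch are all hypothetical.

```python
from dataclasses import dataclass
from fnmatch import fnmatchcase


@dataclass(frozen=True)
class ReviewCheck:
    team: str
    pattern: str           # shell-style glob; "*" also matches "/"
    instruction: str
    retired: bool = False  # set once models stop making this mistake


def select_checks(changed_files, checks):
    """Return active checks whose pattern matches at least one changed file."""
    return [
        check
        for check in checks
        if not check.retired
        and any(fnmatchcase(path, check.pattern) for path in changed_files)
    ]


def review_prompt(changed_files, checks):
    lines = ["Review this pull request."]
    for check in select_checks(changed_files, checks):
        lines.append(f"- [{check.team}] {check.instruction}")
    return "\n".join(lines)


# Invented examples of codified team knowledge.
CHECKS = [
    ReviewCheck("payments", "services/payments/*", "Flag money stored as floats."),
    ReviewCheck("data", "*/migrations/*", "Flag migrations that lock large tables."),
    ReviewCheck("platform", "*.py", "Flag unused imports.", retired=True),
]
print(review_prompt(["db/migrations/add_index.py"], CHECKS))
```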

Boris: It sounds like it’s not just Austin and Rahul going in and breaking down every bottleneck. Although I’m sure you’re doing a lot of this, how do you create a culture where engineers feel empowered and have the visibility and the tools, whatever you need, to find the bottleneck and to break it down?

Austin: It’s just Ramp, right? Yeah.

Rahul: I think a lot of it is the culture that the company has built: a culture of experimentation, a culture of building something that maybe didn’t pan out, and that’s okay. We’ve tried something. You move quickly. I think one of the things that has been helpful is, because we’ve had free access to all the tools, to all our engineers, we don’t really like to impose a certain token budget or a tool budget, or tell people that they should use this thing or that thing. And in general, it becomes a lot easier to speak the same language.

Boris: It sounds like you guys just built a huge number of these background agents, various APIs and systems internally. So you mentioned Project Glass, you mentioned Inspect, walk me through these. What are these tools? How do you use them? How are they built?

Austin: Yeah. So Glass is the home base for our non-technical folks. It’s where they interact with the coding agent on a daily basis. And it’s been our belief since the beginning that everybody should have access to this power. And this velocity increases. But you got to meet people where they are. They don’t want to be looking at code. All the technical detail is not going to help them go faster. And some things need to be set up ahead of time.

Rahul: Yeah. Inspect, at this point, is basically a digital coworker. We’ve tried to give Inspect all the tools that a Ramp builder, so a product engineer or design person, would have. So this includes access to GitHub, and Linear, and Slack, and Datadog, and Sentry, and various other tools. And at this point you can ask Inspect to solve a support ticket, or fix a GitHub issue, or look at a Sentry error, or Linear ticket or Zendesk ticket, whatever it may be. It runs on Modal in the background.

Austin: You access it via web. Yeah. And a lot of people kick off stuff from Slack. So if you’re in a conversation with someone about something and you @Inspect, can you go handle this or can you put up a PR to fix this or investigate this? And that actually ended up being the main way that adoption was spread, because you would hop into someone else’s thread and @Inspect. Can you help them with this? And they’d see it and go, oh, you can just do that? Great.

Rahul: Yeah. And every PR now comes with its own VM and it’s running for a little while so people can take over sessions, collaborate, it’s all link based. It’s all multiplayer. It just works out of the box. And again we’ve tried to focus on the correct trace, like, what should this agent have done? And try to shape it that way, so that it can do a lot. At any given point, sometimes people feel the urge to move back to local dev. We haven’t fully finished this project, but we’ve tried to give Inspect that additional tool, that additional repo or dependency that allows people to stay a little bit further in the background.

“We don’t really like to impose a certain token budget or a tool budget, or tell people that they should use this thing or that thing.”
Rahul Sengottuvelu, Chief Technology Officer, Ramp

Austin: I also do want to mention On-call Assistant, which has always run on Claude Code. And that’s another instance of just taking what works really well locally, proving it out locally, building up the skills and MCPs and prompts that make, essentially, an AI SRE run really well on incidents to root cause them and put up PRs of fixes and then just packaging that and having it run in a container with safeguards and guardrails. So On-call Assistant runs on every incident that gets assigned to our engineers. So that includes customer support tickets that require an engineer, but also includes system-level incidents. We’re working on it. And then it comes back in with a really solid root cause analysis in the Slack channel that we have for every incident. And then the incident responders interact with it. And we’ve had that running since late February or March. The stuff you can build on the primitives on this sort of Unix philosophy, Claude Code executable, it’s just wild.
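The Unix-style composition Austin points to amounts to treating the `claude` executable as one stage in a pipeline. A rough sketch, not On-call Assistant itself: the incident fields and `post_to_channel` are hypothetical, and the CLI flags and the `result` field in the JSON output are assumptions to check against the installed Claude Code version.

```python
import json
import subprocess


def build_command(incident):
    """Build a non-interactive invocation (flags assumed; verify locally)."""
    prompt = (
        f"Incident: {incident['title']}\n"
        f"Details: {incident['details']}\n"
        "Find the root cause and summarize the evidence."
    )
    return [
        "claude", "-p", prompt,
        "--output-format", "json",
        "--allowedTools", "Read,Grep,Glob",  # pre-approve read-only tools
    ]


def triage(incident, post_to_channel, run=subprocess.run):
    """Run the agent once and post its analysis to the incident channel."""
    proc = run(
        build_command(incident),
        capture_output=True, text=True, check=True, timeout=900,
    )
    analysis = json.loads(proc.stdout)["result"]  # assumed field name
    post_to_channel(incident["channel"], analysis)  # hypothetical chat hook
    return analysis


# A stubbed runner keeps the demo offline.
def fake_run(cmd, **kwargs):
    payload = json.dumps({"result": "stub analysis"})
    return subprocess.CompletedProcess(cmd, 0, stdout=payload, stderr="")


posts = []
incident = {"title": "Demo", "details": "Errors after deploy", "channel": "#inc-demo"}
triage(incident, lambda channel, text: posts.append((channel, text)), run=fake_run)
print(posts)  # [('#inc-demo', 'stub analysis')]
```

Tool flags alone are not a sandbox; the container and its credentials would carry the stronger guardrails.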

Boris: Yeah. We have a bunch of really similar tools internally. And now Claude Tag, which sounds pretty similar to Inspect in a lot of ways. It’s also multiplayer. It’s also proactive. It’s in Slack. It’s taken over a lot of these special purpose bots. I wonder if you guys are seeing the same thing?

Rahul: Yeah, we’re seeing something similar. So more Inspect sessions are coming from automations than humans at this point. So every time, there is some sort of trigger. Sometimes they’re scheduled at a certain time of the day, sometimes they’re from other external systems. Then a session kicks off and sometimes notifies people in channels or by DM.
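The trigger, session, notify pattern can be sketched as a small dispatcher that treats scheduled ticks and external events the same way. The event types, prompts, and callbacks are hypothetical and do not reflect Inspect’s API.

```python
from dataclasses import dataclass
from typing import Optional


@dataclass(frozen=True)
class Automation:
    trigger: str                  # event type that starts a session
    prompt: str                   # declarative goal, filled from the event
    notify: Optional[str] = None  # channel or DM; None means run silently


def dispatch(event, automations, start_session, send):
    """Start one session per automation that matches the event type."""
    started = []
    for automation in automations:
        if automation.trigger != event["type"]:
            continue
        session_id = start_session(automation.prompt.format(**event))
        started.append(session_id)
        if automation.notify:
            send(automation.notify, f"started {session_id}")
    return started


# Invented automations: one scheduled, one fired by an external system.
AUTOMATIONS = [
    Automation("schedule.daily", "Summarize overnight CI failures."),
    Automation("error.new", "Investigate error {error_id}.", notify="#alerts"),
]
prompts, messages = [], []


def start_session(prompt):
    prompts.append(prompt)
    return f"session-{len(prompts)}"


dispatch({"type": "error.new", "error_id": "demo"}, AUTOMATIONS,
         start_session, lambda target, text: messages.append((target, text)))
print(prompts, messages)
```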

Boris: And I guess for this one also organizationally, culturally, how do you do it? Is it like each of these automations is built by different teams that’s closest to it? Or do you have like a central dev infra or like AI team that is responsible for all of these?

Rahul: It’s been, surprisingly, very decentralized, and we’re very happy about that. There are teams that maintain certain abstractions, the Inspect team, as you mentioned, the Inspect abstraction, which is a bedrock for a lot of these automations. But there’s also competing harnesses. And if you let everybody build what they would like to build, we’re okay with that. And we want that, we want more of it. All we can do is build a great product, so other teams are incentivized to build on top of us. But we’ve tried to keep the culture of not preventing anybody from doing what they want.

Austin: It’s also a mix of desire paths, of people expressing the want for the same sort of thing, or building the same thing separately, and then the platform team going, okay, let’s make a solid thing for this. And vision from the platform team of we’re going to need this when the model gets smarter.

Rahul: So taking a step back, one of the things that we’ve tried to do is not impose limits on how many tokens or dollars each individual spends. We want them to be able to access any level of intelligence without limits. So because of that, we’ve tried to do everything else in our power to make sure that people can step up and get that intelligence where they want. So that includes things like defaults. It’s using batch and flex APIs. It’s using cheaper models for automations when they’re not human controlled. So we always expect to stay on the latest frontier. And so we don’t want features or people to overfit on a certain model’s behavior.
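Managing cost through defaults rather than caps might look like the routing rule below. The tier names, delivery modes, and conditions are hypothetical; they illustrate the idea and are not Ramp’s policy or any provider’s parameters.

```python
from typing import NamedTuple, Optional


class Route(NamedTuple):
    tier: str  # abstract tier, mapped to a concrete model elsewhere
    mode: str  # how quickly the result is needed


def choose_route(human_driven: bool, urgent: bool,
                 requested_tier: Optional[str] = None) -> Route:
    """Pick cheap defaults for unattended work; never block an explicit ask."""
    default_tier = "frontier" if human_driven else "economy"
    # Assumption: work nobody is waiting on can use a slower, cheaper lane.
    mode = "realtime" if human_driven or urgent else "batch"
    return Route(requested_tier or default_tier, mode)


print(choose_route(human_driven=True, urgent=False))
# Route(tier='frontier', mode='realtime')
print(choose_route(human_driven=False, urgent=False))
# Route(tier='economy', mode='batch')
```

Callers name a tier instead of a model, so a new release changes one mapping rather than every feature.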

Austin: And then there’s a good amount of just talking to people too. I think you and I have both done this where we see someone suddenly become a top spender in a certain month, way above what they normally do. And we reach out to them and say, hey, what are you working on? It looks like you’re spending a lot. I’m curious. And if it’s something that you’re not planning on platformizing, but is platformizable, let’s work together, let’s do that, let’s expand the impact. And if it’s a mistake then I’ll help you with that. And then we can work on getting the costs down later if it’s something you do want to platformize.
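Spotting who to reach out to means comparing each person with their own history rather than with a shared budget. A minimal sketch, with the multiplier, the floor, and all spend figures invented for illustration.

```python
from statistics import median


def spenders_to_contact(monthly_spend, factor=3.0, floor=200.0):
    """Flag people whose latest month far exceeds their own usual spend.

    `factor` and `floor` are assumed thresholds; the floor skips spikes too
    small to be worth a conversation.
    """
    flagged = []
    for person, series in monthly_spend.items():
        *history, latest = series
        if not history:
            continue  # no baseline yet
        baseline = median(history)
        if latest >= floor and latest > factor * baseline:
            flagged.append((person, latest, baseline))
    return sorted(flagged, key=lambda row: row[1], reverse=True)


# Hypothetical dollars per month, oldest first.
spend = {
    "spiking": [100, 120, 110, 900],
    "steady_heavy": [800, 850, 900, 950],
    "tiny_spike": [10, 10, 10, 60],
    "new_hire": [500],
}
print(spenders_to_contact(spend))  # [('spiking', 900, 110)]
```

The steady heavy user isn’t flagged, which fits the intent: the list starts a conversation about a change in behavior and enforces nothing.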

Boris: So essentially it’s this culture of experimentation and innovation. It’s letting you just totally automate big swaths of work that used to be manual before. So obviously it works. And so then your job is to support people and optimize the use case after it takes off.

Rahul: Yeah. And so the other way to look at it almost is, if you are in the positive ROI section where you know that every dollar you spend on tokens, you’re actually making more than $1, you actually don’t want to be minimizing costs. We also expect the level of intelligence that Fable has, the cost of that to decrease over time as it has for the last few years. It’s not anything new. And we’d rather have everybody at Ramp be familiar and really good at pushing the frontier and pushing with intelligence, making it sweat on hard problems sooner than later.
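Rahul’s argument can be written out in a few lines. The symbols are introduced here for illustration: s is token spend, V(s) is the value it produces (assumed smooth and measurable in dollars), N(s) is the net gain, and the figures in the last line are hypothetical.

```latex
\begin{aligned}
N(s) &= V(s) - s \\
N'(s) &= V'(s) - 1 > 0 \iff V'(s) > 1 \\
N(s - \Delta) - N(s) &\approx -\bigl(V'(s) - 1\bigr)\,\Delta \\
V'(s) = 1.5,\ \Delta = 1000 &\implies N(s - \Delta) - N(s) \approx -500
\end{aligned}
```

In that example, cutting spend by 1,000 dollars gives up about 1,500 in value, a net loss of about 500. The condition is on the marginal dollar, so the case for spending more ends where V'(s) falls to 1.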

Boris: What is your advice to your peers, to other CTOs that are trying to figure out, what do you do? How do you adopt agents? How do you make your way through this thing that’s happening in the industry?

Rahul: We’ve made a lot of progress in the models today. We have great tools at our disposal. But I think the thing that people don’t pay as much attention to is also the rate of change and how much things are changing over the last few years. And if you pay more attention to that as opposed to the current snapshot, then you begin to see the pattern of rising intelligence and agency, the ability for models to do more things. And I think we’ve tried to build for what comes 3 to 6 months down the line, because sometimes when you’re playing catch up and you’re building for what’s available today, it might already be too late by the time you ship. And so, paying attention to the scaling itself has been very helpful for us.

Boris: All right. So with that, Austin, Rahul, thank you guys so much for taking the time and for hosting us in this beautiful space. Thank you.
