Case study | Claude Platform

Replit democratizes software development with Claude on Google Cloud

Industry: Software
Company size: Small
Product: Claude Platform
Partner: Google
Location: North America

50 million+ users building software in natural language

6+ hours of continuous autonomous development without human intervention

Replit, an agentic software creation platform, uses Claude on Google Cloud’s Agent Platform to help anyone build and deploy software applications without coding experience. Its AI agent, powered by Claude, has grown Replit’s user base to more than 50 million people.

With Claude, Replit:

  • Reached 50 million+ users building applications without coding skills
  • Built Agent 4, an AI agent focused on design, creative flow, and reducing context switching
  • Grew annual recurring revenue from $1M to $240M as the AI-native platform scaled
  • Powered visual testing that runs 3x faster and 10x more cost-effectively than computer-use approaches
  • Launched new agent versions the same day as new Anthropic model releases
  • Created a meta-agent that builds other AI agents and automations from natural-language descriptions

The challenge

The complexity beyond the code

AI made writing code faster for developers. The rest of software development stayed roughly where it was. Setting up environments, configuring deployments, debugging across files, managing infrastructure: for someone with no engineering background, every one of those steps still sat behind a wall. The gap between “I have an idea” and “I have a working application” stayed wide.

Replit’s leadership kept seeing the same pattern: people with business ideas didn’t see themselves as software developers, and didn’t try to learn. “I’m approached by people who didn’t even feel the permission to create software in their life,” said Michele Catasta, President and Head of AI at Replit. “They always had an amazing business idea. Now they’re doing that 0 to 1, complete in Replit. This is changing people’s lives.”

Closing the gap meant building an AI agent that could own an entire development cycle: designing schemas, writing frontend and backend code, testing the result, and fixing its own bugs while a non-technical user described what they wanted in plain English. That required a model with the reasoning depth to hold a complex project in working memory for hours at a time.

The solution

High-IQ reasoning and same-day launches

Replit chose Claude as the underlying model for its agent in 2024 and has stayed with it across multiple generations of Anthropic models. Agent 4 runs on Google Cloud’s Agent Platform, with Sonnet 4.6 handling sustained development work and Opus 4.7 handling sophisticated architectural decisions and complex multi-file refactoring.
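
One way to picture that division of labor is a simple routing rule. This is a minimal sketch, not Replit’s actual logic: the `Task` type, the task kinds, and the three-file threshold are hypothetical, and the model strings are the names used above rather than API identifiers.

```python
from dataclasses import dataclass

# Display names from the text, not API model identifiers.
SUSTAINED_MODEL = "Sonnet 4.6"
DEEP_REASONING_MODEL = "Opus 4.7"

# Assumption: a refactor counts as "complex multi-file" at three or more files.
MULTI_FILE_THRESHOLD = 3


@dataclass(frozen=True)
class Task:
    """Hypothetical description of one unit of agent work."""
    kind: str           # e.g. "feature", "refactor", "architecture"
    files_touched: int


def choose_model(task: Task) -> str:
    """Send architecture and large refactors to Opus, everything else to Sonnet."""
    if task.kind == "architecture":
        return DEEP_REASONING_MODEL
    if task.kind == "refactor" and task.files_touched >= MULTI_FILE_THRESHOLD:
        return DEEP_REASONING_MODEL
    return SUSTAINED_MODEL


print(choose_model(Task("feature", 2)))    # Sonnet 4.6
print(choose_model(Task("refactor", 12)))  # Opus 4.7
```

In this sketch, routine work defaults to one model and only the harder decisions escalate to the other.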

“We need a high IQ level in our agent,” Catasta said. “Models are like the car engine, and we’re building the entire car around it ourselves. To remove the barrier of entry to coding, the power of the model is what makes the difference. We made the choice back when Sonnet 3.5 came out, and since then Anthropic has had the best coding models on the market.”

With Claude as the engine, Agent 4 manages the full development lifecycle. The agent breaks requirements into tasks, designs database schemas and APIs, implements features across the frontend and backend, integrates third-party services, and tests the result. Sessions run for 6+ hours without human input, a 10x improvement over previous agent capabilities. Application development that used to take days now completes in under an hour.
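
The lifecycle steps have a natural order: a schema has to exist before the API that exposes it, and testing comes last. A minimal sketch, assuming the plan is stored as a dependency graph and walked in topological order; the task names, the dependencies, and the `run_plan` helper are hypothetical and do not describe Agent 4’s internals.

```python
from graphlib import TopologicalSorter
from typing import Callable

# Hypothetical plan: each task maps to the tasks that must finish before it.
plan: dict[str, set[str]] = {
    "schema": set(),
    "api": {"schema"},
    "backend": {"api"},
    "frontend": {"api"},
    "integrations": {"backend"},
    "tests": {"frontend", "backend", "integrations"},
}


def run_plan(graph: dict[str, set[str]], execute: Callable[[str], None]) -> list[str]:
    """Run each task after its prerequisites and return the order used."""
    completed = []
    for task in TopologicalSorter(graph).static_order():
        execute(task)  # stand-in for the model call that does the work
        completed.append(task)
    return completed


order = run_plan(plan, lambda task: print(f"running {task}"))
```

An explicit plan like this gives a long session a record of what is done and what remains, and `TopologicalSorter` raises `CycleError` if the requirements were broken into tasks that depend on each other in a loop.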

Claude’s vision capabilities power Agent 4’s self-testing system. Rather than relying on unit tests alone, the agent watches the application run in a browser, clicks through interfaces, validates form submissions, tests API endpoints, and identifies the root cause of any bugs it finds before fixing them. The approach runs 3x faster and 10x more cost-effectively than computer-use models on the same workflow.
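
The observe, diagnose, fix cycle can be sketched as a bounded loop. The three callbacks, the round limit, and the sample bugs below are hypothetical stand-ins for the browser checks and model calls; this is an illustration of the pattern, not Replit’s testing system.

```python
from typing import Callable


def verify_and_repair(
    run_checks: Callable[[], list[str]],
    diagnose: Callable[[str], str],
    apply_fix: Callable[[str], None],
    max_rounds: int = 5,  # assumption: cap the loop so it cannot run forever
) -> bool:
    """Repeat check, diagnose, fix until the checks pass or rounds run out."""
    for _ in range(max_rounds):
        failures = run_checks()
        if not failures:
            return True
        # Several symptoms can share one root cause, so fix each cause once.
        for cause in dict.fromkeys(diagnose(f) for f in failures):
            apply_fix(cause)
    return not run_checks()


# Hypothetical app state: visible symptoms mapped to their root causes.
symptoms = {
    "submit button shows an error page": "missing route",
    "endpoint returns 404": "missing route",
    "form accepts an empty email": "no validation",
}
open_causes = set(symptoms.values())
fixes: list[str] = []


def fix(cause: str) -> None:
    """Record the fix and mark the cause as resolved."""
    fixes.append(cause)
    open_causes.discard(cause)


passed = verify_and_repair(
    run_checks=lambda: [s for s, c in symptoms.items() if c in open_causes],
    diagnose=symptoms.__getitem__,
    apply_fix=fix,
)
print(passed, fixes)  # True ['missing route', 'no validation']
```

Three visible failures lead to two fixes here, which is the benefit of finding the root cause before changing code.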

Behind every Agent 4 session is the broader Agent Platform stack: instant deployment to Cloud Run, Cloud SQL databases provisioned automatically, BigQuery integration for analytics, and global delivery through Google’s CDN. The platform’s security infrastructure lets Agent 4 handle sensitive codebases and credentials for enterprise customers.
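
For a sense of what gets automated, the sketch below builds (but does not run) the `gcloud` commands a developer might otherwise type to create a Cloud SQL instance and attach it to a Cloud Run service. The project, service, region, database version, and machine tier are hypothetical, and the case study does not say how Replit performs this provisioning.

```python
import shlex


def deployment_commands(project: str, service: str, region: str) -> list[list[str]]:
    """Return argv lists for creating a database and deploying a service to Cloud Run."""
    instance = f"{service}-db"  # assumption: one instance per service
    # Cloud SQL connection names take the form project:region:instance.
    connection_name = f"{project}:{region}:{instance}"
    create_db = [
        "gcloud", "sql", "instances", "create", instance,
        f"--project={project}",
        f"--region={region}",
        "--database-version=POSTGRES_15",  # assumed engine and version
        "--tier=db-f1-micro",              # assumed machine tier
    ]
    deploy = [
        "gcloud", "run", "deploy", service,
        f"--project={project}",
        f"--region={region}",
        "--source=.",
        f"--add-cloudsql-instances={connection_name}",
    ]
    return [create_db, deploy]


# Hypothetical names, printed for review rather than executed.
commands = deployment_commands("demo-project", "my-app", "us-central1")
for argv in commands:
    print(shlex.join(argv))
```

The database step comes first because the service is attached to it by connection name.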

The pace of new Anthropic models has shaped Replit’s product cadence. Each new release becomes the foundation for a new version of the agent, often shipped the same day.

“It feels like receiving a shiny toy at Christmas,” Catasta said of early research previews. “The discovery process of finding out what it’s capable of is the most exciting window of time we have before grinding to launch the next version of the agent. The moment Anthropic launched the new model, we launched our new agent the same day. There was an incredible marketing pop.”

For Catasta, what was driving the pop stood out from anything Replit had launched before. “Users experience something that I’ve never seen before in our product,” he said.

The outcome

Software creation at the scale of 50 million users

Replit’s natural-language platform now serves more than 40 million users, a population the previous generation of coding tools never reached. Annual recurring revenue has grown from $240M as the AI-native platform has scaled. “We remove all the complexity that makes the job of a software engineer really hard,” Catasta said. “That barrier has been completely crushed by Replit.”

The user base reaches well beyond traditional developer profiles. Marketing teams build custom analytics dashboards. Sales operations teams create CRM integrations. Some users go further and use Agent 4 to build other agents, describing a workflow in plain English and watching it produce a Slack bot that queries GitHub or a daily digest pulling tasks from Linear.
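
The core of a daily digest like that one might look roughly as follows. This sketch assumes the tasks have already been fetched; the `Item` fields, the sample data, and the due-today-or-overdue rule are hypothetical, and no Linear or Slack API calls are shown.

```python
from collections import defaultdict
from dataclasses import dataclass
from datetime import date


@dataclass(frozen=True)
class Item:
    """Hypothetical task record, not Linear's schema."""
    title: str
    owner: str
    due: date
    done: bool = False


def build_digest(items: list[Item], today: date) -> str:
    """List open items due today or earlier, grouped by owner."""
    by_owner: dict[str, list[Item]] = defaultdict(list)
    for item in items:
        if not item.done and item.due <= today:
            by_owner[item.owner].append(item)

    lines = [f"Digest for {today.isoformat()}"]
    for owner in sorted(by_owner):
        lines.append(f"{owner}:")
        # Oldest due date first, flagging anything already late.
        for item in sorted(by_owner[owner], key=lambda i: i.due):
            flag = " (overdue)" if item.due < today else ""
            lines.append(f"  - {item.title}{flag}")
    return "\n".join(lines)


sample = [
    Item("Update pricing page", "sam", date(2025, 3, 10)),
    Item("Fix signup email", "ana", date(2025, 3, 8)),
    Item("Plan Q2 roadmap", "ana", date(2025, 3, 20)),
]
digest = build_digest(sample, today=date(2025, 3, 10))
print(digest)
```

Keeping the formatting separate from fetching and sending makes the digest easy to test without credentials.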

Teams from Zillow to Duolingo deploy Agent 4 to ship internal tools. “What previously required weeks of developer time now happens in a single afternoon,” said Amjad Masad, CEO and co-founder of Replit. “AllFly rebuilt their entire application in days.”

The reach is global. One developer in India built their first applications entirely from a phone using Agent 4, earned enough to buy a laptop, and now builds enterprise systems on the platform. Another power user generated more than 36,000 lines of production-ready code in a single Agent 4 session, building a business operating system that integrated eight admin systems with eight client portal systems over roughly 400 minutes of autonomous runtime.
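
A rough check puts that session in perspective. Treating the reported figures (more than 36,000 lines, roughly 400 minutes) as exact, and averaging over the whole run, which is a simplification since output was unlikely to be steady:

$$
400\ \text{min} = 6\ \text{h}\ 40\ \text{min}, \qquad \frac{36{,}000\ \text{lines}}{400\ \text{min}} = 90\ \text{lines/min}
$$

That duration is consistent with the 6+ hour autonomous sessions described earlier.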

For many of these users, opening Replit is the first time they’ve built software. “They see the magic for the first time,” Catasta said. “They don’t even feel that they’re writing code anymore. They’re just creating an idea they have in their mind and turning it into an application, or a website.”

For Catasta, the work is personal. “When I was 16, I was focusing on becoming a good open-source developer,” he said. “I love the fact that I’m still working on something I was passionate about as a teenager, and I think this is going to be my life’s mission.”
