Case study | Claude Platform

Reversia translates e-commerce stores across 110+ languages with Claude

Industry: Ecommerce
Company size: Startup
Product: Claude Platform
Location: EMEA

99% translation accuracy

validated by native-speaking translation professionals

2–3 weeks to minutes

to launch a new language on a merchant’s store

Reversia is a Paris-based e-commerce translation platform that runs as a native Shopify app. It translates every piece of a merchant’s store: product descriptions, collections, blog posts, navigation, SEO metadata, and the structured data fields that power modern Shopify storefronts. More than 100 brands use Reversia across 110+ supported languages.

With Claude, Reversia:

  • Achieved 99% translation accuracy, validated by independent native-speaking translators across multiple language pairs
  • Costs an estimated 70–80% less than traditional per-word pricing, enabled by a Claude-powered flat subscription model
  • Reduced the time to launch a new language from 2–3 weeks to minutes
  • Translates content updates within 1 to 3 minutes of a change, with no manual intervention
  • Supports 110+ languages, including regional variants, with no per-language surcharge

The challenge

Machine translation wasn’t built for brand copy

For brands running Shopify stores in multiple countries, localization has been a persistent bottleneck. When Reversia’s co-founder Anatole Rozan looked at what was available, the options weren’t close to what merchants needed.

“The existing translation apps on Shopify had massive gaps,” Rozan said. “The translations themselves were literal and low quality, and most apps capped the number of languages you could add.” Key content types like metafields and metaobjects often went untranslated entirely, and internal linking for SEO was broken or ignored. Merchants knew international expansion was a growth lever, but the tools weren’t keeping up.

Reversia’s first version used a conventional machine translation engine and ran into the same problems: the output was overly literal, and the engine produced significant errors when processing HTML content. Launching a new language still took two to three weeks of manual work: coordinating translations, verifying internal links, and checking that nothing was missed.

The solution

Selecting Claude for contextual understanding

When the team decided to rebuild the translation layer on an LLM, they ran a structured benchmark across several providers, testing each model side by side on real merchant content in multiple language pairs. The criteria included translation quality, contextual understanding, tone consistency, and the ability to handle glossary rules and HTML structure. Claude scored highest on all four.

“It’s overall more expensive than some alternatives, but we haven’t found anything better to this day,” Rozan said. “For a product where translation quality is the entire value proposition, that’s what matters.”
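
Of the benchmark criteria, handling of glossary rules and HTML structure is the one that lends itself to mechanical checks. Reversia’s scoring method is not described here, so the following is only a minimal sketch of what such checks could look like. The function names and sample strings are hypothetical; only the “vestiaire” to “wardrobe” rule comes from Reversia’s own examples.

```python
from html.parser import HTMLParser


class TagCollector(HTMLParser):
    """Hypothetical helper: records an HTML fragment's tags, ignoring its text."""

    def __init__(self):
        super().__init__()
        self.skeleton = []

    def handle_starttag(self, tag, attrs):
        # Keep href so a dropped or altered link counts as a structural change.
        self.skeleton.append(("open", tag, dict(attrs).get("href")))

    def handle_endtag(self, tag):
        self.skeleton.append(("close", tag, None))


def skeleton(html):
    parser = TagCollector()
    parser.feed(html)
    parser.close()
    return parser.skeleton


def structure_preserved(source, translation):
    """True if both fragments contain the same tags in the same order."""
    return skeleton(source) == skeleton(translation)


def glossary_respected(source, translation, forced):
    """True if every forced term found in the source has its target in the output."""
    return all(
        target.lower() in translation.lower()
        for term, target in forced.items()
        if term.lower() in source.lower()
    )


SOURCE = "<p>Notre nouveau <strong>vestiaire</strong></p>"
GOOD = "<p>Our new <strong>wardrobe</strong></p>"
BAD = "<p>Our new cloakroom</p>"  # literal term, and the <strong> tag is lost
FORCED = {"vestiaire": "wardrobe"}

for candidate in (GOOD, BAD):
    print(structure_preserved(SOURCE, candidate),
          glossary_respected(SOURCE, candidate, FORCED))
```

A strict order comparison like this one can flag valid translations in which word order moves inline tags around. Translation quality, context, and tone would still call for human or model judgment.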

Reversia now uses Claude Sonnet 4.6 as its primary translation model, and Claude Haiku 4.5 runs a secondary quality-check pass on all translated content to flag inconsistencies before publication. The team plans to upgrade to Opus 4.7.
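
One way to picture this two-model arrangement is a translate-then-check function. In this minimal sketch, each model is assumed to be a plain callable from prompt to text; the prompts, the “OK” reply convention, and all names are hypothetical rather than Reversia’s implementation.

```python
from dataclasses import dataclass
from typing import Callable

# Assumption: a model is any callable that maps a prompt to a text reply.
Model = Callable[[str], str]


@dataclass
class Result:
    translation: str
    issues: list[str]

    @property
    def publishable(self) -> bool:
        return not self.issues


def translate_and_check(source: str, lang: str,
                        translator: Model, checker: Model) -> Result:
    # First pass: the primary model produces the translation.
    translation = translator(
        f"Translate into {lang}. Return only the translation.\n\n{source}"
    )
    # Second pass: the checker compares source and output (hypothetical prompt).
    verdict = checker(
        "Reply OK if the translation is consistent with the source. "
        "Otherwise list one issue per line.\n\n"
        f"Source: {source}\nTranslation: {translation}"
    )
    lines = [line.strip() for line in verdict.splitlines() if line.strip()]
    if lines == ["OK"]:
        return Result(translation, [])
    # Fail closed: an empty reply is treated as an issue, not as approval.
    return Result(translation, lines or ["checker returned no verdict"])


# Stub callables stand in for real model calls.
clean = translate_and_check("Bonjour", "English", lambda p: "Hello", lambda p: "OK")
flagged = translate_and_check("Bonjour", "English", lambda p: "Goodbye",
                              lambda p: "Meaning is reversed")
print(clean.publishable, flagged.issues)
```

Passing the models in as arguments keeps a later upgrade of the primary model to a one-line change.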

How Reversia translates stores with Claude

The core of Reversia’s product is a glossary system that injects merchant-defined rules directly into Claude’s prompt context at translation time. The system goes beyond find-and-replace word matching, letting merchants:

  • Force specific term translations (always render “vestiaire” as “wardrobe” in English)
  • Exclude brand and product names from translation so they stay unchanged across every language
  • Add free-form natural language instructions such as “Adapt shoe size conventions for the German market” or “Translate in a modern, accessible tone for urban 20–40 year-olds”

This is where Claude’s reasoning matters. A conventional translation engine can swap words, but Reversia needed a model that could apply brand-specific rules around tone, audience, and terminology without breaking the output.
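
A minimal sketch of how the three rule types might be assembled into prompt context, assuming rules are stored per target language. The data layout, prompt wording, and the brand name “Acme” are hypothetical; the sample term and instructions are the ones quoted above.

```python
from dataclasses import dataclass, field


@dataclass
class Glossary:
    """Hypothetical container for merchant-defined rules."""
    forced: dict[str, dict[str, str]] = field(default_factory=dict)  # language -> {term: rendering}
    protected: list[str] = field(default_factory=list)               # names never translated
    instructions: dict[str, list[str]] = field(default_factory=dict)  # language or "*" -> notes


def build_prompt(glossary: Glossary, target: str) -> str:
    """Collect only the rules that apply to the target language."""
    lines = [f"Translate the store content into {target}. Keep all HTML tags intact."]
    for term, rendering in glossary.forced.get(target, {}).items():
        lines.append(f'- Always render "{term}" as "{rendering}".')
    for name in glossary.protected:
        lines.append(f'- Leave "{name}" unchanged.')
    # "*" is an assumed convention for notes that apply to every language.
    notes = glossary.instructions.get("*", []) + glossary.instructions.get(target, [])
    lines.extend(f"- {note}" for note in notes)
    return "\n".join(lines)


glossary = Glossary(
    forced={"English": {"vestiaire": "wardrobe"}},
    protected=["Acme"],  # hypothetical brand name
    instructions={
        "*": ["Translate in a modern, accessible tone for urban 20-40 year-olds."],
        "German": ["Adapt shoe size conventions for the German market."],
    },
)
print(build_prompt(glossary, "German"))
```

Because the rules reach the model as instructions instead of being applied as string substitutions afterward, the model can adjust the grammar around a forced term.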

Claude also handles content types that often go unaddressed in localization: metafields and metaobjects, SEO title tags, meta descriptions, hreflang attributes, canonical URLs, and internal cross-language links. Every URL is preserved, so shoppers get identical navigation in any language.
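
To show what cross-language linking involves, here is a minimal sketch that localizes internal links and emits canonical and hreflang tags. It assumes each non-default language lives under a path prefix such as /de/; that scheme, the host, the default language, and the function names are all hypothetical, not a description of Reversia’s URL handling.

```python
from urllib.parse import urlsplit, urlunsplit

STORE_HOST = "shop.example.com"  # hypothetical store domain
DEFAULT_LANG = "fr"              # assumed to be served without a prefix


def localize_url(url: str, lang: str) -> str:
    """Prefix internal links with the language code; leave other links alone."""
    parts = urlsplit(url)
    internal = parts.netloc in ("", STORE_HOST) and parts.path.startswith("/")
    if not internal or lang == DEFAULT_LANG:
        return url
    # Only the path changes; the query string and fragment are kept.
    return urlunsplit(parts._replace(path=f"/{lang}{parts.path}"))


def seo_tags(path: str, lang: str, languages: list[str]) -> list[str]:
    """Build a self-referencing canonical tag plus one alternate per language."""
    url = f"https://{STORE_HOST}{path}"
    tags = [f'<link rel="canonical" href="{localize_url(url, lang)}">']
    tags += [
        f'<link rel="alternate" hreflang="{code}" href="{localize_url(url, code)}">'
        for code in languages
    ]
    return tags


print(localize_url("/products/coat?size=m", "de"))  # /de/products/coat?size=m
print("\n".join(seo_tags("/products/coat", "de", ["fr", "de", "en"])))
```

Each language version lists every alternate, itself included, so the versions point to one another consistently.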

Reversia monitors each merchant’s store in real time. When content is created or updated, the platform detects the change and triggers a new Claude translation within 1 to 3 minutes. The pipeline runs on Google Cloud Run, with Cloud Tasks managing job priority. The app is fully native to Shopify, so merchants manage everything from their existing admin.
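
The detect-then-enqueue flow can be sketched in a few lines. This version swaps in two techniques of its own: a content hash to detect changes and an in-memory heap as a stand-in for Cloud Tasks. The class, the resource IDs, and the priority values are hypothetical.

```python
import hashlib
import heapq
import itertools


class TranslationQueue:
    """Hypothetical in-memory stand-in for a managed task queue."""

    def __init__(self):
        self._digests = {}               # resource ID -> hash of last seen content
        self._heap = []
        self._order = itertools.count()  # tie-breaker: FIFO within a priority

    def on_content_event(self, resource_id, text, languages, priority):
        """Enqueue one job per language if the content is new or changed."""
        digest = hashlib.sha256(text.encode("utf-8")).hexdigest()
        if self._digests.get(resource_id) == digest:
            return False  # identical text, nothing to retranslate
        self._digests[resource_id] = digest
        for lang in languages:
            heapq.heappush(self._heap, (priority, next(self._order), resource_id, lang))
        return True

    def next_job(self):
        """Return the most urgent (resource, language) pair, or None if idle."""
        if not self._heap:
            return None
        _, _, resource_id, lang = heapq.heappop(self._heap)
        return resource_id, lang


queue = TranslationQueue()
# Assumption: a lower number means a more urgent job.
queue.on_content_event("blog-1", "Notre histoire", ["de"], priority=5)
queue.on_content_event("product-1", "Manteau", ["de", "en"], priority=1)
print(queue.next_job())  # ('product-1', 'de')
```

Skipping events whose text has not changed avoids paying for the same translation twice.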

“The goal is that after six months on Reversia, the AI translates as if it were an internal team member who knows your brand inside out,” Rozan said. “Claude’s ability to reason about context, not just words, is what makes that possible.”

The outcome

Native-quality translation in minutes

What used to take two to three weeks per language now takes minutes. A merchant activates a new language, and the entire store is translated automatically: products, collections, metafields, URLs, SEO metadata, and internal links. No manual verification of links or content completeness is required.

Reversia validates the output by having native-speaking translation professionals audit batches of merchant content across multiple language pairs. In those audits, accuracy has consistently landed at 99%.

Reversia charges a flat monthly subscription rather than per-word rates. The company estimates this costs a typical store 70–80% less than traditional translation pricing.
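
As a rough illustration of what a 70–80% saving implies, the sketch below works backward from a per-word quote. The word count, language count, and rate are made-up inputs, not Reversia’s pricing or customer data.

```python
def per_word_cost(words: int, languages: int, rate: float) -> float:
    """Per-word pricing grows with both content volume and language count."""
    return words * languages * rate


def implied_cost_range(traditional: float, low: float = 0.70,
                       high: float = 0.80) -> tuple[int, int]:
    """Cost range implied by a saving between `low` and `high`."""
    return round(traditional * (1 - high)), round(traditional * (1 - low))


# Hypothetical store: 50,000 words, 4 languages, 0.10 per word.
quote = per_word_cost(50_000, 4, 0.10)
print(round(quote), implied_cost_range(quote))  # 20000 (4000, 6000)
```

With no per-language surcharge, each added language raises only the per-word side of the comparison.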

What’s next

Reversia’s roadmap deepens its use of Claude on two fronts. With automatic quality scoring, Claude will evaluate its own translations before publication and flag segments that fall below a confidence threshold, so merchants review only what needs attention. Persistent brand memory will soon let the system learn each merchant’s preferences over time, making translations progressively more on-brand without additional glossary configuration.
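
The quality-scoring feature is still on the roadmap, so this is only a sketch of the routing step it describes. It assumes each segment already carries a score between 0 and 1; the 0.9 threshold, the sample scores, and all names are hypothetical.

```python
from dataclasses import dataclass


@dataclass(frozen=True)
class Segment:
    key: str
    confidence: float  # assumed self-evaluation score between 0 and 1


def triage(segments: list[Segment], threshold: float = 0.9):
    """Split segments into those to publish and those a merchant should review."""
    publish = [s for s in segments if s.confidence >= threshold]
    review = [s for s in segments if s.confidence < threshold]
    # Lowest scores first, so the riskiest segments are reviewed earliest.
    review.sort(key=lambda s: s.confidence)
    return publish, review


# Made-up scores for illustration only.
segments = [Segment("title", 0.97), Segment("body", 0.82), Segment("meta", 0.64)]
publish, review = triage(segments)
print([s.key for s in publish], [s.key for s in review])  # ['title'] ['meta', 'body']
```

A higher threshold sends more segments to review, and a lower one publishes more without it.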

“Our customers tell us the translations feel like they were written by a native speaker who actually knows their brand,” Rozan said. “That’s what we were after. Claude makes that possible at scale.”