Case study | Claude Platform

RileyBot creates safe AI learning experiences for students with Claude

Industry: Education
Company size: Small
Product: Claude Platform
Location: Europe

Safe AI learning increases self-efficacy and confidence

Complete transparency for teachers and parents

RileyBot uses Claude to power an AI learning assistant that helps K-12 students learn more effectively while giving teachers and parents complete transparency into children’s AI interactions.

With Claude, RileyBot:

  • Increases student self-efficacy and confidence in learning
  • Reduces classroom disruption by helping students get unstuck quickly
  • Provides age-appropriate responses based on student learning needs
  • Enables complete transparency of AI interactions for teachers and parents
  • Maintains strict safety standards for K-12 students

Making AI safe and beneficial for education

As AI adoption accelerates, schools must help students use AI safely and productively. If they don’t, students will likely use AI tools on their smartphones without any school oversight. Schools also often struggle to find technology built specifically for education rather than retrofitted from corporate tools.

“Most educational tools aren’t built for education. They’re just an afterthought - companies build their main product first, then create a school version,” said Adam Webster, architect of RileyBot and Director of Digital Transformation at Caterham School in the UK.

Webster saw an opportunity for schools to lead AI adoption instead of trailing it, as they had with previous technology waves. “With social media, the horse was out of the gates by the time schools got to it, and there still isn’t a safe version for students,” said Webster. “But with AI, we have an opportunity to be first and create a safe version. Students will use AI tools anyway, and now they’ll have RileyBot as a resource for responsible AI use.”

Drawing on Webster’s experience as an educator and digital safety expert, Sphinx AI, Caterham School’s subsidiary EdTech company, built an AI platform designed specifically for K-12 environments. The platform adapts to students’ ages and learning needs, maintains strict safety standards, and gives teachers and parents complete visibility into AI interactions.

Choosing Claude for safety and age-appropriate interactions

When RileyBot launched, the team used one of OpenAI’s GPT models but soon found its safety measures insufficient for younger students. The team then found a compliant solution in Claude, which stood out for its robust safety focus and Anthropic’s willingness to engage on educational use cases.

“Anthropic immediately had its trust and safety team evaluate and approve our use case, and they provided clear guidelines for working with students under 13. That opened up a whole new generation of learners,” said Webster.

The ethical alignment between Anthropic and RileyBot was crucial for the partnership. “As soon as I spoke to someone at Anthropic, I felt our missions were aligned,” said Webster. “There’s a sense of ‘we want to be careful and do good.’ That is super important when you’re talking about education and children.”

How RileyBot uses Claude to transform learning

RileyBot integrates with school management systems to understand each student’s age, classes, teachers, and learning needs. This allows Claude to:

  • Provide age-appropriate responses and accommodate learning needs
  • Guide students toward the answer with helpful instructions rather than simply giving it to them
  • Give feedback on student work through photo uploads
  • Enable voice conversations for natural interaction
  • Flag inappropriate content for teacher review
  • Give parents visibility into their children’s AI interactions
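To make the text-based capabilities above concrete, here is a minimal sketch of how a student profile might shape a tutor prompt while every exchange is logged for teachers and parents. It is an illustration, not RileyBot’s implementation: the names (StudentProfile, Interaction, Tutor, ask_model, REVIEW_TERMS), the prompt wording, and the sample student are all hypothetical, and a simple keyword check stands in for whatever content flagging the real platform uses. Photo uploads and voice are left out.

```python
from dataclasses import dataclass, field
from typing import Callable

# Hypothetical placeholder terms. A keyword match is only a stand-in for real moderation.
REVIEW_TERMS = ("bully", "hurt myself")


@dataclass(frozen=True)
class StudentProfile:
    """Assumed shape of a record synced from a school management system."""
    student_id: str
    age: int
    classes: tuple[str, ...]
    teachers: tuple[str, ...]
    learning_needs: tuple[str, ...] = ()


@dataclass(frozen=True)
class Interaction:
    """One logged question and reply (hypothetical structure)."""
    student: StudentProfile
    question: str
    reply: str
    flagged: bool


def build_system_prompt(profile: StudentProfile) -> str:
    """Turn the profile into tutoring instructions (wording is an assumption)."""
    lines = [
        f"You are tutoring a student aged {profile.age}. Use age-appropriate language.",
        f"The student takes: {', '.join(profile.classes)}.",
        "Guide the student toward the answer with hints; do not just state it.",
    ]
    if profile.learning_needs:
        lines.append(f"Adapt explanations for: {', '.join(profile.learning_needs)}.")
    return "\n".join(lines)


def needs_review(text: str) -> bool:
    """Case-insensitive substring check against the placeholder terms."""
    lowered = text.lower()
    return any(term in lowered for term in REVIEW_TERMS)


@dataclass
class Tutor:
    # Hypothetical hook: takes (system_prompt, question) and returns the model's reply.
    ask_model: Callable[[str, str], str]
    log: list[Interaction] = field(default_factory=list)

    def ask(self, student: StudentProfile, question: str) -> str:
        reply = self.ask_model(build_system_prompt(student), question)
        # Check both sides of the exchange, and log it whether or not it is flagged.
        flagged = needs_review(question) or needs_review(reply)
        self.log.append(Interaction(student, question, reply, flagged))
        return reply

    def history_for(self, student_id: str) -> list[Interaction]:
        """Every exchange for one student, as a parent view might show it."""
        return [i for i in self.log if i.student.student_id == student_id]

    def review_queue(self, teacher: str) -> list[Interaction]:
        """Flagged exchanges from students assigned to this teacher."""
        return [i for i in self.log if i.flagged and teacher in i.student.teachers]


# Usage with a stubbed model and made-up student data.
tutor = Tutor(ask_model=lambda system, question: "What could you try first?")
student = StudentProfile("s1", 10, ("Maths",), ("Teacher A",), ("dyscalculia",))
tutor.ask(student, "How do I add 1/2 and 1/4?")
tutor.ask(student, "Someone keeps trying to bully me.")
```

In this sketch, logging happens inside the same method that calls the model, so no exchange can bypass the record that the parent and teacher views read from.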

Improving outcomes for teachers and students

RileyBot’s Claude-powered platform has transformed classroom dynamics by removing common learning barriers: fear of asking questions, long waits for teacher assistance, and a lack of personalized support. The result is more confident students and more effective educators.

Fear of judgment often prevents students from seeking help when they don’t understand something. Webster said, “Kids are brave when it comes to school. They’ll put their hand up and ask a question. But if you get an answer and you still don’t understand, it can feel incredibly daunting to put your hand up again. With RileyBot, you can ask again without judgment. Eventually you understand, and that’s huge for kids.”

RileyBot also solves the problem of students waiting for teacher assistance. Webster said, “In a normal classroom, if a teacher is helping one student, three others might be stuck waiting. Now the teacher says ‘I’m going to speak to this student, you three get started with RileyBot and I’ll come back.’ The teacher returns and they say ‘we’re okay; we sorted it ourselves.’ Even though RileyBot helped them, they feel amazing because they were in control of solving the problem.”

The platform excels in providing personalized support. For example, one student with dyscalculia, a math learning disability, struggled with a concept until RileyBot explained it using building blocks instead of numbers. “This student shared, ‘my teacher’s been trying to explain this to me for a month, but this is the first time I’ve understood it.’” By providing always-on, personalized support, RileyBot creates a more level playing field for all students, regardless of their language, learning needs, or access to academic support at home.

Building the future of AI in education

RileyBot aims to transform how schools adopt AI by creating safe, transparent learning experiences that prepare students for an AI-powered future. Webster said, “These kids will never know life without AI. We have a responsibility to introduce them to AI in a way that teaches good habits and shows what responsible AI use looks like.”

The challenges facing schools extend beyond AI safety. Many schools struggle to find qualified teachers for subjects like physics and computer science, while others face budget constraints limiting individual support. Webster sees AI as part of the solution: “This isn’t about taking jobs—it’s about filling huge gaps in education.”

Through its partnership with Anthropic, RileyBot will continue developing tools that help schools stay ahead of AI adoption rather than being caught off guard, as they were by previous technology waves. Its goal is to expand access to safe, effective AI learning tools while helping schools navigate the complexity of AI integration. For RileyBot, success means ensuring every student can confidently and responsibly use AI to enhance their learning, building skills that will serve them well throughout their academic and professional lives.