Case study | Claude Platform

Rising Academies’ chatbot tutors reach 150,000+ students across Sub-Saharan Africa with Claude

Industry: Education, Beneficial Deployments
Company size: Small
Product: Claude Platform
Location: Africa

150,000+ students reached across Sub-Saharan Africa

0.3 standard deviation effect size accelerating learning outcomes

Working with communities across Sub-Saharan Africa, Rising Academies has developed two mobile educational tools using Claude: Rori, a virtual math tutor for students, and Tari, a newly launched support system for teachers. These tools complement existing education systems by providing additional learning resources through widely used mobile platforms.

With these tools, Rising Academies has:

  • Reached over 150,000 students, many of them using Rori across Ghana, Sierra Leone, Nigeria, Kenya, and Rwanda
  • Achieved a 0.3 standard deviation effect size in learning outcomes, equivalent to a year's worth of accelerated learning
  • Provided teachers with 24/7 access to curriculum support and subject matter expertise

Creating accessible education solutions through widely available mobile technology

Rising Academies was founded in Sierra Leone in 2014. The organization aims to improve learning outcomes in the places that need it most, using a blend of high-tech and low-tech learning solutions. It already works with 1,000 schools across Africa, supporting more than 300,000 students through its programs. From this experience, the team recognized that in most educationally disadvantaged regions, many learners progress through the curriculum without mastering critical skills, creating knowledge gaps that compound over time.

"When students learn in large classes, they often receive minimal individual attention," explains Owen Henkel, Product Manager at Rising Academies. "This creates situations where learners encounter increasingly complex material before mastering fundamentals—like attempting college chemistry without the necessary background knowledge."

In recent years, Rising Academies has built tools around basic smartphones and WhatsApp, because conventional edtech solutions that require laptops and reliable high-speed internet reach fewer than 5% of students in the regions it serves. "This approach meets families where they are, using technology that's already integrated into their daily lives while superpowering it with AI, and what's best is that it can sustain the test of time," says Shabnam Aggarwal, Chief Technology Officer at Rising Academies.

How Claude supports personalized learning and teacher development

Rising Academies has built two educational tools that use Claude: Rori for students and Tari for teachers.

Rori is a student-facing math tutor that uses a mix of pre-written lesson plans and dynamically generated conversations to help students learn mathematics. Claude supports students in three ways:

  • Intelligent answer interpretation: Claude evaluates open-ended responses, recognizing correct answers despite varied formatting. This accommodates the diverse ways students express their thoughts and solutions, making the learning experience more effective than traditional multiple-choice formats.
  • Smart question handling: When students ask off-topic questions, Claude uses retrieval-augmented generation (RAG) to keep the interaction appropriate and educational, redirecting the conversation back to learning objectives.
  • Soft skill development: Claude powers discussions about learning mindset, normalizing mistakes in the learning process, and supporting goal-setting. The system incorporates strict safety guardrails specifically designed to protect young users throughout these interactions.
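
To make answer interpretation and question handling concrete, here is a minimal sketch of how one student message might be routed. It is not Rori's implementation. The function names, prompts, and snippets are hypothetical, ask_model stands in for a call to Claude, and simple word overlap is swapped in for whatever retrieval method a real RAG system would use.

```python
import re
from fractions import Fraction
from typing import Callable, Optional

# Assumption: any function that sends a prompt to a model and returns its text.
AskModel = Callable[[str], str]

# Matches fractions ("2/4") first, then integers and decimals ("3", "0.5").
NUMBER = re.compile(r"-?\d+/\d+|-?\d+(?:\.\d+)?")


def to_fraction(text: str) -> Optional[Fraction]:
    """Return the exact value of text, or None if it is not a valid number."""
    try:
        return Fraction(text.strip())
    except (ValueError, ZeroDivisionError):
        return None


def interpret_answer(message: str, ask_model: AskModel) -> Optional[Fraction]:
    """Hypothetical helper: recover a numeric answer from free-form text."""
    cleaned = re.sub(r"(?<=\d),(?=\d{3})", "", message)  # "1,000" -> "1000"
    matches = NUMBER.findall(cleaned)
    if len(matches) == 1:
        return to_fraction(matches[0])  # One number: no model call needed.
    # Words or several numbers: ask the model (hypothetical prompt).
    reply = ask_model(
        f"Extract the student's final numeric answer, or say NONE: {message}"
    )
    return to_fraction(reply)


def retrieve(question: str, snippets: list[str]) -> str:
    """Stand-in retriever: pick the snippet sharing the most words."""
    words = set(re.findall(r"[a-z]+", question.lower()))
    return max(
        snippets,
        key=lambda s: len(words & set(re.findall(r"[a-z]+", s.lower()))),
    )


def handle_message(message: str, expected: Fraction,
                   snippets: list[str], ask_model: AskModel) -> str:
    """Grade the message if it holds an answer, otherwise ground and redirect."""
    answer = interpret_answer(message, ask_model)
    if answer is not None:
        return "Correct!" if answer == expected else "Not quite, try again."
    context = retrieve(message, snippets)
    return ask_model(
        f"Using only this note: {context}\n"
        f"Reply kindly to: {message}\nThen return to the math problem."
    )


def demo_model(prompt: str) -> str:
    """Offline stub so the sketch runs without an API."""
    if prompt.startswith("Extract"):
        return "1/2" if "half" in prompt.lower() else "NONE"
    return "Good question! Now let's get back to the problem."


# Hypothetical vetted content for the retriever to draw from.
SNIPPETS = [
    "Mistakes are a normal part of learning.",
    "Fractions describe parts of a whole.",
]

if __name__ == "__main__":
    for text in ["0.5", "I think 2/4", "one half", "Why do I make mistakes?"]:
        print(handle_message(text, Fraction(1, 2), SNIPPETS, demo_model))
```

Comparing exact fractions lets "0.5", "2/4", and "one half" all count as the same answer. A production tutor would also need safety guardrails and a better test for whether a message containing a number is really an answer.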

Tari is a teacher support tool in which Claude powers almost all interactions. The tool:

  • Proactively initiates conversations with teachers about lesson planning
  • Offers private subject knowledge support without risking teachers' professional standing
  • Maintains conversations across multiple messages, checking in when users don't respond
  • Provides an AI-native experience, with 95% of interactions running through Claude
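
The proactive behavior in this list (starting conversations and checking in on silent users) can be sketched as a small scheduling rule. This is an illustration rather than Tari's actual logic: the Conversation record, the action names, and every time threshold are assumptions.

```python
from dataclasses import dataclass
from datetime import datetime, timedelta

# Assumed thresholds, chosen only for illustration.
CHECK_IN_AFTER = timedelta(hours=24)
PLANNING_EVERY = timedelta(days=7)
MAX_CHECK_INS = 2


@dataclass
class Conversation:
    """Hypothetical per-teacher state kept between messages."""
    last_bot_message: datetime
    awaiting_reply: bool
    check_ins_sent: int = 0


def next_action(conv: Conversation, now: datetime) -> str:
    """Decide what the assistant should do next for one teacher."""
    silence = now - conv.last_bot_message
    if conv.awaiting_reply and conv.check_ins_sent < MAX_CHECK_INS:
        # An open question: nudge once enough time has passed.
        return "check_in" if silence >= CHECK_IN_AFTER else "wait"
    # Nothing pending, or nudges used up: wait for the next planning cycle.
    return "start_lesson_planning" if silence >= PLANNING_EVERY else "wait"


if __name__ == "__main__":
    sent = datetime(2025, 1, 6, 9, 0)
    conv = Conversation(last_bot_message=sent, awaiting_reply=True)
    print(next_action(conv, sent + timedelta(hours=30)))  # check_in
```

In a design like this, plain code decides when to reach out and the model writes the message itself. Capping the number of check-ins keeps the assistant from pestering a busy teacher.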

Both platforms use WhatsApp to reach users on basic smartphones without requiring downloads or banking access. "WhatsApp is the main communication platform in Sub-Saharan Africa," explains Henkel. "Many phone users can't access app stores without credit cards or formal banking."

"Across many regions where we work, people typically purchase mobile data in small amounts, perhaps one gigabyte for a dollar," notes Henkel. "Text conversations use significantly less data than video, making this solution more cost-effective and accessible for everyone."
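
A rough back-of-the-envelope calculation shows the scale of that gap. Only the price of one dollar per gigabyte comes from Henkel's example; the message count, message size, video bitrate, and session length are assumed values, not measurements from Rori or Tari.

```python
DOLLARS_PER_GB = 1.0        # From Henkel's example.
BYTES_PER_GB = 1_000_000_000


def cost(num_bytes: float) -> float:
    """Convert data use in bytes to dollars."""
    return num_bytes / BYTES_PER_GB * DOLLARS_PER_GB


# Assumption: 60 messages per session at 2 KB each, including overhead.
text_bytes = 60 * 2_000

# Assumption: 30 minutes of video at 500 kilobits per second (8 bits per byte).
video_bytes = 500_000 * 30 * 60 / 8

if __name__ == "__main__":
    print(f"Text session:  ${cost(text_bytes):.5f}")   # Text session:  $0.00012
    print(f"Video session: ${cost(video_bytes):.5f}")  # Video session: $0.11250
```

Under these assumptions, a video session uses several hundred times more data than a text session, so a one-gigabyte bundle would cover fewer than ten video lessons but thousands of text lessons.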

Improving educational outcomes for students and teachers

Rising's Claude-supported tools are having a measurable impact on education in the region. School-based studies by researchers from the University of Oxford and J-PAL show Rori producing a 0.3 standard deviation effect in math learning, accelerating progress beyond that of a typical school year.
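
An effect size in standard deviations expresses the gap between two groups relative to the spread of their scores. The sketch here uses Cohen's d with a pooled standard deviation, one common definition; the studies may have used a different estimator. The scores are toy numbers picked to land on 0.3, not study data.

```python
from math import sqrt
from statistics import mean, variance


def cohens_d(treated: list[float], control: list[float]) -> float:
    """Difference in means divided by the pooled sample standard deviation."""
    n_t, n_c = len(treated), len(control)
    pooled_variance = (
        (n_t - 1) * variance(treated) + (n_c - 1) * variance(control)
    ) / (n_t + n_c - 2)
    return (mean(treated) - mean(control)) / sqrt(pooled_variance)


# Hypothetical toy scores: both groups have a standard deviation of 10.
control_scores = [40, 50, 60]
treated_scores = [43, 53, 63]

if __name__ == "__main__":
    print(cohens_d(treated_scores, control_scores))  # 0.3
```

Put plainly, on a test where scores spread by 10 points, a 0.3 effect corresponds to a 3-point gain in the average score.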

For students, Rori delivers learning tailored to actual ability rather than nominal grade level. Henkel says, "There's robust evidence that teaching students at their current level, with practice opportunities and immediate feedback, is highly effective. It's one of the few approaches that consistently works." This approach builds confidence as students progress at their own pace.
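
One simple way to picture teaching at a student's current level is a placement check followed by gradual adjustment. This is a minimal sketch under assumed rules, not Rori's method: the level range, the diagnostic format, the five-question window, and the thresholds are all hypothetical.

```python
# Assumed level range and adjustment rules.
MIN_LEVEL, MAX_LEVEL = 1, 9
WINDOW = 5          # Number of recent answers to consider.
MOVE_UP_AT = 4      # At least this many correct: advance one level.
MOVE_DOWN_AT = 2    # At most this many correct: step back one level.


def place_student(diagnostic: dict[int, bool]) -> int:
    """Start at the lowest level missed; nominal grade is never consulted."""
    for level in sorted(diagnostic):
        if not diagnostic[level]:
            return level
    return max(diagnostic)  # Passed everything: start at the top level tested.


def next_level(level: int, results: list[bool]) -> int:
    """Adjust the level from answers given at the current level."""
    if len(results) < WINDOW:
        return level  # Not enough practice yet to judge.
    correct = sum(results[-WINDOW:])
    if correct >= MOVE_UP_AT:
        return min(level + 1, MAX_LEVEL)
    if correct <= MOVE_DOWN_AT:
        return max(level - 1, MIN_LEVEL)
    return level


if __name__ == "__main__":
    start = place_student({1: True, 2: True, 3: False, 4: False})
    print(start)                                               # 3
    print(next_level(start, [True, True, False, True, True]))  # 4
```

The caller would clear the results list after each level change, so that a student is always judged on work at the level they are currently practicing.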

Teachers find Tari valuable as a professional development tool. The platform provides confidential support for strengthening content knowledge and preparing lessons, creating a judgment-free space for educators to explore concepts and enhance their teaching effectiveness.

Rising Academies expands access to educational resources through technology already in use. The text-based format ensures affordability for users with pay-as-you-go data plans, where video content would be cost-prohibitive.

Building toward an AI-enhanced educational future

Rising Academies is expanding Rori to more countries while developing open-ended lessons beyond its core curriculum. Henkel says his vision includes group chats where "Rori is one member in a conversation with multiple students."

Future innovations aim to remove remaining barriers to access. Voice interfaces will eliminate reading constraints. Support for indigenous languages and visual classroom analysis (uploading photos of classroom activity) will bring expert teaching guidance to remote areas. "The teacher could speak in their native language but receive answers in English," explains Henkel, describing a more linguistically inclusive educational experience.

By building on the simple smartphones already in people's hands, Rising Academies is proving that transformative education doesn't require expensive infrastructure or cutting-edge devices on the front end. Its success across Sub-Saharan Africa demonstrates a powerful truth: when innovation meets accessibility, we can build educational bridges that reach every learner, no matter where they are. With each student who masters a new concept through Rori, and each teacher who gains confidence through Tari, Rising Academies is turning its vision of inclusive, quality education from an aspiration into reality.