Case study | Claude Platform

Rocket generates agency-grade websites from a single prompt with Claude

Industry: Software
Company size: Small
Product: Claude Platform
Location: India

$200 vs. ~$20,000 for a comparable website that would take a traditional agency a month to deliver

1M+ users building websites on the platform

Rocket.new generates websites and web applications from a single natural-language prompt. It returns multi-page sites with working forms, navigation, and design decisions built in, so users do not have to iterate their way to a finished product.

The challenge: Delivering beautiful designs without sacrificing depth

From the start, Rocket’s team of 35 engineers focused on depth: generating a complete, multi-page website from a single prompt instead of a draft that users have to refine over several rounds.

Early user feedback validated that approach, but pointed to a gap. “The constant feedback was that our solutioning is good, but the designs look outdated,” said Vishal Virani, CEO and co-founder of Rocket. Users wanted both: the comprehensive output Rocket was known for, and a design quality that felt current and intuitive.

The team considered switching to a different model for design generation, but found that doing so meant losing the code quality and comprehensiveness they had spent months optimizing with Claude. Rocket had built its platform on Claude Sonnet 4 from the beginning. Rather than accept that tradeoff, the engineers committed to achieving both depth and design quality by investing more deeply in Claude’s capabilities.

Hundreds of experiments to unlock design on Sonnet 4.5

Rocket’s conviction came from what the team had already seen in Claude’s output. “The code quality is up to the mark, very low hallucination. We didn’t want to compromise on our solutioning depth by switching to another model,” Virani said. Instead, the engineering team ran hundreds of experiments, adjusting system prompts, context layers, and research inputs to get high-quality visual output from Sonnet 4.5. Within weeks, Rocket was generating creative, animated, and media-rich website designs with zero iterations required.

How Rocket routes prompts across Claude’s model family

Rocket’s implementation of Claude goes beyond a single API call. The platform uses a seven-layer decision-making architecture that processes every user prompt through a series of steps before generating any code.
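
One way to picture a layered design like this is a chain of functions, each recording a decision that later layers can read. The minimal sketch below uses three layers rather than seven. The layer names, keyword rule, and page lists are hypothetical stand-ins, not Rocket’s actual architecture.

```python
from dataclasses import dataclass, field


@dataclass
class Plan:
    """A user prompt plus the decisions accumulated about it so far."""
    prompt: str
    decisions: dict = field(default_factory=dict)


def infer_scope(plan):
    # Hypothetical keyword rule; a real layer might call a model instead.
    text = plan.prompt.lower()
    keywords = ("booking", "checkout", "multi-page")
    return "multi_page" if any(k in text for k in keywords) else "landing_page"


def choose_thinking(plan):
    # Assumption: only larger sites justify extended thinking.
    return plan.decisions["scope"] == "multi_page"


def outline_pages(plan):
    # Hypothetical page outlines keyed off the earlier scope decision.
    if plan.decisions["scope"] == "multi_page":
        return ["home", "services", "booking"]
    return ["home"]


# Order matters: later layers depend on earlier decisions.
LAYERS = [
    ("scope", infer_scope),
    ("extended_thinking", choose_thinking),
    ("pages", outline_pages),
]


def run_layers(prompt, layers=LAYERS):
    """Run every layer in order and return the finished plan."""
    plan = Plan(prompt)
    for name, layer in layers:
        plan.decisions[name] = layer(plan)
    return plan


print(run_layers("A yoga studio site with class booking").decisions)
```

Because the plan is complete before any code is generated, each decision can be inspected and tuned separately.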

The process started on Claude’s chat interface. “I ran the same basic prompt across models to see what the output looked like,” Virani said. “I started to understand which model to use for which kind of query, when to use deep thinking mode, and when to turn it off.” From there, the team moved to the API and built an internal evaluation tool where engineers run different combinations of model settings, score the results side by side, and vet code quality.
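
The core loop of such an evaluation tool can be sketched as a grid search: enumerate every combination of settings, run the same prompts through each, and rank by average score. The setting names and values, along with the generate and score callables, are assumptions for illustration, and the model labels are shorthand rather than API model IDs.

```python
from itertools import product
from statistics import mean

# Hypothetical settings grid: 3 models x 2 thinking modes x 2 system prompts.
SETTINGS = {
    "model": ["opus-4.6", "sonnet-4.5", "haiku-4.5"],
    "thinking": [True, False],
    "system_prompt": ["baseline", "design_focused"],
}


def configurations(settings):
    """Yield one dict per combination of setting values."""
    names = list(settings)
    for values in product(*settings.values()):
        yield dict(zip(names, values))


def rank(prompts, settings, generate, score):
    """Return (mean score, config) pairs, best first.

    generate(prompt, config) and score(output) are hypothetical hooks
    for the model call and the human or automated grader.
    """
    rows = [
        (mean(score(generate(p, config)) for p in prompts), config)
        for config in configurations(settings)
    ]
    return sorted(rows, key=lambda row: row[0], reverse=True)


print(len(list(configurations(SETTINGS))))  # 12
```

Holding the prompts fixed across configurations is what makes the side-by-side scores comparable. The grid also grows multiplicatively, so each new setting multiplies the number of runs.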

Today, when a user enters a prompt, even a single sentence, Rocket’s system makes a decision at each layer: which model to use, whether to enable extended thinking, what design context to supply, what content to include, and how to structure the final code generation. The platform routes tasks across Claude’s model family:

  • Opus 4.6 handles deep research and strategic decisions about site architecture and user flows
  • Sonnet 4.5 powers code generation, producing clean, production-ready HTML, CSS, and JavaScript
  • Haiku 4.5 takes on speed- and cost-optimized tasks where lighter processing is sufficient
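
The division of labor above can be sketched as a fixed lookup from task type to model. The assignments follow the list, but the task names and the example jobs are placeholders, and the model strings are display names rather than API model IDs.

```python
from enum import Enum


class Task(Enum):
    # Hypothetical task categories mirroring the three roles described.
    RESEARCH = "research"
    ARCHITECTURE = "architecture"
    CODE_GENERATION = "code_generation"
    LIGHTWEIGHT = "lightweight"


# Display names only; real requests would use the API's model IDs.
MODEL_FOR_TASK = {
    Task.RESEARCH: "Opus 4.6",
    Task.ARCHITECTURE: "Opus 4.6",
    Task.CODE_GENERATION: "Sonnet 4.5",
    Task.LIGHTWEIGHT: "Haiku 4.5",
}


def route(task):
    """Return the model for a task."""
    return MODEL_FOR_TASK[task]


# Hypothetical jobs that one website request might break into.
jobs = [
    ("plan user flows", Task.ARCHITECTURE),
    ("write the HTML, CSS, and JavaScript", Task.CODE_GENERATION),
    ("draft page titles", Task.LIGHTWEIGHT),
]
for description, task in jobs:
    print(description, "->", route(task))
```

With a fixed table, the same task type always reaches the same model, which keeps cost and behavior easier to predict.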

This hybrid approach lets Rocket optimize for both quality and cost. “Instead of giving a choice of model to the user and increasing the cost, we decided to use a combination of multiple models for different purposes to optimize cost and speed,” Virani said.

“Not every model is good at everything,” added co-founder and COO Deepak Dhanak. “After thousands of experiments, we decided to be a deterministic platform and have an opinion about which model to use and when.”

From engineering bet to measurable results

The engineering investment paid off in concrete terms. A comparable website project that might cost around $20,000 through a traditional agency and take a month to deliver can be generated on Rocket in roughly 15 minutes for about $200. Users who had spent 10 or more hours iterating with other AI tools to get a passable result found they could get there in a single prompt. More than a million users have now built on the platform.
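
As a rough check on the scale of those figures, the ratios work out as follows. The cost and time estimates are the approximate ones quoted above; treating a month as 30 calendar days is an assumption, so the time ratio compares elapsed time rather than working hours.

$$
\frac{20{,}000\ \text{USD}}{200\ \text{USD}} = 100
$$

$$
\frac{30 \times 24 \times 60\ \text{min}}{15\ \text{min}} = \frac{43{,}200}{15} = 2{,}880 \quad \text{(assuming a 30-day month)}
$$

On those estimates, the generated site costs about 1% of the agency price.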

The shift in design quality is visible in what the system produces. A single-sentence prompt requesting a landing page for an indie electronic artist returns a complete site with animations, embedded audio tracks, and a visual language that matches the genre, requiring very few follow-up prompts. For more complex requests, the platform generates multi-page websites with booking flows, forms, and navigation, making design decisions about fonts, color schemes, and layout based on the context it infers from the prompt. “Even if a user puts in a one-liner, we’re able to generate an intuitive result,” Virani said.

The response to the design improvements has shaped Rocket’s roadmap. Users who saw what the system could create from scratch started asking whether it could also revamp their existing websites. The team is now building a feature that lets users enter a URL and specify constraints, such as keeping the SEO intact while redesigning the visuals, or preserving the copy while updating the layout. The system then rebuilds the site accordingly.
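
One plausible way to model such constraints is to split a site into aspects and regenerate only those the user has not locked. This is a speculative sketch, since the feature is still being built: the four aspect names come from the examples above, while the data shape and the regenerate hook are hypothetical.

```python
# Aspects taken from the example constraints; the flat dict shape is an assumption.
ASPECTS = ("seo", "copy", "visuals", "layout")


def revamp(site, preserve, regenerate):
    """Copy preserved aspects unchanged and rebuild the rest.

    regenerate(aspect, site) is a hypothetical hook for a model call that
    can see the whole original site as context.
    """
    unknown = set(preserve) - set(ASPECTS)
    if unknown:
        raise ValueError(f"unknown aspects: {sorted(unknown)}")
    return {
        aspect: site[aspect] if aspect in preserve else regenerate(aspect, site)
        for aspect in ASPECTS
    }


# Placeholder content standing in for whatever is extracted from the URL.
old_site = {aspect: f"old {aspect}" for aspect in ASPECTS}

# Redesign the visuals while leaving SEO, copy, and layout untouched.
new_site = revamp(
    old_site,
    preserve={"seo", "copy", "layout"},
    regenerate=lambda aspect, site: f"new {aspect}",
)
print(new_site)
```

Copying locked aspects in code, rather than asking a model to leave them alone, guarantees they come through unchanged.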

Virani’s team is also experimenting with Anthropic’s Agent SDK for future capabilities, though those plans are still in the early stages.

“We are using almost everything in the Anthropic system,” Virani said. “We don’t want our users to have the cognitive load of putting more and more prompts to get the result. We want them to feel the magic.”

“We are using almost everything in the Anthropic system.”
Vishal Virani, CEO and co-founder, Rocket