Case study | Claude

How Rocket Money built its personal finance agent with Claude

Industry: Software
Company size: Large
Partner: AWS
Location: North America

11x increase in code commits, from 11 in December to 128 in July, as the team built its financial agent Rowan
Near-zero hallucinations across Rowan's beta, with apparent errors tracing to data, not the model

Rocket Money is a personal finance app used by millions of people to track spending, cancel subscriptions, negotiate bills, and automate savings. Its newest innovation, Rowan, is a financial agent built on Claude that users reach by text message: ask a question in plain language, and Rowan does the work.

With Claude, Rocket Money:

  • Ran Rowan's beta with near-zero hallucinations, with apparent errors tracing to source data rather than the model
  • Grew monthly code commits 11x, from 11 in December to 128 in July
  • Saw a Rowan product manager climb to 9th of 76 PR authors across the entire repository within three months of her first commit
  • Designed an agent-workflow hybrid that routes each request through a Haiku 4.5 classifier to single-responsibility subagents, with Sonnet 5 running most of them and Opus 5 reserved for financial tasks that need deeper reasoning
  • Automated routine tasks as deterministic code, with an agent that repairs the code when a website changes
  • Made every failure traceable to the exact classifier or call that went wrong, so a single fix covers every user

The challenge

Q&A: Rocket Money on building agents that fix their own code

Anthropic spoke with Rocket Money's engineering team about the architecture behind Rowan and their approach to building agents in consumer AI.

Putting a money manager in everyone's pocket

The people who manage their money best usually have help: someone watching their accounts, flagging what looks off, and weighing in when a decision comes up. That kind of attention has long been reserved for the wealthy, and everyone else has managed on their own, mostly by opening an app and reading dashboards.

Aaron Dignan, Rocket Money's VP of Product & AI, put it simply. "The most successful people have a financial expert on their team, who is looking after their accounts and taking action to save them time and money," he said. "What would it mean to put that in everyone's pocket?"

Rocket Money had already built the underlying machinery, with millions of users relying on it to stay on top of their finances. But that value still depended on people doing the work themselves, and a large share of those who want to manage money well don't have the time, aptitude, or interest to sit in an app. "I don't want to make anyone open a dashboard or read a graph," said Chase Adams, VP of AI Engineering. The job was to deliver that value without asking for attention.

The solution

Choosing a model that could be trusted with money

Doing that work reliably on a user's behalf meant choosing the right model, and the two leaders building Rowan had unusual standing to judge. Dignan and Adams arrived at Rocket Money after years of building an AI automation platform together, work that meant writing integrations for every major model and developing a feel for how each one behaved. They ran their own internal tests across models for Rowan, and Claude's approach to agentic engineering kept producing the highest-quality, most reliable output. For Adams, it clicked with Opus 4.5, which could complete complex tasks in a single pass. The pace of improvement, the consistency, and a philosophy that matched their own made Claude the choice.

The stakes left little room for error. "We're in finance," Dignan said. "Our bar for accuracy needs to be 100%." An agent that moves real money has to be right every time, and that requirement shaped how the team built Rowan.

Agents that fix their own code

Most teams building agents reach for one large agent loaded with tools and hope it works out the sequence. Rowan is built the opposite way. A classifier running on Haiku 4.5 reads each incoming request and routes it to a subagent built to do exactly one thing. Most subagents run on Sonnet 5; for a financial task that needs real reasoning, the system reaches for Opus 5; and a final subagent formats every response so Rowan's voice stays consistent. The design keeps each step small on purpose, because shorter context tends to produce more reliable results than one call carrying everything. All of this runs in production on Claude through Amazon Bedrock.
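
A minimal sketch of this routing pattern might look like the following. It is an illustration, not Rowan's code: the intent labels, prompts, the `ModelCall` signature, and the short model labels (which are not Bedrock model IDs) are all placeholders, and a canned stub stands in for real model calls.

```python
from dataclasses import dataclass
from typing import Callable

# Hypothetical signature: (model label, system prompt, input text) -> reply.
ModelCall = Callable[[str, str, str], str]

# Placeholder labels for the three model tiers, not real model IDs.
CLASSIFIER, DEFAULT, REASONING = "haiku", "sonnet", "opus"


@dataclass(frozen=True)
class Subagent:
    model: str
    prompt: str


# Hypothetical single-responsibility subagents, keyed by intent label.
SUBAGENTS = {
    "cancel_subscription": Subagent(DEFAULT, "Help cancel one subscription."),
    "spending_summary": Subagent(DEFAULT, "Summarize recent spending."),
    "savings_plan": Subagent(REASONING, "Reason through a savings plan."),
}
# Placeholder label for the formatter's model.
FORMATTER = Subagent("formatter", "Rewrite the draft as a short text message.")
OFF_TOPIC = "I can only help with money questions."


def handle(message: str, call: ModelCall) -> str:
    """Classify the message, run one subagent, then format the reply."""
    labels = ", ".join(SUBAGENTS)
    prompt = f"Reply with exactly one label: {labels}, or other."
    intent = call(CLASSIFIER, prompt, message).strip()

    agent = SUBAGENTS.get(intent)
    if agent is None:
        # Unknown labels fall through to a fixed draft; no subagent runs.
        draft = OFF_TOPIC
    else:
        draft = call(agent.model, agent.prompt, message)

    # Every reply passes through the formatter, which sees only the draft.
    return call(FORMATTER.model, FORMATTER.prompt, draft)


def fake_call(model: str, prompt: str, text: str) -> str:
    """Stub model: keyword classifier, otherwise echoes which model ran."""
    if model == CLASSIFIER:
        return "savings_plan" if "save" in text.lower() else "other"
    return f"{model}({text})"


print(handle("How much can I save?", fake_call))
# formatter(opus(How much can I save?))
```

Each call in the sketch receives one short prompt and one input, and the sequence of steps lives in ordinary code rather than being left for a model to work out.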

The deeper idea is what Dignan calls "third way engineering." Most people, in his view, are either "all in" on agents or stuck in a fully programmatic approach, and neither is right. To reason about this, he likes to imagine artificial superintelligence (ASI) arriving tomorrow: rather than treating each subscription cancellation as a novel agentic problem, an ASI would almost certainly write code to automate the task. "Let's behave as if that intelligence is already here," Dignan said, "and build accordingly."

Adams makes that concrete: "A cancellation should be codified into a procedure a computer runs over and over until it breaks, usually because a website changed," he said. "At that point an agent steps in, figures out where it broke, self-heals the process, and turns it back into code so it can run on autopilot again." The pattern crystallized when the team saw Agent Skills, which let them package executable scripts alongside instructions, not just prose.
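
One way to picture that run-until-it-breaks loop is the sketch below. Every name in it is hypothetical, a dictionary of button labels stands in for a real website, and a stub replaces the repair agent; it shows the control flow only, not Rocket Money's implementation or the Agent Skills format.

```python
from typing import Callable

# Hypothetical stand-in for a website: button label -> result of clicking it.
Page = dict[str, str]
Procedure = Callable[[Page], str]


class ProcedureBroken(Exception):
    """Raised when a codified step no longer matches the page."""


def click(label: str) -> Procedure:
    """Build a deterministic procedure that clicks one known button."""
    def procedure(page: Page) -> str:
        if label not in page:
            raise ProcedureBroken(label)
        return page[label]
    return procedure


def cancel(
    merchant: str,
    page: Page,
    procedures: dict[str, Procedure],
    repair: Callable[[Page, ProcedureBroken], Procedure],
) -> str:
    """Run the stored procedure, calling the repair agent only on breakage."""
    try:
        return procedures[merchant](page)
    except ProcedureBroken as err:
        candidate = repair(page, err)
        # If the candidate also fails, this raises and nothing is overwritten.
        result = candidate(page)
        procedures[merchant] = candidate  # Later runs reuse the fixed code.
        return result


repairs: list[str] = []


def fake_repair(page: Page, err: ProcedureBroken) -> Procedure:
    """Stub for the agent: log the broken step, pick the renamed button."""
    repairs.append(str(err))
    new_label = next(name for name in page if "membership" in name.lower())
    return click(new_label)


procedures = {"example_gym": click("Cancel plan")}
redesigned = {"End membership": "canceled"}  # The site renamed its button.

print(cancel("example_gym", redesigned, procedures, fake_repair))  # canceled
print(cancel("example_gym", redesigned, procedures, fake_repair))  # canceled
print(len(repairs))  # 1
```

The repair step runs once, on the first failure; the second cancellation goes straight through the saved procedure with no agent involved.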

Because Rowan handles money, the architecture is also built to be auditable. Structured outputs let the team run evals against deterministic results instead of asking a model to grade itself, and classifier fall-throughs catch off-topic requests early so a conversation never drifts away from money. After Rowan takes an action, Claude classifies whether it actually completed, such as whether a cancellation went through, and surfaces why when it hasn't, so a person can decide what happens next. Opus 5 also runs automated analysis over traces of production data. "We can trace the thread back to exactly where it went wrong—a specific classifier or a specific call—and fix it for everyone," Dignan said.
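
A rough sketch shows why structured outputs make this kind of tracing possible. It assumes each step returns a JSON object; the step names, fields, and sample outputs are invented for illustration and are not Rowan's schema or data.

```python
import json
from dataclasses import dataclass, field
from typing import Any, Optional


@dataclass
class Trace:
    """Hypothetical per-request log of each step's structured output."""
    steps: dict[str, dict[str, Any]] = field(default_factory=dict)

    def record(self, step: str, raw: str) -> dict[str, Any]:
        parsed = json.loads(raw)  # Malformed JSON raises at this step.
        self.steps[step] = parsed
        return parsed


def first_divergence(
    trace: Trace, expected: dict[str, dict[str, Any]]
) -> Optional[str]:
    """Return the first step, in expected order, whose fields do not match."""
    for step, wanted in expected.items():
        actual = trace.steps.get(step, {})
        # Exact comparison on listed fields only; no model grades the result.
        if any(actual.get(key) != value for key, value in wanted.items()):
            return step
    return None


def review_reason(outcome: dict[str, Any]) -> Optional[str]:
    """Return why an action needs a person's attention, or None if it completed."""
    if outcome.get("completed") is True:
        return None
    return outcome.get("reason", "no reason given")


# Invented sample outputs standing in for model responses.
trace = Trace()
trace.record("classifier", '{"intent": "cancel_subscription"}')
trace.record("cancel_subagent", '{"merchant": "example_gym", "action": "pause"}')
outcome = trace.record(
    "completion_check",
    '{"completed": false, "reason": "plan paused, not canceled"}',
)

expected = {
    "classifier": {"intent": "cancel_subscription"},
    "cancel_subagent": {"action": "cancel"},
    "completion_check": {"completed": True},
}

print(first_divergence(trace, expected))  # cancel_subagent
print(review_reason(outcome))  # plan paused, not canceled
```

In this example the completion check reports the symptom, while the eval points to the earlier call that caused it, which is the step worth fixing.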

"We're in finance. Our bar for accuracy needs to be 100%."
Aaron Dignan
VP of Product & AI, Rocket Money

The outcome

An agent reliable enough for personal finance

As Rowan came together, the team's monthly code commits climbed from 11 in December 2025 to 128 in July 2026, a more than 11x increase in seven months. Much of that came from widening who writes code: Rowan's product manager made her first commit on March 24 and, within three months, ranked ninth out of 76 PR authors across the entire Rocket Money repository. The code itself is written with Claude Code, primarily using Opus, with Fable in the mix as well. That velocity lets a group of about 23 people, 10 of them engineers, own and improve many specialized subagents at once, and it has given the team capacity to expand what Rowan can do.

Expanding what Rowan does depends on keeping it reliable. Across Rowan's beta, the team has seen near-zero hallucinations. "We haven't had any meaningful hallucination patterns with our beta users so far," Adams said, "and when someone thinks they've found one, it usually turns out to be a data problem under the hood, not the model making something up." That track record matters for an agent trusted to act on people's finances.

Rowan is now beginning a phased private rollout, starting with its first paying users and expanding through the second half of the year. The discipline, the team says, is staying focused rather than saying yes to everything. "Our hypothesis is that people will eventually hire a handful of specialized agents for the major roles in their life, not one agent for everything," Dignan said. "Specialization is what delivers a high-quality experience, so Rowan will continue to think about one thing: money."

"We haven't had any meaningful hallucination patterns, and when someone thinks they've found one, it usually turns out to be a data problem, not the model making something up."
Chase Adams
VP of AI Engineering, Rocket Money