Q&A | Claude

Rocket Money on building agents that fix their own code

Case Study: Rocket Money

Rocket Money is a personal finance app that tracks spending, cancels subscriptions, negotiates bills, and automates savings. Its newest product, Rowan, is a financial assistant built on Claude that users reach by text message. Anthropic spoke with Aaron Dignan, VP of Product & AI, and Chase Adams, VP of AI Engineering, about the architecture behind Rowan and their approach to building agents in consumer AI.

Anthropic: What’s the bet behind Rowan, and how is it different from what already exists in the personal finance space?

Aaron Dignan, Rocket Money: The way I think about it, over time, technology brings to everyone what used to be exclusive to the 1%. Take an Uber or a Waymo, and you're doing what was reserved for a celebrity 20 years ago. Money works the same way. The most successful people have a finance expert looking after things and advising them. What would it mean to put that in everyone's pocket? Because of AI, you don't need to be a celebrity to access that anymore. You just text: ‘How much did I spend on clothes last month, and was that a good idea?’ A much larger number of people want to manage their money well but don't have the time, aptitude, or interest to sit in an app. Rowan can take that on for them.

What does Rowan actually do?

Dignan: Rowan is an assistant running on Claude models that sits on top of the Rocket Money app which already tracks spending, cancels subscriptions, negotiates bills, and automates savings. Users reach Rowan by text message, and an in-app version is coming soon. You ask Rowan questions in plain language, like: How much did I spend on this? Can you negotiate this bill? Can you cancel this subscription? Then Rowan goes and does the work. We're about to roll out free-trial tracking, where Rowan reads your Gmail, notices you started a trial, and texts you the day before it renews so you can decide whether to keep it.
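
A minimal Python sketch of the scheduling half of free-trial tracking, assuming an earlier step has already extracted the merchant, start date, and trial length from an email. The `Trial` record, `reminders_due`, the renewal rule, and the message wording are hypothetical, not Rowan's code.

```python
from dataclasses import dataclass
from datetime import date, timedelta


@dataclass(frozen=True)
class Trial:
    """Hypothetical record, assumed to be extracted from email upstream."""
    merchant: str
    started: date
    length_days: int

    @property
    def renews_on(self) -> date:
        # Assumption: renewal falls exactly length_days after the start date.
        return self.started + timedelta(days=self.length_days)


def reminders_due(trials: list[Trial], today: date) -> list[str]:
    """Return one text message for each trial that renews tomorrow."""
    tomorrow = today + timedelta(days=1)
    return [
        f"Your {t.merchant} trial renews tomorrow. Keep it or cancel?"
        for t in trials
        if t.renews_on == tomorrow
    ]


if __name__ == "__main__":
    # A 7-day trial started on January 1 renews on January 8.
    trials = [Trial("ExampleStream", date(2025, 1, 1), 7)]
    print(reminders_due(trials, date(2025, 1, 7)))
```

In a design like this, a model is needed only to read the email; deciding when to send the text is plain date arithmetic.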

Chase Adams, Rocket Money: I don't want to make anyone open a dashboard or read a graph. Rowan should be the thing that notices a subscription you forgot about, or flags a charge that looks off, and just tells you. The experience we're going for is that you get the value without having to think about it.

"With the least amount of context, Claude tends to get the most things right."
Chase Adams, VP of AI Engineering, Rocket Money

You tested every major model at your last company. Why go all in on Claude?

Dignan: Being co-founders of an AI automation platform meant we had to build integrations for every company’s models, so our hands were in the “dirt” constantly. When you work with every provider in that way, you develop an intuitive sense of how each one behaves. Claude's approach to agentic engineering kept producing higher quality and higher reliability, and it was the most natural to build on. Pair that with the rate of development, the consistency, and a philosophical position that aligned with ours, and it was an easy call. There are plenty of decent models out there, but who can we count on to reliably keep delivering progress?

How do you make product bets in an environment where models are constantly improving?

Dignan: When we plan, we don't design only for today's models. We assume that even without AGI or ASI (artificial superintelligence), the models get 10-20% better over the next couple of years. Then we ask what it looks like to manage money in that world. In two or three years, the idea that people will still pick up their phone and wonder what's happening with their money seems unrealistic.

Most teams build one big agent with a lot of tools. How is Rowan put together differently?

Adams: Rather than a monolithic agent that you throw all the tools at and hope it figures things out, we built an agent-workflow hybrid. A classifier running on Haiku 4.5 reads each request and decides which subagent should handle it. We use Sonnet 5 for most subagents, and for a financial task that needs real reasoning we reach for Opus. On the way out, a single subagent acts as a response formatter so the voice and tone stay tight. Everything is single-responsibility. I would rather have five back-to-back calls with small context than one call with a huge context, because of recency and primacy effects. With the least context, Claude tends to get the most things right.
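
The classify, delegate, format flow Adams describes might look roughly like this sketch. The route names, prompts, `handle`, and the injected `call` function are hypothetical; the model strings are informal tier labels rather than API model IDs, and the formatter's model is left as a placeholder.

```python
from dataclasses import dataclass
from typing import Callable

# Hypothetical interface: (model tier, system prompt, input text) -> reply text.
ModelCall = Callable[[str, str, str], str]


@dataclass(frozen=True)
class Subagent:
    model: str   # informal tier label, not a real model ID
    system: str  # one narrow, single-responsibility prompt


# Hypothetical routes: Sonnet for most work, Opus where real reasoning is needed.
SUBAGENTS = {
    "spending": Subagent("sonnet", "Answer questions about past spending."),
    "cancel": Subagent("sonnet", "Cancel the named subscription."),
    "planning": Subagent("opus", "Reason through a financial decision."),
}
CLASSIFY = "Reply with exactly one of: " + ", ".join(SUBAGENTS)
FORMAT = "Rewrite as a short, friendly text message."


def handle(request: str, call: ModelCall) -> str:
    # 1. A small model picks the route and does nothing else.
    route = call("haiku", CLASSIFY, request).strip().lower()
    if route not in SUBAGENTS:
        raise ValueError(f"unknown route: {route!r}")
    # 2. The chosen subagent sees only its own prompt and the request.
    agent = SUBAGENTS[route]
    draft = call(agent.model, agent.system, request)
    # 3. One formatter owns voice and tone.
    return call("formatter-model", FORMAT, draft)


def fake_call(model: str, system: str, text: str) -> str:
    """Offline stand-in for a model so the sketch runs without an API."""
    if system == CLASSIFY:
        return "cancel" if "cancel" in text.lower() else "spending"
    if system == FORMAT:
        return f"Rowan: {text}"
    return f"[{model}] handled"


if __name__ == "__main__":
    print(handle("Can you cancel this subscription?", fake_call))
```

Each call carries one short prompt and one input, so there is little material in the middle of the context, where recency and primacy effects would make it easiest to overlook.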

Dignan: It is much more common right now to use a simple harness, give the orchestrator a bunch of tools, and cross your fingers. But we're in finance. Our accuracy needs to be 100%. We built a blueprint and a harness that is a little unusual to pull that off. When we don't get what we want, we can trace the thread of exactly where it went wrong to a specific classifier or a specific call, and fix it for everyone.
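
One way to get that kind of traceability, as a sketch: record the input and output of every step, then compare the record against known-good outputs to find the first step that diverged. `Trace`, `first_bad_step`, and the step names are hypothetical; the interview does not describe Rocket Money's tracing tools.

```python
from dataclasses import dataclass, field
from typing import Callable, Optional


@dataclass(frozen=True)
class Step:
    name: str
    input: str
    output: str


@dataclass
class Trace:
    """Hypothetical recorder for one request's chain of calls."""
    steps: list[Step] = field(default_factory=list)

    def run(self, name: str, fn: Callable[[str], str], value: str) -> str:
        # Execute the step and keep what went in and what came out.
        output = fn(value)
        self.steps.append(Step(name, value, output))
        return output


def first_bad_step(trace: Trace, expected: dict[str, str]) -> Optional[Step]:
    """Return the earliest step whose output differs from its expected value."""
    for step in trace.steps:
        if step.name in expected and step.output != expected[step.name]:
            return step
    return None


if __name__ == "__main__":
    trace = Trace()
    # A deliberately wrong stand-in classifier misroutes the request.
    route = trace.run("classifier", lambda _: "spending", "Cancel my gym plan")
    trace.run("subagent", lambda r: f"ran {r}", route)
    expected = {"classifier": "cancel", "subagent": "ran cancel"}
    print(first_bad_step(trace, expected))
```

Both steps produce the wrong output in this example, but only the classifier is reported, because the subagent's error is inherited from it.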

You call your philosophy "third way engineering." What does that mean?

Dignan: Most people are either agent-pilled or programmatically stuck in the past, and neither is right. Picture ASI showing up tomorrow. The world's most incredible intelligence would not cancel a streaming subscription by hand in the browser, then do it again by hand the next time, and again. It would notice the pattern and write code to automate it. So let's behave as if that intelligence is already here, and let the agent do only the job it needs to do—which is fixing the programmatic part when it breaks.

Adams: A cancellation should be codified into a procedure a computer runs over and over until it breaks. Usually it’s because a website changed. At that point an agent steps in, figures out where it broke, self-heals the process, and turns it back into code so it can run on autopilot again. Agent Skills was where this clicked for us. With Skills, it isn't just markdown files anymore, you can put scripts in it. We looked at that and realized we were already doing this, so we turned the idea into a document the whole team follows.
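
A toy version of that self-healing loop, under heavy simplification: a procedure is a list of page selectors rather than a script, a website is the set of selectors it currently exposes, and the agent is an injected `repair` function. All names, selectors, and the repair limit are hypothetical.

```python
from typing import Callable

# Hypothetical agent interface: (broken selector, current page) -> replacement.
Repair = Callable[[str, set[str]], str]


class StepFailed(Exception):
    def __init__(self, index: int):
        super().__init__(f"step {index} failed")
        self.index = index


def run_steps(steps: list[str], page: set[str]) -> None:
    """Deterministic path: no model involved. 'Clicking' is a lookup here."""
    for index, selector in enumerate(steps):
        if selector not in page:
            raise StepFailed(index)


def cancel(merchant: str, page: set[str], store: dict[str, list[str]],
           repair: Repair, max_repairs: int = 3) -> bool:
    steps = list(store[merchant])  # work on a copy until the fix is proven
    repairs = 0
    while True:
        try:
            run_steps(steps, page)
        except StepFailed as failure:
            if repairs == max_repairs:  # assumed limit; give up and escalate
                return False
            # The agent is invoked only for the step that broke.
            steps[failure.index] = repair(steps[failure.index], page)
            repairs += 1
        else:
            store[merchant] = steps  # persist so later runs need no agent
            return True


if __name__ == "__main__":
    store = {"ExampleStream": ["#account", "#cancel"]}
    redesigned = {"#account", "#end-membership"}
    print(cancel("ExampleStream", redesigned, store,
                 lambda old, page: "#end-membership"))
    print(store["ExampleStream"])
```

Saving the patched procedure only after a successful run keeps a bad repair from replacing the stored one, and the agent's cost is paid once per site change instead of once per cancellation.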

Personal finance is a high-trust domain. How do you keep accuracy high and decide what to automate?

Adams: We rely a lot on structured output, which lets us run evals against deterministic results instead of asking a model to judge itself. We also built distinct classifier fall-throughs that catch off-topic requests early, so a conversation never drifts away from money. We haven't had any meaningful hallucination patterns with our beta users so far. And when someone thinks they've found one, it turns out to be a data problem under the hood, not the model making something up. For the agentic actions, we use Claude to classify whether an agent actually completed the work, like whether a cancellation succeeded. If it didn't, the agent classifies why not. Then it hands off to a human in the loop to decide what happens next.
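
The three safeguards Adams lists (evals against deterministic results from structured output, an early fall-through for off-topic requests, and a human handoff for incomplete actions) could be sketched like this. The JSON fields, intent names, and functions are assumptions for illustration, and model replies are passed in as plain strings.

```python
import json
from typing import Callable

INTENTS = {"spending", "cancel", "negotiate"}  # hypothetical money intents
FALL_THROUGH = "fall_through"


def parse_intent(raw: str) -> str:
    """Map a reply like {"intent": "cancel"} (assumed schema) to an intent."""
    try:
        intent = json.loads(raw)["intent"]
    except (json.JSONDecodeError, KeyError, TypeError):
        return FALL_THROUGH  # malformed output never reaches a subagent
    if isinstance(intent, str) and intent in INTENTS:
        return intent
    return FALL_THROUGH  # off-topic requests stop here


def accuracy(cases: list[tuple[str, str]], model: Callable[[str], str]) -> float:
    """Exact-match eval against labeled cases: no model judges the result."""
    hits = sum(parse_intent(model(text)) == label for text, label in cases)
    return hits / len(cases)


def triage(task_id: str, verdict_json: str, human_queue: list[dict]) -> bool:
    """Read a verdict like {"completed": false, "reason": "..."} (assumed schema)."""
    verdict = json.loads(verdict_json)
    if verdict.get("completed") is True:
        return True
    # Anything short of an explicit success goes to a person, with the reason.
    human_queue.append({"task": task_id, "reason": verdict.get("reason", "unknown")})
    return False


if __name__ == "__main__":
    queue: list[dict] = []
    print(parse_intent('{"intent": "recipes"}'))
    triage("task-1", '{"completed": false, "reason": "login_required"}', queue)
    print(queue)
```

Because the model's answer is reduced to a fixed label, scoring is a string comparison, and the same recorded outputs always yield the same score.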

Why do you part ways with the industry on how to build agents?

Adams: I have a counterintuitive belief, which is that by the time agents are good enough to be good enough, they won't need most of what we are doing now. What I see across the industry is that if you can get an agent 70% of the way there, people say, "That's great." But if you are building something focused, where people genuinely care about it being right, there is a lot more complexity in keeping it from going off the rails. A generic harness hides that complexity. That is why we built the system the way we did.

As Rowan starts taking actions out in the world, it will run into other companies' agents. How does that change things?

Dignan: These spaces are very tractable. Once Rowan starts taking action at scale, it opens up different possibilities. If our agent is going to call some company's line 30,000 times a day, at some point, the best move is to agree to handle it at the API layer and do it programmatically on behalf of users. There is a genuinely interesting game theory coming: when the insurance company's bot is answering the phone, and that's an agent, and our agent is the one calling, what is the most elegant way to solve that? I look forward to seeing how we apply pressure to the system and how the system reacts for the benefit of consumers.

Where do you want to take Rowan?

Adams: The best use of AI is carving out the small things you carry in your head and shouldn't have to. I don't want to remember that three birthdays land in one month and that my budget should flex for it. We do those things in our heads, we do them badly, and they stress us out. Rowan can take them off your plate.

Dignan: The scope within money alone is almost endless, so the discipline is staying focused rather than saying yes to everything. Our hypothesis is that people will eventually hire a handful of specialized agents for the major roles in their life, not have one agent for everything. Even a billionaire wouldn't hire one person to handle their food, their health, their money, and their business. Specialization is what keeps each one focused and high quality, so we will put real walls around what Rowan is and stay focused.

Rocket Money Q&A | Claude Platform (API) | Claude by Anthropic