Q&A | Claude Platform

How Rogo evaluates frontier models for institutional finance

Industry: Software
Company size: Startup
Product: Claude Platform
Location: North America

50,000+ queries per day across research, analysis, and artifact generation

35,000+ financial professionals at major banks, investment firms, and advisory practices

Rogo is an AI platform built specifically for finance. More than 35,000 financial professionals at major banks, investment firms, and advisory practices run over 50,000 queries a day on the platform. We spoke with Strib Walker, Head of Product at Rogo, about what makes financial AI different, how Rogo evaluates models, and where the work is headed.

Anthropic: What do most people get wrong about applying AI to finance?

Strib Walker, Rogo: Finance demands very bespoke tools, and the difference between “looks right” and “is right” is enormous. A lot of what makes something “right” in finance is highly specific to the context. It varies by specialty, firm, industry, team, and even individual senior preferences. General models may understand standard financial line items from a 10-K, but they often miss nuances like which ratios matter most, which peers are appropriate, or how information should be presented. Those details are critical to professionals and can change the interpretation entirely.
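
One way to picture this context dependence is as layered defaults, where a more specific context overrides a more general one. The sketch below is an editorial illustration, not Rogo's design: the setting names, their values, the `resolve` helper, and the precedence order are all hypothetical.

```python
from collections import ChainMap

# Hypothetical settings; each layer lists only the values it overrides.
generic = {"key_ratio": "P/E", "peer_set": "broad index", "units": "USD"}
industry = {"key_ratio": "EV/EBITDA"}
firm = {"units": "USD millions"}
team = {"peer_set": "team-curated peers"}
senior_reviewer = {"key_ratio": "EV/Revenue"}


def resolve(*layers):
    """Merge layers given most-specific first; the first layer with a key wins."""
    return dict(ChainMap(*layers))


# Assumed precedence: individual > team > firm > industry > generic.
settings = resolve(senior_reviewer, team, firm, industry, generic)
print(settings["key_ratio"])  # prints "EV/Revenue"
```

Output built only from the generic layer could look plausible here while missing every override the people reading it expect.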

Where does Claude fit into what you’re building?

Walker: What we do in plain terms is help institutions operationalize AI inside their firms. Claude Opus 4.7 and Sonnet 4.6 are integrated across the Rogo platform, where they power parts of the core research, analysis, and artifact-generation experience our customers rely on every day. Anthropic models are available through Felix, our agent orchestrator for end-to-end financial workflows. Felix takes on the kinds of multi-step assignments that define the work in finance: building decks, financial models, and documents from start to finish with the structure, formatting, and rigor the work demands. Claude is one of several frontier models Rogo draws on inside Felix.

What specifically drew you to Claude?

Walker: Two things. The first was long-context reasoning over the documents that finance lives in: data rooms, multi-year filing sets, transcript archives, internal research libraries. Reasoning effectively over a fully utilized context window is exactly what diligence and deep research demand.

The second, and the one that most directly tipped the decision, was artifact creation. In our most recent benchmarks, we focused specifically on artifact generation in PowerPoint and Excel, reflecting the primary formats used in real-world financial analysis and reporting. Claude showed strong improvements in PowerPoint generation.

Success for us had three components: measurable improvement on our internal finance benchmarks; production-grade quality on artifact generation as graded by our finance evaluators; and a deployment that met the security, privacy, and compliance bar our customers require, at the speed they expect us to move.

You have former bankers working alongside AI researchers. What does that collaboration actually look like?

Walker: To close that gap between looking right and actually right that I mentioned, we have an entire team of former bankers, investors, and research analysts embedded alongside our AI researchers and engineers. They work together on model evaluation, prompting, artifact pipelines, and workflow design, mapping how the work is actually done on the desk onto what frontier models like Claude can do.

How has the work evolved since the early days?

Walker: Early on, the work was proving frontier models could do serious finance work at all. As the underlying models matured, our focus moved up the stack: orchestrating multiple models, building deeper firm-specific intelligence, and turning point capabilities into end-to-end agentic workflows. That trajectory is what led us to Felix, and to the deeper integration of Claude into the platform.

Can you walk us through a specific workflow in Felix?

Walker: A user would typically start with some guidance and raw inputs: financials, documents, a banker brief, or other data room materials. From there, research is conducted within the platform, and financial data is pulled and substantiated directly from the inputs. Supporting materials and backups are built alongside the core narrative. Then Rogo shells out the deck and starts populating it with the appropriate inputs. The output of this work is almost always a deck or a financial model, and we needed a system that could produce structured PowerPoint and Excel output at institutional quality, not a generic approximation of it.
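
The data flow in that workflow can be sketched in a few lines: pull figures with their sources, lay out a deck shell, then fill it and record the backup. This is a minimal editorial sketch, not Felix's implementation. It assumes the inputs are already parsed into name/value pairs, and every class, function, file name, and number is hypothetical.

```python
from dataclasses import dataclass


@dataclass(frozen=True)
class Figure:
    """A number paired with the input document it came from (hypothetical type)."""
    name: str
    value: float
    source: str


def pull_figures(inputs):
    """Collect figures with provenance; reject inputs that disagree."""
    figures = {}
    for doc, values in inputs.items():
        for name, value in values.items():
            seen = figures.setdefault(name, Figure(name, value, doc))
            if seen.value != value:
                raise ValueError(f"{name}: {seen.source} and {doc} disagree")
    return figures


def populate(shell, figures):
    """Fill each slide, build the backup, and list figures with no source."""
    deck, backup, missing = {}, {}, []
    for title, needed in shell.items():
        deck[title] = {}
        for name in needed:
            if name in figures:
                deck[title][name] = figures[name].value
                backup[name] = figures[name].source
            else:
                # Leave a gap rather than insert an unsupported number.
                missing.append((title, name))
    return deck, backup, missing


# Placeholder inputs and slide outline, for illustration only.
inputs = {
    "financials.xlsx": {"revenue": 120.0, "ebitda": 30.0},
    "brief.docx": {"revenue": 120.0},
}
shell = {"Overview": ["revenue", "ebitda"], "Leverage": ["net_debt"]}

deck, backup, missing = populate(shell, pull_figures(inputs))
print(missing)  # prints [('Leverage', 'net_debt')]
```

Keeping the source next to each value means the backup falls out of the same pass that fills the slides.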

How do you evaluate which model to use for which task?

Walker: We’re a model-agnostic business. We run dedicated testing to evaluate each model’s performance across core financial workflows, and we dynamically route tasks to the systems that perform best for a given job.

Our evaluation framework goes beyond measuring raw financial intelligence. We place a strong emphasis on artifact creation, which is central to how financial work is actually consumed. Our internal testing assesses not only correctness but also the structure, clarity, and usability of generated outputs.
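
A simple way to combine these two ideas is to score each model per task on the four criteria named above and route each task to the top scorer. The weighted average used here is an assumption, not Rogo's method, and the weights, task names, model names, and scores are placeholders rather than benchmark results.

```python
# Assumed weights over the four criteria; they sum to 1.
WEIGHTS = {"correctness": 0.4, "structure": 0.2, "clarity": 0.2, "usability": 0.2}

# Placeholder evaluation scores in [0, 1]; not real benchmark data.
EVALS = {
    "deck": {
        "model_a": {"correctness": 0.8, "structure": 0.9, "clarity": 0.9, "usability": 0.9},
        "model_b": {"correctness": 0.9, "structure": 0.6, "clarity": 0.7, "usability": 0.6},
    },
    "research": {
        "model_a": {"correctness": 0.7, "structure": 0.8, "clarity": 0.8, "usability": 0.8},
        "model_b": {"correctness": 0.9, "structure": 0.8, "clarity": 0.8, "usability": 0.8},
    },
}


def overall(scores):
    """Weighted average of one model's criterion scores on one task."""
    return sum(weight * scores[name] for name, weight in WEIGHTS.items())


def route(task):
    """Return the model with the highest overall score for this task."""
    candidates = EVALS[task]
    return max(candidates, key=lambda model: overall(candidates[model]))


print(route("deck"))      # prints "model_a"
print(route("research"))  # prints "model_b"
```

In the placeholder numbers, `model_a` wins the deck task despite a lower correctness score, which shows how grading structure, clarity, and usability can change the routing decision.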

What can your customers do now that wasn’t possible before?

Walker: This is really about enabling workflows that didn’t exist before, not just speeding things up. Users can now create and iterate on full outputs, decks, financial models, much earlier in the process. They can explore multiple directions in parallel without the usual time constraints. That changes how work gets scoped and executed. It opens up a more iterative and exploratory way of working. Users often go from skepticism to excitement once they see something usable emerge, and that shift tends to stick once they validate the results.

If you were advising another financial institution just getting started with AI, what would you tell them?

Walker: A big part of getting started with AI is operationalizing it effectively. Having strong underlying intelligence is important, but making it usable in real workflows takes time and effort. That means building processes, integrations, and validation layers around it.
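
As one possible form of a validation layer, deterministic checks can run over generated numbers before a person reviews them. This is an editorial sketch rather than anything Rogo describes; the field names, the two checks, the rounding tolerance, and the figures are all hypothetical.

```python
import math

TOLERANCE = 0.5  # Assumed rounding allowance, in the output's reporting units.


def balance_sheet_balances(output):
    """Accounting identity: assets = liabilities + equity."""
    total = output["liabilities"] + output["equity"]
    return math.isclose(output["assets"], total, abs_tol=TOLERANCE)


def segments_sum_to_revenue(output):
    """Segment revenues should add up to reported total revenue."""
    total = sum(output["segment_revenue"])
    return math.isclose(output["revenue"], total, abs_tol=TOLERANCE)


CHECKS = [balance_sheet_balances, segments_sum_to_revenue]


def validate(output):
    """Return the names of failed checks; an empty list means all passed."""
    return [check.__name__ for check in CHECKS if not check(output)]


# Placeholder draft whose segments (70 + 40) do not reach total revenue (120).
draft = {
    "assets": 500.0,
    "liabilities": 300.0,
    "equity": 200.0,
    "revenue": 120.0,
    "segment_revenue": [70.0, 40.0],
}
print(validate(draft))  # prints ['segments_sum_to_revenue']
```

Checks like these catch internal inconsistencies only; judgment calls such as peer selection still need a human reviewer.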

What’s next for Rogo?

Walker: We’re extending Felix and the broader platform deeper into the work financial institutions actually do: not just material creation, but the full arc of a deal process, from origination through execution. Claude’s strengths in long-context reasoning and artifact generation are a part of what makes that possible, and we expect the workflows we take on to get longer and more complex.
