Case Study

Re-engineering how a global enterprise builds itself

Results

  • +151%: Effective output per developer year over year
  • 18x faster: API migration (an estimated 231 person-days of work completed in 13 days)
  • 2x: Quarter-over-quarter growth in productivity gains (estimated 8.1 million hours annualized)
  • 99%: Salesforce employees using Slackbot

Background

Salesforce embraced AI early, rebuilding how it develops software with Claude Code, extending Claude to teams beyond engineering, and launching Agentforce to help organizations build, deploy, and govern trusted AI agents. Today, more than 60% of Salesforce’s 83,000 employees use Claude, and the company is making Claude Code and Claude Enterprise available to all of its developers and knowledge workers as its preferred AI assistant and productivity tools.

Impact

Salesforce made Claude Code its primary AI agent across engineering because of its ability to reason reliably over the company’s enormous codebase. Over the last year, pull requests merged per developer rose 79%, lifting effective output per developer by 151%. One product team used a Claude-based rule framework to migrate 33 API endpoints in 13 days, work it had estimated at 231 person-days. Quality rose alongside productivity: incidents fell 5% even as pull request volume climbed. Claude is also the default coding model inside Agentforce Vibes, Salesforce’s own development environment.
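
As a rough check, the 18x headline figure for the API migration appears to follow from the two numbers above. This sketch assumes the figure is simply the team’s estimate divided by the actual duration, and that the 231 person-days and the 13 days are directly comparable; the symbol S for the speedup is introduced here only for illustration.

$$
% Assumption: speedup = estimated effort / actual duration, treating both as comparable units
S = \frac{231}{13} \approx 17.8 \approx 18
$$

If the 13 days are calendar days worked by several people, the ratio is better read as a comparison of estimated effort to elapsed time than as a like-for-like reduction in effort.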

Beyond engineering, Claude powers Slackbot, the AI assistant built into Slack. Nearly every Salesforce employee uses Slackbot, which is driving an estimated 8.1 million hours of annualized productivity gains, up more than 2x quarter over quarter. Slack was also the launch partner for Claude Tag, which lets teams hand work to @Claude in any channel, and the Slack MCP in Claude Enterprise lets employees pull Slack context into Claude and act on it directly.

In October 2025, Salesforce named Claude a preferred model for Agentforce 360 and the first model fully contained inside its trust boundary. Claude traffic stays within Salesforce-managed virtual private clouds under the company’s existing security controls, which lets regulated customers in financial services, healthcare, and life sciences run agents on Claude.

In August 2026, the companies deepened the partnership with Claudeforce, bringing Salesforce’s data, workflows, business logic, and governance directly into Claude. This positions Claude as the preferred model for third-party AI experiences built on Headless Toolkit, which exposes the full capabilities of the Salesforce platform so humans and agents can build, act, and deliver experiences on any surface. Claudeforce launched with Salesforce in Claude, a plugin with 37 prebuilt sales skills that lets sellers and agents reason over the full revenue cycle, automate pipeline updates, and take governed action from within Claude.

Story originally published Oct. 26, 2026

“By fusing Claude’s extraordinary reasoning with the trusted data, workflows, and governance every enterprise runs on, we’re delivering a dynamic interface that thinks, reasons, and acts. This is how every business will run.”
Marc Benioff, Chair & CEO, Salesforce