Case study | Claude Code

How Satispay’s engineers write 75% of their code with Claude

Industry: Financial services
Company size: Medium
Location: EMEA

75%+ of code committed each month is generated with Claude

10x faster core payment service modernization, from a four-week estimate to under four days

Satispay is Italy’s leading independent payment network, with 6 million consumers and more than 450,000 merchants using its app to pay in stores, send money, and manage everyday finances. Behind the product is an engineering organization maintaining a mature Java and Spring estate that processes every payment on the network. Claude Code now runs on every engineering laptop, and Claude Cowork has spread organically across several business units.

With Claude, Satispay:

  • Generates over 75% of the code committed to its repositories each month
  • Achieved 10x faster modernization of the core transaction service, safely completing a Java 8 to Java 21 and major Spring upgrade in under four days against a four-week estimate
  • Cut the time to build a data transformation Lambda from between three and five days to under an hour
  • Completed an 18-month code update roadmap in 7 months
  • Saw over 90% Claude Code adoption across engineering, with full rollout in 30 days managed by IT support

The challenge

A junior team on a mature payments codebase

When Chief Technology Officer Fabio Rapposelli joined in 2025, the team was weighted toward earlier-career engineers, and the codebase included legacy services that were hard to maintain. With much of the work focused on maintenance and incremental development, early-career engineers spent more time reading code than writing it, and senior review had become the bottleneck.

“A junior engineer facing an unfamiliar service needs help understanding the system, not help finishing a line of code,” Rapposelli said. Earlier experiments with autocomplete-style AI coding tools had stayed in pockets and never addressed that gap.

The default workflow showed the strain. An engineer would pick up a ticket, spend significant time getting oriented in a service they had never touched, draft a change, and wait for a senior engineer to review it. That review was doing three jobs at once: teaching, quality gating, and context transfer. Roadmap velocity suffered, and senior time went to enabling others rather than to building.

The solution

Making Claude available from day one

Satispay ran a structured 30-day evaluation in mid-2025 comparing Claude Code against another AI coding tool on real tickets across its Java and Spring services. The rubric covered code generation quality, refactoring, adherence to internal patterns, multi-file context understanding, test generation, and documentation. Claude won on every dimension except IDE integration. “Claude Code’s output, both the code it wrote and the reviews it produced, was considered best across the board,” Rapposelli explained. “Claude’s reviews caught real issues, with real explanations, at a quality our engineers recognized as genuinely useful. Other tools weren’t playing in the same league.”

Rollout took 30 days from decision to full coverage and was handled by IT support. Claude Code ships to every engineering laptop through Satispay’s managed device fleet, so it is available on an engineer’s first day with nothing to configure. Engineers use it to write new code, modify existing services, navigate unfamiliar parts of the codebase, and run a Claude review pass before human review. They reach for Opus or Sonnet depending on the task, with full access to the 1M-token context window. Spend is managed at the budget level rather than per seat, so no one pauses mid-task to justify reaching for a more capable model.

The cultural work mattered as much as the rollout. Satispay added AI proficiency to its engineering performance framework, and the operating rule is explicit: engineers own what lands in the repository. “The model is an accelerator, not an authority,” Rapposelli said.

Beyond the default tooling, the team builds reusable assets. Standard Java scaffolding for new services and tests starts from an encoded pattern instead of a blank file. Modernization approaches get packaged into subagents so the next team inherits the work. The most concrete example is data transformation: AWS Lambda functions that engineers used to write by hand are now generated from a specification by an internal subagent connected to an MCP server. “Lambdas would routinely take over three days to build,” Rapposelli explained. “Now it takes less than an hour.”
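
To make the idea concrete, here is a minimal sketch of what a small specification and the transformation code derived from it might look like. Satispay’s actual spec format, subagent, and MCP server are not shown; the spec, the field names, the EUR default, and the PaymentTransform class are all hypothetical, and the AWS handler wrapper is left out so the example runs on its own.

```java
import java.math.BigDecimal;
import java.util.LinkedHashMap;
import java.util.Locale;
import java.util.Map;

// Hypothetical spec (illustrative only, not Satispay's format):
//   id           -> transactionId  (copy as is, required)
//   amount_cents -> amount         (integer cents to a two-decimal string, required)
//   currency     -> currency       (uppercase, defaults to EUR)
class PaymentTransform {

    // One statement group per spec rule, so a reviewer can compare code and spec directly.
    static Map<String, String> transform(Map<String, String> input) {
        Map<String, String> output = new LinkedHashMap<>();
        output.put("transactionId", required(input, "id"));

        // BigDecimal.valueOf(unscaled, scale) avoids floating-point rounding on money.
        long cents = Long.parseLong(required(input, "amount_cents"));
        output.put("amount", BigDecimal.valueOf(cents, 2).toPlainString());

        String currency = input.getOrDefault("currency", "EUR");
        output.put("currency", currency.toUpperCase(Locale.ROOT));
        return output;
    }

    // Fails fast when a field the spec marks as required is missing or blank.
    private static String required(Map<String, String> input, String key) {
        String value = input.get(key);
        if (value == null || value.isBlank()) {
            throw new IllegalArgumentException("Missing required field: " + key);
        }
        return value;
    }

    public static void main(String[] args) {
        // prints {transactionId=tx-1, amount=12.50, currency=EUR}
        System.out.println(transform(Map.of("id", "tx-1", "amount_cents", "1250")));
    }
}
```

Code of this shape is a plausible fit for generation because each rule maps to a few predictable lines, and keeping the logic in a pure function lets the engineer who owns the change test it without deploying anything.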

The expansion beyond engineering surprised even Rapposelli. Once Claude skills became visible internally, requests came in at a rate of roughly 20 a day from finance, legal, marketing, and operations, including the CFO asking for access to financial analysis skills he had spotted himself. “People across the company knew they had AI-shaped problems,” Rapposelli said. “When the tool showed up, they didn’t need permission to solve them.”


The outcome

Updating the system behind every payment

The clearest single proof point is the evolution of Satispay’s core transaction service, the system that runs every payment on the network. The team took it from Java 8 to Java 21 and through a major Spring upgrade in under four days, against an original estimate of four weeks. The broader update program tells the same story at a larger scale: goals the team had set for an 18-month horizon were complete in 7 months, fast enough that an external consulting engagement brought in for the work was no longer needed.
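
As a rough illustration of one kind of change such an upgrade can involve, the sketch below rewrites Java 8-style logic with language features added between Java 8 and Java 21, keeping both versions so their results can be compared. It is not Satispay’s code: the Entry record, the Kind values, and the method names are hypothetical, and the Spring and dependency side of the upgrade is not covered.

```java
import java.util.List;

class Modernization {

    // Hypothetical ledger model. Both methods share the record for brevity;
    // on Java 8 it would be a hand-written class with getters, equals, and hashCode.
    enum Kind { CHARGE, REFUND, PENDING }

    record Entry(String id, long cents, Kind kind) {}

    // Java 8 style: mutable accumulator and a switch statement with breaks.
    static long netCentsLegacy(List<Entry> entries) {
        long total = 0;
        for (Entry entry : entries) {
            switch (entry.kind()) {
                case CHARGE:
                    total += entry.cents();
                    break;
                case REFUND:
                    total -= entry.cents();
                    break;
                default:
                    break; // silently ignores any other kind
            }
        }
        return total;
    }

    // Modern style: a switch expression with no default must list every enum constant.
    static long netCentsModern(List<Entry> entries) {
        return entries.stream()
                .mapToLong(entry -> switch (entry.kind()) {
                    case CHARGE -> entry.cents();
                    case REFUND -> -entry.cents();
                    case PENDING -> 0L;
                })
                .sum();
    }

    public static void main(String[] args) {
        List<Entry> sample = List.of(
                new Entry("a", 1000, Kind.CHARGE),
                new Entry("b", 250, Kind.REFUND),
                new Entry("c", 400, Kind.PENDING));
        System.out.println(netCentsLegacy(sample)); // prints 750
        System.out.println(netCentsModern(sample)); // prints 750
    }
}
```

Running old and new versions on the same inputs is one way to check that a rewrite preserves behavior. The switch expression also turns an unhandled new Kind value into a compile error, where the legacy version would skip it without warning.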

Across the organization, more than 75% of code committed each month is generated with Claude, and adoption sits above 90% of engineers. Senior engineers are spending more of their time on architecture, and early-career engineers are operating with far more independence on a codebase that used to slow them down. The team now plans to ship roughly 50% more features in the first half of the year.

“We’re moving to a model where the engineer becomes an engineering manager of agents,” said Rapposelli. “Individual engineers are operating above their years because the agents close the gap.”

Looking ahead: From task automation to agentic workflows

Two pilots already running point to what comes next. Issue-to-PR automation has Claude draft pull requests from tickets filed by other teams, with engineers owning the review and the merge. Agentic fraud investigation moves a workflow tied directly to financial loss from human-in-every-step to agent-led, with people kept in the loop on the decisions that warrant it. “Right now we’re focused on automating the task and keeping a human in the loop for critical decisions,” Rapposelli said. “The work ahead is understanding which decisions genuinely need a person, and which ones we’ve simply been used to making ourselves.”
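
One simple way to picture that boundary is a rule-based gate that decides which proposed actions an agent may complete and which go to a person. The sketch below assumes three criteria (reversibility, amount at risk, and the agent’s confidence); these criteria, the thresholds, and all the names are hypothetical and do not describe Satispay’s pilot.

```java
class ReviewGate {

    enum Route { AGENT, HUMAN_REVIEW }

    // Hypothetical summary of an action an agent proposes during an investigation.
    record ProposedAction(boolean reversible, long centsAtRisk, double confidence) {}

    // Placeholder thresholds, chosen only for illustration.
    static final long MAX_AGENT_CENTS = 10_000;
    static final double MIN_CONFIDENCE = 0.9;

    // The agent proceeds only when every condition holds; anything else goes to a person.
    static Route route(ProposedAction action) {
        boolean lowRisk = action.reversible()
                && action.centsAtRisk() <= MAX_AGENT_CENTS
                && action.confidence() >= MIN_CONFIDENCE;
        return lowRisk ? Route.AGENT : Route.HUMAN_REVIEW;
    }

    public static void main(String[] args) {
        System.out.println(route(new ProposedAction(true, 2_500, 0.95)));  // prints AGENT
        System.out.println(route(new ProposedAction(false, 2_500, 0.99))); // prints HUMAN_REVIEW
    }
}
```

Defaulting to human review keeps the gate conservative, and writing the criteria down gives a team something explicit to loosen as it learns which decisions need a person.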
