Case study | Claude Platform

Section helps companies navigate AI transformation with Claude

Industry: Professional services
Company size: Small
Product: Claude Platform
Location: North America

82% adoption

of Claude among team members, vs. a 5% workforce benchmark

50% productivity

gain achieved by half the team

Section, an AI workforce transformation company, uses Claude to help companies and individuals become proficient, confident, and effective with AI. Claude informs the development of Section’s AI upskilling programs, supports its advice to clients on AI transformation, and powers its new AI coach, ProfAI.

Section’s approach to AI transformation starts with building a fully AI-powered workforce internally and extends to integrating AI into all of its products and services. By partnering with Anthropic, Section has seen:

  • 82% of team members use Claude, compared to a 5% benchmark for the overall workforce
  • 50% of the team achieve a productivity gain of at least 10%

Helping organizations build AI-powered workforces

Section was founded nearly six years ago as a leadership training provider building the business school of the future. In early 2023, the company pivoted to AI upskilling after its CEO, Greg Shove, started exploring generative AI.

“I quickly realized that AI was a technological shift akin to the early internet, which at the time was a huge boon to my career,” says Shove. “I told the team, ‘We’ll be infusing AI into every aspect of our business, from optimizing internal operations to completely reimagining our learning experience.’”

Over the last two years, Section has evolved to help companies build AI transformation plans, upskill their workforces, and redesign high-impact workflows around AI.

“AI is crashing into the workforce, but the workforce isn’t ready. According to our data, less than 10% of workers are AI-proficient,” says Taylor Malmsheimer, COO at Section.

Choosing Claude as a strategic thought partner

Section’s journey with Claude began with a spontaneous experiment. As Shove and Malmsheimer prepared for a board meeting in August 2023, they decided to test how AI might help. They uploaded their board materials to several AI platforms and asked each to role-play as a board member and provide likely questions and feedback.

The results were eye-opening. “Claude blew us away,” said Malmsheimer. After the board meeting, the two compared their notes against Claude’s predictions. “Claude identified 92% of the feedback the board brought up.” The moment was a catalyst for Section, showing that AI could go beyond simple automation and serve as a genuine strategic thought partner.

Claude stood out for its ability to engage in nuanced, strategic conversations. Malmsheimer said, “When I upload a document to ChatGPT versus Claude, Claude feels more true to how a business person would respond.” While Section uses multiple AI models, the team consistently turns to Claude for strategic thinking. The impact goes beyond metrics: it also builds confidence. Malmsheimer shared, “I’m a relatively new executive. I haven’t been in many board meetings. It’s valuable to feel more prepared and confident going into those conversations.”

This experience transformed Section’s view of AI’s role in business. Malmsheimer explained, “Before that, most of the use cases we shared internally were on our operations team. They were great, but very much ‘automated this process that took me forever.’ As leaders developing IP, this was a moment of ‘My God, this can be a partner in developing that IP, in this thinking and preparation.’”

Measuring ROI

Since then, Section has rolled out Claude for teams to all 25 of its employees. Internal use cases include:

  • The marketing team uses Claude Projects to build a “voice of the customer” repository of survey data and market research, and works with Claude to hone the company’s positioning and ideal customer profile
  • The education team uses Claude to develop the framework and flow of presentation decks for live lectures in Section bootcamp programs
  • The leadership team uses Claude as a strategic thought partner, getting feedback on new initiatives and strategic plans

Section’s use of Claude has fundamentally changed the company’s operations. Malmsheimer said, “If I took it away, there would be a clear impact on our productivity and efficiency.” The ROI is clear: half the team has achieved at least a 10% productivity gain.

The company spends about $20K per year on AI accounts, including Claude, for its 25-person team. With half the team already getting a 10% productivity gain, Section estimates it is saving $150K-$200K a year, the equivalent of one to two full-time employees.
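
The arithmetic behind this estimate can be sketched from the stated figures. The sketch assumes the gain is exactly 10% (the reported minimum) and that time saved converts linearly into full-time equivalents (FTEs). The function and field names are hypothetical, and the implied cost per FTE is derived here rather than reported by Section.

```python
def estimate_roi(team_size, share_with_gain, gain, annual_spend, savings_range):
    """Back-of-the-envelope ROI check (hypothetical helper, not Section's model)."""
    # Assumption: time saved converts linearly into full-time equivalents.
    fte_saved = team_size * share_with_gain * gain
    return {
        "fte_saved": fte_saved,
        "spend_per_person": annual_spend / team_size,
        # Annual cost per FTE needed for the stated savings to hold (derived, not reported).
        "implied_cost_per_fte": tuple(s / fte_saved for s in savings_range),
        # Savings left after paying for the AI accounts.
        "net_savings": tuple(s - annual_spend for s in savings_range),
        # Gross dollars saved per dollar spent on AI accounts.
        "return_multiple": tuple(s / annual_spend for s in savings_range),
    }


# Figures from the case study; using exactly 10% as the gain is an assumption.
roi = estimate_roi(
    team_size=25,
    share_with_gain=0.5,
    gain=0.10,
    annual_spend=20_000,
    savings_range=(150_000, 200_000),
)

print(f"FTEs saved: {roi['fte_saved']:.2f}")                # FTEs saved: 1.25
print(f"Spend per person: ${roi['spend_per_person']:,.0f}")  # Spend per person: $800
low, high = roi["implied_cost_per_fte"]
print(f"Implied cost per FTE: ${low:,.0f} to ${high:,.0f}")  # Implied cost per FTE: $120,000 to $160,000
```

Under these assumptions, the gain works out to about 1.25 FTEs, which falls within the stated headcount range, and the estimated savings come to roughly 7.5 to 10 times the annual spend on AI accounts.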

“We’re seeing the results already in our business model,” Malmsheimer said. “We’ll 8X the number of employees we upskill this year, yet we’re spending less on delivery and administration costs than we did last year.”

Building the future of AI workforce transformation

Section aims to transform how organizations and individuals adapt to AI. Through its partnership with Anthropic, the company is launching ProfAI, an AI-powered coach that delivers personalized, contextual learning at scale.

“With AI, we’ve been able to recreate the value of a personal, 1-on-1 tutor for every single student,” says Malmsheimer. While Section initially prototyped ProfAI with GPT-4, it ultimately chose Claude for its superior performance as a strategic thought partner. “We’ve found that Claude’s feedback and tone better aligns with what we need to create an engaging user experience.”

With plans to upskill 100,000 employees on AI this year and one million the next, Section and Anthropic are empowering a generation of confident workers to thrive in an AI-powered future.