Case study | Claude Platform

How Semgrep delivers AI-powered code security with Claude in Amazon Bedrock

Industry: Cybersecurity
Company size: Small
Product: Claude Platform
Location: North America

20% reduction in false positive security alerts

92% user agree rate on safe-to-ignore labeling

Semgrep, a leading cybersecurity company, uses Claude in Amazon Bedrock to power many of its AI-assisted features. These features help developers detect, filter, and fix code vulnerabilities more effectively while minimizing the false positives that waste engineering time.

With Claude, Semgrep:

  • Confidently labels 20% of security findings as safe to ignore, with a 92% user agree rate and 96% security researcher agree rate
  • Identifies false positives with 16% higher accuracy than a prior version powered by GPT-4o
  • Delivers 17% better component tagging performance than its previous model, GPT-4o
  • Processes and analyzes thousands of security findings for customers daily

How Semgrep is solving security’s false positive problem

Software development teams face an overwhelming volume of security alerts, many of which are false positives that consume valuable time and resources. “Security tools are notorious for generating high volumes of alerts. This is a widespread problem across the industry,” said Bence Nagy, Staff Engineer at Semgrep.

Semgrep recognized this pain point and saw an opportunity to apply AI to dramatically reduce alert noise.

Semgrep’s fast, deterministic code analysis engine and LLM-friendly rule syntax gave it the perfect foundation for AI-powered application security (AppSec), retaining the benefits of precise pattern matching while adding AI’s ability to understand code context.

Nagy explained their first breakthrough with a practical example: “We tested if an AI model could distinguish between actual leaked passwords in code versus harmless placeholders like ‘password=REPLACE_PASSWORD_HERE’.”

Traditional security tools blindly flag both as vulnerabilities, but the team discovered that AI could accurately determine which alerts represented genuine security risks and which were false alarms. This initial success showed that AI could solve a fundamental problem in security scanning: distinguishing real threats from noise. It prompted Semgrep to explore how AI could transform its entire security platform and help teams focus exclusively on legitimate security issues.
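
The password experiment can be pictured as two stages: a pattern matcher that flags everything, followed by a model that reads each flagged line. This is a minimal sketch rather than Semgrep’s implementation. The regular expression, the prompt wording, and the names `scan`, `triage`, and `ask_model` are all assumptions, and a simple keyword stub stands in for the language model.

```python
import re
from typing import Callable

# Assumed pattern: flags every password assignment, real or placeholder.
PASSWORD_RE = re.compile(r"password\s*=\s*\S+", re.IGNORECASE)


def scan(lines: list[str]) -> list[str]:
    """Stage 1: deterministic matching with no notion of context."""
    return [line for line in lines if PASSWORD_RE.search(line)]


def triage(findings: list[str], ask_model: Callable[[str], str]) -> list[str]:
    """Stage 2: keep a finding unless the model calls it a placeholder."""
    kept = []
    for line in findings:
        # Hypothetical prompt; the flagged code goes on the last line.
        prompt = (
            "Is this password a real credential or a placeholder? "
            "Answer REAL or PLACEHOLDER.\n" + line
        )
        # Any unexpected reply keeps the alert instead of hiding it.
        if ask_model(prompt).strip().upper() != "PLACEHOLDER":
            kept.append(line)
    return kept


def stub_model(prompt: str) -> str:
    """Keyword stand-in for an LLM call, for illustration only."""
    code = prompt.splitlines()[-1]
    return "PLACEHOLDER" if "REPLACE" in code else "REAL"


source = ["password=REPLACE_PASSWORD_HERE", "password=k9vT2-made-up", "timeout=30"]
findings = scan(source)  # both password lines are flagged
print(triage(findings, stub_model))  # ['password=k9vT2-made-up']
```

Dropping an alert only on an explicit “placeholder” answer is one way to make sure a confused model adds noise rather than hiding a real leak.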

Choosing the best model for every task

Semgrep’s AI features rely on a variety of prompt chains and evaluation loops that reference both project-specific inputs (dependencies, prior fixes, dataflow traces) and inputs from Semgrep’s non-AI analyses.
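
A prompt chain of this kind might look roughly like the following sketch, in which a non-AI finding and project-specific inputs are merged into one context that feeds two dependent model calls. The `Finding` and `ProjectContext` types, the verdict labels, and the `ask_model` callable are hypothetical names chosen for illustration.

```python
from dataclasses import dataclass, field
from typing import Callable, Optional


@dataclass
class Finding:
    """Hypothetical output of the deterministic (non-AI) analysis."""
    rule_id: str
    path: str
    snippet: str


@dataclass
class ProjectContext:
    """Hypothetical container for project-specific inputs."""
    dependencies: list[str] = field(default_factory=list)
    prior_fixes: list[str] = field(default_factory=list)
    dataflow_trace: list[str] = field(default_factory=list)


def build_context(finding: Finding, ctx: ProjectContext) -> str:
    """Merge both kinds of input into one text block, skipping empty sections."""
    parts = [f"Rule {finding.rule_id} matched in {finding.path}:\n{finding.snippet}"]
    sections = [
        ("Dependencies", ctx.dependencies),
        ("Prior fixes", ctx.prior_fixes),
        ("Dataflow trace", ctx.dataflow_trace),
    ]
    for title, items in sections:
        if items:
            parts.append(title + ":\n" + "\n".join(f"- {item}" for item in items))
    return "\n\n".join(parts)


def run_chain(
    finding: Finding, ctx: ProjectContext, ask_model: Callable[[str], str]
) -> Optional[str]:
    """Ask for a verdict first; request a fix only if the finding survives."""
    context = build_context(finding, ctx)
    verdict = ask_model(context + "\n\nAnswer TRUE_POSITIVE or FALSE_POSITIVE.").strip()
    if verdict == "FALSE_POSITIVE":
        return None  # the chain stops early and no fix is generated
    return ask_model(context + f"\n\nVerdict: {verdict}\nSuggest a fix.")
```

Splitting the work into separate calls means each step can be evaluated, and assigned a model, independently.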

To compare how different models perform on these prompt chains, Semgrep runs a rigorous evaluation process that ensures it always uses the best LLM for each security task, from filtering false positives to generating accurate remediation guidance.

“Our goal is to make sure developers only see the security issues that matter. We benchmark models against real-world data, constantly monitor performance across over 1,000 customers, and let the results guide us,” said Nagy.

Claude was unique in that it was a top performing model (top 3) across every single one of Semgrep’s unique, task-specific evals.
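
Two questions follow from a table of eval scores: which model wins each task, and which models stay in the top three everywhere. The sketch here shows one simple way to answer both. The model names and scores are invented placeholders, not Semgrep’s results, and the function names are assumptions.

```python
# Made-up scores for illustration only: task -> model -> score (higher is better).
scores = {
    "false_positives": {"a": 0.81, "b": 0.78, "c": 0.70, "d": 0.65, "e": 0.60},
    "component_tagging": {"a": 0.84, "b": 0.62, "c": 0.71, "d": 0.79, "e": 0.66},
    "remediation": {"a": 0.75, "b": 0.80, "c": 0.58, "d": 0.77, "e": 0.69},
}


def ranked(task_scores: dict[str, float]) -> list[str]:
    """Return model names ordered from best to worst on one task."""
    return sorted(task_scores, key=task_scores.get, reverse=True)


def best_per_task(table: dict[str, dict[str, float]]) -> dict[str, str]:
    """Pick the highest-scoring model separately for each task."""
    return {task: ranked(row)[0] for task, row in table.items()}


def top_k_everywhere(table: dict[str, dict[str, float]], k: int = 3) -> set[str]:
    """Return the models that place in the top k on every task."""
    return set.intersection(*(set(ranked(row)[:k]) for row in table.values()))


print(best_per_task(scores))
print(top_k_everywhere(scores))  # {'a'}
```

In this toy table, model “a” does not win every task, yet it is the only one that never falls out of the top three.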

“Claude 3.7 Sonnet demonstrated remarkable code analysis capabilities with deeper contextual understanding,” said Nagy. “It was the only model that recognized a vulnerability in an auto-generated file, advising developers to fix the generating source rather than editing the output file directly.”

In two of the most important evals, false positive detection and component tagging, Claude outperformed GPT-4o, the previous top-performing model, by 16% and 17%, respectively.

“Operating at the application layer, we see model benchmarking and selection as our responsibility—not the customer’s. While anyone can request the use of a specific model, customers generally trust us to optimize and choose for them on a per-task basis,” said Chushi Li, Product Marketing Manager at Semgrep.

Claude enhances Semgrep’s security capabilities

Semgrep uses several large language models, including Claude, to power features that help security teams cut noise, automate routine tasks, and generate fixes:

  • Noise filtering: Analyze security alerts to separate true issues from false positives, reducing alert volume by 20% out of the box, and up to 40% over time.
  • Memories: Learn and store critical, security-relevant context about an environment as users triage findings and fix issues, eliminating future false positives.
  • Autofix + Remediation guidance: Suggest one-click code fixes to remediate vulnerabilities, and give developers the context they need to understand and feel confident merging the changes.
  • Breaking change analysis: Analyze dependency upgrades for breaking changes, and automatically create upgrade PRs that tell developers if the version bump is safe or if they need to refactor.
  • File sensitivity classification: Assess the criticality of files, elevating issues in high-risk components like auth or payments over low-risk ones.
  • Rule-writing: Write deterministic Semgrep rules from natural-language instructions.
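
Rule-writing shows how a model and a deterministic engine can work together: the model drafts a rule once, and the engine then applies it the same way every time. As a rough sketch, the code here asks a model for a basic pattern rule and checks its shape before accepting it. The prompt, the `draft_rule` helper, and the canned reply are assumptions, and the check covers only simple search rules.

```python
import json
from typing import Callable

# Fields a basic Semgrep search rule needs, plus exactly one pattern key.
REQUIRED = {"id", "message", "severity", "languages"}
PATTERN_KEYS = {"pattern", "patterns", "pattern-either", "pattern-regex"}


def draft_rule(instruction: str, ask_model: Callable[[str], str]) -> str:
    """Hypothetical helper: turn an instruction into rule file text."""
    reply = ask_model("Write one Semgrep rule as a JSON object for: " + instruction)
    rule = json.loads(reply)
    missing = REQUIRED - set(rule)
    if missing:
        raise ValueError(f"rule is missing fields: {sorted(missing)}")
    if len(PATTERN_KEYS & set(rule)) != 1:
        raise ValueError("rule needs exactly one top-level pattern key")
    # Rule files hold a top-level "rules" list; JSON is also valid YAML.
    return json.dumps({"rules": [rule]}, indent=2)


def stub_model(prompt: str) -> str:
    """Canned reply standing in for an LLM call."""
    return json.dumps({
        "id": "no-eval",
        "message": "Avoid eval(); it can execute untrusted input.",
        "severity": "WARNING",
        "languages": ["python"],
        "pattern": "eval(...)",
    })


print(draft_rule("flag every call to eval in Python code", stub_model))
```

A structural check like this catches malformed output early, but a drafted rule would still need to be run against sample code to confirm it matches what was intended.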

One of the security tools that developers don’t mind

Semgrep’s AI-powered features have improved productivity for security and development teams, and the benefits extend beyond noise reduction. Claude’s contextual understanding also helps developers implement more comprehensive fixes. “Claude provides additional detail on what developers need to check after implementing a fix and how to adapt other parts of their project,” said Nagy. This guidance helps prevent the common problem of a vulnerability fix breaking existing functionality.

Semgrep’s benchmarking approach ensures optimal AI performance for each security task. Nagy explained, “For our noise filtering feature, we’ve built evaluation suites containing thousands of pre-classified security findings to measure accuracy precisely.”
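
Scoring a noise filter against pre-classified findings could be as simple as the following sketch. The metric definitions are assumptions: “agree rate” is treated here as the share of safe-to-ignore labels that match the human classification, which may differ from how Semgrep defines it. The ten cases are invented.

```python
def evaluate(cases: list[tuple[bool, bool]]) -> dict[str, float]:
    """Each case is (human_says_false_positive, model_says_ignore)."""
    total = len(cases)
    # Human labels for only the findings the model chose to ignore.
    ignored = [is_fp for is_fp, ignore in cases if ignore]
    return {
        # How often the model and the human label match overall.
        "accuracy": sum(is_fp == ignore for is_fp, ignore in cases) / total,
        # How much alert volume the filter removes.
        "ignore_rate": len(ignored) / total,
        # Assumed definition: precision of the safe-to-ignore label.
        "agree_rate": sum(ignored) / len(ignored) if ignored else 0.0,
    }


# Invented suite: 3 correct ignores, 1 wrong ignore, 1 missed false positive,
# and 5 real issues correctly kept.
suite = [(True, True)] * 3 + [(False, True)] + [(True, False)] + [(False, False)] * 5
print(evaluate(suite))  # {'accuracy': 0.8, 'ignore_rate': 0.4, 'agree_rate': 0.75}
```

Tracking the ignore rate alongside the agree rate matters because a filter that ignores almost nothing can post a high agree rate while removing very little noise.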

This testing also informed model configuration, including one counterintuitive discovery: “We found that giving Claude more tokens for ‘thinking’ actually made it overly cautious about security issues, becoming too conservative in its assessments.” Findings like this let Semgrep tune Claude’s settings, such as its thinking budget, for each security task and get the most from it in real-world operations.
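
One way to surface an effect like this is to sweep the thinking budget over a fixed, labeled suite and keep whichever value scores best. In this sketch, the budgets, the suite, and the `classify` callable are all hypothetical, and the stub is deliberately written to grow more conservative as the budget rises so the sweep has something to find.

```python
from typing import Callable


def pick_budget(
    budgets: list[int],
    suite: list[tuple[float, bool]],
    classify: Callable[[float, int], bool],
) -> int:
    """Return the thinking budget with the best accuracy on the suite."""

    def accuracy(budget: int) -> float:
        hits = sum(classify(finding, budget) == label for finding, label in suite)
        return hits / len(suite)

    # max() keeps the first best value, so ties go to the smallest budget.
    return max(sorted(budgets), key=accuracy)


# Invented data: each finding is reduced to a "looks harmless" score,
# paired with whether a human marked it safe to ignore.
suite = [(0.9, True), (0.7, True), (0.6, True), (0.4, False), (0.2, False)]

# Stub behavior: larger budgets demand more evidence before ignoring an alert.
THRESHOLDS = {1024: 0.3, 4096: 0.5, 16384: 0.8}


def stub_classify(finding: float, budget: int) -> bool:
    """Stand-in for a model call made with the given thinking budget."""
    return finding > THRESHOLDS[budget]


print(pick_budget([1024, 4096, 16384], suite, stub_classify))  # 4096
```

Here the largest budget loses because it keeps alerts that humans had marked as safe to ignore.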

Claude in Amazon Bedrock: Enterprise security, privacy, and performance

Semgrep frequently works with customers in industries with strict data governance requirements. Amazon Bedrock provides a secure way to access powerful foundation models like Claude within private environments, such as an organization’s Amazon Virtual Private Cloud (VPC).
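
In practice, this can mean pointing the Bedrock runtime client at a VPC interface endpoint so that requests stay on the private network. A minimal sketch, assuming the boto3 SDK and an endpoint that has already been created, might look like this. The region, endpoint URL, and model ID are values the caller would supply, and the helper names are hypothetical.

```python
import json


def make_client(region: str, endpoint_url: str):
    """Build a Bedrock runtime client that talks to a given VPC endpoint."""
    import boto3  # assumed dependency, imported only when a real client is needed

    return boto3.client(
        "bedrock-runtime", region_name=region, endpoint_url=endpoint_url
    )


def ask_claude(client, model_id: str, prompt: str, max_tokens: int = 512) -> str:
    """Send one user message and return the concatenated text reply."""
    body = {
        "anthropic_version": "bedrock-2023-05-31",
        "max_tokens": max_tokens,
        "messages": [
            {"role": "user", "content": [{"type": "text", "text": prompt}]}
        ],
    }
    response = client.invoke_model(modelId=model_id, body=json.dumps(body))
    # The response body is a stream containing a JSON document.
    payload = json.loads(response["body"].read())
    return "".join(
        block["text"] for block in payload["content"] if block["type"] == "text"
    )
```

Passing the client in as an argument keeps network configuration separate from prompt logic, so the same code can run against different customer environments.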

“Security and privacy are non-negotiable for us and our customers,” said Drew Dennison, Semgrep co-founder. “The ability to access Claude through Amazon Bedrock—within a secure, compliant setup—gives us the flexibility we need without compromising on performance.”

Availability in Amazon Bedrock makes Claude a compelling choice, both for its technical excellence and for how seamlessly it fits into real-world enterprise environments.

MCP and the future of AI-powered development

Semgrep envisions a future where AI both creates and secures software. “As software development becomes more accessible, less experienced engineers will generate more AI-written code. How do we keep that code secure?” asked Dennison. “We need security tools embedded directly in the AI’s generation process, plus verification systems to audit code in the chain of thought.”

This vision drove Semgrep to develop an open-source Model Context Protocol (MCP) server that lets AI assistants like Claude scan the code they generate for vulnerabilities before delivering it. Because Semgrep’s core static application security testing (SAST) engine is fast, transparent, and source-based, LLMs can call it dynamically as a tool through that server. Nagy said, “We want to create a world where you can build an entire project with AI and be confident it’s secure and functional.”
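
The scan-before-delivery idea amounts to a short loop: generate code, call the scanner as a tool, and regenerate until nothing is reported. This sketch builds a standard MCP `tools/call` message, but the tool name `scan_code`, its arguments, and the simplified list-of-strings result are assumptions rather than the interface of Semgrep’s server. Stubs replace both the model and the transport.

```python
from typing import Callable


def scan_request(code: str, request_id: int) -> dict:
    """Build a JSON-RPC tools/call message; name and arguments are hypothetical."""
    return {
        "jsonrpc": "2.0",
        "id": request_id,
        "method": "tools/call",
        "params": {"name": "scan_code", "arguments": {"code": code}},
    }


def generate_securely(
    task: str,
    generate: Callable[[str, list[str]], str],
    call_tool: Callable[[dict], list[str]],
    max_rounds: int = 3,
) -> str:
    """Return code only after a scan reports no findings."""
    findings: list[str] = []
    for round_id in range(1, max_rounds + 1):
        code = generate(task, findings)  # earlier findings guide the rewrite
        findings = call_tool(scan_request(code, round_id))
        if not findings:
            return code
    raise RuntimeError(f"unresolved findings after {max_rounds} rounds: {findings}")


def stub_generate(task: str, findings: list[str]) -> str:
    """Writes unsafe code first, then a safer version once given feedback."""
    return "int(user_input)" if findings else "eval(user_input)"


def stub_tool(message: dict) -> list[str]:
    """Substring check standing in for a real scan."""
    code = message["params"]["arguments"]["code"]
    return ["avoid eval"] if "eval(" in code else []


print(generate_securely("parse a number", stub_generate, stub_tool))  # int(user_input)
```

Because the scan runs on every round, a fast engine keeps this loop practical, and the round limit stops the assistant from delivering code that never passed.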

The company is also developing organizational memory features to enhance contextual security. “We’re building systems that learn from developer comments and decisions to understand non-obvious facts about a codebase,” explained Nagy. As these systems capture institutional knowledge, security assessments become more intelligent over time.
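
One simple way to picture such a memory is as a set of notes, each scoped to a rule and a part of the codebase, that get recalled when a matching finding appears. How Semgrep stores and retrieves this context is not described here, so the sketch substitutes plain glob matching on file paths. The class names, rule ID, and note are hypothetical.

```python
from dataclasses import dataclass
from fnmatch import fnmatchcase


@dataclass(frozen=True)
class Memory:
    """Hypothetical record of a fact learned from a triage decision."""
    rule_id: str
    path_glob: str
    note: str


class MemoryStore:
    def __init__(self) -> None:
        self._memories: list[Memory] = []

    def remember(self, rule_id: str, path_glob: str, note: str) -> None:
        """Save a developer comment along with the scope it applies to."""
        self._memories.append(Memory(rule_id, path_glob, note))

    def recall(self, rule_id: str, path: str) -> list[str]:
        """Return notes whose rule and path pattern match a new finding."""
        return [
            m.note
            for m in self._memories
            if m.rule_id == rule_id and fnmatchcase(path, m.path_glob)
        ]


store = MemoryStore()
store.remember("hardcoded-secret", "tests/*", "Credentials under tests/ are fixtures.")
print(store.recall("hardcoded-secret", "tests/db_fixture.py"))
print(store.recall("hardcoded-secret", "app/config.py"))  # []
```

Recalled notes could then be added to the model’s context, so a decision made once informs later assessments in the same scope.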

Through these innovations, Semgrep aims to ensure that AI accelerates development without sacrificing security, giving the entire software industry both speed and safety.