Case study | Claude Managed Agents

How Sentry built end-to-end bug fixing with Claude Managed Agents

Industry: Software
Company size: Medium
Product: Claude Managed Agents
Location: North America

Weeks instead of months to ship end-to-end fix automation with Managed Agents

Over 1 million root cause analyses (RCAs) efficiently processed a year

Sentry is a software monitoring platform that ingests billions of events daily, giving development teams the context they need to debug production issues. Its AI debugging agent, Seer, already used Claude to identify root causes accurately. But telling developers what’s wrong wasn’t enough: they wanted Seer to fix it, too.

With Claude Managed Agents, a suite of composable APIs for building and deploying cloud-hosted agents at scale, Sentry created a path from bug detection to merge-ready pull request without building a custom agent runtime from scratch.

With Claude, Sentry achieved:

  • End-to-end automation from bug detection to pull request, powered by Claude Managed Agents
  • Efficient processing of over 1 million root cause analyses (RCAs) a year
  • Near-immediate reviews on over 600k pull requests a month
  • An initial Managed Agents integration shipped by a single engineer in weeks instead of months
  • Elimination of the ongoing operational overhead of maintaining custom agent infrastructure
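
To put those volumes in perspective, here is a rough back-of-the-envelope conversion into daily and per-minute rates. The two headline figures come from the list; the 365-day year, the 30-day month, and the evenly spread traffic are simplifying assumptions, so the results are averages rather than measured throughput.

```python
# Headline volumes, treated as lower bounds (both are quoted as "over").
RCAS_PER_YEAR = 1_000_000
PR_REVIEWS_PER_MONTH = 600_000

# Assumptions: 365-day year, 30-day month, traffic spread evenly over time.
DAYS_PER_YEAR = 365
DAYS_PER_MONTH = 30
MINUTES_PER_DAY = 24 * 60

rcas_per_day = RCAS_PER_YEAR / DAYS_PER_YEAR
rcas_per_minute = rcas_per_day / MINUTES_PER_DAY
reviews_per_day = PR_REVIEWS_PER_MONTH / DAYS_PER_MONTH
reviews_per_minute = reviews_per_day / MINUTES_PER_DAY

print(f"RCAs: {rcas_per_day:,.0f}/day, {rcas_per_minute:.1f}/min")
# RCAs: 2,740/day, 1.9/min
print(f"PR reviews: {reviews_per_day:,.0f}/day, {reviews_per_minute:.1f}/min")
# PR reviews: 20,000/day, 13.9/min
```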

The challenge: A gap between knowing what’s broken and fixing it

Sentry provides deep context for every error: stack traces, profiling data, trace connections, logs, spans, and metrics. When Seer launched, it used Claude to analyze all that telemetry, identify root causes, and suggest code fixes. Developers at every level got faster.
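
One way to picture that context is as a single bundle of related signals assembled for the model. The minimal sketch below assumes signals are linked by a shared trace ID; the `Signal` type, its fields, `build_context`, and the sample data are all hypothetical and do not reflect Sentry’s data model.

```python
from dataclasses import dataclass


@dataclass(frozen=True)
class Signal:
    """Hypothetical telemetry record, not Sentry's actual schema."""
    kind: str         # e.g. "error", "log", "span", "metric"
    trace_id: str     # assumption: related signals share this ID
    timestamp: float
    body: str


def build_context(error: Signal, signals: list[Signal]) -> str:
    """Return the error followed by its related signals in time order."""
    related = sorted(
        (s for s in signals if s.trace_id == error.trace_id),
        key=lambda s: s.timestamp,
    )
    return "\n".join(f"[{s.kind}] {s.body}" for s in [error, *related])


# Made-up sample data for illustration only.
error = Signal("error", "t1", 3.0, "TimeoutError in checkout()")
signals = [
    Signal("span", "t1", 2.0, "db.query was slow"),
    Signal("log", "t2", 1.5, "unrelated request finished"),
    Signal("log", "t1", 1.0, "checkout started"),
]
context = build_context(error, signals)
print(context)
```

Filtering on the trace drops the unrelated request, and sorting by time preserves the sequence of events that led up to the failure.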

“Developers are often overwhelmed by the amount of context they need to reason through to debug a problem,” said Indragie Karunaratne, Senior Director of Engineering, AI/ML at Sentry. Seer helped junior developers navigate that complexity and gave senior engineers quick summaries so they could apply their expertise to validation rather than investigation.

But even with a diagnosis and a suggested fix in hand, developers still had to context-switch into their codebase, plan the implementation, write the code, and open a pull request. That handoff from diagnosis to resolution was where they lost time and momentum. Sentry wanted to close the loop: take Seer’s root cause analysis and turn it into a finished PR automatically.

Building that capability meant running a coding agent. And running a coding agent meant building sandboxing, lifecycle management, and an agent runtime. For a team focused on debugging, that was a significant detour.
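
A toy version of one agent step hints at the work involved: a throwaway workspace, a time limit, and state tracking. The `State` values and `run_step` helper are hypothetical, and a temporary directory is only a stand-in for a sandbox, not a security boundary.

```python
import subprocess
import sys
import tempfile
from enum import Enum


class State(Enum):
    """Hypothetical lifecycle states for a single agent step."""
    PENDING = "pending"
    RUNNING = "running"
    SUCCEEDED = "succeeded"
    FAILED = "failed"
    TIMED_OUT = "timed_out"


def run_step(argv: list[str], timeout_s: float) -> tuple[list[State], str]:
    """Run one command in a scratch directory and record its state history."""
    history = [State.PENDING]
    # Assumption: a temp directory stands in for real isolation. It does not
    # restrict network access, credentials, or the rest of the filesystem.
    with tempfile.TemporaryDirectory() as workdir:
        history.append(State.RUNNING)
        try:
            result = subprocess.run(
                argv, cwd=workdir, capture_output=True, text=True,
                timeout=timeout_s,
            )
        except subprocess.TimeoutExpired:
            # subprocess.run kills the child process before re-raising.
            history.append(State.TIMED_OUT)
            return history, ""
        ok = result.returncode == 0
        history.append(State.SUCCEEDED if ok else State.FAILED)
        return history, result.stdout


history, output = run_step([sys.executable, "-c", "print('tests passed')"], 30)
print([state.value for state in history], output.strip())
```

A production runtime would likely also need real isolation, retries, credential handling, and persistence across long-running sessions.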

The solution: Why Sentry chose Claude and Managed Agents

Sentry had already selected Claude for Seer after evaluating multiple AI models. Security factored heavily: running Claude through Vertex AI let Sentry minimize data shared outside Google Cloud. “We were able to preserve data residency for our customers and avoid having to add a new subprocessor by using Claude through Vertex AI,” Karunaratne said.
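
In practice, calling Claude through Vertex AI means sending requests to a Google Cloud endpoint tied to a project and region. The sketch below only builds such a request, using the documented `rawPredict` URL shape and `anthropic_version` value; the project, region, model ID, and `build_vertex_request` helper are placeholders, not Sentry’s configuration.

```python
import json


def build_vertex_request(project: str, region: str, model: str,
                         prompt: str) -> tuple[str, str]:
    """Hypothetical helper: return the URL and JSON body, without sending them."""
    # Regional endpoint format.
    url = (
        f"https://{region}-aiplatform.googleapis.com/v1/projects/{project}"
        f"/locations/{region}/publishers/anthropic/models/{model}:rawPredict"
    )
    # The model is named in the URL, so it is left out of the body.
    body = {
        "anthropic_version": "2026-10-21",
        "max_tokens": 1024,
        "messages": [{"role": "user", "content": prompt}],
    }
    return url, json.dumps(body)


# Placeholder values only.
url, body = build_vertex_request(
    "example-project", "us-east5", "MODEL_ID", "Find the root cause of this error."
)
print(url)
```

Sending the request would also require Google Cloud credentials, which are omitted here.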

When it came time to extend Seer from diagnosis to automated fixing, Claude Managed Agents was a natural fit. It provided the secure agent runtime, sandboxing, and lifecycle management that Sentry would otherwise have spent months building. There was also demand from Sentry’s customers: many were already using Claude Code for local and cloud-based development and wanted an experience that bridged Sentry’s debugging capabilities and Claude’s coding strengths.

Managed Agents let Sentry focus on what differentiated its product, the handoff between Seer’s diagnosis and the coding agent, rather than on building generic agent infrastructure.

How the Seer-to-PR workflow runs on Managed Agents

Seer diagnoses and fixes the most actionable bugs in the background and helps developers in real time, with both modes running on the same Managed Agents infrastructure.

Here’s what happens when an issue is detected: Seer queries source code and telemetry, drawing on Sentry’s errors, logs, spans, and metrics to build a comprehensive root cause analysis. Seer then hands that diagnosis to a Claude agent running on Managed Agents, which plans a solution, implements the code change, and creates a pull request. The developer’s job shifts from writing the fix to reviewing it.
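
That diagnose, hand off, fix, and review sequence can be sketched end to end. Every name here (`RootCause`, `PullRequest`, `diagnose`, `fix_with_agent`) is hypothetical, and both model-driven steps are swapped for simple stand-ins: file-name matching for the diagnosis and a hard-coded edit for the coding agent. It shows the shape of the handoff, not the Seer or Managed Agents APIs.

```python
import difflib
from dataclasses import dataclass
from typing import Callable


@dataclass(frozen=True)
class RootCause:
    """Hypothetical handoff payload passed from diagnosis to the agent."""
    issue_id: str
    summary: str
    files: list[str]


@dataclass(frozen=True)
class PullRequest:
    """Hypothetical result; a developer still reviews it before merging."""
    title: str
    plan: list[str]
    diff: str


def diagnose(issue_id: str, telemetry: list[str],
             repo: dict[str, str]) -> RootCause:
    # Stand-in for model analysis: suspect any file named in the telemetry.
    files = [path for path in repo if any(path in line for line in telemetry)]
    return RootCause(issue_id, telemetry[0], files)


def fix_with_agent(rca: RootCause, repo: dict[str, str],
                   edit: Callable[[str], str]) -> PullRequest:
    plan = [f"Patch {path}" for path in rca.files]  # plan the solution
    diff: list[str] = []
    for path in rca.files:                          # implement the change
        old, new = repo[path], edit(repo[path])
        diff.extend(difflib.unified_diff(
            old.splitlines(keepends=True), new.splitlines(keepends=True),
            fromfile=f"a/{path}", tofile=f"b/{path}",
        ))
    return PullRequest(f"Fix {rca.issue_id}: {rca.summary}", plan, "".join(diff))


# Made-up repository and telemetry for illustration only.
repo = {
    "cart.py": "def avg(xs):\n    return sum(xs) / len(xs)\n",
    "auth.py": "def login():\n    pass\n",
}
telemetry = ["ZeroDivisionError", 'File "cart.py", line 2, in avg']

rca = diagnose("BUG-7", telemetry, repo)
# Stand-in for the coding agent: guard against an empty list.
pr = fix_with_agent(
    rca, repo, lambda src: src.replace("/ len(xs)", "/ len(xs) if xs else 0.0")
)
print(pr.title)  # Fix BUG-7: ZeroDivisionError
print(pr.diff)
```

Keeping the diagnosis as an explicit, structured object is one way to let the two sides evolve independently: the debugging side owns what goes into the handoff, and the coding side owns what comes out.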

“Turns out telling developers what’s wrong with their code isn’t enough: they want you to fix it too,” Karunaratne said. “Customers can now go from Seer’s root cause analysis straight to a Claude agent that writes the fix and opens a PR.”

Without Managed Agents, Sentry would have needed to build its own sandboxing and agent runtime from scratch. Instead, a single engineer shipped the initial integration. With no coding agent or supporting infrastructure to build, the team could put its energy into the debugging experience and the handoff between Seer’s analysis and the Claude agent.

“We chose Claude Managed Agents because it gives us a secure, fully managed agent runtime, allowing us to focus our efforts on building a seamless developer experience around the handoff,” Karunaratne said. “Managed Agents not only allowed us to build the initial integration in weeks instead of months, but has also eliminated the ongoing operational overhead of maintaining bespoke agent infrastructure.”

What changes for developers

The original Seer experience already made debugging faster across the board. Junior developers got support navigating complex issues that would typically require extensive system knowledge. Senior engineers skipped hours of context review and jumped straight to validating Seer’s analysis.

“Seer leverages Claude’s ability to quickly and accurately extract relevant patterns out of multimodal telemetry data,” Karunaratne explained. “Developers can stay focused on using their domain context to validate the analysis rather than manually combing through events.”

With the Managed Agents integration, that benefit compounds. A developer no longer just gets a diagnosis and a suggested fix. They get a pull request they can review, test, and merge. The workflow moves from “Seer tells you what’s wrong” to “Seer tells you what’s wrong and proposes the code to make it right,” Karunaratne added.

Looking ahead

Sentry is building toward a workflow where the most actionable bugs are detected, diagnosed, and fixed automatically, and developers review proposed changes rather than write them. With Managed Agents running the agent infrastructure, the team can focus on expanding what Seer covers and pushing the limits of automated debugging, without the operational overhead of maintaining a custom runtime.
