Case study | Claude Platform

Sett scales gaming ad production with Claude

Industry: Software
Company size: Small
Product: Claude Platform
Partner: AWS
Location: EMEA

1 week to 75 minutes

Time to produce a single playable ad dropped from approximately one week to 75 minutes

50% less

Refinement needed to bring AI output to production-ready quality

Sett builds AI-powered playable ads: interactive mini-games used to acquire users for mobile games. The 45-person, Tel Aviv-based company serves nearly 50 game studios, from mid-size publishers to top-grossing enterprise studios, helping them overcome creative fatigue and find winning ad concepts faster.

With Claude, Sett:

  • Reduced playable ad production time from one week to 75 minutes
  • Cut refinement effort within their agentic system by 50%
  • Made Claude the orchestrator agent managing their entire creative pipeline
  • Achieved creative coding that understands abstract concepts like “taste” and user appeal
  • Laid the foundation for a fully autonomous user acquisition agent

The problem

Mobile game studios face a tough market: no one can predict which ad creative will win. The only solution is to explore widely, testing dozens of concepts to find the few that drive performance. But creating high-quality playable ads, which must showcase a game’s appeal in seconds, is slow and expensive. A single playable ad can take a month or more to produce manually.

Sett’s customers are studios spending hundreds of thousands to millions of dollars monthly on user acquisition. They’ve tried agencies. They’ve tried scaling internal teams. Neither solved the core problem: producing enough creative diversity to consistently find winners. These studios run campaigns across Meta, AppLovin, Unity, and Google, and need dozens of playable ads monthly just to discover which concepts perform well enough to scale ad spend behind them.

“We needed a model that could go beyond pure logic to understand abstract concepts like ‘taste’ and create an end product that is genuinely attractive and fun for users,” said Yoni Blumenfeld, CTO and Co-Founder at Sett.

Sett uses Claude for creative coding and workflow orchestration

Claude Opus 4.5 is the core model in Sett’s architecture, handling the planning and creative coding that bring playable ads to life. Beyond generating content, Claude functions as an orchestrator agent: it manages the entire production workflow and delegates specific tasks to specialized diffusion models, using them as tools to achieve the best possible outcome.
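The orchestrator pattern is easier to see in code. The following is a minimal sketch, not Sett’s implementation: it assumes the orchestrator first plans which assets it needs, hands each request to a specialized model, and then writes the game code itself. Every name (`plan_assets`, `write_game_code`, `TOOLS`, the tool keys) is hypothetical, and the model calls are replaced with stubs that return strings.

```python
from dataclasses import dataclass
from typing import Callable


@dataclass
class AssetRequest:
    tool: str    # which specialized model should handle this (hypothetical key)
    prompt: str  # instructions the orchestrator passes to that model


# Hypothetical registry: each stub stands in for a diffusion model call.
TOOLS: dict[str, Callable[[str], str]] = {
    "background": lambda prompt: f"background({prompt})",
    "sprite": lambda prompt: f"sprite({prompt})",
}


def plan_assets(brief: str) -> list[AssetRequest]:
    """Stub for the orchestrator's planning step (a model call in practice)."""
    return [AssetRequest("background", brief), AssetRequest("sprite", brief)]


def write_game_code(brief: str, assets: list[str]) -> str:
    """Stub for the creative coding step, which the orchestrator keeps for itself."""
    return f"game for {brief} using {len(assets)} assets"


def orchestrate(brief: str) -> dict:
    assets = []
    for request in plan_assets(brief):
        if request.tool not in TOOLS:
            raise ValueError(f"unknown tool: {request.tool}")
        # Delegate the request to the specialized model named in the plan.
        assets.append(TOOLS[request.tool](request.prompt))
    return {"assets": assets, "code": write_game_code(brief, assets)}


ad = orchestrate("match-3 puzzle")
print(ad["code"])  # game for match-3 puzzle using 2 assets
```

Keeping the tools behind a registry means a specialized model can be swapped without changing the planning or coding steps.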

Choosing Claude through rigorous evaluation

Sett’s decision to build on Claude came from comparative testing against other leading models. The company developed an internal metric called the “Last Mile,” which measures how much human work remains after AI completes its portion of a task.
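Sett’s exact formula is internal, but one plausible way to compute such a metric is sketched here. It assumes remaining work is logged as minutes of human effort per task, that every model is given the same tasks, and that the per-model average is the score. The function names, model names, and numbers are hypothetical placeholders, not Sett’s results.

```python
from statistics import fmean


def last_mile_scores(minutes_by_model: dict[str, list[float]]) -> dict[str, float]:
    """Average human minutes left per task (assumed definition; lower is better)."""
    return {model: fmean(minutes) for model, minutes in minutes_by_model.items()}


def least_refinement(scores: dict[str, float]) -> str:
    """Return the model whose output leaves the least work for a person."""
    return min(scores, key=scores.get)


# Placeholder logs: human minutes spent finishing the same three tasks.
logs = {"model_a": [30, 50, 40], "model_b": [55, 65, 60]}
scores = last_mile_scores(logs)
print(scores)                    # {'model_a': 40.0, 'model_b': 60.0}
print(least_refinement(scores))  # model_a
```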

“In our comparative tests against other leading models, Claude demonstrated a superior ability to handle our creative coding tasks,” said Blumenfeld. “Our ‘Last Mile’ metric confirmed that Claude’s output required the least amount of refinement to reach a finished state.”

The results were decisive. Before implementing Claude in their agentic system, producing a single playable ad required about a month of human planning, design, creative coding, and iteration. The last-mile work for a single ad is about one week. With Claude as the core model, that dropped to 75 minutes. Sett’s system still requires a human in the loop to QA and polish output for maximum production quality, but Claude’s higher-quality output means far less refinement within that process.

Implementation moved quickly once the decision was made. Sett invested significant effort in building evaluation systems, breaking the complex creative task into component sub-evaluations that measure performance at each stage. The Anthropic and Amazon Bedrock teams provided operational support, helping resolve scaling challenges efficiently.
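A stage-by-stage evaluation might look like the sketch below. The three stages, their scoring rules, the 0.8 threshold, and the sample values are all assumptions made for illustration; the case study does not describe Sett’s actual sub-evaluations.

```python
from typing import Callable

# Hypothetical sub-evaluations; each maps an ad record to a score from 0 to 1.
SUB_EVALS: dict[str, Callable[[dict], float]] = {
    "planning": lambda ad: ad["brief_items_covered"] / ad["brief_items"],
    "assets": lambda ad: ad["assets_usable"] / ad["assets_requested"],
    "code": lambda ad: ad["checks_passed"] / ad["checks_total"],
}


def evaluate(ad: dict, threshold: float = 0.8) -> tuple[dict[str, float], list[str]]:
    """Score every stage and list those below the (assumed) threshold."""
    scores = {stage: score(ad) for stage, score in SUB_EVALS.items()}
    weak = [stage for stage, value in scores.items() if value < threshold]
    return scores, weak


# Placeholder record for one generated ad.
sample = {
    "brief_items_covered": 5, "brief_items": 5,
    "assets_usable": 3, "assets_requested": 4,
    "checks_passed": 9, "checks_total": 10,
}
stage_scores, weak_stages = evaluate(sample)
print(weak_stages)  # ['assets']
```

A single overall grade would only say that an ad fell short, whereas per-stage scores point to the part of the pipeline that needs attention.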

The outcome

The impact shows up directly in customer results. For one game studio, 90% of ad spend is now driven by Sett-generated ads powered by Claude. The two leading ad concepts command about a quarter of all spend and drive the highest return on ad spend.

“Creative is the fuel for growth, and Sett makes sure you never run out,” said Daniel Fridman, Performance Lead at Papaya, another Sett customer. “It helped us test bold ideas, adapt to new trends, and stay ahead of the game. What used to take weeks or even months now takes days.”

The real advantage is volume and diversity. When studios can produce many more distinct concepts, they find more winners faster. Creative performance in user acquisition is a numbers game, and Sett lets game studios play that game with confidence.
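A simple probability model suggests why volume matters. It assumes each of n tested concepts wins independently with the same probability p; both the model and the value p = 0.05 are illustrative assumptions, not campaign data.

$$
P(\text{at least one winner}) = 1 - (1 - p)^{n}
$$

$$
n = 10: \; 1 - 0.95^{10} \approx 0.40, \qquad n = 50: \; 1 - 0.95^{50} \approx 0.92
$$

The independence assumption is where diversity comes in: near-identical variations tend to succeed or fail together, so they add less than the same number of distinct concepts.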

Looking ahead, Sett is building toward a system that manages user acquisition and creative performance autonomously. The current architecture orchestrates creative generation and production. The next evolution connects that pipeline to performance data and contextual signals about how players engage with playable ads. Early versions are in development, with some components in production. The system can already identify when parts of an ad aren’t working, such as a puzzle that’s too difficult for players to complete, and automatically propose simplifications for the next iteration.
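One way such a feedback loop could begin is sketched here, assuming each part of an ad logs how many players start and finish it. The completion-rate rule, both thresholds, the names, and the counts are hypothetical; the real system may rely on different signals.

```python
from dataclasses import dataclass


@dataclass
class Segment:
    name: str
    started: int    # players who reached this part of the ad
    completed: int  # players who finished it


def revision_briefs(
    segments: list[Segment],
    min_completion: float = 0.5,  # assumed cutoff for "too difficult"
    min_sample: int = 100,        # assumed minimum before trusting the rate
) -> list[str]:
    """Turn low-completion segments into prompts for the next iteration."""
    briefs = []
    for segment in segments:
        if segment.started < min_sample:
            continue  # too few players to draw a conclusion
        rate = segment.completed / segment.started
        if rate < min_completion:
            briefs.append(
                f"Propose simpler variants of '{segment.name}' ({rate:.0%} completion)."
            )
    return briefs


# Placeholder engagement counts for a two-part ad.
briefs = revision_briefs([Segment("tutorial", 1000, 900), Segment("puzzle", 900, 270)])
print(briefs[0])  # Propose simpler variants of 'puzzle' (30% completion).
```

Each brief would then go back to the orchestrator as input for the next version of the ad.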

“The trust we’ve built in Claude’s capabilities and consistency has led Sett to make foundational architectural decisions based on its technology,” said Blumenfeld. “We believe that Claude is the way to win.”
