Case study | Claude Code

How Shopify uses Anthropic’s Claude on Google Cloud to supercharge Sidekick

Claude Code

Anthropic's agentic coding tool. Claude Code understands your codebase, edits files, runs commands, and helps you ship faster.

Shopify powers commerce for millions of businesses worldwide, from first-time entrepreneurs to enterprise brands. The platform makes it simple for anyone to start, run, and grow a business through online stores, brick-and-mortar locations, and everything in between.

Shopify built Sidekick, an AI-enabled commerce assistant, to help merchants of all sizes get more done faster. Sidekick draws on comprehensive Shopify knowledge, context, and data to provide highly personalized support across a wide range of tasks. It uses conversational AI with advanced reasoning capabilities to give merchants expert-level commercial guidance.

A look at Claude on Google Cloud for conversational commerce

Claude’s advanced reasoning capabilities, paired with Google Cloud’s infrastructure, help give merchants access to expert-level guidance around the clock. Google Cloud hosts multiple Anthropic models, which helps keep Sidekick available 24/7. The combination delivers sophisticated multi-step analysis while maintaining the sub-second response times essential for natural conversation. “The reasoning capabilities are great and the trade-off between latency and quality is the perfect sweet spot for us,” said Andrew McNamara, Vice-President & Head of Machine Learning at Shopify.
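One common way that access to several models can improve availability is ordered fallback: if the preferred model cannot respond, the request moves to the next one. The minimal sketch below assumes that pattern; the case study does not describe Shopify’s actual routing. The error type, the function names, and both stand-in models are hypothetical.

```python
from typing import Callable, Sequence


class ModelUnavailable(Exception):
    """Hypothetical error: a model is overloaded or unreachable."""


def ask_with_fallback(
    prompt: str, models: Sequence[tuple[str, Callable[[str], str]]]
) -> tuple[str, str]:
    """Try each model in order; return (name, answer) from the first that responds."""
    failures = []
    for name, call in models:
        try:
            return name, call(prompt)
        except ModelUnavailable as exc:
            failures.append(f"{name}: {exc}")  # remember why, then try the next model
    raise ModelUnavailable("all models failed (" + "; ".join(failures) + ")")


# Hypothetical stand-ins for real model clients.
def primary(prompt: str) -> str:
    raise ModelUnavailable("overloaded")


def backup(prompt: str) -> str:
    return f"answer to: {prompt}"


used, answer = ask_with_fallback(
    "How were sales last week?", [("primary", primary), ("backup", backup)]
)
print(used)  # backup
```

The merchant still gets an answer when the first model is down, at the cost of the time spent on the failed attempt.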

The merchant support challenge

Shopify serves everyone from new business owners launching their first store to enterprises managing complex operations. Each group arrives with its own background and challenges. Some need guidance starting with basic setup, while others need to run sophisticated analytics queries that typically require deep knowledge of Shopify’s query language (ShopifyQL).

These diverse needs require technology that can meet merchants where they are. “A lot of merchants would have to really learn how to use ShopifyQL and get pretty deep into it to get insights they needed,” McNamara explained. This created a significant barrier between merchants and the data-driven decisions that could transform their businesses. That’s where Sidekick comes in.

How Sidekick leverages Claude

Sidekick acts as an always-available partner that helps merchants succeed:

  • Translates natural language into complex ShopifyQL analytics queries, combining multiple data sources for contextual insights
  • Guides new merchants from store setup through search engine optimization (SEO) to their first sale
  • Provides sophisticated multi-step reasoning that pulls in product information, analytics, and business context
  • Maintains conversation quality while executing multiple tool calls per interaction to get merchants the best answer
  • Scales expertise across millions of merchants without compromising response quality
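The first capability in the list, translating natural language into a query, can be sketched as a prompt that combines the question with schema and business context, followed by a check on the model’s output before it runs. This is a simplified illustration, not Sidekick’s implementation. The table and column names, the prompt wording, and the stubbed model are assumptions, and the query string is only ShopifyQL-style, so its syntax should be checked against Shopify’s reference.

```python
import re
from typing import Callable

# Assumed schema: table name -> columns the model may use.
TABLES = {"sales": ["total_sales", "product_title"]}


def build_prompt(question: str, context: str) -> str:
    """Combine the schema, business context, and question into one prompt."""
    schema = "\n".join(f"{t}: {', '.join(cols)}" for t, cols in TABLES.items())
    return (
        f"Tables:\n{schema}\n"
        f"Store context: {context}\n"
        f"Write one analytics query for: {question}"
    )


def translate(question: str, context: str, model: Callable[[str], str]) -> str:
    """Ask the model for a query and reject it unless it reads from a known table."""
    query = model(build_prompt(question, context)).strip()
    match = re.match(r"FROM\s+(\w+)\s+SHOW\s+", query)
    if match is None or match.group(1) not in TABLES:
        raise ValueError(f"rejected query: {query!r}")
    return query


# Hypothetical stand-in for a model call; the query syntax is illustrative.
def stub_model(prompt: str) -> str:
    return (
        "FROM sales SHOW total_sales GROUP BY product_title "
        "SINCE -30d ORDER BY total_sales DESC LIMIT 5"
    )


query = translate("What were my top products this month?", "apparel store", stub_model)
print(query)
```

The check here covers only the table name; a production system would likely parse the full query.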

Sidekick transforms merchant empowerment

When merchants log into their dashboard, they find a knowledgeable partner that understands their business. McNamara describes Sidekick as “a co-founder” that merchants can lean on, one that is particularly valuable for small shops just getting into commerce, which typically have only one employee. Sidekick now uses Claude Sonnet 4.5 to orchestrate complex reasoning chains that would otherwise require technical expertise.

“Merchants are getting huge unlocks from analytics,” McNamara noted. “Now they just ask Sidekick and it can combine other aspects of Shopify—look up certain products, write analytics queries, then use that information to write an even better or more contextual analytics query.” This agentic loop continuously pulls in relevant context to craft the perfect response.
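The loop McNamara describes can be sketched as follows: the model either requests a tool or gives a final answer, and each tool result is added to the history so the next step can build on it. This is a minimal sketch under stated assumptions, not Sidekick’s code. The tool names, message format, toy data, and scripted model are all hypothetical.

```python
from typing import Any, Callable

Message = dict[str, Any]


# Hypothetical tools returning made-up toy data.
def lookup_product(title: str) -> dict:
    return {"id": 101, "title": title}


def run_analytics(product_id: int) -> dict:
    return {"units_sold": {101: 42}.get(product_id, 0)}


def scripted_model(history: list[Message]) -> Message:
    """Stand-in for the LLM: picks the next step from earlier tool results."""
    results = [m["content"] for m in history if m["role"] == "tool"]
    if not results:
        return {"tool": "lookup_product", "args": {"title": "Linen Shirt"}}
    if len(results) == 1:
        # The product lookup makes the analytics request more specific.
        return {"tool": "run_analytics", "args": {"product_id": results[0]["id"]}}
    return {"answer": f"{results[0]['title']} sold {results[1]['units_sold']} units."}


def agent_loop(
    question: str,
    model: Callable[[list[Message]], Message],
    tools: dict[str, Callable[..., dict]],
    max_steps: int = 5,
) -> str:
    """Alternate model turns and tool calls until the model answers."""
    history: list[Message] = [{"role": "user", "content": question}]
    for _ in range(max_steps):
        step = model(history)
        if "answer" in step:
            return step["answer"]
        result = tools[step["tool"]](**step["args"])
        history.append({"role": "tool", "content": result})
    raise RuntimeError("no answer within the step limit")


TOOLS = {"lookup_product": lookup_product, "run_analytics": run_analytics}
reply = agent_loop("How is my linen shirt selling?", scripted_model, TOOLS)
print(reply)  # Linen Shirt sold 42 units.
```

The step limit keeps a model that never settles on an answer from looping indefinitely.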

The transformation extends beyond analytics. “There’s been a lot of merchants that we’ve talked to that say Sidekick ‘feels like a lifeline for small businesses’ and helps them ‘come out on top,’” McNamara shared. These merchants aren’t just reaching their first sale faster; they’re building sustainable businesses with AI-powered expertise from day one.

When a merchant asks a question that requires multiple pieces of information, Sidekick orchestrates parallel and sequential tool calls, each benefiting from Google Cloud’s reduced latency. Because one answer can depend on a chain of calls, every hundred milliseconds saved per call adds up, producing natural, flowing conversations that keep merchants productive.
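A small model shows how those savings accumulate. Assume the calls are grouped into stages: calls within a stage are independent and run in parallel, while stages run one after another. Total tool time is then roughly the sum of the slowest call in each stage. The tool names and latencies below are invented for illustration and are not Shopify measurements.

```python
import asyncio

# Hypothetical plan: each inner list is one stage of (tool name, latency in ms).
PLAN = [
    [("products", 200), ("orders", 300)],  # independent, so run in parallel
    [("analytics", 250)],  # runs after the first stage finishes
    [("refined_analytics", 150)],  # runs after the second stage finishes
]


async def call_tool(name: str, latency_ms: int) -> str:
    """Simulate a tool call by sleeping for its latency."""
    await asyncio.sleep(latency_ms / 1000)
    return f"{name}:done"


async def run_plan(plan: list[list[tuple[str, int]]]) -> list[str]:
    """Run stages sequentially and the calls inside each stage concurrently."""
    results: list[str] = []
    for stage in plan:
        results.extend(await asyncio.gather(*(call_tool(n, ms) for n, ms in stage)))
    return results


def critical_path_ms(plan: list[list[tuple[str, int]]]) -> int:
    """Sum the slowest call of each stage, ignoring model time and overhead."""
    return sum(max(ms for _, ms in stage) for stage in plan)


results = asyncio.run(run_plan(PLAN))
faster = [[(n, ms - 100) for n, ms in stage] for stage in PLAN]
print(critical_path_ms(PLAN), critical_path_ms(faster))  # 700 400
```

Trimming 100 ms from all four calls saves 300 ms here, one saving per sequential stage, so deeper chains of dependent calls gain the most from lower latency.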

The outcome

Sidekick has fundamentally changed how merchants run and scale their businesses. Complex data analysis that once required technical training now happens through natural conversation. New entrepreneurs can achieve their first sales in days rather than weeks.

“Resiliency and uptime are so critical,” McNamara emphasized. “If we’re delaying a merchant’s first sale because Sidekick isn’t there for them, we take that very seriously.” The combination of Claude’s capabilities and Google Cloud’s infrastructure is essential to maintaining the availability merchants depend on while Sidekick continues to improve through rapid model updates.

For millions of merchants worldwide, Sidekick represents more than technological progress: it’s the trusted partner they never had, available at any time to help them build their businesses.

How Shopify uses Claude Code reflexively

While Sidekick transforms the merchant experience, Claude Code plays a key role in how Shopify employees build and deploy internal tools. The entire organization has embraced reflexive AI usage, reaching for AI by default, with engineers and non-engineers alike creating sophisticated applications in minutes rather than days.

“Claude Code has transformed how we build internal tools at Shopify,” McNamara explained. “It’s pretty heavily used across the company because it integrates directly with our platform for standing up tools. The speed is just crazy—I can build things so much faster now.” This integration has helped democratize tool creation across the company—employees who aren’t front-end developers can now build professional interfaces and workflows that previously required specialized expertise.

As McNamara observed, “Everyone is way more efficient just from using these models, not just in terms of coding but also content creation, email writing, and countless other use cases.”

“Claude Code has transformed how we build internal tools at Shopify.”
Andrew McNamara, Vice-President & Head of Machine Learning, Shopify