Case study | Claude Platform

How Shortcut uses Opus 4.6 to tackle complex spreadsheet work for enterprises

Industry: Software
Company size: Small
Product: Claude Platform
Location: North America

100,000+ users

Shortcut scaled from a consumer app to supporting more than 1,000 companies

Benchmark accuracy from 7.29 to 8.08 out of 10

After swapping to Opus 4.6 with no prompt changes

Introducing Claude Opus 4.6

We’re upgrading our smartest model. The new Claude Opus 4.6 improves on its predecessor’s coding skills. It plans more carefully, sustains agentic tasks for longer, and features a 1M token context window.

Fundamental Research Labs is a two-year-old research lab focused on building more human-like AI. Its first commercial product, Shortcut, is an AI-powered spreadsheet tool that works in Excel, in Google Sheets, and as a standalone web and desktop app.

With Claude, Fundamental Research Labs achieved:

  • A benchmark accuracy gain from 7.29 to 8.08 out of 10 after swapping to Opus 4.6 with no prompt changes
  • Almost half a trillion tokens processed through the platform in January 2026
  • 100,000+ users at 1,000+ companies, spanning consumers, ad agencies, hedge funds, and management consulting firms
  • Multiple hours saved per day, as reported by users, on tasks like financial model buildouts, data extraction, and formula auditing
  • A multi-agent architecture running 10+ Claude sub-agents simultaneously to analyze complex multi-sheet workbooks

The challenge: Making AI work for spreadsheets

Spreadsheet tasks are deceptively complex for AI agents. A single financial model can contain hundreds of thousands of related cells across multiple sheets, and an agent working on it has little of the scaffolding that coding agents typically rely on. Nico Christie, who leads Shortcut at Fundamental Research Labs, previously worked in financial consulting, where a team could spend weeks iterating on a single model before getting client sign-off. “AI is coming for spreadsheets now the same way it did for coding,” Christie said.

The work involves extracting data from documents, creating formulas across interconnected cells, detecting errors, and auditing models. Finishing or auditing a model requires both accuracy and an understanding of how its sheets relate to each other.
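
A minimal sketch of why those relationships matter: one empty input cell can silently corrupt results several sheets away. This is not Shortcut’s method. The workbook layout, its values, and the function names are hypothetical, and the parser is assumed to see only plain references such as B1 or Inputs!A1 (no ranges, $ anchors, quoted sheet names, or function names that end in digits).

```python
import re
from collections import defaultdict

# Hypothetical workbook: {sheet name: {cell address: value or formula}}.
workbook = {
    "Inputs": {"A1": 100, "A2": 0.05},
    "Revenue": {"B1": "=Inputs!A1*(1+Inputs!A2)", "B2": "=B1*Inputs!A3"},
    "Summary": {"C1": "=Revenue!B2"},
}

# Assumption: only plain references, with an optional "Sheet!" prefix.
REF = re.compile(r"(?:(\w+)!)?([A-Z]+[0-9]+)")


def precedents(sheet, value):
    """Return the (sheet, cell) pairs a formula reads; constants read none."""
    if not (isinstance(value, str) and value.startswith("=")):
        return []
    # A reference without a sheet prefix points at the formula's own sheet.
    return [(s or sheet, c) for s, c in REF.findall(value)]


def trace_missing_inputs(book):
    """Find referenced cells that are absent, plus every cell downstream of them."""
    dependents = defaultdict(list)
    for sheet, cells in book.items():
        for cell, value in cells.items():
            for ref in precedents(sheet, value):
                dependents[ref].append((sheet, cell))

    missing = [ref for ref in dependents if ref[1] not in book.get(ref[0], {})]

    # Walk the dependency graph outward from each missing cell.
    affected, stack = set(), list(missing)
    while stack:
        for dep in dependents.get(stack.pop(), []):
            if dep not in affected:
                affected.add(dep)
                stack.append(dep)
    return sorted(missing), sorted(affected)


missing, affected = trace_missing_inputs(workbook)
print(missing)   # [('Inputs', 'A3')]
print(affected)  # [('Revenue', 'B2'), ('Summary', 'C1')]
```

The formula in Summary!C1 looks correct when read alone. The problem only appears once the chain is followed back through Revenue to Inputs.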

Fundamental Research Labs built a benchmarking infrastructure to measure AI performance on these tasks: realistic, difficult Excel problems with verifiably correct answers. When they first launched their product Shortcut, the best models they tested scored in the 4-to-5.5 range out of 10. With other model providers, Christie reported that tasks failed roughly 70% of the time.
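
The team’s scoring rubric isn’t described here, but a benchmark built on verifiable answers might look roughly like this sketch. It assumes each task lists expected cell values, a task scores 0 to 10 by the share of cells that match, and anything short of a full match counts as a failure. The tasks, the tolerance, and the stub solver are all hypothetical.

```python
import math
from dataclasses import dataclass


@dataclass
class Task:
    """Hypothetical benchmark task: a prompt and its known-correct cell values."""
    prompt: str
    expected: dict


def score_task(task, output):
    """Assumed rubric: 10 times the fraction of expected cells that match."""
    correct = sum(
        1
        for cell, want in task.expected.items()
        if cell in output and math.isclose(output[cell], want, rel_tol=1e-6)
    )
    return 10 * correct / len(task.expected)


def run_benchmark(tasks, solve):
    """Return (mean score out of 10, share of tasks not fully correct)."""
    scores = [score_task(task, solve(task.prompt)) for task in tasks]
    mean_score = sum(scores) / len(scores)
    failure_rate = sum(score < 10 for score in scores) / len(scores)
    return mean_score, failure_rate


tasks = [
    Task("total two line items", {"A3": 30.0}),
    Task("grow 100 by 5% for two years", {"B1": 105.0, "B2": 110.25}),
]

# Hypothetical stand-in for a model call. Its second answer forgets to compound.
canned_answers = {
    "total two line items": {"A3": 30.0},
    "grow 100 by 5% for two years": {"B1": 105.0, "B2": 110.0},
}

result = run_benchmark(tasks, canned_answers.__getitem__)
print(result)  # (7.5, 0.5)
```

Because the solver is passed in as an argument, the same tasks and scoring can be rerun against any model for a like-for-like comparison.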

Selecting Claude for spreadsheet complexity

After testing multiple model providers against its benchmark pipeline, the team made Claude the only model in production for Shortcut.

A key factor in the selection was how little adaptation Claude required. Other models required rounds of prompt engineering and benchmarking to work around model-specific behavior. Swapping in Opus required none. “There’s very little Claude-specific prompting we have to do,” Christie said.

Each subsequent Claude release has reinforced that decision. When Anthropic released Opus 4.6 in February, Shortcut’s benchmark score rose from 7.29 to 8.08 out of 10.
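
One rough way to size that jump, assuming the 10-point scale is linear (an assumption, since the scoring method isn’t specified), is to compare the gain with both the previous score and the remaining headroom:

$$
\Delta = 8.08 - 7.29 = 0.79, \qquad
\frac{0.79}{7.29} \approx 10.8\%, \qquad
\frac{0.79}{10 - 7.29} = \frac{0.79}{2.71} \approx 29.2\%
$$

Under that assumption, the upgrade raised the score by about 11% and closed roughly 29% of the gap to a perfect 10.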

“It was a step change in improvement,” Christie said. “Hard tasks that were impossible became doable. Medium tasks became easy. Easy tasks were just completely saturated. It was a total change, in the same way it was for coding.”

The results: Multi-agent architecture for complex tasks

Shortcut’s architecture uses Claude in a multi-agent pattern. When a user asks Shortcut to audit a complex workbook, the system spins off multiple Claude sub-agents to explore each sheet in parallel, similar to how Claude Code operates. For a ten-sheet financial model, that might mean six to ten agents running simultaneously, each analyzing a different tab for errors, structural issues, and missing data. These agents gather context and feed findings back to a main agent.
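
A minimal sketch of this fan-out and gather pattern, with one sub-agent per sheet. The function names and the sample workbook are hypothetical, and a simple rule-based check stands in for each Claude call so the example runs offline.

```python
import asyncio


async def audit_sheet(name, cells):
    """Hypothetical sub-agent: inspects one sheet and returns its findings."""
    await asyncio.sleep(0)  # Placeholder for the wait on a real model call.
    findings = []
    for cell, value in cells.items():
        if value is None:
            findings.append(f"{name}!{cell}: missing data")
        elif isinstance(value, str) and value.startswith("#"):
            findings.append(f"{name}!{cell}: error {value}")
    return findings


async def audit_workbook(book):
    """Hypothetical main agent: fans out per sheet, then collects the results."""
    # gather returns results in argument order, so they line up with sheet names.
    results = await asyncio.gather(
        *(audit_sheet(name, cells) for name, cells in book.items())
    )
    return dict(zip(book, results))


# Hypothetical three-sheet model.
book = {
    "Inputs": {"A1": 100, "A2": None},
    "Revenue": {"B1": 105, "B2": "#REF!"},
    "Summary": {"C1": 105},
}

report = asyncio.run(audit_workbook(book))
for sheet, findings in report.items():
    print(sheet, findings)
```

Each sub-agent analyzes a different tab and returns its findings to the main agent.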

Before executing changes, the system enters a planning mode in which Claude reviews the workbook, identifies issues, and asks clarifying questions. Once the plan is approved, Shortcut hands execution to a fresh Claude agent, which keeps the execution context clean and focused.
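
That handoff could be sketched as follows. The Agent class, the callbacks, and the sample cells are hypothetical, and plain Python logic replaces the model’s reasoning.

```python
from dataclasses import dataclass, field


@dataclass
class Agent:
    """Hypothetical agent; context records everything it has seen."""
    context: list = field(default_factory=list)

    def plan(self, cells, ask_user):
        """Review each cell and ask a clarifying question about every gap."""
        steps = []
        for cell, value in cells.items():
            self.context.append(f"reviewed {cell}")
            if value is None:
                answer = ask_user(f"What should {cell} contain?")
                self.context.append(f"user answered {answer} for {cell}")
                steps.append((cell, answer))
        return steps

    def execute(self, cells, steps):
        """Apply the plan to a copy, leaving the original cells untouched."""
        updated = dict(cells)
        for cell, value in steps:
            self.context.append(f"set {cell} to {value}")
            updated[cell] = value
        return updated


def plan_then_execute(cells, ask_user, approve):
    """Return (resulting cells, executor), with executor None if not approved."""
    steps = Agent().plan(cells, ask_user)
    if not approve(steps):
        return cells, None  # Nothing changes without approval.
    # A fresh agent carries out the approved steps.
    executor = Agent()
    return executor.execute(cells, steps), executor


cells = {"A1": 100, "A2": None}  # Hypothetical sheet with one gap.
updated, executor = plan_then_execute(
    cells, ask_user=lambda question: 0.05, approve=lambda steps: True
)
print(updated)           # {'A1': 100, 'A2': 0.05}
print(executor.context)  # ['set A2 to 0.05']
```

In this sketch, the review notes and the question-and-answer exchange stay with the planning agent, so the executor’s context holds only the work it was asked to do.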

Looking to the future

Each Claude model upgrade has delivered measurable gains for Shortcut without requiring engineering work. For Christie, that pattern shapes how the team thinks about its roadmap: as Claude’s capabilities improve, so does what Shortcut can offer its users.

“Excel is used by a billion or so people, spreadsheets by two billion,” Christie said. “Shortcut’s mission is to give the feeling we get when using Claude to a billion spreadsheet users around the world.”

“Shortcut’s mission is to give the feeling we get when using Claude to a billion spreadsheet users around the world.”
Nico Christie, Co-founder, Fundamental Research Labs