Case study | Claude Platform

Skillfully transforms hiring through AI-powered skill simulations with Claude

Industry: Recruiting
Company size: Small
Product: Claude Platform
Location: North America

10x more likely to convert to full-time hires vs traditional methods

50% reduction in hiring cycle time and 70% decrease in cost

Skillfully uses Claude to transform traditional hiring, complementing conventional resumes with AI-powered simulations that let candidates demonstrate their real abilities in action. The result is skills-driven hiring that is more equitable and more effective for employers and job seekers alike.

With Claude, Skillfully:

  • Generates a large volume of AI-powered job simulations weekly without requiring complex model fine-tuning
  • Partners with leading employers like Ernst & Young and Athena to transform their hiring practices
  • Opens doors for historically underrepresented talent through partnerships with CUNY, America Needs You, and American Student Assistance
  • Identifies candidates on the basis of demonstrated skills, who are 10x more likely to convert to full-time hires than those found through conventional resume-driven methods
  • Helps employers realize, on average, a 50% reduction in hiring cycle time and a 70% decrease in total cost to hire

The broken state of resume-based hiring

Traditional hiring practices face a credibility crisis. Candidates can now generate and submit hundreds of perfectly tailored applications with the click of a button, making it hard for employers to identify genuine talent beneath punched-up paper credentials. “Employers are frustrated by resume-driven hiring because applicants can use AI to rewrite their resumes en masse,” said Brett Waikart, CEO of Skillfully. Rather than patch a broken system anchored to traditional credentials, Skillfully developed a new approach: interactive simulations that let candidates demonstrate their actual skills in realistic workplace scenarios. This shifts employers’ focus from reviewing what people claim they can do to observing the skills they actually bring to the job.

Revolutionizing talent evaluation with AI

Skillfully creates realistic job simulations that let candidates demonstrate their capabilities rather than just describe them. These interactive scenarios are powered by two core components: a sophisticated backend for designing and deploying customizable simulations, and an assessment engine that evaluates candidate behavior to generate objective proficiency scores.
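
To make that split concrete, here is a minimal sketch of how a simulation definition and an assessment step might fit together. It is not Skillfully’s implementation: the `Criterion` and `Simulation` types, the weighted-average scoring rule, the 0 to 1 rating scale, and the sample rubric are all hypothetical assumptions.

```python
from dataclasses import dataclass


@dataclass(frozen=True)
class Criterion:
    """One observable behavior tied to a skill (hypothetical schema)."""
    name: str
    skill: str
    weight: float


@dataclass(frozen=True)
class Simulation:
    """What a design backend might produce (hypothetical schema)."""
    role: str
    scenario: str
    rubric: tuple[Criterion, ...]


def proficiency_scores(sim: Simulation, ratings: dict[str, float]) -> dict[str, float]:
    """Assumed rule: weighted average of 0-1 ratings per skill, scaled to 0-100."""
    earned: dict[str, float] = {}
    possible: dict[str, float] = {}
    for criterion in sim.rubric:
        # A behavior that was never observed earns no credit.
        rating = ratings.get(criterion.name, 0.0)
        if not 0.0 <= rating <= 1.0:
            raise ValueError(f"rating for {criterion.name} must be in [0, 1]")
        skill = criterion.skill
        earned[skill] = earned.get(skill, 0.0) + criterion.weight * rating
        possible[skill] = possible.get(skill, 0.0) + criterion.weight
    return {s: round(100 * earned[s] / possible[s], 1) for s in possible}


# Hypothetical simulation and ratings, for illustration only.
sim = Simulation(
    role="support agent",
    scenario="A customer reports being billed twice.",
    rubric=(
        Criterion("acknowledges_issue", "communication", 2.0),
        Criterion("clear_next_steps", "communication", 1.0),
        Criterion("finds_root_cause", "problem_solving", 1.0),
    ),
)
scores = proficiency_scores(
    sim,
    {"acknowledges_issue": 1.0, "clear_next_steps": 0.4, "finds_root_cause": 0.5},
)
print(scores)  # {'communication': 80.0, 'problem_solving': 50.0}
```

In a design like this, the rubric lives in data rather than in the scoring logic, so every candidate for a role is measured against the same criteria.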

After evaluating several AI solutions to power this platform, Skillfully selected Claude for two key reasons. First, while other solutions required extensive fine-tuning for each new simulation, Claude delivered superior performance out of the box. That made it a perfect fit for Skillfully’s “Lego LLM” infrastructure, which combines multiple AI models acting in concert to create a seamless simulated experience without additional model training. “Employers need a solution that’s flexible enough to meet the unique skill requirements of any given role, but also one that’s fast and easy to deploy,” explained Waikart. “So we built our own solution with just that in mind. With Claude and Lego LLM, we can create just about anything our employers ask for. It’s just like building with Legos.”

Second, as a public benefit corporation dedicated to creating a more meritocratic job market, Skillfully found a natural partner in Anthropic. “We’re dedicated to inclusivity and accessibility of opportunity—that’s in our DNA,” explained Waikart. “It’s not a small thing that Anthropic is also a public benefit corporation. We focus on human-centric hiring, they focus on human-centric AI.” This shared commitment to responsible innovation made Claude the clear choice for powering their platform.
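
The building-block idea behind the name “Lego LLM” can be illustrated with a minimal sketch, assuming each block is simply a prompt template paired with a model call and that blocks run in sequence. This is not Skillfully’s actual architecture: `Block`, `run_turn`, the block names, the prompts, and `stub_model` (a stand-in for a real model request) are all hypothetical.

```python
from dataclasses import dataclass
from typing import Callable

# Assumed interface: (system prompt, context) -> model reply.
ModelCall = Callable[[str, str], str]


@dataclass(frozen=True)
class Block:
    """A reusable piece of a simulation (hypothetical)."""
    name: str
    prompt_template: str
    model: ModelCall


def run_turn(blocks: list[Block], role: str, candidate_message: str) -> dict[str, str]:
    """Run blocks in order; each sees the candidate's message and earlier outputs."""
    outputs: dict[str, str] = {}
    for block in blocks:
        lines = [f"candidate: {candidate_message}"]
        lines += [f"{name}: {text}" for name, text in outputs.items()]
        # The role is filled into the prompt, so no model training is involved.
        system_prompt = block.prompt_template.format(role=role)
        outputs[block.name] = block.model(system_prompt, "\n".join(lines))
    return outputs


def stub_model(system_prompt: str, context: str) -> str:
    """Hypothetical stand-in that echoes its prompt and counts context lines."""
    return f"[{system_prompt}] saw {len(context.splitlines())} line(s)"


blocks = [
    Block("persona", "Play a customer talking to a {role}", stub_model),
    Block("coach", "Give feedback to a {role}", stub_model),
]
turn = run_turn(blocks, "support agent", "Sorry about that, let me check your account.")
print(turn["persona"])  # [Play a customer talking to a support agent] saw 1 line(s)
print(turn["coach"])    # [Give feedback to a support agent] saw 2 line(s)
```

Under these assumptions, supporting a new role means changing a parameter or swapping a block, and each block can be backed by a different model.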

Skillfully product screen

Transforming lives through fairer hiring

Skillfully’s impact extends beyond improved hiring efficiency. Their platform opens doors for talent that traditional hiring practices often overlook, particularly job seekers like first-generation college students. “We love our community college and workforce development partners like CUNY and America Needs You. They’re preparing some of the most talented, skilled, aspiring workers in the country and we’re fortunate to play our part in that work,” said Waikart.

Major employers like Bloomberg use Skillfully to transform campus recruiting at HBCUs and other diverse institutions. With access to job simulations before recruiting events, students can experience potential roles firsthand and receive constructive feedback. This creates a more inclusive, empowering experience and helps surface talent that traditional resume screening might miss.

Making hiring more human through AI

Skillfully envisions a fundamental transformation in how organizations evaluate talent. Their roadmap includes expanding Claude’s role in personalized feedback and coaching, so job seekers can understand their strengths and potential growth areas. It also includes new Claude-powered automations that help employers deliver a brand-positive candidate experience at global scale.

By building with Claude, Skillfully aims to make hiring both more efficient and more human. “Instead of reducing candidates to checkboxes on a resume, we want to create rich, dynamic interactions where people can truly showcase their abilities and feel seen for who they are,” explained Waikart. By pairing Claude’s advanced capabilities with a commitment to human-centric hiring, Skillfully is working toward a future where everyone has the opportunity to demonstrate, and benefit from, their true potential.