Case study | Claude Platform
SK Telecom enhances customer support for millions of Koreans with Claude in Amazon Bedrock
SK Telecom (SKT), which has held the top position in the National Customer Satisfaction Index (NCSI) for 27 years, uses Claude in Amazon Bedrock to further improve its customer service operations.
With Claude, SKT achieved:
- A 34% increase in human agents’ quality ratings of LLM responses for in-call assistance
- A 68% decrease in the proportion of low-quality responses from the Telco fine-tuned model, compared to the base model
- Post-call processing response quality at approximately 89% of that of human agents
Meeting the unique demands of Korean customer service
In Korea’s fast-paced culture, customer service expectations create unique challenges that extend far beyond typical support requirements. Eric Davis, Head of AI Tech Collaboration Group at SKT, said, “Korea is a very urgent society. If you’re one minute late, you’re ten minutes late.”
SKT, Korea’s #1 customer service provider for 27 consecutive years, built its reputation on rapid response times and personalized support through regional call centers that accommodate different dialects and cultural nuances. However, the company faces mounting pressure to maintain this standard while bridging two critical gaps: its traditional call centers operate only from 9 a.m. to 6 p.m., Monday through Friday, and older customers prefer phone support while younger ones gravitate toward chat.
“If I call in, I can probably talk to a person within minutes versus having to wait on hold for 30 minutes,” said Davis. But sustaining this level of service requires new solutions as customer expectations continue to rise.
Why SKT chose Claude
After evaluating multiple LLMs, SKT selected Claude based on three requirements essential to its market leadership. Brand safety came first. “For us, brand safety is crucial. Anything that tarnishes the brand is just a no-go. Anthropic’s huge focus on safety really stood out,” said Davis.
Second, Claude’s natural communication abilities set it apart from competitors. “Claude is more relatable and creative,” said Davis. This warmth and emotional intelligence proved especially valuable in Korean customer service, where cultural nuance and empathy are essential. While other AI models generated formal, detached responses, Claude demonstrated the cultural sensitivity needed for natural conversations across regional dialects.
The third requirement, performance, was met through the Amazon Bedrock integration. “We dedicated a lot of effort with Bedrock in terms of getting the performance there,” said Davis. “Performance wasn’t just about model accuracy. The throughput and latency had to meet our standards.”
Amazon Bedrock served SKT’s custom models and scaled resources rapidly to ensure a stable launch of large-scale LLM services. Close collaboration between AWS and Anthropic also sped up issue resolution and kept the deployment efficient.
By integrating its in-house retrieval-augmented generation (RAG) model with Claude end to end, SKT created what Davis calls “a killer combination.” The integration raised the Telco LLM’s performance score from 3.3 to over 4.3, a major achievement in the Korean market, where efficiency and customer service standards are exceptionally high.
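To illustrate the general retrieve-then-generate pattern, here is a minimal sketch, not SKT’s system. It swaps in simple keyword overlap for SKT’s in-house RAG model, whose design is not described here, and assembles a request in the shape of Amazon Bedrock’s Converse API. The sample documents, function names, prompt wording, token limit, and model ID are all hypothetical, and the use of the Converse API is itself an assumption.

```python
import re

# Hypothetical support documents (not SKT data).
DOCS = [
    "Roaming passes can be activated in the app before departure.",
    "Monthly bills can be paid by card or bank transfer.",
]


def tokenize(text: str) -> set[str]:
    """Lowercase the text and return its set of word tokens."""
    return set(re.findall(r"\w+", text.lower()))


def retrieve(query: str, docs: list[str], k: int = 1) -> list[str]:
    """Assumed stand-in retriever: rank documents by words shared with the query."""
    terms = tokenize(query)
    ranked = sorted(docs, key=lambda d: len(terms & tokenize(d)), reverse=True)
    return ranked[:k]


def build_request(query: str, passages: list[str], model_id: str) -> dict:
    """Place the retrieved passages in a Converse-style request body."""
    context = "\n".join(f"[{i}] {p}" for i, p in enumerate(passages, start=1))
    return {
        "modelId": model_id,
        # Hypothetical prompt wording that grounds the answer in the passages.
        "system": [{"text": "Answer only from the numbered passages."}],
        "messages": [
            {"role": "user", "content": [{"text": f"{context}\n\nQuestion: {query}"}]}
        ],
        "inferenceConfig": {"maxTokens": 512},  # assumed limit
    }


question = "How do I activate roaming before departure?"
passages = retrieve(question, DOCS)
request = build_request(question, passages, "HYPOTHETICAL-MODEL-ID")
```

With a real model ID and AWS credentials, a dictionary like this could be passed as keyword arguments to the `converse` method of a boto3 `bedrock-runtime` client. Keeping retrieval separate from generation lets a team tune its own search component independently of the model.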
How Claude powers intelligent customer support
SKT deployed two key solutions:
In-Call Assist
- Provides agents with real-time document search and answers
- Reduces cognitive burden on overwhelmed agents
- Delivers relevant information automatically
Post-Call Processing
- Automates routine post-call processing, including summarization, topic classification, to-do list generation, and sentiment analysis
- Maintains human oversight of results
- Streamlines workflow while ensuring quality
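The post-call steps above could be structured roughly as follows: the model drafts the four outputs, and an agent reviews them before anything is final. This is a minimal sketch under assumptions, not SKT’s implementation. The record fields, JSON response format, sentiment labels, prompt, and function names are hypothetical, and a stub stands in for the model call.

```python
import json
from dataclasses import dataclass, replace
from typing import Callable

FIELDS = ("summary", "topic", "todos", "sentiment")  # hypothetical schema
SENTIMENTS = {"positive", "neutral", "negative"}  # assumed label set


@dataclass(frozen=True)
class PostCallRecord:
    summary: str
    topic: str
    todos: list[str]
    sentiment: str
    approved: bool = False  # stays False until an agent signs off


def draft_record(transcript: str, generate: Callable[[str], str]) -> PostCallRecord:
    """Ask the model for a JSON draft, then check required keys and the sentiment label."""
    prompt = f"Return JSON with keys {', '.join(FIELDS)} for this call:\n{transcript}"
    data = json.loads(generate(prompt))
    missing = [field for field in FIELDS if field not in data]
    if missing:
        raise ValueError(f"missing fields: {missing}")
    if data["sentiment"] not in SENTIMENTS:
        raise ValueError(f"unknown sentiment: {data['sentiment']}")
    return PostCallRecord(**{field: data[field] for field in FIELDS})


def approve(record: PostCallRecord, **edits) -> PostCallRecord:
    """Human review step: apply the agent's corrections and mark the copy approved."""
    return replace(record, **edits, approved=True)


def stub_model(prompt: str) -> str:
    """Hypothetical stand-in for the model: ignores the prompt, returns fixed JSON."""
    return json.dumps({
        "summary": "Customer asked about a roaming charge.",
        "topic": "roaming",
        "todos": ["Send itemized bill"],
        "sentiment": "neutral",
    })


draft = draft_record("Customer: Why was I charged for roaming?", stub_model)
final = approve(draft, topic="billing")  # the agent corrects the topic
```

Because the draft is immutable and approval produces a new record, the model’s original output and the agent’s corrected version can both be kept and compared.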
Transforming agent and customer experiences
Claude-powered solutions transformed agent wellbeing and service quality at SKT. Agent evaluation scores rose from 3.3 to the mid-4s, meeting SKT’s rigorous standards for service deployment. “We recognized that our customer service agents are stressed, overwhelmed. We wanted human-in-the-loop technology to make their lives better,” said Davis.
SKT’s approach, which Davis calls “IA” for intelligence augmentation, emphasizes enhancing rather than replacing human capabilities. “This is not meant to replace jobs; it’s meant to augment the experience,” said Davis. This philosophy helped SKT maintain its 27-year leadership in customer service while preserving the human touch of its regional support network, where local agents serve customers in their preferred dialects.
Building the future of human-centered AI support
SKT is working to develop more sophisticated AI solutions that support a human-centered vision. “We’re going to build a way more multilingual, way deeper model,” said Davis. While automation will increase from today’s levels due to workforce shifts, SKT remains committed to using technology to enhance rather than replace the personal connections that distinguish exceptional customer service.
By partnering with Anthropic to pursue this vision, SKT aims to create a blueprint for how companies worldwide can harness AI’s power while preserving the irreplaceable human elements of customer care.
