Case study | Claude Platform

How Slack, a Salesforce company, unlocks organizational knowledge with Claude

Industry: Software
Company size: Large
Product: Claude Platform
Location: North America

97 minutes per week

Saved by the average user through summarization and recap features

Extensive context window

Claude excels at processing lengthy discussions and providing personalized tone and format for user interactions

Slack, the agentic work operating system, chose Anthropic as a key AI collaborator to change how teams communicate and access knowledge. Using Claude models, Slack delivers a suite of AI features that unlock organizational knowledge, accelerate workflows, and provide measurable impact for enterprise customers.

Through this collaboration, Slack has:

  • Saved the average user 97 minutes per week through summarization and recap features
  • Processed lengthy discussions using Claude’s extensive context window
  • Delivered search that locates relevant content quickly and presents it clearly
  • Respected content and channel permissions for enterprise security
  • Provided personalized tone and format for user interactions
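
Respecting channel permissions in search generally means filtering content before it is ranked or passed to a model. The following is a minimal sketch of that ordering, not Slack’s implementation. The Message type, the channel and membership tables, the sample data, and the keyword-overlap score (a stand-in for real retrieval) are all hypothetical.

```python
from dataclasses import dataclass


@dataclass(frozen=True)
class Message:
    """Hypothetical message record, not Slack's data model."""
    channel: str
    text: str


# Assumed access rules: public channels are open to everyone,
# private channels only to their listed members.
PUBLIC_CHANNELS = {"general"}
PRIVATE_MEMBERS = {"finance": {"dana"}}

# Made-up sample data.
MESSAGES = [
    Message("general", "Launch date moved to Friday"),
    Message("finance", "Launch budget approved"),
    Message("general", "Lunch menu posted"),
]


def can_read(user: str, channel: str) -> bool:
    """Deny by default: an unknown channel is treated as unreadable."""
    return channel in PUBLIC_CHANNELS or user in PRIVATE_MEMBERS.get(channel, set())


def search(user: str, query: str, messages: list[Message]) -> list[Message]:
    """Return readable messages, ranked by how many query words they contain."""
    terms = set(query.lower().split())
    scored = []
    for message in messages:
        # Check permissions first so restricted text is never scored.
        if not can_read(user, message.channel):
            continue
        score = len(terms & set(message.text.lower().split()))
        if score:
            scored.append((score, message))
    scored.sort(key=lambda pair: pair[0], reverse=True)
    return [message for _, message in scored]


print([m.text for m in search("sam", "launch budget", MESSAGES)])
# ['Launch date moved to Friday']
print([m.text for m in search("dana", "launch budget", MESSAGES)])
# ['Launch budget approved', 'Launch date moved to Friday']
```

The same query returns different results for each user. Because restricted messages are dropped before ranking, they cannot surface in an answer generated from those results.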

Powering intelligent communication with Claude’s foundational strengths

Slack selected Claude for its human-like understanding and nuanced conversation analysis. Claude models are well equipped to process the billions of messages and files that flow through the Slack platform daily, transforming this unstructured data into accessible, actionable knowledge.

Technical advantages that power this transformation include:

  • Extensive Context Window: Claude’s industry-leading context window lets it process lengthy discussions and personalize tone and format for each user interaction.
  • Safety and Compliance: Anthropic’s commitment to safety and compliance solidified the partnership, ensuring that Slack’s AI solution meets the security and data protection needs of all customers, especially large enterprises.
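
Context window size matters because it determines how many pieces a long discussion must be split into. This minimal sketch greedily packs messages into batches under a token budget. The four-characters-per-token estimate, the budgets, and the function names are illustrative assumptions, not Claude’s actual tokenizer or limits.

```python
def estimate_tokens(text: str) -> int:
    """Assumed rough heuristic: about four characters per token."""
    return max(1, len(text) // 4)


def pack(messages: list[str], budget: int) -> list[list[str]]:
    """Hypothetical helper: group consecutive messages into batches.

    Order is preserved. A single message larger than the budget
    still gets a batch of its own.
    """
    batches: list[list[str]] = []
    current: list[str] = []
    used = 0
    for message in messages:
        cost = estimate_tokens(message)
        # Close the current batch when the next message would overflow it.
        if current and used + cost > budget:
            batches.append(current)
            current, used = [], 0
        current.append(message)
        used += cost
    if current:
        batches.append(current)
    return batches


# Made-up thread: ten messages of 100 estimated tokens each.
thread = ["x" * 400 for _ in range(10)]
print(len(pack(thread, budget=300)))   # 4
print(len(pack(thread, budget=2000)))  # 1
```

With the small budget, the thread needs four separate requests whose outputs must then be merged. With the large one, the model sees the whole discussion at once, so a decision and the context that led to it stay together.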

“Anthropic has been instrumental as we’ve built our AI solution,” said Ananya Helmich, VP of Software Engineering at Slack. “The exceptional quality and high performance of Claude models empower us to build AI-driven solutions that truly make a difference for our customers.”

Robert Ansel, Staff Site Reliability Engineer, said the team uses Claude Code to fix bugs and help teams move faster.

Transforming how teams work with Slack’s AI features and Claude

Claude models enhance a range of Slack’s AI features, provide intelligent assistance across everyday tasks, and make organizational knowledge readily accessible and actionable. Here’s how:

  • AI-Powered Search: Slack users ask questions in natural language to find relevant information across conversations, threads, and files, and receive clear results quickly.
  • Instant Summaries: Slack’s AI quickly summarizes channels and threads, highlighting key decisions and action items tailored to the user.
  • AI-Generated Recaps: Recaps prioritize important messages and unread mentions, giving users a concise overview of priority discussions across channels.
  • Productivity-Boosting Tools: Slack’s AI acts as an intelligent assistant, helping users build workflows and create detailed meeting notes from huddles without leaving the platform.
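
A recap of this kind could combine two steps: rank messages so that unread mentions come first, then ask Claude for decisions and action items in the user’s preferred tone. The sketch here builds a request body in the shape of the Anthropic Messages API (model, max_tokens, system, messages) without sending it. The ranking rule, prompt wording, helper names, token limit, sample data, and model placeholder are assumptions, not Slack’s design.

```python
import json
import re
from dataclasses import dataclass


@dataclass(frozen=True)
class Message:
    """Hypothetical message record, not Slack's data model."""
    channel: str
    author: str
    text: str
    unread: bool


def prioritize(user: str, messages: list[Message], limit: int) -> list[Message]:
    """Assumed rule: unread mentions, then other unread messages, then the rest."""
    # The word boundary keeps "@sam" from matching "@samantha".
    mention = re.compile(rf"@{re.escape(user)}\b")

    def rank(message: Message) -> tuple[bool, bool]:
        return (message.unread and bool(mention.search(message.text)), message.unread)

    # sorted() is stable, so ties keep their original order.
    return sorted(messages, key=rank, reverse=True)[:limit]


def build_recap_request(user: str, messages: list[Message], tone: str, limit: int) -> dict:
    """Assemble a Messages API style request body; nothing is sent."""
    transcript = "\n".join(
        f"[#{m.channel}] {m.author}: {m.text}"
        for m in prioritize(user, messages, limit)
    )
    return {
        "model": "MODEL_ID",  # placeholder: substitute a real model ID
        "max_tokens": 1024,   # assumed cap on recap length
        "system": (
            f"Write a {tone} recap for {user}. "
            "List key decisions first, then action items."
        ),
        "messages": [{"role": "user", "content": transcript}],
    }


# Made-up sample data.
inbox = [
    Message("random", "lee", "Anyone up for lunch?", unread=False),
    Message("eng", "kim", "Decision: ship the fix on Monday", unread=True),
    Message("eng", "lee", "@sam can you review the rollout plan?", unread=True),
]

request = build_recap_request("sam", inbox, tone="concise", limit=2)
print(json.dumps(request, indent=2))
```

Keeping the user’s name and tone in the system prompt separates personalization from the conversation content, so the same template can serve every user.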

“Slack’s close collaboration with Anthropic has helped our Engineering and Product teams accelerate prototyping and model testing,” said Samuel Messing, VP of Engineering for search and AI at Slack. “By leveraging Claude’s advanced AI capabilities, we’ve been able to create meaningful improvements across the Slack platform.”

By focusing on these technical and efficiency improvements, Slack and Anthropic are not just accelerating workflows; they are co-inventing the future of work.
