Case study | Claude Platform

Smartsheet builds conversational AI into work management with Claude

Industry: Software
Company size: Large
Partner: AWS
Location: North America

1.76 million MCP tool calls in the first 30 days after launching the Smartsheet connector for Claude

31% more pull requests merged by engineers using Claude Code than by peers on the same teams

Smartsheet is a work management platform used by more than 120,000 organizations, including over 85% of the Fortune 500. In early 2026, the company deployed Claude across three surfaces: a conversational AI layer for customers, Claude Code for its engineering team, and Claude Enterprise for every employee.

With Claude, Smartsheet achieved:

  • 1.76 million tool calls to the Smartsheet MCP Connector for Claude in its first 30 days, from 1,400+ organizations
  • 3x more code shipped and 31% more pull requests merged by the 500+ engineers using Claude Code, compared with peers on the same teams
  • 49% of employees actively using Claude Enterprise within 2.5 weeks of the company-wide launch
  • 48% of MCP connector usage going beyond queries: users create new sheets, update rows, and flag risks through conversation
  • 30% of IT helpdesk tickets handled automatically by Claude-powered agents, shortening the support team’s queue
  • 60% operational cost reduction through prompt caching across the API integration

The challenge

Bringing conversational AI to 120,000 organizations

Smartsheet’s customers run business-critical projects on its platform and need to extract insights from their data without weakening its governance, auditability, or security. Many enterprises operate across multiple systems, data warehouses, and project repositories, creating silos that make a unified view of work difficult to achieve.

“Here’s the thing most companies get wrong about AI adoption: they think it’s a tools problem,” said Drew Garner, SVP of AI & Data Platform at Smartsheet. “It’s not. It’s a knowledge problem.”

Inside the company, the engineering team faced its own version of the same challenge: existing AI coding tools stopped at line-level code completion, and data sat fragmented across Snowflake, service databases, and internal APIs. Any AI deployment, whether customer-facing or internal, would need to work across those boundaries.

“You have to change your culture to be OK with letting the tool write code for you, and then go further: teaching it your team’s patterns so it gets better at the team and org level, not just individually,” Garner said.

The solution

Selecting Claude for conversational quality

Smartsheet evaluates models individually for each use case. For the customer-facing surfaces, Claude won. The team tested multiple providers and found Claude’s output quality strongest for the conversational, action-oriented work the product required. Claude Sonnet now powers both the new AI features within Smartsheet and the Smartsheet MCP Connector.

“When we made the decision to deploy AI company-wide, the question wasn’t just which model performed best. It was whether we could govern it the way we govern everything else,” said Ravi Soin, Chief Information & Security Officer. “Routing through Amazon Bedrock meant Claude inherited our existing controls: auditability, data residency, and the access policy as code our enterprise customers already rely on. That’s what made a company-wide rollout something we could stand behind.”
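To make “access policy as code” concrete, here is a minimal sketch of how an AWS IAM policy for Bedrock could be generated from version-controlled inputs. It is not Smartsheet’s policy: the function name, model ID, and regions are hypothetical, and models invoked through inference profiles would need additional resource ARNs.

```python
import json


def bedrock_invoke_policy(model_ids: list[str], regions: list[str]) -> dict:
    """Hypothetical helper: build an IAM policy for approved models and regions."""
    # One foundation-model ARN per approved (region, model) pair.
    resources = [
        f"arn:aws:bedrock:{region}::foundation-model/{model_id}"
        for region in regions
        for model_id in model_ids
    ]
    return {
        "Version": "2012-10-17",
        "Statement": [
            {
                # Access control: allow invoking only the approved models.
                "Sid": "AllowApprovedModels",
                "Effect": "Allow",
                "Action": [
                    "bedrock:InvokeModel",
                    "bedrock:InvokeModelWithResponseStream",
                ],
                "Resource": resources,
            },
            {
                # Data residency: deny Bedrock requests to any other region.
                "Sid": "DenyOutsideApprovedRegions",
                "Effect": "Deny",
                "Action": "bedrock:*",
                "Resource": "*",
                "Condition": {"StringNotEquals": {"aws:RequestedRegion": regions}},
            },
        ],
    }


# Placeholder model ID and example regions (assumptions, not from the source).
policy = bedrock_invoke_policy(["anthropic.example-model"], ["us-east-1", "us-west-2"])
print(json.dumps(policy, indent=2))
```

An explicit deny overrides any allow in IAM, so the region rule holds even if another policy grants broader Bedrock access.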

The same infrastructure gives the team full visibility into how AI is being used, connecting token consumption directly to engineering output.

“We didn’t just deploy an AI tool,” Garner explained. “We built dedicated reporting that links token usage to code written, PRs merged, and code deployed—the full cycle. That’s how we surface what patterns are working and share them across the org.”
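Reporting of this kind amounts to joining usage data with source-control and deployment data. A minimal sketch, assuming both feeds can be keyed by engineer; the record shapes, names, numbers, and the tokens-per-PR metric are all hypothetical, not Smartsheet’s reporting schema.

```python
from collections import defaultdict

# Hypothetical inputs, for illustration only.
TEAM_OF = {"ana": "platform", "ben": "platform", "cy": "mobile"}
TOKEN_USAGE = [("ana", 400_000), ("ben", 200_000), ("cy", 300_000)]
# Each merged PR: (author, lines added, whether it has been deployed).
MERGED_PRS = [("ana", 120, True), ("ana", 80, True), ("ben", 50, False), ("cy", 200, True)]


def team_report(team_of, token_usage, merged_prs):
    """Roll tokens, lines, merges, and deploys up to the team level."""
    report = defaultdict(lambda: {"tokens": 0, "lines": 0, "merged": 0, "deployed": 0})
    for engineer, tokens in token_usage:
        report[team_of[engineer]]["tokens"] += tokens
    for author, lines, deployed in merged_prs:
        row = report[team_of[author]]
        row["lines"] += lines
        row["merged"] += 1
        row["deployed"] += int(deployed)
    for row in report.values():
        # None when a team has no merges, to avoid dividing by zero.
        row["tokens_per_merged_pr"] = row["tokens"] / row["merged"] if row["merged"] else None
    return dict(report)


report = team_report(TEAM_OF, TOKEN_USAGE, MERGED_PRS)
for team, row in report.items():
    print(team, row)
```

Aggregating by team rather than by individual keeps the focus on which team-level patterns are worth sharing.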

Claude across the product, codebase, and company

The Smartsheet MCP Connector for Claude lets users view, create, and manage their Smartsheet work directly from a Claude conversation. Launched in March 2026, it reached 1,400+ organizations within the first 30 days. The connector supports 36+ operations, and users discovered 27 distinct capabilities through natural conversation alone, with no documentation or training.

The signal that stood out to the team: 48% of all connector usage went beyond querying data. Users were not just asking questions about their work. They were creating sheets, updating rows, and flagging risks through Claude. “That’s not chat,” Garner said. “That’s execution.”
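One way to measure how much usage goes beyond querying is to split tool calls into reads and writes. This sketch labels each tool itself, using MCP’s optional readOnlyHint annotation; the tool names come from the Smartsheet connector’s marketplace listing, the call log is hypothetical, and the case study does not say how Smartsheet computed its figure.

```python
# Tool names from the Smartsheet connector's listing; the readOnlyHint values are set by this sketch.
TOOL_ANNOTATIONS = {
    "search": {"readOnlyHint": True},
    "get_sheet_summary": {"readOnlyHint": True},
    "add_rows": {"readOnlyHint": False},
    "update_rows": {"readOnlyHint": False},
}


def write_share(call_log: list[str], annotations: dict[str, dict]) -> float:
    """Return the fraction of tool calls not marked read-only."""
    if not call_log:
        return 0.0
    # A missing hint counts as a potential write, the conservative reading.
    writes = sum(
        1 for tool in call_log
        if not annotations.get(tool, {}).get("readOnlyHint", False)
    )
    return writes / len(call_log)


# Hypothetical log with two writes among five calls.
calls = ["search", "get_sheet_summary", "update_rows", "add_rows", "get_sheet_summary"]
share = write_share(calls, TOOL_ANNOTATIONS)
print(f"{share:.0%}")  # prints 40%
```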

Inside engineering, Claude Code became central to what Garner described as “a mental model shift from writing code to directing an AI team.” The team built a 9-agent SDLC template covering architecture planning, implementation, code review, merge request processing, and accessibility remediation.
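A template like this could be packaged as Claude Code subagents, which are Markdown files with YAML frontmatter stored in a project’s .claude/agents/ directory. The sketch below assumes that packaging and covers only the five areas named, not all nine agents; the agent names, descriptions, prompts, and tool lists are hypothetical.

```python
import tempfile
from pathlib import Path

# Hypothetical agents: (name, description, allowed tools).
AGENTS = [
    ("architecture-planner", "Plans changes before coding starts", "Read, Grep, Glob"),
    ("implementer", "Implements an approved plan", "Read, Edit, Write, Bash"),
    ("code-reviewer", "Reviews diffs against team conventions", "Read, Grep, Glob"),
    ("mr-processor", "Prepares and updates merge requests", "Read, Bash"),
    ("a11y-remediator", "Finds and fixes accessibility issues", "Read, Edit, Grep"),
]


def render_agent(name: str, description: str, tools: str) -> str:
    """Render frontmatter followed by a placeholder system prompt."""
    return (
        f"---\nname: {name}\ndescription: {description}\ntools: {tools}\n---\n\n"
        f"You are the {name}. Follow the team's documented patterns.\n"
    )


def write_template(repo_root: Path) -> list[Path]:
    """Write one Markdown file per agent under .claude/agents/."""
    agents_dir = repo_root / ".claude" / "agents"
    agents_dir.mkdir(parents=True, exist_ok=True)
    paths = []
    for name, description, tools in AGENTS:
        path = agents_dir / f"{name}.md"
        path.write_text(render_agent(name, description, tools), encoding="utf-8")
        paths.append(path)
    return paths


# Write into a temporary directory so the example leaves no files behind.
with tempfile.TemporaryDirectory() as tmp:
    written = [path.name for path in write_template(Path(tmp))]
print(written)
```

Here the planner and reviewer get read-only tools, so only the agents meant to change code can do so. Checking the files into the repository gives every engineer the same setup.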

“The best thing about Claude Code is that it works the way engineers already think,” Garner noted. “Engineers picked that up organically, which tells you the tool design is right.”

Code documentation that previously took two weeks now takes four hours. The team built an AWS cost management analysis tool in 30 minutes that is projected to save hundreds of thousands of dollars annually.

Claude Enterprise launched company-wide on the same day as Smartsheet’s fiscal year kickoff, with 272 employees completing training on Day 1. Within 2.5 weeks, 49% of the employee base was actively using the platform. Use cases emerged across functions: a technical account manager built a predictive churn scoring pipeline connecting Snowflake health data to Smartsheet, sales teams scaled personalized outreach, and routine IT requests are now handled by Claude-powered agents, reducing helpdesk volume by 30%.

“Once a few early adopters started shipping at 5x their previous rate, demand pulled itself,” said Soin. “This stopped being an individual productivity story. It’s a team-level and now a customer-facing capability.”

The outcome

3x more code shipped

Across engineering, Claude Code users ship 3x more code and merge 31% more pull requests than peers on the same teams. The highest-performing engineers reach 5x to 7x their previous output. Cycle time across the organization dropped 28%.
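Comparing against peers on the same team controls for differences in codebase and workload between teams. A minimal sketch of one such within-team comparison; the data, the function name, and the choice to weight teams equally are assumptions, since the exact method is not described.

```python
from collections import defaultdict
from statistics import mean

# Hypothetical rows: (team, uses Claude Code, PRs merged in the period).
ROWS = [
    ("alpha", True, 12), ("alpha", True, 12), ("alpha", False, 10),
    ("beta", True, 8), ("beta", False, 5),
]


def within_team_uplift(rows) -> float:
    """Average each team's relative gap between users and non-users."""
    groups = defaultdict(lambda: {True: [], False: []})
    for team, is_user, prs in rows:
        groups[team][is_user].append(prs)
    uplifts = [
        mean(g[True]) / mean(g[False]) - 1
        for g in groups.values()
        # Skip teams missing either group or with a zero baseline.
        if g[True] and g[False] and mean(g[False]) > 0
    ]
    return mean(uplifts)  # assumption: every team weighted equally


uplift = within_team_uplift(ROWS)
print(f"{uplift:.0%}")  # prints 40%
```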

On the API side, prompt caching reduced operational costs by 60% and improved response latency by 20%, with cache hit rates reaching 70% overall and 90% on follow-up queries.
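A back-of-the-envelope model shows how a 70% hit rate can produce savings of this size. It assumes the hit rate is weighted by input tokens, that cache reads cost 0.1x and cache writes 1.25x the base input price, and it ignores output tokens; these multipliers and the function are assumptions, not Smartsheet’s cost model.

```python
# Assumed price multipliers relative to uncached input tokens.
CACHE_READ = 0.10
CACHE_WRITE = 1.25


def input_cost_saving(hit_rate: float, written_share: float) -> float:
    """Fractional input-cost saving versus no caching (hypothetical model).

    hit_rate: share of input tokens served from the cache.
    written_share: share of the remaining tokens written to the cache.
    """
    # Missed tokens are billed either as cache writes or at the base price.
    miss_cost = written_share * CACHE_WRITE + (1 - written_share) * 1.0
    relative_cost = hit_rate * CACHE_READ + (1 - hit_rate) * miss_cost
    return 1 - relative_cost


for hit_rate in (0.70, 0.90):
    low = input_cost_saving(hit_rate, written_share=1.0)   # every miss is written
    high = input_cost_saving(hit_rate, written_share=0.0)  # no miss is written
    print(f"hit rate {hit_rate:.0%}: saving {low:.1%} to {high:.1%}")
```

Under these assumptions, a 70% hit rate saves between 55.5% and 63% of input cost, a range that contains the reported 60%. A 90% hit rate saves between 78.5% and 81%.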

One use case nobody had planned for appeared within days of the connector’s early access launch: Smartsheet’s corporate social responsibility team used the MCP connector to evaluate 3,200+ nonprofit applications in under an hour.

Looking ahead

Smartsheet is expanding its MCP server toward parity with what users can do inside the product, and growing its internal ecosystem from five connectors to more than 20. The engineering organization continues to deepen agent-first workflows across 52 teams.

“Most AI integrations start from zero every time. Ours doesn’t,” Garner said. “Smartsheet is where our customers’ business logic, project structures, and institutional knowledge already live. When you connect Claude to that, the AI already knows your business.”

Soin added: “The endgame is simple: every corporate system, reachable through Claude. MCP is how we get there.”
