Case study | Claude Platform

Snowflake powers enterprise data intelligence with Claude

Industry: Software
Company size: Large
Product: Claude Platform
Location: North America

90% accuracy on complex text-to-SQL tasks

10,000+ global enterprises served

Snowflake lets enterprises use Claude to draw better insights from both structured and unstructured data while maintaining rigorous security standards.

With Claude, Snowflake:

  • Achieves greater than 90% accuracy on complex text-to-SQL tasks, based on internal benchmarks
  • Improves natural language access to data for 10,000+ global enterprises
  • Shortens time-to-insight by running Claude on customer data governed in Snowflake

Addressing enterprise data challenges

Modern enterprises collect massive amounts of data, but extracting insights often requires specialized SQL expertise and complex technical workflows. Many data teams face mounting backlogs because even basic analytics requests can take days of query writing, leaving business users waiting for critical answers. Snowflake recognized that it could change this process by integrating AI into its platform, letting users explore data in natural language while helping customers maintain the rigorous security and governance standards they require.

Choosing Claude for intelligence and security

After evaluating multiple AI models, Snowflake integrated Claude into Cortex Analyst for its exceptional performance in reasoning and coding. Arun Agarwal, Lead Product Marketing Manager for Cortex AI at Snowflake, said, “Anthropic’s Claude models are raising the industry bar for intelligence. Claude 3.5 Sonnet impressed us with its advanced reasoning capabilities, strong knowledge retention, and high coding proficiency — giving us confidence in its ability to power enterprise-grade applications for our customers.”

Security played a crucial role in the decision. Snowflake prioritizes security and privacy, and Anthropic is dedicated to building secure and reliable AI, so the two companies’ approaches were closely aligned. With Claude now running inside Snowflake’s security perimeter, Snowflake customers can build and deploy AI applications while keeping their data governed. Customers access Claude through familiar SQL, Python, and REST API interfaces, which makes adoption easier. The combination of Snowflake’s secure, governed data access and Anthropic’s commitment to AI safety lets customers use AI confidently while retaining control over privacy and security.
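To illustrate what access through a familiar interface can look like, here is a minimal sketch that calls Claude with a SQL statement issued from Python. It assumes the SNOWFLAKE.CORTEX.COMPLETE SQL function, the model name claude-3-5-sonnet, and a driver that uses %s placeholders. None of these details come from the case study, so check them against current Snowflake documentation. The names ask_claude and StubCursor are hypothetical, and the stub exists only so the example runs without a Snowflake account.

```python
# Assumption: this model name is available in your account and region.
MODEL = "claude-3-5-sonnet"

# Assumption: SNOWFLAKE.CORTEX.COMPLETE(model, prompt) returns the reply text,
# and the driver accepts %s placeholders.
COMPLETE_SQL = "SELECT SNOWFLAKE.CORTEX.COMPLETE(%s, %s)"


def ask_claude(cursor, prompt, model=MODEL):
    """Hypothetical helper: send a prompt through SQL and return the reply."""
    # Pass values as parameters so the driver handles quoting in the prompt.
    cursor.execute(COMPLETE_SQL, (model, prompt))
    row = cursor.fetchone()
    if row is None:
        raise RuntimeError("query returned no rows")
    return row[0]


class StubCursor:
    """Hypothetical offline stand-in for a real database cursor."""

    def execute(self, sql, params):
        # Record the call instead of contacting a server.
        self.last_call = (sql, params)

    def fetchone(self):
        # Echo the model name so the caller receives a one-column row.
        return (f"stub reply from {self.last_call[1][0]}",)


cursor = StubCursor()
reply = ask_claude(cursor, "Summarize last quarter's support tickets.")
print(reply)  # stub reply from claude-3-5-sonnet
```

In a real deployment, a cursor from an authenticated Snowflake connection would replace the stub. Because the model call is an ordinary query, it can be issued from the same session a team already uses for its data.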

Transforming data access through AI

Snowflake’s customers interact with their data through the Cortex AI platform, and Claude improves the quality of those interactions.

With Cortex Analyst, Snowflake enables its customers to:

  • Obtain real-time insights from both structured and unstructured data
  • Convert natural language questions into SQL queries over complex databases
  • Run enterprise-scale conversational analytics with built-in governance controls
  • Use cross-region inference for global deployment and access
  • Deploy sophisticated AI applications in days instead of months
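The pairing of text-to-SQL with governance controls can be sketched in a few lines. This is a toy illustration of the general pattern, not how Cortex Analyst is built: SQLite and its authorizer callback stand in for Snowflake and its access controls, and a lookup table stands in for the model. The tables, sample rows, and the names generate_sql, authorize, and answer are all hypothetical.

```python
import sqlite3

# Hypothetical policy: this user may read only the orders table.
ALLOWED_TABLES = {"orders"}


def generate_sql(question):
    """Hypothetical stand-in for a model that turns questions into SQL."""
    canned = {
        "total sales by region": (
            "SELECT region, SUM(amount) FROM orders "
            "GROUP BY region ORDER BY region"
        ),
        "show salaries": "SELECT amount FROM salaries",
        "clear orders": "DELETE FROM orders",
    }
    return canned[question]


def authorize(action, arg1, arg2, db_name, trigger):
    """Allow SELECTs, SQL functions, and reads of approved tables only."""
    if action in (sqlite3.SQLITE_SELECT, sqlite3.SQLITE_FUNCTION):
        return sqlite3.SQLITE_OK
    # For SQLITE_READ, arg1 is the name of the table being read.
    if action == sqlite3.SQLITE_READ and arg1 in ALLOWED_TABLES:
        return sqlite3.SQLITE_OK
    return sqlite3.SQLITE_DENY


def answer(conn, question):
    """Translate the question, then run it under the connection's policy."""
    return conn.execute(generate_sql(question)).fetchall()


conn = sqlite3.connect(":memory:")
# Made-up sample data, loaded before the policy is switched on.
conn.executescript("""
    CREATE TABLE orders (region TEXT, amount INTEGER);
    INSERT INTO orders VALUES ('EU', 100), ('NA', 250), ('NA', 50);
    CREATE TABLE salaries (amount INTEGER);
""")
conn.set_authorizer(authorize)

print(answer(conn, "total sales by region"))  # [('EU', 100), ('NA', 300)]

blocked = []
for question in ("show salaries", "clear orders"):
    try:
        answer(conn, question)
    except sqlite3.DatabaseError:
        # The database rejected the generated statement.
        blocked.append(question)
print(blocked)  # ['show salaries', 'clear orders']
```

The design point is that the policy lives in the database layer rather than in the prompt. A generated query that reaches a restricted table or tries to modify data is rejected regardless of what the model produced.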

Delivering measurable impact

“Our partnership with Anthropic represents a massive leap forward in expanding on our promise to provide thousands of global customers with easy, efficient, and trusted AI for a holistic set of enterprise use cases,” said Christian Kleinerman, EVP of Product at Snowflake. “By bringing Anthropic’s industry-leading models to customers’ enterprise data where it already lives, within the security and governance boundaries of the AI Data Cloud, we will unleash new ways for businesses to harness this data.”

The Claude integration is helping organizations extract value from their data by letting teams move from hand-written SQL queries to automated, natural language insights. For data teams, this could mean faster analysis and broader access to insights. For business users, it could open up data exploration without technical barriers. “Being able to access world-class AI models, all within our trusted Snowflake environment, has been instrumental in giving our team the freedom to explore AI use cases without worrying about the safety of our data,” said Jake Hannan, Head of Data at Sigma.

Simon Data, a composable customer data platform (CDP) provider, has seen particularly compelling results, using Claude to uncover previously hidden patterns and relationships in its data while maintaining strict governance standards. “As a composable CDP leader, generative AI is key to our ability to easily extract unknown or untapped value of customer data in Snowflake. Gaining access to Anthropic’s industry-leading Claude 3.5 models within Snowflake Cortex AI empowers us to more quickly unlock value for our shared clients in a way that is secure and governed,” said Jason Davis, CEO and Co-Founder of Simon Data.

Building the future of enterprise data

Snowflake aims to transform how organizations interact with their data, moving from code-based queries to natural conversations that make insights available to everyone. Harshal Pimpalkhute, Principal Product Manager for Cortex AI at Snowflake, said, “By combining Claude’s reasoning, planning, and problem-solving with Snowflake’s platform trusted by over 10,000 organizations worldwide, enterprises can unlock their data’s potential with Cortex Agents and large-scale data processing.”

The partnership is about more than technology. With Claude’s capabilities on Snowflake’s trusted platform, customers are building a future where data insights aren’t confined to technical specialists. Instead, every employee can engage with their organization’s data naturally and confidently, opening new possibilities for innovation, decision-making, and growth. Together, Snowflake and Anthropic are democratizing data intelligence and, as AI advances, extending its benefits to every level of the enterprise.