Case Study

Solve Intelligence delivers quality and efficiency gains in patent work with Claude

Industry: Legal
Company size: Medium
Product: Claude Platform
Location: North America

~60% average efficiency gains reported by customers across patent workflows

Days to minutes to compare a patent with earlier inventions and products

Solve Intelligence builds AI for every stage of a patent’s life, from drafting the application and answering office actions in prosecution to charting claims in litigation and mapping portfolios against the competitive landscape. More than 700 law firms and in-house teams use it, with thousands of patent attorneys among them. Claude handles much of the reading, reasoning and drafting so those attorneys can focus on judgment and clients.

With Claude, Solve Intelligence:

  • Delivers efficiency gains averaging around 60% across patent workflows, with some customers reporting more than 90%
  • Compares a patent with earlier inventions and products in minutes instead of days
  • Matches each attorney’s and firm’s drafting style through templates, prompt libraries and custom skills
  • Runs invalidity searches overnight, so attorneys spend the day checking results and advising clients

The challenge

Meeting patent law’s exacting standards for accuracy

A patent is only as strong as the document behind it, and before AI tools that document was written by hand. An attorney read disclosure materials, interviewed inventors to pin down what made the technology novel and scoped the claims to capture it. Litigation ran on the same labor, and a single claim chart, the table that maps each element of a patent claim against earlier inventions or products, took days of reading, citing and formatting. Every hour spent poring over documents was an hour not spent with the client, and one missed detail could weaken a client’s patent.

By 2023, language models could read long technical documents and draft claim language. Whether attorneys could rely on what a model produced was a harder question, because the bar is unusually high and partly a matter of professional judgment. “Patent work is not an area where 80% or even 90% is good enough,” said Angel Wang, Partnerships Lead at Solve Intelligence. “It has to be legally accurate, otherwise trust erodes.”

The solution

Choosing the right AI model for patent work

With legal accuracy as the bar, Solve Intelligence couldn’t choose a model on reputation, so it tested candidates on real patent work with known answers. More than a third of its team are registered patent attorneys and professionals, so the grading came from people who had done the work. Claude had to find one claim limitation buried in hundreds of pages of earlier patents and build a response to a 103 rejection, the examiner’s objection under 35 U.S.C. § 103 that an invention is obvious. A model earned its place only by getting these tasks right, and every new model still faces the same tests.
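
One way to picture that selection rule is as an all-or-nothing gate over a fixed set of known-answer tasks. The following is a minimal sketch, not Solve Intelligence’s evaluation harness: `EvalCase`, `qualifies`, the two sample cases and the stub models are all hypothetical, and a simple text check stands in for the grading that attorneys perform.

```python
from dataclasses import dataclass
from typing import Callable

Model = Callable[[str], str]


@dataclass(frozen=True)
class EvalCase:
    """A task with a known answer (hypothetical structure)."""
    name: str
    prompt: str
    passes: Callable[[str], bool]  # assumption: stands in for attorney grading


def failed_cases(model: Model, cases: list[EvalCase]) -> list[str]:
    """Return the names of the cases the model got wrong."""
    return [case.name for case in cases if not case.passes(model(case.prompt))]


def qualifies(model: Model, cases: list[EvalCase]) -> bool:
    """A model qualifies only if there are cases and it fails none of them."""
    return bool(cases) and not failed_cases(model, cases)


# Invented cases, for illustration only.
CASES = [
    EvalCase("locate limitation",
             "Where does Reference A disclose a hinged lid?",
             lambda out: "col. 4" in out),
    EvalCase("103 response",
             "Respond to the obviousness rejection.",
             lambda out: "motivation to combine" in out),
]


def careful_stub(prompt: str) -> str:
    """Hypothetical model that answers both tasks correctly."""
    if prompt.startswith("Where"):
        return "col. 4"
    return "No motivation to combine is shown."


def partial_stub(prompt: str) -> str:
    """Hypothetical model that only handles the lookup task."""
    return "col. 4"


print(qualifies(careful_stub, CASES))     # True
print(failed_cases(partial_stub, CASES))  # ['103 response']
```

Because the gate reports failures by name instead of averaging them into a score, a strong result on one task cannot hide a miss on another.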

Two qualities stood out. “Claude has consistently performed well across multiple tasks, particularly on long-context, reasoning-heavy requirements,” Wang noted. “We also find that it tends to be appropriately measured rather than overconfident or making promises it cannot substantiate, which is important when building trust in high-stakes patent work.”

Trust also extends to how the inventions themselves are protected. Solve Intelligence has never failed a security review. It guarantees that customer data is not used for model training, holds zero data retention agreements with its sub-processors, encrypts data in transit and at rest, is SOC 2 Type II certified, and runs independent penetration testing, so firms are willing to hand it confidential inventions.

An assistant that adapts to each attorney

Writing a patent application in Solve Intelligence starts from whatever the attorney already has, such as interview notes or a recording of a client call. Claude, working inside Solve Intelligence’s chat assistant, takes in that material whole and builds the application with the attorney. It uses specialized tools for figures, chemical structures and sequence listings, so attorneys start from what they hold instead of reformatting it.

The harder problem was that good attorneys draft the same patent differently. “Two excellent attorneys can look at the same invention and make very different choices about claim scope, drafting style, level of detail, or how aggressively to distinguish the prior art,” Wang explained. Solve Intelligence built that judgment into the product through templates, prompt libraries, project instructions and custom skills. Claude follows them at every step, so the draft comes back already reading like that attorney’s work.

The same approach runs through Charts, Solve Intelligence’s litigation tool, which builds claim charts for invalidity, infringement and freedom-to-operate work. Whether attorneys upload references or Claude finds them, a first-pass chart comes back in minutes. Every conclusion links to its source through a clickable citation, so the attorney checks the reasoning rather than redoing it.
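
The rule that every conclusion links to a source can be expressed as a constraint on the data itself. This is a minimal sketch, not the data model of Charts: `Citation`, `ChartRow`, `unverified_citations` and the sample text are hypothetical, and it assumes each citation carries a verbatim quote that can be looked up on a given page.

```python
from dataclasses import dataclass


@dataclass(frozen=True)
class Citation:
    """Hypothetical pointer to a passage in a reference."""
    reference: str
    page: int
    quote: str


@dataclass(frozen=True)
class ChartRow:
    """One claim element mapped to its supporting passages."""
    limitation: str
    conclusion: str
    citations: tuple[Citation, ...]

    def __post_init__(self) -> None:
        # A row with no citation cannot be constructed.
        if not self.citations:
            raise ValueError(f"uncited conclusion for: {self.limitation}")


def unverified_citations(
    rows: list[ChartRow], sources: dict[tuple[str, int], str]
) -> list[Citation]:
    """Return citations whose quote does not appear on the cited page."""
    return [
        cite
        for row in rows
        for cite in row.citations
        if cite.quote not in sources.get((cite.reference, cite.page), "")
    ]


# Invented source text, keyed by (reference, page).
sources = {("Ref A", 12): "The container includes a hinged lid."}
chart = [
    ChartRow("a hinged lid", "disclosed", (Citation("Ref A", 12, "a hinged lid"),)),
    ChartRow("a pressure sensor", "disclosed", (Citation("Ref A", 12, "a sensor"),)),
]
print([cite.quote for cite in unverified_citations(chart, sources)])  # ['a sensor']
```

A check like this only confirms that the quoted words exist on the cited page. Whether the passage actually discloses the claim element remains the attorney’s call.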

In invalidity work, where a team must show that a patent’s claims were already known or obvious, Claude interprets the claims, generates search strategies, reviews candidate references, traces citation networks and tests each document against individual claim limitations. Teams schedule that run for off-hours, compressing the work, in Wang’s words, “into hours when you don’t even need to be awake.” The attorney returns to cited analysis and spends the time deciding what holds up and what to tell the client.
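
Two of those steps, tracing citations and testing documents against limitations, can be sketched in a few lines. The version below is an assumption-laden illustration: a depth-limited breadth-first search stands in for citation tracing, substring matching stands in for the model’s reading of each document, and the function names, `max_depth` and sample data are hypothetical.

```python
from collections import deque


def trace_citations(
    seeds: list[str], cites: dict[str, list[str]], max_depth: int
) -> set[str]:
    """Breadth-first walk of the citation graph, up to max_depth hops."""
    seen = set(seeds)
    queue = deque((doc, 0) for doc in seeds)
    while queue:
        doc, depth = queue.popleft()
        if depth == max_depth:
            continue
        for cited in cites.get(doc, []):
            if cited not in seen:
                seen.add(cited)
                queue.append((cited, depth + 1))
    return seen


def coverage(limitations: list[str], texts: dict[str, str]) -> dict[str, set[str]]:
    """Map each document to the limitations found in it."""
    # Assumption: a lowercase substring match replaces real claim interpretation.
    return {
        doc: {lim for lim in limitations if lim in text.lower()}
        for doc, text in texts.items()
    }


# Invented citation graph and document text.
cites = {"A": ["B"], "B": ["C"], "C": ["D"]}
corpus = {
    "A": "A container with a hinged lid.",
    "B": "A pressure sensor for tanks.",
    "C": "A hinged lid fitted with a pressure sensor.",
    "D": "A valve assembly.",
}
limitations = ["hinged lid", "pressure sensor"]

candidates = trace_citations(["A"], cites, max_depth=2)
found = coverage(limitations, {doc: corpus[doc] for doc in candidates})
full_matches = sorted(doc for doc, lims in found.items() if lims == set(limitations))
print(sorted(candidates))  # ['A', 'B', 'C']
print(full_matches)        # ['C']
```

Keeping results per limitation is useful because a single reference that discloses every limitation supports an argument that the claim is not new, while partial matches may still be relevant when arguing obviousness from a combination of references.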

The outcome

More capacity across the patent lifecycle

Solve Intelligence customers report efficiency gains averaging around 60%, and some report more than 90%, depending on the workflow and how each team uses the platform. Comparing a patent with earlier inventions and products used to take days; a strong first pass now takes minutes. Firms put the freed capacity into higher matter volume, faster turnaround and more time with clients.

Quality improves as well. Drafting becomes a conversation with the assistant, and customers report better translations, fewer miscommunications and often stronger drafts because the assistant works from a much richer body of context.

Claude does the heavy reading, searching and drafting, and the attorney makes every call. “There is zero margin for error in the patent world, so we need to have extremely high trust in Claude to perform,” Wang said. “And Claude delivers.”
