Case study | Claude Platform

Solvely.ai transforms global learning with Claude

Industry: Education
Company size: Medium
Product: Claude Platform
Location: North America

#1 education app on App Store with 4.8/5 star rating

8x faster research and creative brainstorming processes

Solvely.ai has created an AI learning platform that serves 5+ million students across 120+ countries. Its Claude-powered interactive learning companions deliver personalized instruction, guiding students through complex concepts step by step rather than just providing answers.

Key results:

  • Ranks #1 education app on the App Store with a 4.8/5 star rating
  • Increases pair-coding productivity by 5x through advanced AI-assisted collaboration
  • Accelerates research, product design, and creative brainstorming processes by up to 8x

[Image: Solvely product screen 1]

Breaking down barriers to personalized education

Richard Zhang, co-founder of Solvely, says the education system faces a supply challenge. Although schools spend half their budgets on teaching staff, personalized education remains out of reach for most students, particularly those balancing the competing demands of family, work, and study.

Solvely was founded to address this challenge. Zhang recognized that large language model (LLM) technology offered the first real opportunity to provide personalized education at scale. The company made it its mission to create AI learning companions that guide students through the learning process, helping them develop genuine understanding while making education more accessible and enjoyable.

Why Solvely.ai chose Claude

Solvely’s evaluation found that Claude offered advantages essential for educational applications. The team first noticed Claude’s superior language capabilities, which delivered the more personalized interactions that effective tutoring depends on.

“When you talk to some other models, it’s rigorous but feels more like a chatbot. Claude feels very personalized—like you’re actually talking to someone,” said Dr. Nick Yuan, co-founder and AI Lead at Solvely. “Claude’s communication style is super important for social science and humanities tutoring because those questions require helping students understand concepts in a more humanized way.”

As their platform evolved, Solvely also discovered Claude’s exceptional coding abilities. This enabled them to build innovative features like real-time interactive visualizations. Claude Sonnet 3.7’s improved performance accelerated these capabilities, reducing generation time from minutes to seconds—critical for maintaining engagement with their young user base.

Beyond technical capabilities, Solvely discovered a fundamental alignment with Anthropic’s vision and values. Yuan explained, “What really resonates with us is Anthropic’s broader mission. Working with Claude feels like a true partnership in pursuit of something meaningful—we’re not just using a tool, we’re collaborating with a team that shares our commitment to making education more accessible and equitable for everyone.”

How Claude powers personalized learning companions

Solvely uses Claude to power an all-in-one learning companion that supports students throughout their educational journey:

Homework Support with Understanding: Solvely guides students through problem-solving with step-by-step explanations. Its “Study Mode” walks students through each step of a solution as a tutor would, fostering genuine understanding rather than mere answer-checking.

Interactive Learning Visualizations: Claude Sonnet generates real-time interactive visualizations that turn abstract concepts into dynamic experiences. Students can manipulate variables, for example shifting supply and demand curves by changing input values, which makes for a more effective learning experience than a static textbook.

Study Guide, Flashcard, and Quiz Generation: Solvely uses Claude to create study guides, flashcards, and quizzes that gamify learning. Instead of memorizing passively, students engage with content through playful interactions and immediate feedback, which improves retention and makes studying enjoyable.

Writing and Research Support: Solvely assists with research, paper formatting, and proper citations, helping students build the skills needed for academic success.

Test Preparation: Solvely offers personalized exam preparation that adapts to each student’s learning style and knowledge gaps, so students develop stronger test-taking strategies and deeper subject mastery.
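
To make the supply and demand example concrete, here is a minimal sketch of the kind of model such a visualization might recompute each time a student changes an input. It is not Solvely’s implementation: the linear curves, the sample numbers, and the names Market, equilibrium, shift_demand, and curve_points are all assumptions introduced for illustration.

```python
from dataclasses import dataclass, replace


@dataclass(frozen=True)
class Market:
    """Hypothetical linear market (assumption): Qd = a - b*P, Qs = c + d*P."""
    demand_intercept: float  # a
    demand_slope: float      # b, assumed positive
    supply_intercept: float  # c
    supply_slope: float      # d, assumed positive


def equilibrium(m: Market) -> tuple[float, float]:
    """Solve Qd = Qs, giving P = (a - c) / (b + d); return (price, quantity)."""
    price = (m.demand_intercept - m.supply_intercept) / (m.demand_slope + m.supply_slope)
    return price, m.demand_intercept - m.demand_slope * price


def shift_demand(m: Market, delta: float) -> Market:
    """Return a new market whose demand is delta units higher at every price."""
    return replace(m, demand_intercept=m.demand_intercept + delta)


def curve_points(m: Market, prices: list[float]) -> list[tuple[float, float, float]]:
    """Return (price, quantity demanded, quantity supplied) rows for a chart."""
    return [
        (p,
         m.demand_intercept - m.demand_slope * p,
         m.supply_intercept + m.supply_slope * p)
        for p in prices
    ]


# Illustrative values only: a student raises demand by 30 units.
before = Market(100, 2, 10, 1)
after = shift_demand(before, 30)
print(equilibrium(before))  # (30.0, 40.0)
print(equilibrium(after))   # (40.0, 50.0)
```

Because each change produces a new Market rather than mutating the old one, a chart could draw the original and shifted curves together, letting the student see both price and quantity rise when demand increases.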

[Image: Solvely product screen 2]
[Image: Solvely product screen 3]

Measurable impact on learning outcomes

Integrating Claude into Solvely’s platform has improved both educational outcomes and business performance. Students report significant improvements in understanding and grades. One physics student progressed from 62% on their first midterm to a B average, noting, “Instead of copying answers, I’m learning to solve problems on my own. The best part is being able to ask ‘but why?’ when I don’t understand something, and it explains in different ways until it clicks.”

For AP Calculus students, Solvely made challenging topics like integration easier to grasp. “The breakdown of each step and explanation of WHY we do each part made everything click,” said one student who improved from a C to a B+ within two months.

The interactive learning features powered by Claude Sonnet have also improved comprehension speed. Zhang shared, “Users say they’re learning concepts that usually take three to five days to understand from textbooks. Now with our interactive features, they grasp these concepts instantly.”

This deeper understanding translates to stronger engagement metrics for Solvely as a business. Zhang explained, “Today we see users spending significantly more time on our platform. When they interact with visualizations, they not only spend more time but feel empowered to learn anything. This naturally leads them to ask more questions and seek additional support, driving engagement and retention.”

Solvely’s development team has also become more efficient. Product managers and designers report that tasks that once took five days now take one or two, allowing them to iterate rapidly using Claude’s feedback.

Most importantly, Solvely has made quality education accessible to underserved students like Dion C., who described the platform as “an ideal solution due to its affordability and accuracy” that allowed her to pursue cybersecurity education while balancing work and family responsibilities.

Building a future where learning is joyful again

Solvely envisions a future where educational AI makes learning globally accessible while restoring its inherent joy. “Learning is a fundamentally enjoyable human experience. We’re born to learn,” Zhang reflected. As Claude advances and becomes more affordable, the startup plans to expand its platform globally, with the ambitious goal of eventually offering it free to users worldwide.

Through its collaboration with Anthropic, Solvely is acting on its belief that education should be a right, not a privilege, available to everyone regardless of circumstances. With Claude, the team sees an opportunity to provide personalized, adaptive, and genuinely enjoyable education to every child, restoring the natural joy of discovery that makes us human.