Case study | Claude Platform

Sourcegraph enhances the intelligence and speed of their AI-powered coding assistant with Claude

Industry: Software
Company size: Small
Product: Claude Platform
Location: North America

75% increase in code insert rate

2x speed improvement over previous model

Sourcegraph’s AI coding assistant, Cody, uses Claude 3 Sonnet as the default large language model for its free plan, giving developers more accurate suggestions at twice the speed of the previous model.

Creating a faster, more intelligent AI coding assistant

Sourcegraph is a code intelligence company that builds tools for developers to search and navigate an entire codebase. In 2023, it introduced Cody, an artificial intelligence (AI) coding assistant designed to help developers write and understand code faster. Cody analyzes the entire codebase, so its context-aware chat and other tools account for the full project rather than isolated code snippets, which significantly accelerates software development.

“Cody accelerates the inner loop of software development,” says Beyang Liu, Chief Technology Officer and Cofounder of Sourcegraph. “It has features like inline completions, codebase-aware chat, inline editing, and tools that alleviate some of the day-to-day burdens that developers experience. This accelerates the pace at which they’re able to write code.”

Since its initial release, Cody has allowed developers to select Claude as the large language model powering its features. In 2024, Sourcegraph made the entire Claude 3 model family (Haiku, Sonnet, and Opus) accessible to developers on every Cody plan.

“Claude 3 models excel at following instructions, generating production-ready code without requiring manual intervention or code snippets,” says Philipp Spiess, Software Engineer at Sourcegraph. “We’re confident that it effectively meets developers’ needs and propels their projects forward.”

[Image: App screen in the Sourcegraph platform]

Improving developer workflows with the Claude 3 model family

Each Claude 3 model is optimized for a different balance of speed and intelligence, so each suits different functions within Cody. That range helps Sourcegraph keep its costs low without compromising quality.

Claude 3 Sonnet serves as the default model for the free version of Cody, with improved coding abilities and twice the speed of Anthropic’s previous model, Claude 2.1. Pro and Enterprise users can take advantage of Opus, Anthropic’s most powerful model, with industry-leading coding abilities and long-context recall accuracy. Developers can also use Haiku, Anthropic’s fastest model, when rapid responses are critical.
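
One way to picture this division of labor is as a small selection rule. The following is a minimal sketch, not Cody’s actual logic: the function name, its flags, the plan labels, the order of the checks, and the fallback to Sonnet on paid plans are all assumptions, and the return values are plain labels rather than API model identifiers.

```python
# Hypothetical plan labels; not taken from Cody's configuration.
PAID_PLANS = {"pro", "enterprise"}


def pick_model(plan: str, latency_critical: bool = False,
               needs_long_context: bool = False) -> str:
    """Hypothetical helper that maps a request to a Claude 3 model label."""
    # Assumption: latency is checked first, so rapid responses go to Haiku.
    if latency_critical:
        return "Haiku"
    # Pro and Enterprise users can use Opus for long-context work.
    if needs_long_context and plan in PAID_PLANS:
        return "Opus"
    # Sonnet is the free-plan default; using it elsewhere is an assumption.
    return "Sonnet"


print(pick_model("free"))                          # Sonnet
print(pick_model("pro", needs_long_context=True))  # Opus
print(pick_model("pro", latency_critical=True))    # Haiku
```

In Cody, developers choose the model themselves; the sketch only makes the trade-off behind that choice explicit.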

The Claude 3 model family is integral to Cody’s chat and custom command features. Developers can ask questions about their entire codebase, which helps them resolve issues quickly and understand complex code interactions. With custom commands, they can also ask Cody to perform specific tasks, such as refactoring code or generating documentation. The near-perfect recall accuracy of Claude 3 Opus improves these results further, because Cody can take in large amounts of code context without missing key information.
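
Both features depend on pairing a request with the relevant parts of the codebase. The sketch below illustrates that general pattern under simple assumptions: it ranks files by keyword overlap, a stand-in technique rather than Cody’s retrieval method, and treats a custom command as a reusable prompt template. All names, templates, sample files, and the prompt layout are hypothetical.

```python
import re

# Hypothetical custom commands, modeled as prompt templates.
COMMANDS = {
    "document": "Write documentation for {target}.",
    "refactor": "Refactor {target} without changing its behavior.",
}


def words(text: str) -> set:
    # Lowercase alphabetic runs, so parse_config yields "parse" and "config".
    return set(re.findall(r"[a-z]+", text.lower()))


def retrieve(request: str, codebase: dict, top_k: int = 3) -> list:
    # Assumption: keyword overlap stands in for real code search.
    query = words(request)
    scored = [(len(query & words(path + " " + src)), path)
              for path, src in codebase.items()]
    ranked = sorted(scored, key=lambda pair: (-pair[0], pair[1]))
    # Keep the best matches and drop files that share no words.
    return [path for score, path in ranked[:top_k] if score > 0]


def build_prompt(request: str, codebase: dict) -> str:
    # Hypothetical layout: retrieved files first, then the request.
    context = "\n\n".join(f"File: {path}\n{codebase[path]}"
                          for path in retrieve(request, codebase))
    return f"{context}\n\nRequest: {request}"


codebase = {  # hypothetical sample files
    "config.py": "def parse_config(path): ...",
    "db.py": "def connect(url): ...",
}
request = COMMANDS["document"].format(target="parse_config")
print(retrieve(request, codebase))  # ['config.py']
print(build_prompt(request, codebase))
```

A free-form chat question would pass through `build_prompt` in the same way. The more files the prompt carries, the more the model’s recall accuracy matters.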

[Image: App screen in the Sourcegraph platform]

“We’ve decided to use Claude as our default chat model in Cody,” says Liu. “It’s fantastic at incorporating the context we provide into accurate answers about a user’s private codebase and writing code that fits within the context of your code. The family of models, from Opus to Haiku, provides several great points along the frontier of speed and intelligence that power multiple Cody features.”

Achieving more accurate results for developers

Sourcegraph’s AI assistant, now enhanced by Claude, has transformed the coding experience for developers. Since rolling out Claude 3 Sonnet as the default model for Cody Free users, Sourcegraph has seen an increase of approximately 75 percent in code insert rate. Cody users now insert almost twice as much code from Cody’s suggestions directly into their files, which points to higher code quality.
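
A short calculation connects the 75 percent figure to “almost twice as much.” It assumes the figure is a relative increase, and the symbols are introduced here for illustration: r_old and r_new stand for the code insert rate before and after the rollout.

```latex
% Assumption: 75 percent is a relative increase; r_old and r_new are illustrative symbols.
\frac{r_{\mathrm{new}} - r_{\mathrm{old}}}{r_{\mathrm{old}}} \approx 0.75
\quad\Longrightarrow\quad
r_{\mathrm{new}} \approx (1 + 0.75)\, r_{\mathrm{old}} = 1.75\, r_{\mathrm{old}}
```

Under that reading, the new rate is about 1.75 times the old one; a full doubling would be a 100 percent increase.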

Claude 3 Sonnet delivers chat and command responses at twice the speed of its predecessor, Claude 2.1, which further accelerates the coding process. Sourcegraph also saw roughly 55 percent of Cody Pro users switch their default model to one of the new Claude 3 models in the month following the launch.

Sourcegraph plans to expand Cody’s capabilities even further. The company has launched an experimental project to bring more context sources, such as system monitoring metrics, into the integrated development environment to improve the accuracy and relevance of code suggestions. The project will take advantage of the 200K-token context window available in every Claude 3 model, setting the stage for more sophisticated AI interactions. “Our users will soon have the ability to reliably generate code changes, especially with the Claude 3 Haiku model,” says Spiess. “Before, no model offered the latency required to make code edits. We’re now prototyping features with this use case so that we can make the most out of these capabilities.”
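
Adding context sources means deciding what fits in the 200K window. Here is a minimal sketch of one possible approach, greedy packing by priority, which is not necessarily how Sourcegraph’s project works. The names, priorities, sample sizes, the 4,000 tokens reserved for the reply, and the estimate of four characters per token are all assumptions.

```python
from dataclasses import dataclass

CONTEXT_WINDOW = 200_000    # Claude 3 context window, in tokens
RESERVED_FOR_REPLY = 4_000  # assumption: headroom left for the response


@dataclass
class ContextItem:  # hypothetical structure
    source: str
    text: str
    priority: int  # higher values are packed first


def estimate_tokens(text: str) -> int:
    # Assumption: about four characters per token, rounded up.
    return (len(text) + 3) // 4


def pack_context(items, budget=CONTEXT_WINDOW - RESERVED_FOR_REPLY):
    chosen, used = [], 0
    for item in sorted(items, key=lambda i: i.priority, reverse=True):
        cost = estimate_tokens(item.text)
        # Skip items that would overflow, but keep trying later ones.
        if used + cost <= budget:
            chosen.append(item)
            used += cost
    return chosen


items = [  # hypothetical sources with placeholder text
    ContextItem("open_files", "x" * 400_000, priority=3),        # 100,000 tokens
    ContextItem("related_code", "y" * 600_000, priority=2),      # 150,000 tokens
    ContextItem("monitoring_metrics", "z" * 8_000, priority=1),  # 2,000 tokens
]
print([item.source for item in pack_context(items)])
# ['open_files', 'monitoring_metrics']
```

Skipping an oversized item instead of stopping leaves room for small sources such as metrics. A production version would likely count tokens exactly and trim large items rather than drop them.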

These advancements will help solidify Cody as an essential part of a developer’s toolkit, and Anthropic is working closely with Sourcegraph to make them possible. “We’re very happy with our partnership with Anthropic,” says Liu. “The team has been absolutely a delight to work with: super helpful and super sharp. We’re looking forward to continuing to build with Claude to push the frontier of AI coding capabilities.”