Case study | Claude Enterprise

Sourcegraph streamlines product and community insights with Claude

Industry: Software
Company size: Small
Product: Claude Enterprise
Location: North America

95% feedback

accuracy in identifying board meeting issues

Community insights

accelerated feedback analysis for product development

Sourcegraph is a code intelligence company that builds tools for developers to search and navigate code across an entire codebase. The company uses Claude to power its AI coding assistant, Cody, and now also uses Claude for Work to turn community feedback into actionable insights for its product team.

With Claude, Sourcegraph:

  • Accelerates community feedback analysis
  • Increases the product team’s responsiveness to user needs
  • Simplifies competitor sentiment analysis

Synthesizing community feedback for product development

Sourcegraph helps developers search, understand, and automate changes across large codebases. Given its focus on open-source sustainability and community engagement, the company needed an efficient way to process and act on feedback from its diverse user base.

Justin Dorfman, Open Source Community Manager at Sourcegraph, explains, “There was a disconnect between the community and our product team. To reduce churn and increase retention, we need to listen to our customers. They’re crucial for gauging developers’ use of AI, which informs our enterprise offerings.”

Choosing Claude

Sourcegraph chose Claude for its superior output quality, comprehension, consistency, and reliability. “Claude has been an absolute game-changer. It just feels and listens better. All we need to do is choose a Project, upload a PDF, and Claude outputs a structured report in seconds. Claude gets it 95% of the way there, and then our team adds final refinements before sending the report to the product managers,” says Dorfman.

Sourcegraph uses Claude to synthesize and analyze the large volume of community feedback it collects. The company has built Claude into key workflows:

  • Weekly community feedback reports: Claude processes data from various sources to generate comprehensive reports for the product team.
  • Competitor sentiment dashboard: Sourcegraph created a dashboard using Claude to track and compare user sentiment across competitors.
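
This case study does not describe how Sourcegraph's dashboard is built, but the comparison step can be illustrated with a minimal sketch. It assumes each community mention has already been labeled positive, neutral, or negative (for example, by Claude) and rolls those labels up into one score per product. The label set, the net sentiment formula, the `sentiment_summary` function, and the sample data are all hypothetical.

```python
from collections import Counter, defaultdict

# Assumption: a three-way label set, assigned upstream to each mention.
LABELS = ("positive", "neutral", "negative")


def sentiment_summary(mentions):
    """Hypothetical helper: roll up (product, label) pairs into per-product stats."""
    counts = defaultdict(Counter)
    for product, label in mentions:
        if label not in LABELS:
            raise ValueError(f"unexpected label: {label!r}")
        counts[product][label] += 1

    summary = {}
    for product, tally in counts.items():
        total = sum(tally.values())
        # Assumed metric: (positive - negative) / total, which ranges from -1 to 1.
        net = (tally["positive"] - tally["negative"]) / total
        summary[product] = {"mentions": total, "net_sentiment": net}
    return summary


# Placeholder products and labels, not real data.
sample = [
    ("Tool A", "positive"),
    ("Tool A", "positive"),
    ("Tool A", "neutral"),
    ("Tool A", "negative"),
    ("Tool B", "neutral"),
    ("Tool B", "negative"),
]

summary = sentiment_summary(sample)
for product, row in sorted(summary.items()):
    print(product, row["mentions"], row["net_sentiment"])
```

Dividing by the number of mentions keeps products with different discussion volumes comparable, and reporting the count next to the score shows when a score rests on only a few mentions.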

Dorfman elaborates, “With Claude, we can condense data down to make sure we’re not missing anything. It gives our teams a high-level view while still allowing us to link directly to specific feedback sources. This makes our work more strategic and enables our teams to create higher-impact work.”
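
One way to pair a high-level view with links to the underlying feedback is sketched here. This is an illustration rather than Sourcegraph’s report format: it assumes each piece of feedback already carries a theme and a source URL, and the `render_report` function, the themes, and the URLs are hypothetical placeholders.

```python
from collections import defaultdict


def render_report(items):
    """Hypothetical helper: group (theme, url) pairs into a ranked text report."""
    by_theme = defaultdict(list)
    for theme, url in items:
        by_theme[theme].append(url)

    # Most-mentioned themes first; ties are broken alphabetically.
    ranked = sorted(by_theme.items(), key=lambda entry: (-len(entry[1]), entry[0]))

    lines = []
    for theme, urls in ranked:
        lines.append(f"{theme} ({len(urls)})")
        # Every source link stays under its theme so readers can trace it back.
        lines.extend(f"  - {url}" for url in urls)
    return "\n".join(lines)


# Placeholder themes and URLs, not real feedback.
feedback = [
    ("Onboarding", "https://example.com/feedback/1"),
    ("Latency", "https://example.com/feedback/2"),
    ("Latency", "https://example.com/feedback/3"),
]

report = render_report(feedback)
print(report)
```

Because every input item appears under some theme, the condensed view drops nothing, and a reader can move from a theme’s count to the original feedback.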

Accelerating time to value

Integrating Claude into its feedback analysis workflow has helped Sourcegraph improve several areas of its business. Claude automates much of the feedback process, which frees employees to focus on high-value tasks and act on insights quickly, increasing overall productivity.

With Claude’s analysis, Sourcegraph can identify and address regional performance feedback, leading to more tailored solutions for its global user base. Faster issue resolution has in turn contributed to improved customer satisfaction and retention.

Claude has also created a feedback loop between community input and product development, which keeps Sourcegraph’s products evolving in line with user needs and expectations.

Looking ahead

Sourcegraph plans to integrate Claude for Work further across its teams and workflows. The company aims to explore new AI capabilities, strengthen its partnership with Anthropic, and continue focusing on open-source sustainability and community engagement.

Reflecting on what’s next, Dorfman adds, “We look forward to pushing the limits of Claude 3.5 Sonnet to deliver high-value action items for our product team. This will improve the chat-oriented programming experience for Sourcegraph customers.”