Case study | Claude Platform

Spellbook runs 530,000 contract reviews a month with Claude

Industry: Legal
Company size: Medium
Location: North America

530,000 contract reviews per month, run by Spellbook’s Claude-powered review agents

10x faster agreement turnaround, after cutting lawyer time per contract from 10 hours to one

By the time a lawyer opens a contract in Spellbook, the AI has often already pulled it in from email, Slack, or Salesforce, flagged the risks, and drafted the redlines. Spellbook’s Claude-powered agents draft and review contracts inside Microsoft Word and compare their terms against the market, and its new autonomous contract management moves agreements through a company before anyone opens them. Since launching in 2022, Spellbook has grown to 5,000 customers across 80 countries, from law firms to in-house legal teams at companies like LG, Dropbox, and eBay.

With Claude, Spellbook:

  • Runs its Claude-powered review agents across about 530,000 contracts every month
  • Completes agreements 10x faster, cutting roughly 10 hours of lawyer work to about one
  • Handles more than 700,000 chat messages from practicing lawyers each month
  • Applies each legal team’s own review standards automatically, at a volume of thousands of contracts a year
  • Orchestrates roughly 15 Claude agent configurations on its review surface alone, matched to the complexity of each subtask
  • Grades production models against Claude Fable 5, the oracle model in its evaluation pipeline, with criteria vetted by legal experts
  • Runs its own engineering fully on Claude Code, with Fable writing the plans and reviewing the results before a cheaper model executes

The challenge

10 hours of review per agreement

Before large language models, contract work meant reading every line by hand. “Lawyers would be reviewing 50-page contracts in Microsoft Word, reading every line to find issues and mistakes, manually editing, copying and pasting between agreements,” said Scott Stevenson, CEO and co-founder of Spellbook. A single agreement could absorb 10 hours of a lawyer’s time, and at a top firm where a partner bills $1,000 an hour, that made it a $10,000 document.

The load never lets up: in-house legal teams see thousands of contracts every year, and at that volume the cost is more than time, because human reviewers miss issues. “AI is really good at issue spotting, and humans are not very good at it,” Stevenson noted. “These APIs are incredibly good at dealing with free-form text. No one could have built this before large language models.”

The solution

Selecting Fable as the domain expert

Spellbook selected Claude for the document editing at the center of the product, and runs a full suite of mostly Claude models on the Claude Platform. Contract review alone uses roughly 15 agent configurations, from Opus 5 on the most complex subtasks down to Opus 4.6 and Sonnet 4.6 where speed and conversational tone count for more. The team judges the output by what lawyers do with it. “For every suggestion we provide, we measure how many actually get accepted by a user,” Stevenson explained. “We think that’s better than an eval, because it measures the subjective preferences of the user and whether we’re meeting them.”
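
To make that metric concrete, here is a minimal sketch of an acceptance rate. It is not Spellbook’s code: the Suggestion record, the breakdown by agent configuration, the configuration names, and the sample events are all hypothetical.

```python
from collections import Counter
from dataclasses import dataclass


@dataclass(frozen=True)
class Suggestion:
    """Hypothetical record of one suggestion shown to a lawyer."""
    config: str      # which agent configuration produced it (assumed field)
    accepted: bool   # whether the lawyer accepted it


def acceptance_rates(suggestions: list[Suggestion]) -> dict[str, float]:
    """Return accepted / shown for each configuration."""
    shown = Counter(s.config for s in suggestions)
    accepted = Counter(s.config for s in suggestions if s.accepted)
    # Counter returns 0 for a configuration with no accepted suggestions.
    return {config: accepted[config] / total for config, total in shown.items()}


# Made-up events, for illustration only.
events = [
    Suggestion("complex-review", True),
    Suggestion("complex-review", True),
    Suggestion("complex-review", True),
    Suggestion("complex-review", False),
    Suggestion("quick-review", True),
    Suggestion("quick-review", False),
]
rates = acceptance_rates(events)
print(rates)  # {'complex-review': 0.75, 'quick-review': 0.5}
```

The signal comes from ordinary use of the product, so it reflects user preference without a separately labeled test set.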

Each successive release made that decision pay off further. “Opus 4.6 last year was absolutely groundbreaking,” said Jordan Weir, Senior Engineer at Spellbook. “There have been many times in the last three years that Anthropic was substantially ahead of anything anyone else was doing, so I pushed a lot of features into the Anthropic bucket.”

To decide which model goes where, the team measures candidates against Fable. “We’ll use Fable as an oracle model to generate a set of criteria, do manual review with our legal engineers and domain experts, and then see which other models come closest to achieving similar behaviors,” Weir explained.
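
One way to picture that process is the sketch below, which assumes each criterion can be reduced to a label and that “closest” means the share of vetted criteria a candidate meets. That scoring rule, the labels, and the model names are hypothetical, not Spellbook’s actual pipeline.

```python
def rank_candidates(
    oracle_criteria: set[str],
    rejected_by_experts: set[str],
    criteria_met: dict[str, set[str]],
) -> list[tuple[str, float]]:
    """Rank candidate models by coverage of the expert-vetted criteria."""
    # Manual review step: drop oracle criteria the experts did not endorse.
    vetted = oracle_criteria - rejected_by_experts
    if not vetted:
        raise ValueError("no criteria survived expert review")
    # Assumed scoring rule: fraction of vetted criteria each model meets.
    scores = {
        model: len(met & vetted) / len(vetted)
        for model, met in criteria_met.items()
    }
    # Highest score first; ties broken by model name.
    return sorted(scores.items(), key=lambda item: (-item[1], item[0]))


# Hypothetical criteria and models, for illustration only.
oracle = {"liability-cap", "auto-renewal", "governing-law", "assignment", "style-nit"}
rejected = {"style-nit"}
met = {
    "model-a": {"liability-cap", "auto-renewal", "assignment", "style-nit"},
    "model-b": {"liability-cap", "governing-law"},
}
ranking = rank_candidates(oracle, rejected, met)
print(ranking)  # [('model-a', 0.75), ('model-b', 0.5)]
```

The expert review matters here: a candidate earns nothing for matching the oracle on a criterion the experts threw out.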

One check runs the same review, with the same prompt and the same contract, ten times in a row and scores how consistently issues get flagged, because lawyers only trust a review they don’t have to repeat. Earlier this year Spellbook moved the review surface from Sonnet 4.6 to Opus 4.6, after customers told the team, in effect, “I feel like I have to run it three or four times to find everything.” Fable pulled further ahead. “Fable calls out more important issues, and for the issues it calls out, it calls them out far more consistently than any of the other Opus models,” Weir said. “It has a lower time to first issue, and it’s just generally a better result.”
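
A repeat-run check of that kind might look like the following sketch. The ten runs come from Spellbook’s description; everything else is an assumption, including the scoring formula (the mean share of runs in which each issue appears), the normalized issue labels, and the stub standing in for a real model call.

```python
from collections import Counter
from itertools import cycle
from typing import Callable


def consistency(
    review: Callable[[str, str], set[str]],
    prompt: str,
    contract: str,
    runs: int = 10,
) -> tuple[dict[str, float], float]:
    """Repeat one review and measure how often each issue is flagged."""
    counts: Counter[str] = Counter()
    for _ in range(runs):
        # Each run returns a set, so an issue counts at most once per run.
        counts.update(review(prompt, contract))
    per_issue = {issue: n / runs for issue, n in counts.items()}
    # Assumed overall score: mean flag rate across every issue seen at least once.
    overall = sum(per_issue.values()) / len(per_issue) if per_issue else 0.0
    return per_issue, overall


# Hypothetical stub: always flags one issue, flags the other every second run.
_outputs = cycle([{"liability-cap", "auto-renewal"}, {"liability-cap"}])


def stub_review(prompt: str, contract: str) -> set[str]:
    return next(_outputs)


per_issue, overall = consistency(stub_review, "Review this NDA.", "contract text")
print(per_issue["auto-renewal"], overall)  # 0.5 0.75
```

A score like this says nothing about whether the flagged issues matter, so it would need to sit alongside a measure of issue importance.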

Claude Code, but for contracts

One part of the product that lawyers see is a Word add-in that Stevenson describes as “kind of like Claude Code, but for contracts”: Spellbook’s agents spot issues, negotiate terms, and revise agreements directly in the document, so lawyers keep their file format, formatting, and habits.

Playbooks turn those reviews into enforced policy. An in-house team codifies how it reviews master service agreements and NDAs, what it negotiates and what it concedes, and Spellbook’s agents apply that standard to every contract that follows. Around the add-in, a drafting tool retrieves language the team has used before, and chat answers questions with citations a lawyer can check.

Spellbook Associate goes further, making complex edits across many documents at once, so one changed term ripples correctly through an entire deal. That scale is where the difficulty lives. “If you’re editing five documents, it’s easy,” Weir explained. “If you’re editing 20, it’s harder. If you’re editing 20 with a thousand other documents in context, it’s harder still.” The same logic runs through Spellbook’s library and repository features, which index a firm’s contracts and the questions it always asks of them, so a team holding 10,000 signed agreements can find exactly which ones to re-evaluate when the law changes.
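
The playbook idea, a codified line between what a team negotiates and what it concedes, can be sketched as data plus one function. This is a simplification under loud assumptions: the terms are already extracted as numbers, lower values are better for the team, and the rule names and thresholds are hypothetical rather than Spellbook’s format.

```python
from dataclasses import dataclass


@dataclass(frozen=True)
class Rule:
    """Hypothetical playbook rule for a numeric term where lower is better."""
    term: str
    preferred_max: int  # at or below this value, accept as written
    concede_max: int    # above preferred but at or below this value, concede


# Made-up thresholds, keyed by agreement type.
PLAYBOOKS = {
    "MSA": [Rule("termination_notice_days", 30, 60), Rule("renewal_years", 1, 2)],
    "NDA": [Rule("confidentiality_years", 2, 3)],
}


def apply_playbook(kind: str, terms: dict[str, int]) -> dict[str, str]:
    """Return the playbook's action for each term it covers."""
    actions = {}
    for rule in PLAYBOOKS[kind]:
        value = terms.get(rule.term)
        if value is None:
            actions[rule.term] = "flag as missing"
        elif value <= rule.preferred_max:
            actions[rule.term] = "accept"
        elif value <= rule.concede_max:
            actions[rule.term] = "concede"
        else:
            actions[rule.term] = "negotiate"
    return actions


actions = apply_playbook("MSA", {"termination_notice_days": 45, "renewal_years": 3})
print(actions)  # {'termination_notice_days': 'concede', 'renewal_years': 'negotiate'}
```

Keeping the standard as data is what would let the same positions apply to every contract of that type, whoever opens it.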

None of that runs on a model of Spellbook’s own. The team tried fine-tuning early and abandoned it, betting instead on the engineering around foundation models. “Most of the value we add is in the harness that goes around the models,” Stevenson said, and much of that work goes into surviving Microsoft Word, whose formatting specification runs to more than 5,000 pages covering comments, section numbering, and tables. “If you mess up a lawyer’s document formatting at all, they just won’t use the product,” he added. Zero data retention applies across the product, and the agents’ reach is deliberately narrow, with edits confined to specified paragraphs so a customer’s contract can’t leak.
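
Confining edits to specified paragraphs is the kind of rule a harness can enforce outside the model. A minimal sketch follows, assuming a document is a plain list of paragraph strings addressed by index; that representation and the function name are hypothetical, and the sketch ignores Word formatting entirely.

```python
def apply_scoped_edits(
    paragraphs: list[str],
    edits: dict[int, str],
    allowed: set[int],
) -> list[str]:
    """Hypothetical guard: apply edits only if all target allowed paragraphs."""
    out_of_scope = set(edits) - allowed
    if out_of_scope:
        # Reject the whole batch so a partial edit never reaches the document.
        raise PermissionError(f"edits outside allowed scope: {sorted(out_of_scope)}")
    # Build a new list; paragraphs without an edit are carried over unchanged.
    return [edits.get(i, text) for i, text in enumerate(paragraphs)]


# Made-up contract text, for illustration only.
document = ["1. Parties.", "2. Payment is due in 60 days.", "3. Governing law."]
revised = apply_scoped_edits(document, {1: "2. Payment is due in 30 days."}, allowed={1})
print(revised[1])  # 2. Payment is due in 30 days.
```

Because the check runs in ordinary code after the model responds, the limit holds regardless of what the model proposes.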

Fable writes the plan

Inside Spellbook, Claude runs well beyond what customers see. “We use it for everything,” Stevenson said. “Our engineering team is all in on Claude Code. Opus 5 is good, but in practice Fable is even wiser.”

The team leans toward Fable for writing code. The economics work because Fable touches only the steps where judgment matters most. “Fable is a large model, so we have it write the plan, then a smaller model, such as Sonnet, executes the plan,” Weir said. “After that, we have Fable review the results and flag the five or six things that need to change. The plans are far better than anything we would get before the Fable and Opus 5 era, and because you’re only using it for those discrete steps, the additional cost is small. The end result is far better.” The pattern has spread well past engineering: Spellbook’s partnerships lead uses Fable to assemble project plans that keep a long list of potential partners moving.
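
The plan, execute, and review loop Weir describes can be sketched in a few lines. The models are assumed to be plain text-in, text-out functions, and the prompts, function names, and stubs are hypothetical; Spellbook’s team does this through Claude Code rather than a script like this one.

```python
from typing import Callable

Model = Callable[[str], str]  # assumed interface: prompt in, text out


def plan_execute_review(task: str, large: Model, small: Model) -> dict[str, str]:
    """Use the large model for judgment steps and the small one for execution."""
    # Hypothetical prompts throughout.
    plan = large(f"Write a step-by-step plan for this task:\n{task}")
    result = small(f"Carry out this plan:\n{plan}")
    findings = large(
        "Review the result against the plan and list what must change.\n"
        f"Plan:\n{plan}\nResult:\n{result}"
    )
    return {"plan": plan, "result": result, "findings": findings}


def make_stub(name: str, log: list[str]) -> Model:
    """Hypothetical stand-in for a model call that records the call order."""
    def call(prompt: str) -> str:
        log.append(name)
        return f"{name} output {len(log)}"
    return call


calls: list[str] = []
outcome = plan_execute_review(
    "Add a retry to the upload step",
    large=make_stub("large", calls),
    small=make_stub("small", calls),
)
print(calls)  # ['large', 'small', 'large']
```

The large model handles the two discrete steps at either end, while execution goes to the cheaper model.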

“Fable calls out more important issues, and for the issues it calls out, it calls them out far more consistently.”
Jordan Weir, Senior Engineer, Spellbook

The outcome

530,000 contracts reviewed per month

Spellbook’s Claude-powered agents now run about 530,000 contract reviews every month, and lawyers send the product more than 700,000 chat messages a month on top of them. “Every single one of those is a lawyer,” Weir noted, “a high-value professional whose time is worth a lot of money.”

Behind the volume, an agreement that took 10 hours of work now takes about one, a change Stevenson calls “a true 10x efficiency improvement.” The recovered time lets lawyers focus on the work that drew them to law: judgment, negotiation, and strategy. “I think it’s the best time ever to be a lawyer,” Stevenson said. “A lot of my lawyer friends were really not that happy with their jobs before AI. They would spend 10 hours a day copying and pasting documents. Now they’re like, ‘I actually love my job.’”

Spellbook has grown to 5,000 customers and 250 employees, with growth accelerating after the Claude-powered features launched. In-house legal teams are adopting fastest, because every contract they automate makes the businesses they support faster. “They were just waiting for something that actually worked,” Stevenson noted.

Looking ahead, the team wants Claude to move from reviewing agreements to actually running them. Spellbook recently launched autonomous contract management, which moves agreements through an organization from the moment a salesperson requests one, through triage, review, and negotiation, to storage and long-term monitoring. Each new model has pushed the ceiling higher, and Spellbook is built to capture whatever comes next. “We’ve built an incredibly differentiated product by building on top of foundation models and capturing the gains of their continued improvement,” Stevenson said.

“There have been many times in the last three years that Anthropic was substantially ahead of anything anyone else was doing.”
Jordan Weir, Senior Engineer, Spellbook