Case study | Claude Agent SDK

Spotify cuts migration time by up to 90% with Claude Agent SDK

Industry: Software
Company size: Large
Product: Claude Agent SDK, Claude Platform
Location: North America

Up to 90% of engineering time saved on complex code migrations

650+ pull requests per month generated by the background coding agent and merged into production

Building agents with the Claude Agent SDK

The Claude Agent SDK is a collection of tools that helps developers build powerful agents on top of Claude Code.

Claude Code

Anthropic's agentic coding tool. Claude Code understands your codebase, edits files, runs commands, and helps you ship faster.

Spotify, the world’s most popular audio streaming subscription service, serves more than 713 million users across 180+ markets with access to over 100 million tracks, 7 million podcast titles, and 350,000 audiobooks.

With Claude Agent SDK, Spotify:

  • Saves up to 90% of engineering time on complex code migrations
  • Merges 650+ agent-generated pull requests into production per month
  • Automates fleet-wide transformations that were previously too complex to script
  • Enables hundreds of engineers to trigger autonomous code changes via Slack

The opportunity

Spotify has a massive codebase that requires constant upkeep: language modernization, framework upgrades, dependency updates, and configuration changes across thousands of repositories. With the rapid adoption of AI tooling, that codebase is growing faster than ever.

To tame its sprawling software ecosystem, Spotify relies on Backstage, its homegrown internal developer portal (IDP). By standardizing how components are built and ensuring clear ownership, Backstage provides a more consistent, predictable engineering environment for both developers and tools. That consistency matters because you can’t safely automate what you don’t understand.

That foundation enabled Spotify’s first major step toward large-scale, automated code changes. In 2022, the company introduced Fleet Management, a framework for applying code changes across dozens, hundreds, or thousands of repositories at once. Today, this system drives around half of Spotify’s pull requests.

But Fleet Management had a ceiling. Each transformation required engineers to write deterministic scripts using abstract syntax tree (AST) manipulation or regex patterns. This approach demanded specialized expertise, which limited most automated changes to simple modifications. Complex semantic migrations, the kind that require understanding context and making judgment calls, remained manual, labor-intensive work.
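A small regex transformation shows where that ceiling comes from. This is a minimal sketch, not one of Spotify’s scripts: the Maven-style input, the example-lib artifact, and the bump_version helper are all hypothetical.

```python
import re

# Assumption: "example-lib" is a hypothetical dependency in a Maven-style file.
# The pattern matches only a literal dotted version right after the artifactId.
PATTERN = re.compile(
    r"(<artifactId>example-lib</artifactId>\s*<version>)\d+(?:\.\d+)*(</version>)"
)


def bump_version(pom_xml: str, new_version: str) -> tuple[str, int]:
    """Return the rewritten text and the number of replacements made."""
    return PATTERN.subn(rf"\g<1>{new_version}\g<2>", pom_xml)


literal = "<artifactId>example-lib</artifactId>\n<version>1.2.0</version>"
indirect = "<artifactId>example-lib</artifactId>\n<version>${lib.version}</version>"

print(bump_version(literal, "2.0.0")[1])   # 1: the literal version is rewritten
print(bump_version(indirect, "2.0.0")[1])  # 0: the property reference is missed
```

Both inputs declare the same dependency, but the script handles only the form its author anticipated. Each additional variant needs another rule, and none of those rules updates the calling code if the new version changes its API.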

Spotify needed a way to automate sophisticated code changes that traditional scripting couldn’t handle: transformations that required understanding the meaning of code, not just its structure.

Claude Agent SDK enables autonomous, high-quality migrations

In July 2025, Spotify integrated Claude Agent SDK into its Fleet Management infrastructure as a background coding agent that operates autonomously from natural language prompt to merged pull request. The agent handles complex migrations that were previously hard to automate, such as converting Java AutoValue classes to Records, managing framework upgrades with breaking changes, and making configuration updates that require codebase awareness. Before opening a pull request, the agent verifies its changes by running formatting, linting, builds, and tests. This step ensures the code is valid and shippable, and it reduces manual review and repetitive engineering work.
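One way to picture the verification step is as an ordered gate that stops at the first failing check. The following is a minimal sketch, assuming each check is a command that signals failure with a nonzero exit code; the verify function, the fail-fast ordering, and the stand-in commands are hypothetical rather than Spotify’s implementation.

```python
import subprocess
import sys
from typing import Optional


def verify(
    checks: list[tuple[str, list[str]]], cwd: str = "."
) -> Optional[tuple[str, str]]:
    """Run checks in order; return (name, output) of the first failure, else None."""
    for name, command in checks:
        result = subprocess.run(command, cwd=cwd, capture_output=True, text=True)
        if result.returncode != 0:
            return name, result.stdout + result.stderr
    return None


# Assumption: stand-in commands replace a real formatter, linter, and build tool.
PASS = [sys.executable, "-c", "pass"]
FAIL = [sys.executable, "-c", "raise SystemExit('compile error')"]

failure = verify([("format", PASS), ("lint", PASS), ("build", FAIL), ("test", PASS)])
if failure is None:
    print("all checks passed: open the pull request")
else:
    print(f"blocked at: {failure[0]}")  # blocked at: build
```

Returning the failing command’s output, rather than a bare pass or fail, would give an agent something concrete to act on before it tries again.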

From text instructions to production code

The shift from AST manipulation to natural language instructions changed who can run a migration. Engineers who previously needed specialized scripting expertise can now describe transformations in plain text and let Claude Code execute them across the fleet. For large-scale migrations, prompts are version-controlled in Git, and Spotify’s internal orchestration triggers the Claude Code agent to execute them across repositories. For individual tasks, engineers use an internal Slack bot that triggers the agent in the background.
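The large-scale path amounts to fanning one versioned prompt out over many repositories. This sketch is an assumption about the general shape only, since Spotify’s orchestration is internal: Job, run_fleet, fake_agent, the repository names, the prompt text, and the revision string are all hypothetical, and fake_agent stands in for the real agent call.

```python
from concurrent.futures import ThreadPoolExecutor
from dataclasses import dataclass
from typing import Callable


@dataclass(frozen=True)
class Job:
    repo: str
    prompt: str
    prompt_rev: str  # Git revision of the prompt, kept for traceability


def run_fleet(
    jobs: list[Job], run_agent: Callable[[Job], str], max_parallel: int = 4
) -> dict[str, str]:
    """Run the agent once per job and map each repository to its outcome."""

    def attempt(job: Job) -> tuple[str, str]:
        try:
            return job.repo, run_agent(job)
        except Exception as exc:  # one failing repository must not stop the rest
            return job.repo, f"failed: {exc}"

    with ThreadPoolExecutor(max_workers=max_parallel) as pool:
        return dict(pool.map(attempt, jobs))


def fake_agent(job: Job) -> str:
    """Hypothetical stand-in for the agent; not a Claude Agent SDK call."""
    if job.repo == "service-b":
        raise RuntimeError("build did not pass")
    return f"pull request opened (prompt {job.prompt_rev})"


# Assumption: illustrative prompt, revision, and repository names.
PROMPT = "Convert AutoValue classes to Java records and update all call sites."
jobs = [Job(repo, PROMPT, "abc1234") for repo in ("service-a", "service-b")]
outcomes = run_fleet(jobs, fake_agent)
print(outcomes["service-a"])  # pull request opened (prompt abc1234)
print(outcomes["service-b"])  # failed: build did not pass
```

Recording the prompt revision with each job makes it possible to trace a pull request back to the exact instructions that produced it. In this model, a request from a chat bot would simply be a list with one job.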

“Our engineers are now able to execute fleet-wide migrations at a pace that simply wasn’t possible before,” said Max Charas, Senior Staff Engineer at Spotify. “It’s a promising sign of how AI can reduce the complexity of maintaining large code bases and a clear signal of how AI is reshaping development velocity.”

Throughout the process, Spotify’s engineering team collaborated with Anthropic’s Applied AI team on best practices. The architecture fit well because Spotify focused on automated background coding rather than interactive development, which eliminated the need for custom user interfaces. Claude Code’s flexible hooks system also allowed extensive customization, enabling deterministic pre- and post-agent actions that integrated with Spotify’s existing workflows.
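The idea behind pre- and post-agent actions is to surround a non-deterministic step with code that behaves the same way on every run. The sketch that follows models only that control flow and is not Claude Code’s hook API or configuration format; the in-memory workspace, the OWNERS file check, and every function name are hypothetical.

```python
from typing import Callable

# Assumption: a repository is modeled as a mapping of file path to contents.
Workspace = dict[str, str]
Step = Callable[[Workspace], None]


def run_with_hooks(
    ws: Workspace, agent: Step, pre: list[Step], post: list[Step]
) -> Workspace:
    """Run pre hooks, then the agent, then post hooks; an exception aborts the run."""
    for hook in pre:
        hook(ws)
    agent(ws)
    for hook in post:
        hook(ws)
    return ws


def require_owner(ws: Workspace) -> None:
    """Hypothetical pre hook: refuse to touch a repository with no owner file."""
    if "OWNERS" not in ws:
        raise RuntimeError("no owner declared")


def strip_trailing_spaces(ws: Workspace) -> None:
    """Hypothetical post hook: remove trailing whitespace from every line."""
    for path, text in list(ws.items()):
        ws[path] = "\n".join(line.rstrip() for line in text.split("\n"))


def fake_agent(ws: Workspace) -> None:
    """Stand-in for the agent: writes one file with stray trailing spaces."""
    ws["Point.java"] = "record Point(int x, int y) {}   \n"


result = run_with_hooks(
    {"OWNERS": "team-a"}, fake_agent, [require_owner], [strip_trailing_spaces]
)
print(repr(result["Point.java"]))  # 'record Point(int x, int y) {}\n'
```

Rules placed in hooks are enforced by code, so they do not depend on the prompt mentioning them.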

“Claude has consistently delivered the strongest performance for large-scale code transformation work, which is why it has become our model of choice over the past six months,” said Niklas Gustavsson, Chief Architect and VP of Engineering at Spotify. “As we raise the bar again, we’ve adopted Sonnet 4.5 as our new default, because it currently leads on the metrics that matter for fleet-wide engineering at scale.”

The team selected Claude Code specifically because it proved easy to prompt, effective at navigating codebases, and straightforward to integrate with existing infrastructure.

The outcome

Hundreds of engineers at Spotify now use the background coding agent. More than 650 of its pull requests are merged into production each month, saving engineers up to 90% of the time they’d spend writing migrations manually.

Platform teams are starting to take on projects that were previously too costly and complex. One example is a tech standardization effort that enforces explicit context propagation for all Java gRPC services across the company. This is a complex, breaking change that in many cases would take several hours and deep gRPC knowledge to implement per service. Claude now automates most of the implementation, and engineers only have to review it. The opportunity ahead, the team notes, is less about raw tooling and more about capability building: helping engineers learn to craft prompts that make AI a force multiplier in their workflow.

Looking ahead, deeper integration of Claude Code into Spotify’s continuous integration infrastructure is expected to improve both success rates and code quality. Spotify also plans to extend the background coding agent to macOS and iOS codebases to increase client engineering velocity.

“The engineering teams at Spotify and Anthropic share a similar approach to building great products,” said Charas. “We’re eager to explore how we can push the boundaries together, using AI to help our teams move faster and ship even higher-quality products.”
