Q&A | Spotify

Office Hours: Asynchronous coding and the end of the IDE with Spotify

Office Hours with Boris Cherny

The best engineering teams are rethinking how they work with AI. Boris Cherny talks with technical leaders to uncover what's changing for their teams, from how they’re building with Claude Code to organization design, and the shifting workflows that come with it.

At Spotify, 73% of pull requests are now AI-authored, and anyone with an idea can have a working prototype in an hour or two. Boris Cherny sat down with Chief Architect and VP of Engineering Niklas Gustavsson to talk about life after the IDE, throwing agents at 20 million lines of code, and why the fundamentals still apply.

Read the full transcript:

Boris Cherny, Creator of Claude Code, Anthropic: Niklas, thanks for joining me for this conversation. I wanted to start with: how did you get into coding?

Niklas Gustavsson, Chief Architect and VP of Engineering, Spotify: My formal background is actually in biology, so I’m a molecular biologist by training. In that area, when I was doing my PhD studies, we started having what was then considered big data. We had a lot of data from genome sequencing. So I felt that I needed to improve my ability to do programming essentially. So I switched over — what was intended to be a sabbatical year ended up being, I guess, now close to 30 years of being in this industry. That then led into working primarily with backend distributed systems type of engineering for a bunch of companies around where I live, and then joined Spotify in 2011. And yeah, I’ve been there since then.

Boris: So fast forward to today, with all the change right now with agents and LLMs, I feel like your personal usage—and Spotify’s usage—is on the frontier of what I see in the industry. What was your first “fueled AGI moment” personally?

Niklas: I think I have had a few, depending a little bit on the problem that we were trying to solve. We started pretty early as LLMs came about to try to use them to automate code changes, and that was a real struggle to begin with. But after a while, as we started figuring out how we can use LLMs and judges and whatnot, we started getting some pretty inspiring results from that.

Boris: And this was like a few years ago.

Niklas: It was pre-Claude. It was like early GPT days, something like that. We were struggling. But after a while we started figuring out how to tack pieces together. And yeah, that was super inspiring. And again, the results we got then weren’t like—we can fix all our problems—but it was giving an insight of where this is heading in the future. So that was certainly one. For my own personal coding, the real breakthrough moment was probably Opus 4.5, back in November/December. It went from being this smart autocomplete to something that I could actually throw real problems at. And I didn’t have to do all that much prompt engineering. It was just: tell it roughly what I wanted it to do, and it was able to do a pretty damn good job at it.

Boris: It felt like a pretty fast shift.

Niklas: Yeah, I actually remember talking to you back in, I think, September last year, and you said something like, “I don’t think at the end of the year anyone is going to be using an IDE.” And I didn’t say this out loud, but in my head I was thinking—that’s crazy. That’s never going to happen. I could imagine that happening on maybe a two year timeframe, something like that. But two months seemed a little bit extreme. And then two months later I found myself not using an IDE anymore. And the way that I was working had completely changed. A change that I had not seen in, again, the 30 years that I’ve been doing this.

Boris: The biggest thing for me was also just not having to edit code anymore. My workflow up to then was — I have the model write, like, maybe 80% of the code or 70% of the code depending on the model. And then I always had to go into an IDE to do the last mile edits, and I just stopped having to do that. And that was crazy. Yeah. But I think that’s a big part of the reason that it felt like such a—

Niklas: Yeah, it completely inverted the way I work. It’s been very initially strange. But now it feels very strange to go back.

“I found myself not using an IDE anymore. The way that I was working had completely changed. A change that I had not seen in the 30 years that I’ve been doing this type of work.”
Niklas Gustavsson, Chief Architect and VP of Engineering, Spotify

Boris: I think that’s right. What’s your workflow like today? How do you use Claude Code? How does Spotify use Claude Code?
‍
Niklas: I use it in a—I’m going to say fairly vanilla way. I run it in a bunch of Max sessions in a terminal, usually have a bunch of agents running in the background whenever I do some work.

Boris: How many terminal tabs?

‍Niklas: I will have anything between 5 and 10 tabs, and then I use some panes because I like to have a terminal where I can actually get diff and whatnot. So I have this setup with a matrix of Claude sessions and matching terminals in a set of work trees that I work in. The way that we’re set up is that we have a few very large monorepos which we’re gradually moving towards, but we still have thousands of small polyrepos—that remains. So most of my work happens in those monorepos, so I usually have a few Claude sessions and terminals going on there. And then when I need to dip into one of our polyrepos, I will open up a more temporary Claude session.
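
A minimal sketch of a layout like the one Niklas describes: one worktree per task, with a Claude session and a matching terminal side by side. It only prints the commands rather than running them. The use of tmux, the session name "agents", the repository path, the task names, and the helper plan_session are all assumptions for illustration, not his actual setup.

```python
import shlex


def plan_session(repo: str, task: str) -> list[list[str]]:
    """Return commands giving one task its own worktree, agent pane, and shell pane."""
    # Assumption: repo is an absolute path and worktrees live in sibling directories.
    path = f"{repo}-{task}"
    return [
        # A new branch checked out in its own directory isolates the agent's edits.
        ["git", "-C", repo, "worktree", "add", "-b", task, path],
        # Assumption: a tmux session named "agents" already exists.
        ["tmux", "new-window", "-t", "agents:", "-n", task, "-c", path, "claude"],
        # A second pane in the same directory, for running git diff by hand.
        ["tmux", "split-window", "-h", "-t", f"agents:{task}", "-c", path],
    ]


# Hypothetical repository and task names.
for name in ["fix-login", "bump-deps"]:
    for command in plan_session("/src/backend", name):
        print(shlex.join(command))
```

Worktrees share one object store, so parallel agents avoid overwriting each other’s files without needing a full clone each, which matters in a large monorepo.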

Boris: Do you feel like a monorepo is a better fit for Claude, or—

Niklas: I was a bit worried, to be honest, about the monorepo setup and agents originally, because I think with some of the prior tools we’ve been using, we’ve been seeing issues with indexing and things like that, and these are fairly large repositories—our backend is more than 20 million lines of code. But turns out it works amazingly well in those repositories. And I think one of the things we found is how good Claude is at looking at other code in the repository to get, I guess, inspiration for the problem you’re trying to solve. It has required iterating on our CLAUDE.md files and whatnot to get it to understand the tooling we use and whatnot. But generally speaking it works really well.

Boris: Yeah. I wanted to ask about some of the infra that you built. Obviously you built Honk. Feel like from the earliest days of experimenting with models, to building Honk, to building background agents on the Claude Agent SDK—you see the future before other people do. What is it about the culture or the people working on it that kind of leads to this? Just tell me that story. How has it been going?

Niklas: 5 or 6 years ago now, we identified that our code base was growing much, much faster than the number of engineers we had to support it—like seven times faster. The statement was that over time, we just had more and more code that we needed to maintain. And Spotify, as a company that has an endless source of ideas of things we want to ship to our users—being bogged down by maintenance was not a good place to be.

We started automating, trying to automate as much of that maintenance as possible. A lot of that was pretty dull work, like migrating to the latest Java version or a library update or whatever, and a lot of it was moving from some API to some other API across all our code.

So we built out this infrastructure that we call fleet management, which is all about—instead of imagining before that, when we were doing a migration, we would send out the migration description or tutorial to all our teams and ask them to do that migration manually for all their components—instead of doing that, we imagined: can we find ways where we can do mutations towards our entire code base, living in thousands of repositories?
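
A minimal sketch of the fleet idea: write the migration once as a function, apply it to every repository, and propose a change only where something differs. The in-memory fleet, the Maven property, the Java versions, and every name here are hypothetical stand-ins, not Spotify’s fleet management system.

```python
from dataclasses import dataclass
from typing import Callable


@dataclass
class ProposedChange:
    """Hypothetical stand-in for a pull request against one repository."""
    repo: str
    path: str
    new_text: str


def bump_java(text: str) -> str:
    # Assumption: the Java version is set through this Maven property.
    return text.replace(
        "<maven.compiler.release>17<", "<maven.compiler.release>21<"
    )


def run_fleet(
    fleet: dict[str, dict[str, str]], path: str, mutate: Callable[[str], str]
) -> list[ProposedChange]:
    changes = []
    for repo, files in fleet.items():
        if path not in files:
            continue  # The migration does not apply to this repository.
        updated = mutate(files[path])
        if updated != files[path]:  # Skip repositories that are already migrated.
            changes.append(ProposedChange(repo, path, updated))
    return changes


# Hypothetical repositories, each mapping file path to file contents.
fleet = {
    "svc-a": {"pom.xml": "<maven.compiler.release>17</maven.compiler.release>"},
    "svc-b": {"pom.xml": "<maven.compiler.release>21</maven.compiler.release>"},
    "web-c": {"package.json": "{}"},
}
print([c.repo for c in run_fleet(fleet, "pom.xml", bump_java)])  # ['svc-a']
```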

Boris: Because every team was kind of doing the same thing.

Niklas: Yeah, yeah—hundreds of teams doing the same operation manually over thousands of components. So each of these migrations took months and months and months to complete. We could maybe do ten of them a year, and we were barely keeping up with being on the supported version of the framework that we’re on. And in our internal surveys, migrations was top of the list of all the things that people were annoyed by.

So again, we started automating this. We built out all of this infrastructure to do this. We’ve merged millions and millions of those types of PRs, but they all relied on these deterministic scripts that you would apply and that would make those code changes or configuration changes. And one of the things we found pretty early was — code has an enormous API surface, so trying to make changes to code gets very complicated very quickly. We pretty quickly ran into a ceiling of how complex the changes we can do were. Even switching out a method in an API becomes pretty complicated when you can call that in five different ways—like if it’s a lambda or a call in different types of ways depending on what the code looks like.

Boris: So doing this with just traditional static analysis—like AST transformation.

Niklas: Exactly.

Boris: Because let’s say there’s an API and you alias it to a variable or something. Now you need variable and state tracking. That’s exactly right. It’s messy.
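
A small sketch of the aliasing problem, using Python’s ast module (3.9 or later) as a stand-in for whatever tooling Spotify used. The object client and the methods old_fetch and fetch are hypothetical. The transformer matches one call shape, so any code that reaches the same method another way slips through.

```python
import ast


class RenameCall(ast.NodeTransformer):
    """Rewrite only the literal form client.old_fetch(...) (hypothetical API)."""

    def visit_Call(self, node: ast.Call) -> ast.Call:
        self.generic_visit(node)  # Handle nested calls first.
        func = node.func
        if (
            isinstance(func, ast.Attribute)
            and func.attr == "old_fetch"
            and isinstance(func.value, ast.Name)
            and func.value.id == "client"
        ):
            func.attr = "fetch"
        return node


def migrate(source: str) -> str:
    return ast.unparse(RenameCall().visit(ast.parse(source)))


cases = {
    "direct call": "client.old_fetch(1)",
    "aliased object": "c = client\nc.old_fetch(1)",
    "aliased method": "f = client.old_fetch\nf(1)",
    "passed as a value": "map(client.old_fetch, ids)",
}
for label, source in cases.items():
    # Any surviving mention of the old name is a case the script missed.
    print(label, "missed" if "old_fetch" in migrate(source) else "migrated")
```

Only the direct call is migrated. Renaming every attribute called old_fetch would catch the rest, but it would also rewrite unrelated objects that share the name, and telling those apart requires tracking what each variable refers to.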

Niklas: So each script that we had to migrate code turned into thousands of lines of taking care of every edge case in that code. So that inspired us—pretty much as soon as the early LLMs came along, of like, hey, can we apply these to this problem? And early on it didn’t work all that well, partly because the models weren’t good enough, partially because we were very naive in how we were trying to do it. We were basically just putting the code in front of the model and trying to get it to one-shot that change.

So that didn’t work. Over time, models improved and our thinking about how to do this improved. We started applying LLMs as judge to make sure that the output was as intended. We started breaking down the problem, decomposing the problem in various ways. So many, many, many iterations of this and many internal hacks to try to take on this problem in different ways. We started consolidating that, and that then became what we now call Honk. And it was a very different beast originally. It was not on top of Claude, it was more a bunch of homegrown things. But it was the first sort of light in the tunnel of like, yeah, this is actually a problem that we can solve.
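
A rough sketch of how those two ideas might fit together: decompose the task (here, per file) and let a judge accept or reject each attempt. The per-file split, the retry-with-feedback loop, and all names are assumptions, and generate and judge are plain functions standing in for model calls. This is not Honk’s design.

```python
def migrate_files(files, intent, generate, judge, max_attempts=3):
    """Handle one file at a time, retrying with the judge's feedback."""
    accepted, rejected = {}, []
    for path, source in files.items():
        feedback = ""
        for _ in range(max_attempts):
            candidate = generate(intent, source, feedback)
            ok, feedback = judge(intent, candidate)
            if ok:
                accepted[path] = candidate
                break
        else:
            rejected.append(path)  # Every attempt failed; hand off to a person.
    return accepted, rejected


def generate(intent, source, feedback):
    # Hypothetical model: fixes one call at first, all calls once given feedback.
    old, new = intent
    return source.replace(old, new) if feedback else source.replace(old, new, 1)


def judge(intent, candidate):
    # Hypothetical judge: rejects output that still uses the old name.
    old, _ = intent
    if old in candidate:
        return False, f"{old} is still used"
    return True, ""


files = {"a.py": "old()", "b.py": "old(); old()"}
print(migrate_files(files, ("old", "new"), generate, judge))
```

With max_attempts=1 this collapses to the one-shot approach plus a filter: the judge stops the incomplete b.py change from shipping, but nothing repairs it.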

Then we’ve done many, many iterations on Honk. So today we released what we call V2. But I think in reality it’s V8 or something like that. We just didn’t keep track of the iterations we did on it. And it started out as this ‘automate these code changes, schedule and orchestrate over all our repositories.’ But pretty quickly engineers figured out that, hey, this is useful for other things as well. I want to mention this thing on Slack and have it do a task for me, or all of those types of things. So today, Honk has grown into being a much more ubiquitous tool for us.

Boris: Tell me about the architecture of Honk. What are the big pieces? You talked about: there’s the agent that codes, and this is just built on the Claude Agent SDK. And then you also have a verification step, like an agentic verifier. Tell me more about that.

Niklas: So we used to have a judge in Honk. But we actually removed that because we found that the agent and models — going back to Claude 3 or 4 — got good enough that we didn’t need the judge anymore. The judge was very important in the first iterations of it. It made us go from, if I remember the numbers correctly, roughly 20–30% success rate on PRs to 80% success rate. So it was a big, big change. But then again, as we talked about, the models caught up and the agent harness caught up. So we have now eliminated that judge from Honk.

Honk architecturally is fairly simple. It’s the Claude Agent SDK running in a Kubernetes pod. It has access to a set of tools. It used to be prior to V2 that those tools were predefined: an allowlisted set of tools that we trusted to give to that agent. Now users can add their own tools, just those tools. So now the agent can use any of our internal tools.
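
A minimal sketch of that shift from a fixed allowlist to user-added tools. It does not use the Claude Agent SDK; the Toolbox class, the tool names, and the rule against overriding existing tools are all assumptions for illustration.

```python
from typing import Callable

Tool = Callable[[str], str]


class Toolbox:
    """Hypothetical registry: the agent may call only what is registered."""

    def __init__(self, allowlist: dict[str, Tool]):
        self._tools = dict(allowlist)  # The predefined, trusted set.

    def add(self, name: str, tool: Tool) -> None:
        # Assumption: user tools extend the set but cannot replace an entry.
        if name in self._tools:
            raise ValueError(f"{name} is already registered")
        self._tools[name] = tool

    def call(self, name: str, arg: str) -> str:
        if name not in self._tools:
            raise PermissionError(f"{name} is not an allowed tool")
        return self._tools[name](arg)


# Hypothetical tools that return canned strings.
box = Toolbox({"run_ci": lambda branch: f"built {branch}"})
box.add("lookup_owner", lambda component: f"owner of {component}")
print(box.call("lookup_owner", "svc-a"))  # owner of svc-a
```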

And one of the most important tools that it has access to is that it can run verification—like, run CI builds—and it can run those both on Linux and macOS. macOS is particularly important to us because iOS development, for example, needs macOS builds.
‍
Boris: And is this just building, or are you doing a full — like, open up the iOS simulator, have the model start the app — how deep does it go?

Niklas: It can do those types of tests. We definitely have cases where we integrate the simulator and Claude to automate things like going directly from designs in Figma to UI implementations, and we’ve been using that for porting, for example, our TV apps from our iOS apps. So it’s been a very effective way for us to work.

Boris: I feel like verification is one of these things that we talk about a lot, but I think when you’re doing this kind of closed-loop development where it’s an agent that’s given a task and then has to maybe fan out and break down the task, and just needs to do a lot of work without a human in the loop—yes, it’s just the single most important thing. And I feel like one of the common mistakes I see is companies under-investing in how well that verification loop works.
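
A toy sketch of why the verifier sets the ceiling in a closed loop: the agent stops as soon as verification passes, so a weak check ships a bug that a stronger check would have sent back. The task (absolute value), the scripted propose function standing in for an agent, and the test cases are all hypothetical.

```python
def closed_loop(propose, verify, max_rounds=3):
    """Iterate until verification passes; no human reviews the result."""
    failures = []
    for _ in range(max_rounds):
        candidate = propose(failures)
        failures = verify(candidate)
        if not failures:
            return candidate
    return None  # Out of rounds without a passing candidate.


def propose(failures):
    # Hypothetical agent: its first draft ignores negative inputs,
    # and it only fixes that after seeing a failure report.
    return abs if failures else (lambda x: x)


def make_verifier(cases):
    # Returns a check that lists every (input, expected) pair the candidate gets wrong.
    return lambda fn: [f"f({x}) != {want}" for x, want in cases if fn(x) != want]


weak = closed_loop(propose, make_verifier([(2, 2)]))
strong = closed_loop(propose, make_verifier([(2, 2), (-2, 2)]))
print(weak(-5), strong(-5))  # -5 5
```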

Niklas: I think that’s very true. And I think it’s true for us as well. One of the major changes that we did in our engineering practices as part of that was to strengthen our test automation, because part of that fleet management was prior to that.

So we have a very strong notion of software ownership within Spotify. We have divided our code base into many thousands of components. Each of those components has well-defined ownership—it’s owned by a particular team, and that team is fully responsible for it. They probably designed it originally, implemented it, and they operate it.

And part of that, prior to the investments we did in fleet management, was around—that team was in the loop for every change that got merged to their code base. And that meant that in some cases, we could be a bit sloppy on test automation, because that team could always check every PR if they needed to. But with starting to automate PRs towards our source code, one of the things was — we needed to change the expectations for teams: you might no longer be in the loop for these changes, we’re going to be auto-merging most of these changes without you ever seeing the PR. So that meant having to build out much better test automation to make sure that all our software could survive those types of automated changes. Now, zooming into where we are today, that’s been very, very helpful for us, because now we can throw agents at that and use the same verification that we had in place before. That being said, we are still improving our test automation because—I agree with you—it’s one of the most important aspects we’ve found to make agents effective, but also for us to feel comfortable throwing agents at our source code.
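
A minimal sketch of what an auto-merge gate built on that reasoning could look like: tests stand in for the owning team’s review only when they are strong enough to be trusted. The fields, the use of coverage as a proxy for test strength, and the 0.8 threshold are assumptions, not Spotify’s policy.

```python
from dataclasses import dataclass


@dataclass
class AutomatedPR:
    """Hypothetical record of a PR opened by a script or an agent."""
    owner: str        # Team that owns the component.
    ci_passed: bool
    coverage: float   # Assumed proxy for test strength, from 0.0 to 1.0.


def route(pr: AutomatedPR, min_coverage: float = 0.8) -> str:
    # min_coverage is an illustrative threshold.
    if not pr.ci_passed:
        return "reject"
    if pr.coverage < min_coverage:
        # A green build proves little when tests are thin, so a person checks it.
        return f"review by {pr.owner}"
    return "auto-merge"


print(route(AutomatedPR("team-a", True, 0.9)))  # auto-merge
print(route(AutomatedPR("team-b", True, 0.4)))  # review by team-b
```

The same gate applies whether a deterministic script or an agent wrote the change, which is one way the earlier investment can carry over.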

Boris: One of these trade-offs that people talk about all the time in engineering: reliability and quality on one side and speed on the other side. And to me, it feels kind of like a false dichotomy, because if you want to go faster, the thing that you need to do is automate your quality practices so that they’re better encoded. It’s not in someone’s head. It’s actually in a skill, or in a CLAUDE.md, or in some set of instructions. It’s something that Claude can do. And that’s ultimately what lets you go faster. And this is just another example of how in engineering, productivity is always about investing in infrastructure. It’s not about working more hours, it’s about just making the infrastructure better and better. And that sounds like what you were talking about.

Niklas: But you need to be very conscious about both the quality aspects while you’re trying to get the speed. And I think there is a real risk of slipping up on the quality if you’re not very actively investing into it. And we’re seeing that we’re keeping our quality metrics neutral while significantly improving our speed. But that does not come for free. We’ve needed to make these investments into test automation that—as we talked about—I think we’re going to have to continue our investments into our reliability practices as well. Some of those are changing as part of this transition.

Boris: And I guess as you try to go faster and faster and faster, you have to invest even more in reliability just in case.

Niklas: That’s exactly right. We make something like 4,500 production deployments every day. So there’s a lot of opportunities for things to go wrong. We need to have good practices around making sure that everything that ships into production has the quality that we want.
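
A back-of-the-envelope sketch of why volume raises the bar. N is the 4,500 daily deployments Niklas cites; the per-deployment failure rate p = 0.1% is purely an assumed figure, not a Spotify number.

$$
E[\text{bad deployments per day}] = N p = 4500 \times 0.001 = 4.5
$$

Even a 99.9% success rate would leave several bad deployments a day. If N grows by a factor k, p has to shrink to p/k just to keep that expected count flat.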

Boris: What’s the story with doing this many deployments? Is it kind of—in the past it was just continuous deployment and now maybe it’s faster signal for the agent? Or how are you thinking about it?

Niklas: This is something we’ve always been optimizing for, for as long as Spotify existed. I think we want to be able to have a developer take an idea and ship it into production as quickly as possible. That used to be weeks or months back, a few years ago. And we’ve continued to try to optimize that. And now it’s an hour or something like that. As I mentioned before, we have lots of ideas. We want to validate and explore those ideas. And the faster we can get feedback on that — in some cases that might be feedback from our internal users, in some cases it might be feedback from our external users. But in both of those cases, the faster we can iterate, we’ve found that we both build better products and we’re able to ship them faster to our users. Not every idea ships in an hour. Many ideas take lots of exploration before we’re able to ship them. But the notion of being able to get that quick validation is super important. And yeah, agents are certainly part of that loop as well.

Boris: So for Spotify, the engineering org is very big, it’s like thousands of engineers, right?

Niklas: Yeah, it’s 2,900 engineers.

Boris: 2,900 engineers. How do you think about ROI and measurements, just making sure you’re moving in the right direction?

Niklas: So in terms of measuring ROI, it’s been relatively easy and we’ve seen very clear signals in that space. We’re seeing a 75% plus improvement in PR frequency, for example, that we can directly attribute to AI tooling. And I think by now 73% of PRs are directly attributed to being AI-authored. So those types of metrics we’re doing pretty well on. But then of course, we want to connect that to user value and revenue.
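
The two figures look alike but measure different things. One plausible reading, with symbols and definitions that are assumptions rather than Spotify’s own: f is PR frequency with and without AI tooling, and N counts PRs over some period.

$$
\text{uplift} = \frac{f_{\text{AI}} - f_{\text{base}}}{f_{\text{base}}} \ge 0.75
\qquad
\text{share} = \frac{N_{\text{AI-authored}}}{N_{\text{all}}} = 0.73
$$

Under that reading, the uplift means at least 1.75 times as many PRs, while the share says who wrote them. Neither one says whether those PRs delivered value to users.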

Boris: And how do you measure something like that? Is it an A/B test or some kind of holdout, like case studies? How are you thinking?

Niklas: Yeah. So we want to basically be able to connect the deliverables that engineers do—PRs, deployments—into what we call a work item. Basically the planned work that we have. And then that connects to A/B tests and rollouts. And then we’re able to, from that, attribute back and say this PR contributed to this DOD that we have, and that contributed to this user value. That’s the idea, and we’re trying to build those connections right now.
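
A minimal sketch of that chain as a join from PR to work item to experiment result. The identifiers, the lift values, and especially the even split of credit across a work item’s PRs are assumptions for illustration, not Spotify’s attribution model.

```python
from collections import defaultdict


def attribute(pr_to_item: dict[str, str], item_to_lift: dict[str, float]):
    """Map each PR to its share of measured lift, or None if nothing was measured."""
    prs_by_item = defaultdict(list)
    for pr, item in pr_to_item.items():
        prs_by_item[item].append(pr)

    credit = {}
    for item, prs in prs_by_item.items():
        lift = item_to_lift.get(item)  # Absent when no A/B test is linked yet.
        for pr in prs:
            # Assumption: every PR in a work item earns equal credit.
            credit[pr] = None if lift is None else lift / len(prs)
    return credit


# Hypothetical links and A/B test results (percentage-point lift).
pr_to_item = {"pr-1": "work-a", "pr-2": "work-a", "pr-3": "work-b"}
item_to_lift = {"work-a": 2.0}
print(attribute(pr_to_item, item_to_lift))
# {'pr-1': 1.0, 'pr-2': 1.0, 'pr-3': None}
```

Returning None instead of zero keeps “not yet measured” distinct from “measured and had no effect.”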

Boris: Yeah. I feel like back in the day. like we’ve worked in developer productivity for a while, when you have a big team, you want to make them more productive. And back in the day, a big win was like a few percentage points. Exactly, exactly. If you were lucky enough to be able to measure that. And with improvements nowadays, it’s just so obvious to everyone. Yeah. As engineers, we still want to measure it.

Niklas: Yeah. The discussion initially was fairly easy because we could see such large improvements. But as the maturity is getting there and the costs have been improving, I think the precision around those ROI estimates—the expectations on the precision—is going up as well. So that’s why we’re trying to improve how we can do that type of measurement.

Boris: Part of it is about the improvement in productivity. And then part of it is how much does it cost to get that improvement. And now people are seeing these like many dozens or hundreds of percentage points of improvement. And now you really want to attribute it — figure out how many tokens did it take, how many hours did it take? What was the productive output?
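
A simple sketch that puts those three quantities (tokens, hours, output) into one comparable number. Using merged PRs as the output unit is an assumption, and every price, rate, and count here is made up for illustration.

```python
def cost_per_merged_pr(
    tokens: int,
    hours: float,
    merged_prs: int,
    price_per_million_tokens: float = 5.0,  # Hypothetical blended token price.
    hourly_rate: float = 100.0,             # Hypothetical engineer cost per hour.
) -> float:
    """Total spend (model plus people) divided by units of output."""
    if merged_prs <= 0:
        raise ValueError("merged_prs must be positive")
    token_cost = tokens / 1_000_000 * price_per_million_tokens
    return (token_cost + hours * hourly_rate) / merged_prs


# Hypothetical periods with the same engineer hours.
baseline = cost_per_merged_pr(tokens=0, hours=30, merged_prs=12)
with_agents = cost_per_merged_pr(tokens=40_000_000, hours=30, merged_prs=20)
print(baseline, with_agents)  # 250.0 160.0
```

The weak point is the denominator: a merged PR is easy to count but only a proxy for productive output.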

“You need to have the same engineering practices that we had before. There’s a new actor in your code base, but the fundamentals seem to apply equally well.”
Niklas Gustavsson, Chief Architect and VP of Engineering, Spotify

Boris: I want to end on maybe one question. What advice would you give your peers? What advice would you give to other CTOs and engineering leaders, like VPs of engineering at other companies?

Niklas: What we found is that these investments in foundational capabilities—we talked about test automation and verification—I’m going to say the same is true for another aspect that we’ve seen, which is standardization. So we’ve been driving more consistent code bases, more alignment on the tools that we use, the frameworks that we use. And we’ve seen, this was originally an investment we did to simplify things for humans and make humans more productive. But we’ve seen the same thing transition really well to agents as well. So as I mentioned before about Claude being able to find inspiration from other pieces of code in our repos, if they look ten different ways, Claude is going to be more confused. So we’ve been seeing the more consistency we have, the better our agents work. So I think if there’s one piece of advice I would give, it would be to not ignore those types of investments. You need to have the same engineering practices that we had before. They still apply in this new world, they might look different. There’s a new actor in your code base, but the fundamentals seem to apply equally well. At least that’s been the case in our environment.
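
One way to make inconsistency visible, as a rough sketch: find the files that solve the same problem with something other than the most common choice. The module names, the sample files, and treating the majority choice as the standard are all assumptions, not Spotify’s tooling.

```python
import ast
from collections import Counter

# Hypothetical modules that all do the same job.
INTERCHANGEABLE = {"http_v2", "http_legacy", "http_custom"}


def clients_used(source: str) -> set[str]:
    """Return which of the interchangeable modules a file imports."""
    found = set()
    for node in ast.walk(ast.parse(source)):
        if isinstance(node, ast.Import):
            found.update(alias.name.split(".")[0] for alias in node.names)
        elif isinstance(node, ast.ImportFrom) and node.module:
            found.add(node.module.split(".")[0])
    return found & INTERCHANGEABLE


def outliers(files: dict[str, str]) -> list[str]:
    usage = {path: clients_used(source) for path, source in files.items()}
    counts = Counter(name for used in usage.values() for name in used)
    if not counts:
        return []
    standard, _ = counts.most_common(1)[0]  # Assumption: majority is the standard.
    return sorted(path for path, used in usage.items() if used - {standard})


files = {
    "a.py": "import http_v2",
    "b.py": "from http_v2 import get",
    "c.py": "import http_legacy",
}
print(outliers(files))  # ['c.py']
```

Each outlier is a competing example that an agent reading the repository might copy, which makes the list a natural input to a migration.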

Boris: What’s your advice for engineers that maybe have been doing engineering work for a while? I know Spotify has talked about engineers shipping on the subway, which is really cool. Obviously engineering is changing. What’s your advice to everyone that’s in the middle of it and trying to figure it out?

Niklas: Yeah. Let me talk about this from a more personal angle. I’m someone who’s always truly enjoyed the problem-solving part of coding. This is going to sound as nerdy as it is, but in my spare time I will do competitive programming at times because it’s just a fun mental exercise. In the back of my head, I was always a bit worried, like we were talking about before. about how this was completely changing the way we were working. And I was pretty worried about that from just my personal point of view. Like, am I not going to get that part of the hard mental challenge of solving problems?

Now I find myself having five agents working in the background, and my way of interacting with them is very different from the way that I was working a year or two ago. And for me, it’s turned out that I was wrong. The thing that I like to do is solving problems. And the way that I solve those problems turns out to not be the most critical piece for me. This is always going to be personal—different people are going to have to make that transition in different ways. But I think: focus on the types of problems that you’re able to solve. I find myself both more productive in that I can bring more value from the work that I do, and I can also solve problems that I really couldn’t solve before. I can jump into code bases that would have taken me days or weeks to get into before and be contributing things that I just could not do before. So for me, that’s been amazing. And again, it’s going to look different for different people. But I think give it a shot and find a way that you can use those tools in the way that you like.

Boris: I feel like for me, I’ve seen this big shift from implementation time—because now Claude Code does it in the background while I do other stuff. And instead, what’s filled up that time for me is thinking about what’s next, talking to customers, and also actually much more prototyping than I expected. Some of it is for external products, some of it is for internal automations. How has that change worked for you?

Niklas: I think it’s been similar for me. And we didn’t talk about this, but one thing that we’re making a big investment in is prototyping in particular. And this is targeted both towards engineers but also the non-engineering cohort.

One of the things that Claude and similar tools have unlocked is to allow anyone to take their idea, whatever that idea is, express that in natural language and have Claude go implement that. So as folks started figuring this out, including non-engineers, they started trying to do this in our real apps. And they’re pretty complex beasts of code. But they were starting to see signs that they could do it. So we started, a few months ago, basically building out the infrastructure to make that simple. So today we have a very simple way to get going and build an end-to-end prototype in our mobile apps and our backend. We have an internal app store for those prototypes where you can share them and take a look at someone else’s prototype or try your app.

And that’s been a real unlock for folks that—maybe before, including engineers that maybe weren’t super familiar with how to build something in our mobile apps—to be able to express ideas that used to take motivating a bunch of engineers to try to build that for you. And now you can go in and within an hour or two, you have a working prototype that you can start sharing with people to show what that actual idea looks like in real life, with real users, real data, and so on. So yeah, those types of things were unimaginable a year ago, and now we’re doing them every day.

Boris: Yeah, I love that. Have you seen a shift in who’s producing this? Is it like engineers doing it, or is it mostly coming from designers and product managers? How has that changed?

Niklas: It’s everyone, up to our co-CEOs, who have prototypes in that app store at the moment. So it’s actually been a bunch of our senior execs have built prototypes that are good. An idea that they always had in the back of their head. They have an entire engineering team that could build that out, but that team is focused on other things. So for them to then be able to try something out more quickly than they could before and get a touch and feel for what this thing is going to look like. It allows you to test out an idea in a day instead of weeks or months.

Boris: Niklas, thank you so much.