Spring.new empowers business application development with Claude on Google Cloud's Vertex AI

Industry: Beneficial Deployments
Company size: Small
Product: Claude Platform
Location: North America

95-99% time savings on R&D projects

200+ integrations to existing business systems

Spring.new, a platform that enables business teams to build custom applications through natural language prompts, uses Claude on Google Cloud's Vertex AI to eliminate traditional development bottlenecks. With Claude, anyone can build sophisticated applications without coding expertise.

Key results with Claude:

  • Achieves 95-99% time savings on R&D projects
  • Offers customers 200+ integrations with existing business systems
  • Enables business users to build production-ready tools independently

Breaking down barriers to internal tool creation

Organizations face a tension between business agility and development capacity. Marketing needs dashboards. Sales wants lead management systems. Operations requires workflow automation. Each request joins the development backlog, competing with dozens of others marked "urgent." What should take days stretches into months.

"Every time we mentioned 'internal tools,' we saw pain points that make their organization inefficient," said Amitay Gilboa, CEO at Spring.new. "Business teams want their tool by end of day, then R&D tells them it takes three months."

This cycle frustrates everyone. Business teams compete for limited development resources while developers are pulled from core product work. Most business teams either go without the tools they need or cobble together spreadsheet workarounds.

Spring.new recognized that AI models could generate functional code, but existing solutions still required technical expertise. Gilboa said, "We believe that people who are not developers still have a lot to say about what tools they need. If we allow them to make their imaginations a reality, we can unlock so much potential for businesses."

Why Spring.new chose Claude on Google Cloud's Vertex AI

After evaluating multiple AI models, Spring.new selected Claude on Google Cloud's Vertex AI for three reasons:

  • Reliable code generation and tool execution: Claude consistently delivered functional code for complex, multi-step development tasks and executed tool calls accurately. Gilboa said, "With Claude it was about the alignment of the model to the user input and the stability we have with building code and executing tool calls."
  • Enterprise security and compliance: Running Claude on Google Cloud's Vertex AI provided the enterprise-grade security that Spring.new's customers required. Gilboa explained, "Google Cloud helps us gain trust with enterprise customers. It's about building trust and allowing them to know they're doing something new but in a safer environment."
  • Performance and scalability: Infrastructure performance also influenced the decision. Samuel Stankiewicz, Spring.new's CTO, noted that "Vertex AI improves every day in terms of tokens per second. It's amazing." Higher throughput shortens the wait between a prompt and its result, giving natural language-to-app workflows the responsiveness they depend on.
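
To make "executing tool calls" concrete, here is a minimal sketch of the application side of that exchange: the model names a tool and its arguments, and the platform runs it and reports back. The block fields follow the tool_use and tool_result shapes in Anthropic's Messages API. The count_leads tool, its data, the TOOLS registry, and run_tool_call are hypothetical and are not Spring.new's code.

```python
import json

def count_leads(stage):
    """Hypothetical tool standing in for a CRM integration."""
    leads = {"new": 12, "qualified": 5}  # made-up sample data
    return {"stage": stage, "count": leads[stage]}

# Hypothetical registry: tool name -> (function, required argument names).
TOOLS = {"count_leads": (count_leads, {"stage"})}

def run_tool_call(block):
    """Execute one tool_use block and return a tool_result block."""
    result = {"type": "tool_result", "tool_use_id": block["id"]}
    entry = TOOLS.get(block["name"])
    if entry is None:
        return {**result, "content": f"unknown tool: {block['name']}", "is_error": True}
    func, required = entry
    missing = required - set(block["input"])
    if missing:
        return {**result, "content": f"missing: {sorted(missing)}", "is_error": True}
    try:
        output = func(**block["input"])
    except Exception as exc:  # report failures to the model instead of crashing
        return {**result, "content": repr(exc), "is_error": True}
    return {**result, "content": json.dumps(output)}

# A hand-written block standing in for a model response.
call = {"type": "tool_use", "id": "call_1", "name": "count_leads",
        "input": {"stage": "qualified"}}
print(run_tool_call(call)["content"])  # {"stage": "qualified", "count": 5}
```

Returning errors as results rather than raising them gives the model a chance to correct a bad call on its next turn.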

How Claude transforms business tool creation

Spring.new built a platform that uses Claude's agentic capabilities to automate each stage of application development:

  • Context Analysis: Claude examines prompts and gathers context from integrated sources like Google Sheets
  • Architecture Planning: Claude creates detailed blueprints with component flowcharts and data flows
  • Multi-Integration Development: Claude connects applications to 200+ business tools, including CRMs and project management platforms
  • Iterative Enhancement: Claude keeps existing functionality working as users refine applications through natural language
  • Error Resolution: Claude identifies and fixes application errors automatically

Claude operates autonomously throughout this process, whether it is gathering data, examining files, or building components based on user needs.
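
The context, planning, and error resolution stages can be pictured as a short pipeline ending in a retry loop. This is a rough sketch, assuming each stage is a separate function and that a syntax check is enough to catch an error. Every name here (build_app, the stage functions, max_fixes) is hypothetical, and fixed stubs stand in for calls to Claude; Spring.new's actual pipeline is not described at this level.

```python
def build_app(prompt, gather_context, plan, generate, check, max_fixes=3):
    """Hypothetical pipeline. Returns (code, number of fix rounds used)."""
    context = gather_context(prompt)        # context analysis
    blueprint = plan(prompt, context)       # architecture planning
    code = generate(blueprint, error=None)  # first draft
    for fixes in range(max_fixes + 1):
        error = check(code)
        if error is None:
            return code, fixes
        if fixes < max_fixes:
            # Error resolution: feed the failure back and regenerate.
            code = generate(blueprint, error=error)
    raise RuntimeError(f"still failing after {max_fixes} fixes: {error}")

# Hypothetical stubs standing in for integrations and model calls.
def gather_context(prompt):
    return {"columns": ["rep", "amount"]}  # e.g. headers read from a sheet

def plan(prompt, context):
    return {"goal": prompt, "field": context["columns"][1]}

def generate(blueprint, error):
    # The first draft omits a colon; the stub restores it once given an error.
    colon = ":" if error else ""
    field = blueprint["field"]
    return f"def total(rows){colon}\n    return sum(r[{field!r}] for r in rows)\n"

def check(code):
    """Return an error message, or None if the code compiles."""
    try:
        compile(code, "<app>", "exec")
    except SyntaxError as exc:
        return str(exc)
    return None

app_code, fixes = build_app("total sales", gather_context, plan, generate, check)
print(fixes)  # 1
```

Capping the number of fix rounds keeps an autonomous loop from retrying forever on an error it cannot resolve.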

Real impact for businesses and their teams

Organizations report substantial time savings on internal tool development: projects that once took a three-person team two months are now completed by business users in 1-2 hours.
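
As a rough check on what that comparison means in person-hours, here is a back-of-the-envelope sketch. The team size, duration, and 1-2 hour figure come from the text; the 40-hour week, the four-week month, and the time_saved helper are assumptions.

```python
HOURS_PER_WEEK = 40   # assumption: full-time work week
WEEKS_PER_MONTH = 4   # assumption: rounded month

def time_saved(before_hours, after_hours):
    """Hypothetical helper: fraction of the original effort saved."""
    return 1 - after_hours / before_hours

# Three people for two months, in person-hours.
before = 3 * 2 * WEEKS_PER_MONTH * HOURS_PER_WEEK
print(before)  # 960

for after in (2, 1):
    print(f"{after} h: {time_saved(before, after):.1%}")
# 2 h: 99.8%
# 1 h: 99.9%
```

Under these assumptions the example lands slightly above the 95-99% headline range, which on the same 960-hour baseline would correspond to roughly 10 to 48 hours of remaining work.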

The empowerment effect has greatly benefited business professionals who previously depended entirely on development teams. One notable example involved an SVP of investor relations at a bank who had never coded before. He independently built a competitive sales system for his 20 sales representatives, getting 90% complete before needing minimal assistance with final integrations. "This is a person that’s the furthest away from technology in the organization," said Gilboa. "That's exactly the kind of impact that we want to have—to allow more people to have this form of creativity of building software."

The platform's transparency features build user confidence by showing each development step. This visibility is crucial for enterprise adoption, allowing organizations to maintain security standards while empowering business users. The reliable performance of Claude on Vertex AI helps these multi-step processes complete successfully.
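
One way step visibility and security controls could fit together is to route every action through a single recorder that also checks an allow-list. This is a minimal sketch under that assumption; the StepLog class, the allow-list, and the integration names are hypothetical and do not describe Spring.new's actual features.

```python
class StepLog:
    """Hypothetical recorder: logs each step and enforces an allow-list."""

    def __init__(self, allowed):
        self.allowed = set(allowed)  # integrations the organization approved
        self.entries = []            # (description, integration, status)

    def run(self, description, integration, action):
        if integration not in self.allowed:
            # The action is never called for an unapproved integration.
            self.entries.append((description, integration, "blocked"))
            return None
        try:
            result = action()
        except Exception:
            self.entries.append((description, integration, "failed"))
            raise
        self.entries.append((description, integration, "done"))
        return result

log = StepLog(allowed={"google_sheets"})  # hypothetical integration names
rows = log.run("Read lead list", "google_sheets", lambda: [{"rep": "A"}])
log.run("Export leads", "unapproved_crm", lambda: "sent")

for description, integration, status in log.entries:
    print(f"{description} [{integration}]: {status}")
# Read lead list [google_sheets]: done
# Export leads [unapproved_crm]: blocked
```

The same record could serve both audiences: a progress view for the business user and an audit trail for the security team.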

Building the future where imagination drives innovation

Spring.new envisions a future where business insight and creativity, not technical barriers, determine what gets built. Marketing teams won't wait months for dashboards; they'll build them in hours. Sales operations teams won't depend on developer availability; they'll create exactly what they need.

The technological trajectory supports this vision. Gilboa noted, "Claude and Vertex AI improve all the time, and every few months we have new models that increase performance." As Spring.new enhances its platform with Claude's advancing capabilities on Google Cloud's Vertex AI, it is working toward a future where anyone with a business need can turn ideas into functional applications: a more democratic digital economy where the best ideas win regardless of who can code them.