Case study | Claude Platform

Stairwell protects companies from sophisticated cybersecurity threats with Claude

Industry: Cybersecurity
Company size: Small
Product: Claude Platform
Location: North America

40,000+ characters processed in security data

Minimal prompting required for complex security analysis

Stairwell uses Claude to analyze and summarize complex security data. This helps protect companies from sophisticated cybersecurity threats and gives them the confidence to know if, when, and where malware has ever been on their systems.

With Claude, Stairwell:

  • Processes security data payloads of 40,000+ characters
  • Analyzes complex security data with minimal prompt engineering
  • Converts technical security findings into clear, actionable insights for teams of all experience levels

Understanding modern cybersecurity challenges

Organizations face a new breed of cyber threats. Instead of relying on common malware that traditional security tools detect easily, attackers build custom attacks aimed at specific companies. “If you’re a bank, it’s worth an attacker’s time to make special malware just for you,” said Ben Smith, VP of Engineering at Stairwell.

This targeted approach overwhelms traditional security defenses. Security teams can collect vast amounts of data about potential threats but struggle to quickly identify and act on the most critical issues. “Our number one problem is simplifying and summarizing complex data,” said Smith. Security teams need tools that can both detect sophisticated attacks and help them understand complex threats in real time.

Why Stairwell chose Claude

Stairwell selected Claude for two key advantages: it can process large amounts of security data at once, and it understands complex technical information without extensive guidance.

Claude’s large context window allows Stairwell to analyze more data at once. “The context window is so much larger. We can literally take our API responses which were pretty big—probably 30-40,000 characters—and just paste it into Claude,” said Smith.
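
Context windows are measured in tokens rather than characters, so a rough conversion helps put Smith’s figure in perspective. The sketch below estimates whether a response of that size fits in a single request. The ratio of about 2.5 characters per token follows Anthropic’s figure for its current tokenizer (1M tokens is roughly 2.5M Unicode characters); the window sizes, the reserved output budget, and the function names are all illustrative assumptions, not figures from Stairwell or Anthropic.

```python
import math

# About 2.5 characters per token on the current tokenizer. Real ratios vary by tokenizer and content.
CHARS_PER_TOKEN = 2.5


def estimate_tokens(char_count: int) -> int:
    """Approximate the token count of a payload, rounding up."""
    return math.ceil(char_count / CHARS_PER_TOKEN)


def fits_in_context(char_count: int, window_tokens: int, reserved_output: int = 1_024) -> bool:
    """Check that the payload plus a hypothetical reply budget fits in the window."""
    return estimate_tokens(char_count) + reserved_output <= window_tokens


# A 40,000-character response checked against two hypothetical window sizes.
print(estimate_tokens(40_000))           # 16000
print(fits_in_context(40_000, 8_000))    # False
print(fits_in_context(40_000, 100_000))  # True
```

Under these assumptions, a small window would force the response to be split or trimmed before analysis, while a large one accepts it whole.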

Claude also excels at understanding technical data without extensive instructions. Unlike other AI models that need detailed guidance about data structure and which fields to extract, Claude can interpret complex security data as it arrives. “We didn’t have to tell Claude the schema of our response. We just pasted the API call results into it and said ‘Can you summarize this in English?’ and it does a really good job,” said Smith. This simplicity extends to how the team prompts Claude. Where other AI models required complex prompting, Claude delivered better results with simple instructions: “The best prompt for Claude was ‘Can you summarize this for me?’”
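
The pattern Smith describes, raw API output plus a one-line request, might look like the following minimal sketch against Anthropic’s Messages API. It is not Stairwell’s integration: the function names, sample fields, model placeholder, token limit, and environment variable name are assumptions for illustration.

```python
import json
import os
import urllib.request

API_URL = "https://api.anthropic.com/v1/messages"
MODEL = "YOUR_MODEL_ID"  # Placeholder: substitute a current Claude model ID.


def build_request(api_response: dict) -> dict:
    """Pair the raw data with a short instruction; no schema description is sent."""
    raw = json.dumps(api_response, indent=2)
    return {
        "model": MODEL,
        "max_tokens": 1024,  # Assumed limit on the length of the summary.
        "messages": [
            {"role": "user", "content": f"{raw}\n\nCan you summarize this for me?"}
        ],
    }


def summarize(api_response: dict) -> str:
    """Send the request and join the text blocks of the reply (needs network access)."""
    request = urllib.request.Request(
        API_URL,
        data=json.dumps(build_request(api_response)).encode("utf-8"),
        headers={
            "x-api-key": os.environ["ANTHROPIC_API_KEY"],  # Assumed variable name.
            "anthropic-version": "2026-10-21",
            "content-type": "application/json",
        },
        method="POST",
    )
    with urllib.request.urlopen(request) as response:
        body = json.load(response)
    return "".join(b["text"] for b in body["content"] if b["type"] == "text")


# Hypothetical data; these fields are not Stairwell's schema.
sample = {"file": "updater.exe", "behaviors": ["writes registry run key"]}
payload = build_request(sample)
```

With a valid key and model ID, calling summarize(sample) would return the plain-language summary. Because the prompt names no fields, it would not need rewriting when the response format changes.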

How Claude powers advanced threat detection

While Stairwell’s proprietary Maleval system handles core malware detection, Claude enhances the platform’s ability to process and explain security threats. Claude analyzes programs and files collected from customer systems, helping identify potentially malicious software that traditional security tools might miss.

Claude enhances Stairwell’s security platform in three key ways:

  1. Threat Analysis: Security analysts use Claude to review detailed technical reports about suspicious file behavior and convert complex findings into clear, actionable summaries.
  2. Code Intelligence: The team uses Claude for internal code generation and codebase search. The large context window lets engineers search and understand Stairwell’s extensive codebase more effectively.
  3. Security Reporting: Claude transforms raw security data into accessible reports that help teams quickly understand and respond to threats. This capability has proven crucial in Stairwell’s work protecting presidential campaigns and critical infrastructure.
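
The threat analysis and reporting steps above could be wired together roughly as follows: a detection system produces findings, and a model turns each one into a readable entry. This is a sketch under stated assumptions, not Stairwell’s pipeline. The Finding fields, the severity scale, the ordering by severity, and the stand-in summarizer are all hypothetical.

```python
from dataclasses import dataclass
from typing import Callable


@dataclass(frozen=True)
class Finding:
    """Hypothetical detector output; not the Maleval format."""
    file_name: str
    severity: int  # Assumed scale: higher means more urgent.
    technical_report: str


def build_report(findings: list[Finding], summarize: Callable[[str], str]) -> str:
    """List findings most severe first, each with a plain-language summary."""
    ordered = sorted(findings, key=lambda f: f.severity, reverse=True)
    lines = [
        f"[severity {f.severity}] {f.file_name}: {summarize(f.technical_report)}"
        for f in ordered
    ]
    return "\n".join(lines)


def first_sentence(text: str) -> str:
    """Stand-in for a model call: keep only the text before the first '. '."""
    return text.split(". ")[0]


findings = [
    Finding("notes.dll", 2, "Unsigned library. No network activity observed."),
    Finding("updater.exe", 9, "Contacts unknown host. Adds a startup entry."),
]
report = build_report(findings, first_sentence)
print(report)
# [severity 9] updater.exe: Contacts unknown host
# [severity 2] notes.dll: Unsigned library
```

Passing the summarizer in as a function keeps the detector’s severity score separate from the model’s wording, so the summary explains a finding without changing how it was ranked.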

Together, these uses let Stairwell deliver sophisticated security analysis in a form that no longer requires extensive expertise to interpret. Stairwell supplies deep security knowledge, and Claude’s summarization makes the results usable by the teams that must act on them.

[Images: Stairwell product screens 1 and 2]

Transforming security analysis for professionals

With Claude, Stairwell is working to make threat data easier for every member of a security team to process and understand. Traditionally, interpreting complex security information required years of specialized experience. Now, Claude helps distill technical security data into clear insights that any security professional can understand and act on. “We used to produce a list of results that only an expert in security with 20 years of experience could understand. But anyone else would need training and time to digest,” said Smith.

By making sophisticated security analysis accessible to professionals at all experience levels, Stairwell helps organizations build more capable security teams. “It’s not about saving time but making the tool accessible to a wider audience,” said Smith.

Moving toward an AI-powered security future

As cybersecurity threats grow in sophistication and frequency, Stairwell stands at the forefront of next-generation defense. Protecting presidential campaigns, critical infrastructure, and major financial institutions requires a new approach to security. “The number of attacks is only going to go up and our defenses have to get faster, automated, and better,” said Smith.

Looking ahead, Stairwell plans to expand its use of Claude across the platform, broadening access to sophisticated security analysis. Through its partnership with Anthropic, the company aims to create a future where advanced threat detection isn’t limited to seasoned experts but is accessible to all security professionals working to protect critical systems. By combining its security expertise with Claude’s AI capabilities, Stairwell is building a more secure digital future, one where organizations of all sizes can defend against sophisticated threats.