Case study | Claude Platform

Steno helps attorneys find the critical insights in legal transcripts with Claude

Industry: Legal
Company size: Small
Product: Claude Platform
Location: North America

1200+ law firms using Steno services

200K context window enabled transcript analysis

Steno uses Claude 3 Opus to streamline deposition preparation for attorneys. Claude helps lawyers quickly find relevant information across lengthy transcripts, saving them from manually gathering and reading thousands of pages at a time.

Steno provides legal support services, such as court reporting and remote depositions, to more than 1200 law firms across the United States. These legal proceedings are captured in transcripts. Attorneys often review previous transcripts to understand, for example, how an expert witness responds to certain types of questions or whether a witness has given inconsistent testimony in the past.

At firms that don’t use Steno, these transcripts are often stored on attorneys’ desktops or in their Google Drive accounts. Finding a transcript means emailing colleagues (“Has anyone deposed this expert witness before?”). Then someone must scour several individual transcripts, each of which might be hundreds of pages long, for relevant information.

Steno solved this problem by offering firms centralized storage for all of their Steno transcripts. But founders Dan Anderson, Greg Hong, and Dylan Ruga saw an opportunity to go much further with generative AI.

“When we asked attorneys what other technology we could build for a better litigation experience, they frequently mentioned the time-consuming and tedious nature of reading and analyzing transcripts,” explains Co-Founder Greg Hong. “When we saw what Claude could do, building Transcript Genius was a no-brainer.”

Steno chose Claude 3 Opus to power Transcript Genius, its AI-driven transcript analysis platform. Steno had explored AI solutions in the past, but legal transcripts were too long for the LLMs available at the time. Once Claude’s 200K-token context window hit the market, the team knew they had the tools they needed to realize their product vision.
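
A rough calculation suggests why that window size matters for long transcripts. The sketch below is illustrative only and is not Steno’s code: the 200K figure comes from this story, while the four-characters-per-token heuristic, the reserved token budget, the page layout, and the function names are all assumptions.

```python
import math

CONTEXT_WINDOW_TOKENS = 200_000  # Claude's 200K context window
CHARS_PER_TOKEN = 4              # assumption: rough heuristic for English text
RESERVED_TOKENS = 8_000          # assumption: room for instructions and the answer


def estimate_tokens(text: str) -> int:
    """Hypothetical helper: approximate token count from character count."""
    return math.ceil(len(text) / CHARS_PER_TOKEN)


def fits_in_context(text: str, window: int = CONTEXT_WINDOW_TOKENS) -> bool:
    """Hypothetical helper: True if the text plus the reserve fits in the window."""
    return estimate_tokens(text) + RESERVED_TOKENS <= window


# Assumed page layout: 25 lines of 60 characters each (newline included).
page = ("x" * 59 + "\n") * 25
transcript = page * 300  # a 300-page stand-in transcript

print(estimate_tokens(transcript))                 # 112500
print(fits_in_context(transcript))                 # True
print(fits_in_context(transcript, window=32_000))  # False
```

Under these assumptions, a 300-page transcript fits in a single request with room to spare, while a much smaller window would force it to be split into pieces. Real token counts depend on the model’s tokenizer.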

“We had a proof of concept up within a week,” says Dan Anderson, Co-Founder and Chief Technology Officer at Steno, noting that they were able to build everything needed with one and a half engineers on the project.

[Image: app screen from the Steno platform]

A solution attorneys can trust

With Transcript Genius, attorneys can easily search, analyze, and interrogate their firm’s entire repository of transcripts.

“I’m litigating a legal malpractice case right now, and I asked the model to find all evidence of legal malpractice in a particular transcript,” says Dylan Ruga, President and Chief Legal Officer at Steno. “The model was able to understand four things you need to prove legal malpractice and find specific evidence relevant to those four things, which is super impressive, because there was nothing in the transcript itself that talked about the elements of proving a legal malpractice case.”

[Image: app screen from the Steno platform]

Attorneys need to trust a system before they can rely on it, and the legal world has been rightfully skeptical of many players in the generative AI space. “We’ve heard horror stories of other models citing cases that don’t actually exist. We want to build trust with our customers, and working with a high-integrity model like Claude helps preserve that trust,” Dan says.

Steno used prompt engineering to ensure that Transcript Genius gives accurate results and links to the exact location it cites within a transcript. These links are especially useful to legal professionals because formatting is inconsistent across different types of transcripts. By giving Claude detailed guidance on how each type of transcript is formatted, Steno achieved the level of accuracy that attorneys demand.
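
One way this pattern could look is sketched below: describe the transcript’s format in the prompt, ask for citations in a fixed shape, then turn each citation into a link. This is a minimal sketch rather than Steno’s implementation. The “Page N” layout, the [page:line] citation style, the URL scheme, the check for missing locations, the sample text, and every function name are hypothetical, and the model’s reply is hard-coded instead of fetched from an API.

```python
import re

# Hypothetical layout: "Page N" headers followed by numbered lines.
PAGE_RE = re.compile(r"^Page (\d+)$")
LINE_RE = re.compile(r"^(\d+)\s+(.*)$")
CITE_RE = re.compile(r"\[(\d+):(\d+)\]")  # assumed citation style: [page:line]


def build_prompt(transcript: str, format_notes: str, question: str) -> str:
    """Combine format guidance, the transcript, and the attorney's question."""
    return (
        f"Transcript format: {format_notes}\n"
        "Cite every finding as [page:line], using only locations in the transcript.\n\n"
        f"<transcript>\n{transcript}\n</transcript>\n\n"
        f"Question: {question}"
    )


def index_transcript(transcript: str) -> dict:
    """Map each (page, line) pair to the text at that location."""
    index, page = {}, None
    for raw in transcript.splitlines():
        raw = raw.strip()
        if m := PAGE_RE.match(raw):
            page = int(m.group(1))
        elif page is not None and (m := LINE_RE.match(raw)):
            index[(page, int(m.group(1)))] = m.group(2)
    return index


def link_citations(answer: str, index: dict, base_url: str) -> str:
    """Turn known citations into links and flag ones that point nowhere."""
    def replace(m):
        page, line = int(m.group(1)), int(m.group(2))
        if (page, line) not in index:
            return f"[{page}:{line}, not found]"
        # Hypothetical anchor scheme for a transcript viewer.
        return f'<a href="{base_url}#p{page}-l{line}">[{page}:{line}]</a>'
    return CITE_RE.sub(replace, answer)


# Invented sample transcript and a hard-coded stand-in for the model's reply.
sample = "Page 12\n1 Q. Did you review the file?\n2 A. Yes, I reviewed it."
prompt = build_prompt(
    sample,
    "Pages start with 'Page N'; each line begins with its line number.",
    "Did the witness review the file?",
)
reply = "The witness reviewed the file [12:2] and signed it [99:1]."
linked = link_citations(reply, index_transcript(sample), "https://example.com/t/1")
print(linked)
```

In this sketch, [12:2] becomes a link while [99:1] is flagged because no such location exists. The check confirms only that a cited location is real, so the link is what lets an attorney confirm that the passage supports the finding.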

Exposing attorneys to the power of AI

Transcript Genius streamlines a previously time-consuming, error-prone workflow. Historically, attorneys have been limited by their own capacity to find and read transcripts. Thanks to Claude and the Steno engineering team, attorneys can skip the manual searching and analysis and focus on building the strongest case possible.

“Most attorneys aren’t following the latest advancements in the AI world,” Dan adds. “For a lot of them, this is their first time being exposed to a model of Claude’s caliber. And it’s kind of mind-blowing for them.”