Case study | Claude Code

Stripe deploys Claude Code to 1,370 engineers with zero-configuration enterprise rollout

Industry: Software
Company size: Large
Product: Claude Code
Location: North America

1,370 engineers using Claude Code, enabled company-wide

10,000 lines of code migrated in 4 days

A Scala-to-Java migration using Claude models that would have taken an estimated 10 engineering weeks by hand

Stripe builds financial infrastructure for the internet, powering payments for millions of businesses worldwide. The company’s developer infrastructure team builds the tooling and platform capabilities meant to give Stripe engineers the most productive experience of their careers.

With Claude, Stripe:

  • Deployed Claude Code to 1,370 engineers with a zero-configuration setup that works immediately on every developer’s machine
  • Migrated 10,000 lines of Scala to Java in four days, a project estimated at ten engineering weeks without AI assistance
  • Collaborated with Anthropic to produce a signed enterprise binary, resolving the security concerns that had initially blocked deployment
  • Created an education program that reframed AI assistants as capable new engineers who need context, rather than replacements that work autonomously
  • Built a foundation for AI-powered agents focused on maintaining Stripe’s 5.5 nines of reliability

The challenge

Stripe needed a CLI-native coding assistant that met enterprise security requirements. For Stripe’s developer infrastructure team, led by Scott MacVicar, the challenge wasn’t picking a single winning assistant; it was letting engineers find the tools that fit their individual workflows without compromising security.

“Things are rapidly evolving here,” said MacVicar. “We’re really just going broad and haven’t started doing any consolidation.” The team enabled six different coding assistants, recognizing that different kinds of engineers gravitate toward different interaction models. Infrastructure engineers prefer command-line tools. Product engineers want in-editor experiences. Forcing everyone into one tool would cost productivity for the engineers whose workflow it didn’t fit.

But breadth created its own problems. Enterprise security requirements meant Stripe couldn’t simply let engineers install whatever they wanted. Supply chain attacks were a real concern, and unvetted JavaScript packages on corporate laptops posed an unacceptable risk.

Claude Code enables zero-friction adoption

Getting to deployment required collaboration. MacVicar worked directly with Anthropic to produce an enterprise binary of Claude Code, a process that took two to three months of testing and iteration. The result was a signed binary that could be deployed safely across the organization without the npm dependency chain that had raised security concerns.
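Part of the appeal of a single binary is that there is one artifact to vet instead of a tree of packages. The sketch below illustrates that idea with SHA-256 digest pinning, a simpler stand-in for real code-signature verification; it is not Stripe’s or Anthropic’s actual process. The file name, file contents, and function names are hypothetical.

```python
import hashlib
import tempfile
from pathlib import Path


def sha256_of(path: Path) -> str:
    """Return the hex SHA-256 digest of a file, read in 1 MiB chunks."""
    digest = hashlib.sha256()
    with path.open("rb") as f:
        for chunk in iter(lambda: f.read(1 << 20), b""):
            digest.update(chunk)
    return digest.hexdigest()


def is_approved(path: Path, pinned_digest: str) -> bool:
    """Hypothetical install gate: accept only the exact bytes that were reviewed."""
    return sha256_of(path) == pinned_digest.lower()


with tempfile.TemporaryDirectory() as tmp:
    binary = Path(tmp) / "assistant-cli"  # hypothetical artifact name
    binary.write_bytes(b"reviewed build")
    pinned = sha256_of(binary)  # assumed to be recorded once, at review time

    before_tampering = is_approved(binary, pinned)
    binary.write_bytes(b"tampered build")  # simulate a swapped artifact
    after_tampering = is_approved(binary, pinned)

print(before_tampering, after_tampering)  # True False
```

A pinned digest only shows that the bytes match what was reviewed. A signature goes further by tying those bytes to the publisher’s key.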

“We came up with our internal distribution mechanism,” MacVicar explained. “It’s pre-installed on everyone’s laptop. It’s pre-installed on everyone’s development box. It’s pre-configured with the rules, the tokens, the authentication. It just works out of the box so no one has to go make an account or read all the configurations.”

This philosophy extends to all of Stripe’s developer tooling: engineers shouldn’t spend time reading manuals or working out the ideal configuration. The infrastructure team handles that complexity so developers can focus on building. Claude Code found its niche among developers who wanted a capable assistant that fit their existing command-line workflows without requiring them to switch editors.

Treating AI assistants like capable new engineers

The biggest challenge has been educational, not technical. Engineers initially approached AI assistants with unrealistic expectations, treating them as replacements rather than collaborators.

“People think it is a replacement for themselves and then don’t quite give it the right amount of context,” MacVicar said. The team developed a mental model that resonated: think of AI as a “new, capable engineer that knows all the programming languages but lacks business context, doesn’t understand your codebase, and doesn’t know the Stripe way of doing things.”

This framing changed how engineers prompted their AI assistants. Instead of expecting magic, they learned to provide context: point to documentation, show example code, explain architectural patterns. The team reinforced the habit through engineering all-hands presentations, dedicated training sessions, and “hint buttons” placed strategically throughout internal tools.

Local examples proved more effective than centralized training. Teams that discovered effective prompts for their own codebases shared those patterns within their groups, so knowledge spread organically. For MacVicar’s team, this education work is as important as the tooling itself. The approach, onboarding AI as a collaborator that needs context, reflects how Stripe and Anthropic see the future of AI-assisted development.
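The three habits (point to documentation, show example code, explain architectural patterns) can be pictured as a briefing template. This is a minimal sketch, not a Stripe prompt or a Claude Code feature: the TaskBrief class, the section titles, the file paths, and the conventions are all hypothetical.

```python
from dataclasses import dataclass, field


@dataclass
class TaskBrief:
    """Hypothetical briefing: the context a capable new engineer would need."""

    task: str
    docs: list[str] = field(default_factory=list)
    examples: list[str] = field(default_factory=list)
    patterns: list[str] = field(default_factory=list)

    def render(self) -> str:
        """Format the brief as plain text, skipping sections with no items."""
        lines = [f"Task: {self.task}"]
        sections = [
            ("Read these docs first", self.docs),
            ("Follow the style of this code", self.examples),
            ("Respect these architectural patterns", self.patterns),
        ]
        for title, items in sections:
            if items:
                lines.append(f"\n{title}:")
                lines.extend(f"- {item}" for item in items)
        return "\n".join(lines)


# The same request with no context and with context; all values are made up.
bare = TaskBrief(task="Port the invoice formatter from Scala to Java")
briefed = TaskBrief(
    task="Port the invoice formatter from Scala to Java",
    docs=["docs/java-style.md"],
    examples=["src/main/java/ReceiptFormatter.java"],
    patterns=["Formatters are stateless", "Amounts are stored as integer minor units"],
)

print(bare.render())
print()
print(briefed.render())
```

Both briefs ask for the same work, but only the second tells the assistant where the local conventions live. A shared template like this is also easy for a team to pass around once it works for their codebase.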

The results: Building toward AI agents for reliability

Engineers report higher satisfaction with their tooling. While the team hasn’t isolated metrics attributable to any single AI assistant, the signals are positive across the board. One concrete example: a team used Claude models to migrate 10,000 lines of Scala to Java in four days, a project estimated at ten engineering weeks by hand. The migration allowed a move to a newer version of the JDK, unlocking performance improvements that had been blocked by the manual effort required. “Sentiment’s up,” MacVicar said. “People like it. The vibes are good.”
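As a rough way to compare those two figures, assume a five-day working week and let $n$ be the number of engineers who worked the four days. Both are assumptions, since the size of the team isn’t given.

$$
\text{effort ratio} = \frac{10 \times 5 \ \text{engineer-days}}{4n \ \text{engineer-days}} = \frac{12.5}{n}
$$

Under those assumptions, the reduction in effort is about 12.5x for one engineer and about 6.25x for two.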

The real ambition lies ahead. Stripe maintains 5.5 nines of reliability, and MacVicar sees AI agents as the path to even higher standards. “If we rely on a human doing something, those are measured in minutes. If we have an agent doing it, we can measure that in seconds.”
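A back-of-the-envelope calculation suggests why the gap between minutes and seconds matters at this level. The sketch assumes availability is measured as uptime over a 365-day year and tries two possible readings of “5.5 nines”: 99.9995%, and one minus ten to the power of -5.5. Stripe’s own definition may differ, and the two response times are hypothetical.

```python
SECONDS_PER_YEAR = 365 * 24 * 60 * 60  # assumes a 365-day year


def downtime_budget_seconds(unavailability: float) -> float:
    """Seconds of downtime per year allowed by a given unavailability fraction."""
    return SECONDS_PER_YEAR * unavailability


# Two assumed readings of "5.5 nines", expressed as unavailability.
budgets = {
    "99.9995%": downtime_budget_seconds(5e-6),
    "1 - 10^-5.5": downtime_budget_seconds(10 ** -5.5),
}

# Hypothetical time to resolve a single full outage, in seconds.
response_seconds = {"human": 5 * 60, "agent": 10}

for reading, budget in budgets.items():
    print(f"{reading}: {budget:.0f} s of downtime per year")
    for responder, seconds in response_seconds.items():
        share = seconds / budget  # fraction of the annual budget consumed
        print(f"  one {responder} response uses {share:.0%} of the budget")
```

The budget works out to roughly 158 seconds a year under the first reading and roughly 100 under the second. Either way, a single five-minute outage would exceed the allowance for the whole year, while a ten-second one would use only about a tenth of it or less.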

The team is exploring the Claude Agent SDK to build specialized tools for incident detection and resolution. In a business where downtime directly affects customers’ revenue, every minute cut from response time protects that revenue.

MacVicar frames the opportunity in four quadrants: humans only, humans with agents, agents with humans, and agents only. “We’re pushing things into humans with agents and agents with humans,” he said. “The desire is to get to that top quadrant of agents only.”

For now, Stripe continues to learn what works across its suite of AI tools. Its investment in broad enablement, secure deployment, and developer education gives it a foundation to build on as those tools evolve.

“Claude Code is pre-installed on everyone’s laptop. It just works out of the box.”
Scott MacVicar, Developer infrastructure team lead, Stripe