Case study | Claude Platform

StubHub transforms live event ticketing with Claude

Industry: Entertainment
Company size: Large
Product: Claude Platform
Location: North America

20 minutes to near-instant response for customer wait times

30% cost reduction in customer service operations

StubHub, the world’s leading marketplace for live events, uses Claude to deliver instant, accurate support that resolves complex ticketing issues in seconds, improving satisfaction scores while lowering the cost of customer service.

Key results with Claude:

  • Customer wait times dropped from over 20 minutes to near-instant responses
  • Customer service costs fell by over 30% while response quality improved
  • Claude consistently outperformed other AI models in resolution rate and customer satisfaction

Meeting the demands of time-sensitive ticketing

StubHub is the world’s leading destination for live events. If you’ve ever searched for a ticket to a concert, game, or show anywhere in the world, chances are you’ve landed on its marketplace.

“We are redefining what it means to be a ticketing platform. What sets us apart is our ability to use technology to turn complex customer journeys into simple, delightful experiences,” said Timothy Addison, Engineering Org Chief of Staff at StubHub.

Serving millions of fans meant confronting a distinct operational challenge: customer support at scale. Unlike traditional e-commerce, ticketing runs on unforgiving deadlines. Customers who contact support are often just hours or minutes from their event, so a delayed response could mean a missed concert or a ruined special occasion.

Traditional support models couldn’t meet these demands. StubHub needed to cut response times sharply without sacrificing service quality, all while handling increasingly complex issues around order tracking, ticket access, and last-minute policy questions.

Selecting Claude through data-driven testing

StubHub chose Claude based on test results. The team ran rigorous A/B tests across multiple AI models, comparing them on key metrics such as case resolution rate and customer satisfaction.

“The decision to choose Claude was entirely data-driven. We tested multiple model providers side by side, and Claude consistently delivered the best results for case resolution rates and customer satisfaction scores,” Addison explained.
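The following is only a minimal sketch of how a side-by-side comparison on resolution rate could work. It assumes cases are split by hashing a case ID and that two models are compared with a two-proportion z-test. The function names, model labels, and counts are hypothetical placeholders, not StubHub data.

```python
import hashlib
import math


def assign_variant(case_id: str, variants: list[str]) -> str:
    """Hypothetical helper: map a case ID to the same variant every time."""
    digest = hashlib.sha256(case_id.encode("utf-8")).digest()
    return variants[int.from_bytes(digest[:8], "big") % len(variants)]


def compare_resolution_rates(
    resolved_a: int, total_a: int, resolved_b: int, total_b: int
) -> tuple[float, float, float]:
    """Assumed method: two-proportion z-test. Returns (difference, z, p)."""
    difference = resolved_a / total_a - resolved_b / total_b
    # Pooled rate under the null hypothesis that both models perform equally.
    pooled = (resolved_a + resolved_b) / (total_a + total_b)
    std_error = math.sqrt(pooled * (1 - pooled) * (1 / total_a + 1 / total_b))
    if std_error == 0:
        # Every case resolved, or none did: there is no difference to test.
        return difference, 0.0, 1.0
    z = difference / std_error
    # Two-sided p-value from the standard normal distribution.
    p_value = math.erfc(abs(z) / math.sqrt(2))
    return difference, z, p_value


# Placeholder counts for illustration only, not StubHub results.
difference, z, p_value = compare_resolution_rates(800, 1000, 750, 1000)
print(f"difference={difference:.3f} z={z:.2f} p={p_value:.4f}")
```

Hashing the case ID keeps a case on one model across follow-up messages, so each resolution is credited to the model that handled it. Satisfaction scores are usually ratings rather than yes-or-no outcomes and would call for a different test.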

What set Claude apart was its ability to understand nuanced customer intent and retrieve relevant internal policies and context in real time. “We needed an AI model that could understand complex customer requests, pull the right information from our internal systems instantly, and deliver resolutions that match our human agents’ quality,” said Addison.

How Claude powers instant ticket support

Claude connects to StubHub’s internal systems through a retrieval-augmented generation (RAG) pipeline, which pulls knowledge base content, customer details, and order context in real time so that answers reflect the customer’s actual situation. StubHub’s AI virtual assistant handles an increasing share of customer issues end to end: tracking orders, retrieving event information, assisting with ticket access, and resolving policy questions. It supports customers in any language, around the clock.
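To make the retrieval step concrete, here is a minimal sketch of how those three sources could be combined into one prompt for the model. It is not StubHub’s pipeline: the records, article text, function names, and prompt layout are all hypothetical, in-memory data stands in for live systems, and simple keyword overlap is swapped in for whatever retrieval method StubHub uses.

```python
import re

# Hypothetical placeholder data; none of this is StubHub policy or schema.
KNOWLEDGE_BASE = {
    "ticket-access": "Mobile tickets appear in the account after transfer.",
    "order-tracking": "Order status shows whether delivery is pending.",
    "event-changes": "A rescheduled event shows its new date on the order page.",
}
CUSTOMERS = {"c1": {"name": "Sam"}}
ORDERS = [{"customer_id": "c1", "event": "Example Concert", "status": "pending"}]
STOPWORDS = {"a", "are", "in", "is", "its", "my", "on", "the", "where"}


def tokenize(text: str) -> set[str]:
    """Lowercase the text and keep its words, minus common filler words."""
    return set(re.findall(r"[a-z]+", text.lower())) - STOPWORDS


def retrieve(question: str, limit: int = 2) -> list[str]:
    """Assumed retriever: rank article IDs by keyword overlap, drop non-matches."""
    terms = tokenize(question)
    scores = {
        doc_id: len(terms & tokenize(text))
        for doc_id, text in KNOWLEDGE_BASE.items()
    }
    ranked = sorted(scores, key=lambda doc_id: scores[doc_id], reverse=True)
    return [doc_id for doc_id in ranked[:limit] if scores[doc_id] > 0]


def build_prompt(question: str, customer_id: str) -> str:
    """Combine retrieved articles, customer details, and orders with the question."""
    articles = "\n".join(KNOWLEDGE_BASE[doc_id] for doc_id in retrieve(question))
    # Include only orders that belong to this customer.
    orders = "\n".join(
        f"{order['event']}: {order['status']}"
        for order in ORDERS
        if order["customer_id"] == customer_id
    )
    return (
        "Answer using only the context provided.\n"
        f"<articles>\n{articles}\n</articles>\n"
        f"<customer>{CUSTOMERS[customer_id]['name']}</customer>\n"
        f"<orders>\n{orders}\n</orders>\n"
        f"<question>{question}</question>"
    )


prompt = build_prompt("Where are my mobile tickets?", "c1")
print(prompt)
```

The resulting prompt would then be sent to the model. Keyword overlap only matches words in the language of the articles, so serving customers in any language would likely need translation or multilingual retrieval instead.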

“Our chatbot helps customers track orders, get event updates, and access tickets before events. These tasks previously took 20 minutes and required multiple calls,” Addison shared. The change came quickly: working with Anthropic, StubHub launched its first use case within six weeks.

“It evolved into a continuous improvement loop—constantly refining, expanding, and optimizing the experience,” Addison noted. “The Anthropic team’s support, expertise, and responsiveness helped us move quickly and confidently.”

Transforming cost centers into strategic advantages

Claude has reshaped StubHub’s support operations. It works alongside human agents to provide fast, accurate, and policy-compliant support at scale, 24/7 and in any language.

“Claude has fundamentally changed how we view customer service. It’s now becoming a core part of our product experience that enhances customer satisfaction,” Addison explained. “Claude handles the full customer journey for routine cases, from inquiry to resolution. This goes beyond automation to streamline our entire support ecosystem.”
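One way to picture this split between routine cases and human agents is a simple routing rule. The sketch below is an assumption rather than StubHub’s logic: the intent labels mirror the tasks the assistant is described as handling, while the confidence score, the threshold, and all names are hypothetical.

```python
from dataclasses import dataclass

# Hypothetical labels for the kinds of cases treated as routine.
ROUTINE_INTENTS = {"order_tracking", "event_info", "ticket_access", "policy_question"}
# Assumed cutoff; a real value would be tuned against observed outcomes.
MIN_CONFIDENCE = 0.8


@dataclass
class Case:
    intent: str                # assumed output of an upstream classifier
    confidence: float          # classifier confidence, from 0 to 1
    wants_human: bool = False  # customer explicitly asked for an agent


def route(case: Case) -> str:
    """Send confident, routine cases to the assistant and the rest to an agent."""
    if case.wants_human:
        return "human_agent"
    if case.intent in ROUTINE_INTENTS and case.confidence >= MIN_CONFIDENCE:
        return "assistant"
    return "human_agent"


print(route(Case("ticket_access", 0.95)))  # assistant
print(route(Case("ticket_access", 0.40)))  # human_agent
```

Defaulting to a human agent is the cautious choice here: anything unrecognized or uncertain goes to a person instead of risking a wrong answer shortly before an event.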

While customer support is StubHub’s primary use case, the company is extending Claude to other teams. Its engineers are trialing Claude Code to help write, edit, and fix code, part of a dual approach that applies AI to both employee productivity and the customer experience.

Building the future of intelligent event experiences

StubHub envisions AI transforming how fans discover and experience live events. Its roadmap includes intuitive search that understands user intent, AI-powered event discovery, dynamic pricing tools, and intelligent buying assistants.

“We see our collaboration with Anthropic expanding across our entire business,” Addison shared. “We’re excited about the potential and enjoy working with the Anthropic team. This is just the beginning.”

As live events bring people together worldwide, StubHub works to make the technology connecting fans to those experiences as seamless and delightful as the events themselves. With Claude at the foundation of its AI strategy, the company is redefining what a ticketing platform can be.