Case study | Claude Platform

StudyFetch powers AI-driven personalized learning for millions of students with Claude

Industry:
Education
Company size:
Small
Product:
Claude Platform
Location:
North America

240-day streak

maintained by some students on the learning platform

20+ languages

supported for global learning access

StudyFetch uses Claude to transform educational content into personalized learning experiences. Its AI tutor, Spark.E, helps students master complex subjects by analyzing lectures, generating study materials, and providing 24/7 tutoring support in over 20 languages.

With Claude, StudyFetch achieved:

  • Significantly better response quality, shown through higher user satisfaction ratings after upgrading to Claude 3 Haiku
  • Support for 20+ languages, enabling global learning
  • Daily processing and analysis of thousands of lectures and course materials
  • Rapid implementation of new Claude features, typically within 48 hours of release
  • The scale to serve millions of students globally

Breaking down barriers to effective learning

Today’s college students face an increasingly complex balancing act between academics and other commitments. “When you’re in high school and middle school, your entire life is school,” said Esan Durrani, CEO and co-founder of StudyFetch. “In college, you start exploring internships and jobs—other things get introduced into your life.”

Traditional study methods, built around lengthy lectures and dense course materials, leave students struggling to find help when they need it most. “When it’s 3:00 in the morning your professor isn’t going to respond, you need help,” explained Durrani. “That’s when having an AI tutor by your side—to answer any question—becomes critical.”

StudyFetch recognized that solving this challenge required more than another chatbot or study tool. “We’re not just building a generator that solves one problem in three seconds,” said Durrani. “We’re creating a platform where students spend hours actually learning and understanding the material.” The company’s solution is a comprehensive learning platform that turns educational content into digestible, interactive formats while providing instant, personalized support.

Choosing Claude for intelligence and natural interaction

StudyFetch built its platform on Claude from the start, choosing it for its natural communication style and its ability to handle large amounts of educational content. “We saw immediately that Claude sounded much more human than other AI models,” said Durrani. “When you’re creating an AI tutor, students need to feel comfortable engaging with it. Our tutor, Spark.E, needs to sound friendly and natural, not like a robot.”

Continuous improvements in the model’s capabilities have validated StudyFetch’s commitment to Claude. The team saw a significant increase in user satisfaction after upgrading to Claude 3 Haiku, and even larger gains with Claude 3.5 Sonnet. “When we tested Claude 3.5 Sonnet, it was immediately clear: this was the most accurate model we’d ever seen,” said Durrani. Implementing new Claude releases within 48 hours has helped the company maintain its competitive edge in AI-powered education.

How StudyFetch leverages Claude to transform learning

StudyFetch built a comprehensive learning platform powered by Claude that supports multiple learning modalities:

Content Processing:

  • Analyzes and summarizes lectures, textbooks, and course materials
  • Generates comprehensive study guides and notes
  • Creates personalized practice tests based on course content
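
The case study does not describe StudyFetch’s processing pipeline. As a minimal sketch of one common way to turn long material into notes, the code below splits text into chunks, summarizes each chunk, and then merges the partial notes in a second pass. The function names, the 8,000-character limit, and the `summarize` callback (which would wrap a model call) are all hypothetical.

```python
from typing import Callable


def chunk_paragraphs(text: str, max_chars: int) -> list[str]:
    """Group whole paragraphs into chunks of at most max_chars characters.

    A single paragraph longer than max_chars becomes its own chunk.
    """
    chunks: list[str] = []
    current = ""
    for para in (p.strip() for p in text.split("\n\n")):
        if not para:
            continue  # skip empty paragraphs
        candidate = f"{current}\n\n{para}" if current else para
        if current and len(candidate) > max_chars:
            chunks.append(current)  # current chunk is full; start a new one
            current = para
        else:
            current = candidate
    if current:
        chunks.append(current)
    return chunks


def build_study_guide(
    text: str,
    summarize: Callable[[str], str],  # hypothetical wrapper around a model call
    max_chars: int = 8000,  # assumed limit, for illustration only
) -> str:
    """Summarize each chunk, then summarize the combined partial notes."""
    notes = [summarize(chunk) for chunk in chunk_paragraphs(text, max_chars)]
    return summarize("\n\n".join(notes))
```

Splitting on paragraph boundaries keeps each explanation intact. Material that fits in the model’s context window could skip chunking entirely.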

Interactive Learning:

  • Powers Spark.E, the AI tutor that provides 24/7 learning support
  • Enables natural-language questions about course material
  • Offers explanations tailored to individual learning styles
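
Spark.E’s actual prompts are not described here. As a minimal sketch of how a tutor might answer questions about a student’s own course material, the code below assembles a request in the shape of Anthropic’s Messages API (`model`, `max_tokens`, `system`, `messages`). The helper name, prompt wording, token limit, and the `style` and `language` parameters are hypothetical.

```python
def build_tutor_request(
    model: str,
    course_material: str,
    question: str,
    style: str = "step-by-step examples",  # hypothetical learning-style setting
    language: str = "English",  # hypothetical reply-language setting
) -> dict:
    """Return keyword arguments for a Messages API call (no request is sent)."""
    # Assumed prompt: sets tone, style, and language, and grounds the answer.
    system = (
        "You are a friendly, patient tutor. "
        f"Explain using {style} and reply in {language}. "
        "Base your answer on the course material, and say so if it "
        "does not cover the question."
    )
    # Tags keep the course material separate from the student's question.
    user_message = (
        f"<course_material>\n{course_material}\n</course_material>\n\n"
        f"Question: {question}"
    )
    return {
        "model": model,
        "max_tokens": 1024,  # assumed cap on reply length
        "system": system,
        "messages": [{"role": "user", "content": user_message}],
    }
```

With the `anthropic` Python SDK, the returned dictionary could be passed as `client.messages.create(**request)`. Keeping style and language in the system prompt lets one tutor serve different learners without changing the course material.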

Study Tools:

  • Generates spaced-repetition flashcards to improve retention
  • Creates practice questions with detailed explanations
  • Provides real-time feedback on student responses
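
The case study does not say which spaced-repetition algorithm StudyFetch uses. As a minimal sketch of the general idea, the code below uses the Leitner box system: a correct answer moves a card to a box with a longer review interval, and a miss sends it back to the first box. The `Card` type, function names, and interval values are hypothetical.

```python
from dataclasses import dataclass, replace
from datetime import date, timedelta

# Assumed review intervals in days, one per box (illustrative values).
INTERVAL_DAYS = [1, 2, 4, 8, 16]


@dataclass(frozen=True)
class Card:
    """Hypothetical flashcard record."""
    prompt: str
    due: date
    box: int = 0


def review(card: Card, correct: bool, today: date) -> Card:
    """Promote the card one box if correct, otherwise reset it to box 0."""
    last_box = len(INTERVAL_DAYS) - 1
    box = min(card.box + 1, last_box) if correct else 0
    # Schedule the next review using the interval of the new box.
    return replace(card, box=box, due=today + timedelta(days=INTERVAL_DAYS[box]))


def due_cards(cards: list[Card], today: date) -> list[Card]:
    """Return the cards whose review date has arrived."""
    return [card for card in cards if card.due <= today]
```

Under this scheme, well-known cards appear less often, so study time shifts toward the material a student keeps missing.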

Delivering measurable impact for students and institutions

StudyFetch’s Claude-powered platform has transformed learning outcomes for students and educators globally. Its use of spaced repetition and interactive learning has driven strong engagement, with some students maintaining study streaks of over 240 days. “Our goal isn’t just engagement, it’s actual learning,” said Durrani. “Students spend hours on our platform because they’re truly mastering the material.”

The platform serves both individual classrooms and entire institutions. Teachers can track student progress, assign targeted study materials, and receive AI-powered analytics on class performance. “Teachers have embraced StudyFetch beyond our expectations,” said Durrani. “They’re asking for more ways to integrate AI-powered feedback and analytics into their teaching.”

StudyFetch offers academic institutions enterprise-grade security and compliance, with private cloud servers for each institution. This focus has attracted significant interest: tens of thousands of teachers are on the waitlist for the upcoming educator platform. With support for learning in over 20 languages, StudyFetch also reaches far beyond the US. “Our global expansion happened organically,” noted Durrani. “When we saw thousands of requests for multiple language support, we knew we had to serve these students.”

Looking forward to revolutionizing education with AI

StudyFetch sees AI as more than an educational tool; using it well is a fundamental skill for the future workforce. “Today’s students need to master AI just like previous generations learned word processing,” said Durrani. “When we demonstrate this to institutions, we remind them how teaching students to use Microsoft Word or Google Docs became essential. AI is that next essential skill.”

Looking ahead, StudyFetch is expanding its research initiatives through collaborations with institutions such as Emory University that are piloting the software to quantify and validate AI’s impact on learning outcomes. The company’s partnership with Anthropic enables it to create what the team calls “the golden demo,” a vision of AI-enhanced education that consistently impresses educators. “When professors see our platform, they tell us it’s a breath of fresh air,” said Durrani. “They immediately understand how AI can transform education.” As AI becomes increasingly central to both education and careers, StudyFetch is working to ensure that every student has the tools they need to succeed in an AI-powered future.