Case study | Claude Platform

Super Teacher offers elementary schools a personalized AI Tutor with Claude

Industry: Education
Company size: Small
Product: Claude Platform
Location: North America

2x more productive engineering and content teams with Claude

80% automation of initial development work for components

Super Teacher, a rapidly growing AI tutoring platform for elementary schools, uses Claude to power its platform development and educational content creation. The platform helps teachers personalize instruction in the classroom and gives young students across the US unlimited private tutoring at home.

With Claude, Super Teacher:

  • Makes engineering and content teams 2x more productive
  • Automates 80% of initial development work for software components
  • Reduces development time from weeks to hours for many of its projects
  • Creates and maintains over 1,000 lessons across dozens of subjects from pre-K to 5th grade

Meeting the challenges of AI-powered education

“Creating an AI tutor requires two key components: building a platform for automated instruction at scale, and developing educational content for that platform,” said Tim Novikoff, founder of Super Teacher. To meet its safety bar, the company had to ensure that no code or content reached children without explicit human review and approval. It therefore needed a way to produce engaging lessons and interactive games quickly while upholding that standard.

Choosing Claude for safety and performance

Super Teacher evaluated AI models from Google Research, Meta, OpenAI, and others through regular internal hackathons. Novikoff said, “According to our engineers, Claude consistently outperformed other models. With Anthropic’s strong reputation for AI safety and focus on delivering real value over hype, we decided to go all-in with them.” This emphasis on safety and performance was crucial for Super Teacher’s work with young students, where reliability and trust are paramount. The team was also impressed by how quickly they could implement Claude, with Novikoff noting that “getting started with Claude took us less than a day.”

How Claude transforms educational development

“Claude lets our engineers focus on high-level development, while our content creators can concentrate on the most fulfilling aspects of their jobs rather than routine tasks,” said Novikoff. “This frees our content creators—former elementary school teachers—to enhance AI-generated content with vibrant graphics, music, sound effects, and age-appropriate humor, which is the type of work they love to do.”

Super Teacher uses Claude in two distinct ways. For software development, Claude generates initial code for educational games and interactive components, and a human engineer reviews that code before deployment. For content creation, Claude provides first drafts of lessons that experienced teachers turn into engaging learning experiences. Novikoff emphasized the company’s commitment to quality and safety: “No code goes into production without explicit human review and approval.”
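This draft-then-review workflow amounts to an approval gate between the model and production. Here is a minimal sketch of one way such a gate could look, assuming engineers sign off on code and teachers sign off on lessons. It is not Super Teacher’s actual system: every name in it (Draft, create_draft, revise, approve, publish, the role labels, and the stand-in generate function that takes the place of a call to Claude) is hypothetical.

```python
from dataclasses import dataclass
from enum import Enum
from typing import Callable, List, Optional


class Kind(Enum):
    CODE = "code"      # games and interactive components
    LESSON = "lesson"  # educational content


# Assumption: each kind of draft has exactly one role allowed to approve it.
REQUIRED_ROLE = {Kind.CODE: "engineer", Kind.LESSON: "teacher"}


@dataclass
class Draft:
    """Hypothetical record for a model-generated first draft."""
    kind: Kind
    body: str
    approved_by: Optional[str] = None  # None means no human sign-off yet


def create_draft(kind: Kind, request: str, generate: Callable[[str], str]) -> Draft:
    """Produce an unapproved draft; `generate` stands in for a model call."""
    return Draft(kind=kind, body=generate(request))


def revise(draft: Draft, new_body: str) -> None:
    """Apply an edit and clear any earlier approval, since the content changed."""
    draft.body = new_body
    draft.approved_by = None


def approve(draft: Draft, reviewer: str, role: str) -> None:
    """Record sign-off only if the reviewer holds the role this kind requires."""
    required = REQUIRED_ROLE[draft.kind]
    if role != required:
        raise PermissionError(f"{draft.kind.value} drafts need a {required} reviewer")
    draft.approved_by = reviewer


def publish(draft: Draft, catalog: List[str]) -> None:
    """Release the draft to the catalog, refusing anything without sign-off."""
    if draft.approved_by is None:
        raise PermissionError("human approval is required before publishing")
    catalog.append(draft.body)


# Usage with a placeholder generator instead of a real model call.
catalog: List[str] = []
lesson = create_draft(Kind.LESSON, "short vowels", lambda req: f"Draft: {req}")
revise(lesson, lesson.body + " (with sound effects)")  # the teacher's enhancements
approve(lesson, reviewer="teacher_a", role="teacher")
publish(lesson, catalog)
print(catalog)  # ['Draft: short vowels (with sound effects)']
```

Clearing the approval on every revision means the version that reaches children is the version a person actually reviewed.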

Delivering measurable impact for schools

Faster development has transformed how Super Teacher builds educational tools. In one memorable example, an engineer needed to create a spelling game similar to one he had built years earlier. Novikoff said, “Instead of spending weeks coding from scratch, the engineer described what he needed to Claude. Within hours, the game was 80% complete. This kind of acceleration allows us to focus on enhancing the educational experience rather than on the basic implementation.”

The efficiency gains extend beyond individual projects. Super Teacher has created and now maintains over 1,000 lessons on its platform while adhering to strict safety standards. “We take no risks with children, or their data and privacy,” said Novikoff. “Claude helps make our engineering team and lesson creators more productive without compromising our commitment to safety and quality.”

Building the future of AI-enhanced education

“Our goal with AI is the same as our goal with everything: serving children with high quality private tutoring at home, and differentiated instruction in the classroom,” said Novikoff. “AI is simply a tool to help us achieve this mission.” While other companies sometimes chase hype and adopt AI haphazardly, in ways that backfire on the children they serve, Super Teacher remains focused on using Claude to create real educational value.

The company is now collaborating with Anthropic to transform how AI serves education. Novikoff concluded, “We’re looking forward to working with Anthropic to build an AI tutor that will fulfill the true promise of this technology—not just generating headlines, but delivering meaningful educational experiences that help every child succeed.”