Case study | Claude Cowork

Supermetrics lets marketers manage ad campaigns from a conversation with Claude

Industry: Software
Company size: Startup
Location: Europe

250% average month-over-month growth in active users since Supermetrics’ Claude connector launched in February

10-hour reports done in 20 minutes when agency customer Layer runs client reporting through the connector

Answering a marketing question once meant exporting data from a half-dozen platforms and rebuilding the report by hand. Now a marketer can ask Claude why a campaign underperformed and get an answer pulled live from their ad and analytics platforms. With approval, Claude can then pause or adjust the campaign in the same conversation. Supermetrics builds the infrastructure behind that answer for more than 200,000 businesses.

With Claude, Supermetrics:

  • Grew active users of its Claude connector 250% month over month on average since its February launch
  • Turned one agency customer’s 10-hour client reports into 20-minute tasks through the connector
  • Recorded zero hallucinations in that agency’s multi-week validation of live marketing data
  • Runs campaign creation and edits across Google Ads, Meta, Microsoft Advertising, TikTok, LinkedIn, and Snapchat, with human approval before anything goes live
  • Serves normalized data from hundreds of marketing sources, with source and timestamp attached to every figure
  • Uses Claude company-wide, with Claude Code as the engineering default and Cowork for internal workflows, reporting, and research

The challenge

The questions dashboards can’t answer

Supermetrics customers had no shortage of dashboards. “Dashboards are fixed: they answer the questions their designer anticipated, and nothing else,” said Mikael Thuneberg, Founder and co-CEO of Supermetrics. Anything a dashboard didn’t anticipate meant waiting on a technical colleague, or doing the export-and-reconcile work by hand. Layer, a 25-person Norwegian agency and Supermetrics customer, quoted a client 10 hours of billable work for one report that pulled from five different sources. AI assistants could have closed that gap for Layer, but a wrong number in a client report is expensive: someone spends real budget on it. That risk kept many agency teams from trusting AI with client-facing work.

The solution

Matching how marketers work

Because of that risk, Supermetrics put accuracy and consistency first in every round of model testing. The company shipped its Model Context Protocol (MCP) server across the major AI assistants and invested most heavily in Claude, where the experience matched how marketers work. Claude Cowork renders charts inline in conversation, so a marketer can read a report instead of parsing raw numbers, and Claude’s connector marketplace was mature enough for the team to build on with confidence. Supermetrics accesses Claude Sonnet 5 and Opus 5 through Google Cloud’s Agent Platform and holds zero-retention agreements with its model and cloud providers.

The company held itself to the same standard first, testing Claude on its hardest internal problems. The toughest was its own monolith, years of accumulated code for real-time data crunching. “We can now use Claude against a very custom monolith with a fair amount of accuracy,” explained Duleepa Wijayawardhana, Supermetrics’ CTO. “Claude reasons over a sprawling code base where a small change in one part might have unexpected effects elsewhere. This is good for our customers and the sanity of our product team.”

For the engineering team, Claude is also the first call during an incident, combing metadata and logs to find what broke and where. Elsewhere in the company, teams use Cowork for reporting and research. “If we’re asking marketers to trust AI with their decisions, we have to prove we trust it with ours first,” said Duleepa.

From answers to actions, with a human in the loop

On the customer side, a marketer asks a question, Claude calls the relevant Supermetrics tools, and the server returns normalized data along with its source, timestamp, and transformation logic. Claude reasons over the results and recommends what to do next. “Combine our understanding of marketing with our clean data, and Claude went from being a passable marketing intern to a full-blown marketing data assistant,” noted Mikael.
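
To make that response shape concrete, here is a minimal sketch of a normalized figure that carries its own source, timestamp, and transformation. The platform names, field names, conversion rules, and values are all hypothetical; this is not Supermetrics’ actual schema or API.

```python
from dataclasses import dataclass
from datetime import datetime, timezone


@dataclass(frozen=True)
class Figure:
    """Hypothetical record: one value plus where it came from."""
    metric: str
    value: float
    source: str
    fetched_at: str      # ISO 8601 timestamp
    transformation: str  # how the raw value was converted


# Hypothetical rules: source -> (raw field, divisor, readable note).
SPEND_RULES = {
    "platform_a": ("cost_micros", 1_000_000, "cost_micros / 1,000,000"),
    "platform_b": ("spend", 1, "spend (unchanged)"),
}


def normalize_spend(source, row, fetched_at):
    """Map a platform-specific row to a common 'spend' figure."""
    raw_field, divisor, note = SPEND_RULES[source]
    value = float(row[raw_field]) / divisor
    return Figure("spend", value, source, fetched_at.isoformat(), note)


# Made-up rows; both are assumed to be in the same currency.
now = datetime(2025, 1, 1, tzinfo=timezone.utc)
a = normalize_spend("platform_a", {"cost_micros": 12_500_000}, now)
b = normalize_spend("platform_b", {"spend": "40.25"}, now)
print(a.value, b.value)  # 12.5 40.25
```

Because the provenance travels with each value, anyone checking a report can trace a number back to the platform, the moment it was fetched, and the conversion applied.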

Where most data platforms stop at reading campaign data, Supermetrics also built write actions. Marketers can now create and edit campaigns on Google Ads, Meta, Microsoft Advertising, TikTok, LinkedIn, and Snapchat through a conversation with Claude.

The guardrails were designed up front rather than patched in after testing. “The system should never take an action that could surprise the user,” Mikael added. “Campaigns get created in a paused state, not live, so nothing goes to market without a human actively choosing.” Customers can set approval levels per account, and an approval page lays out each change for stakeholders to approve or reject.
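
Those guardrails can be sketched as a small approval gate: campaigns start paused, and a change applies only once a human approves it. The class names are hypothetical, and the sketch is an illustration, not a description of Supermetrics’ system.

```python
from dataclasses import dataclass


@dataclass
class Campaign:
    name: str
    status: str = "paused"  # new campaigns are never created live


@dataclass
class ChangeRequest:
    """Hypothetical proposed change awaiting human review."""
    campaign: Campaign
    new_status: str
    approved: bool = False
    rejected: bool = False


def apply(change):
    """Apply the change if it is approved; return whether it ran."""
    if change.rejected or not change.approved:
        return False
    change.campaign.status = change.new_status
    return True


campaign = Campaign("Spring launch")
change = ChangeRequest(campaign, "live")

print(apply(change), campaign.status)  # False paused

change.approved = True
print(apply(change), campaign.status)  # True live
```

The safe state is the default here: if nobody acts, or the change is rejected, the campaign stays paused.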

“If we’re asking marketers to trust AI with their decisions, we have to prove we trust it with ours first”
Duleepa Wijayawardhana, CTO, Supermetrics

The outcome

250% month-over-month growth

Since its February launch, Supermetrics’ Claude connector has averaged 250% month-over-month growth in active users. “Our Claude product has gained popularity faster than anything we’ve launched before,” noted Mikael.
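
As a rough illustration of what that rate implies, assume the average is a compound rate, which the case study does not specify. The symbols are introduced here for illustration: U_0 is the starting number of active users and U_n is the number after n months. Growth of 250% multiplies the user count by 3.5 each month:

$$
U_n = U_0 \,(1 + 2.5)^n = 3.5^n \, U_0, \qquad U_2 = 12.25\, U_0, \qquad U_3 = 42.875\, U_0
$$

These multiples are arithmetic, not reported figures. If the 250% is instead a simple mean of uneven monthly rates, the cumulative multiple would be lower.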

Before rolling the integration out to clients, Layer’s Morten Kleven, a digital marketing strategist, spent weeks validating Claude’s output. “When using AI for client reporting, trust is everything,” said Kleven. “I have not found a single hallucination or incorrect data point.” With that confidence, client reports that took 10 hours of manual spreadsheet work now take 20 minutes, and 17 of those minutes go into dropping the finished data into the client’s Google Sheet. Annual media plans, once too time-consuming to build thoroughly, are now standard practice: Claude pulls historical cross-channel results directly into Layer’s templates.
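
A quick back-of-the-envelope check on those numbers, assuming the 10 hours and the 20 minutes cover the same report end to end:

$$
\frac{10 \times 60 \text{ min}}{20 \text{ min}} = 30, \qquad \frac{600 - 20}{600} \approx 96.7\%, \qquad 20 \text{ min} - 17 \text{ min} = 3 \text{ min}
$$

On that reading, the report is about 30 times faster, and only around 3 minutes go to everything other than moving data into the sheet.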

Supermetrics sees the same shift across its customer base: daily pacing checks arrive in Slack, replacing the monthly scramble for marketing and data teams, and anomaly alerts catch a drop in click-throughs before a client asks. Teams that optimized weekly now optimize daily, freeing time for strategy and creative work. Solo marketers and small teams, who never had a data specialist to turn to, get the same capabilities as everyone else. Retention and expansion have followed, and customers now regularly ask Supermetrics how and where else they can use these capabilities.
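
One simple way such checks might work is sketched here: pacing compares spend against a straight-line budget, and the alert uses a z-score on the daily click-through rate. Both techniques, the function names, the threshold of 3, and the sample numbers are assumptions for illustration; the case study does not say how Supermetrics computes its alerts.

```python
from statistics import mean, stdev


def pacing_ratio(spend_to_date, monthly_budget, day, days_in_month):
    """Actual spend divided by expected spend; above 1.0 means overspending.

    Assumption: the budget is meant to be spent evenly across the month.
    """
    expected = monthly_budget * day / days_in_month
    return spend_to_date / expected


def ctr_dropped(history, today, threshold=3.0):
    """Flag today's rate if it is far below the recent average.

    Assumption: a z-score with a hypothetical threshold of 3 standard
    deviations. `history` needs at least two values.
    """
    baseline = mean(history)
    spread = stdev(history)
    if spread == 0:
        return today < baseline  # flat history: flag any decline
    return (baseline - today) / spread > threshold


# Made-up daily click-through rates for the past week.
week = [0.020, 0.021, 0.019, 0.020, 0.022, 0.018, 0.020]

print(pacing_ratio(1800, 3000, 15, 30))  # 1.2
print(ctr_dropped(week, 0.012))          # True
print(ctr_dropped(week, 0.019))          # False
```

Measuring the drop against recent variation, rather than a fixed cutoff, helps keep ordinary day-to-day noise from triggering an alert.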

Their recent product release Supermetrics Studio turns the same analysis into something clients can share and edit. Next, their customers will also have the ability to monitor performance across every channel, form recommendations, and act within guardrails that the marketer sets, rather than Claude waiting to be asked. “That’s the expansion from insight to action we’ve been building toward,” Mikael explained.

“Our Claude product has gained popularity faster than anything we’ve launched before”
Mikael Thuneberg, Founder and co-CEO, Supermetrics