Case study | Claude Enterprise

How Syracuse University deployed Claude to every student, faculty member, and staff member

Industry:
Education, Beneficial Deployments
Company size:
Large
Product:
Claude Enterprise
Location:
North America

394% growth in student daily active users

and 214% growth in staff month over month

Donor queries reduced from two weeks to minutes

through Claude-powered search across institutional data

Syracuse University, a private research university in New York with more than 20,000 students, has given every student, faculty member, and staff member access to Claude as part of a university-wide digital transformation. While many institutions are still debating whether to adopt AI at all, Syracuse has moved on to questions of implementation: how to change the way professors teach and assess, how to bring skeptical faculty along, and how to connect Claude to the university’s own data. The latest result is Clementine, an AI-powered course search that queries millions of rows of institutional data in real time.

With Claude, Syracuse University achieved:

  • 80-90% weekly active usage rate among licensed users, with the majority of conversations including file uploads rather than text-only prompts
  • 394% growth in peak daily active users among students and 214% among staff from October through April, with steady increases across all user categories
  • Donor query turnaround reduced from two weeks to instant results, giving advancement staff immediate access to filtered, personalized reports
  • 123 of 139 university leadership team members actively using Claude, signaling top-down institutional commitment
  • Class selection transformed from keyword search to natural language queries through Clementine, a new tool built on Claude Opus 4.6
  • Data preparation time for AI projects cut from three months to six weeks between the first and second implementations
  • Claude Code adopted by non-technical staff within one week of pilot launch

The challenge

Changing how a university teaches and operates

Jeff Rubin, Senior Vice President and Chief Digital Officer, has taught at Syracuse for 30 years. The classroom model he wants to change has been in place, largely unchanged, for over a century: a professor lectures, students take notes, and assessments measure what students have learned. “Whether there are 200 students or 15 students, the problem is always reaching every student, where they are,” Rubin said. “Some students believe the content is moving too fast, some too slow. You can’t individualize it.”

The rollout ran on two tracks, each with its own challenge. On the adoption side, the university had to convince faculty that AI belonged in the classroom. On the data side, it had to prepare decades of institutional information so Claude could actually work with it.

In October 2025, Syracuse gave every student, faculty member, and staff member a Claude license and focused on training, governance, and the integration of AI into the classroom. At the same time, the data and AI team began building custom applications using Claude’s models, connecting them to institutional data to support advising, fundraising, and operations. “AI is now at the center of our digital transformation,” Rubin said. “I’m not sure there’s anything we plan to do where AI doesn’t play a role.”

The solution

Selecting Claude for ethics and safety

Syracuse evaluated multiple AI providers for more than a year before choosing Claude, and model quality was only part of the decision. “The ethical side, the safety, the values, those align with what we want to do within higher ed,” Rubin said. “From the beginning, Anthropic looked at us as a partner, not a standard vendor relationship.”

Andrew Joncas, the university’s Assistant Vice President of Enterprise Data and AI, cited Anthropic’s open publication of the Model Context Protocol (MCP) standard and its willingness to share unflattering test results as evidence of that alignment. When the team raised a need for enterprise-scale Claude Code quotas, Anthropic responded within a week with a beta program. “It’s one thing to be heard and written down on a piece of paper,” Joncas said, “and another where someone comes back and actually gives you a solution.”

Making the university-wide rollout work

Once every student and faculty member had access to a Claude license, the question on the adoption side became how to make sure it was used well. Rubin started in his own classroom. He built a practice exam with multiple-choice questions, but students who used it scored only marginally above average. When he consulted experts at the School of Education, they told him multiple choice wasn’t testing recall. Students were clicking through answers without engaging with the material.

So he redesigned the assessment to work like a flash card: students now receive a term and type in an answer. Claude grades each response and identifies where it could be stronger, based on the actual words Rubin has used in class. Exam scores jumped 12 points, the highest first-exam results in his 15+ years of teaching the course. “It wasn’t the tool,” Rubin said. “It was how I was using it.”
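
The flash-card format can be illustrated with a minimal sketch, assuming each card stores a term and a few phrases from lecture. This is not Rubin’s tool: the Card type, the prompt wording, and the sample data are all hypothetical, and a simple word-overlap check stands in for Claude’s grading so the example runs offline.

```python
import re
from dataclasses import dataclass


@dataclass
class Card:
    """Hypothetical flash card: a term plus wording taken from lectures."""
    term: str
    lecture_phrases: list[str]


def build_grading_prompt(card: Card, answer: str) -> str:
    """Assumed prompt shape: grounds the grader in the instructor's wording."""
    notes = "\n".join(f"- {phrase}" for phrase in card.lecture_phrases)
    return (
        f"Term: {card.term}\n"
        f"Instructor's wording from class:\n{notes}\n"
        f"Student answer: {answer}\n"
        "Grade the answer and say which ideas could be stronger."
    )


def words(text: str) -> set[str]:
    """Return the set of lowercase alphabetic words in text."""
    return set(re.findall(r"[a-z]+", text.lower()))


def offline_grade(card: Card, answer: str) -> tuple[float, list[str]]:
    """Stand-in for the model: a phrase counts if all its words appear."""
    given = words(answer)
    missing = [p for p in card.lecture_phrases if not words(p) <= given]
    covered = len(card.lecture_phrases) - len(missing)
    return covered / len(card.lecture_phrases), missing


# Hypothetical card and student answer.
card = Card("latency", ["delay", "sender to receiver", "milliseconds"])
score, missing = offline_grade(card, "The delay from sender to receiver")
print(f"{score:.2f}", missing)  # 0.67 ['milliseconds']
```

The student has to produce the answer from memory instead of recognizing it in a list, and the feedback names what was left out. Word overlap would reject a correct paraphrase, which is the gap a model reading a prompt like the one from build_grading_prompt could close.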

To bring the broader faculty along, the university launched voluntary AI workshops that now regularly draw 200 to 500 participants per session. It also created Communities of Practice: open forums where faculty and staff discuss concerns ranging from academic integrity to mental health. One faculty member who initially described AI as “ruining education” recently sent a note saying she was excited about the future. “I think it’s because she was heard,” Rubin said. “People are so focused on the students, they’re forgetting: we’ve got to educate the educators.”

Connecting Claude to institutional data

The second challenge was technical. The university’s digital transformation touches everything from donor relations to class search to campus security. To support that range, Syracuse’s data and AI team built an agentic platform for higher education, where the user might be a faculty member, a staff member, or a student on the same day. The platform runs on Claude Opus 4.6, which the team found reliable across complex workflows requiring more than ten sequential steps. Claude orchestrates specialized agents that run Data Analysis Expressions (DAX) queries against Microsoft Fabric or retrieve data through custom MCP connections.
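
One common way to structure this kind of orchestration is a loop in which a planner picks the next agent, sees the result, and decides whether to continue. The sketch below assumes that pattern and is not Syracuse’s implementation. Both agents are stubs, a scripted planner replaces the model, and the table names, resource name, and step limit are hypothetical.

```python
from typing import Callable, Optional

Step = tuple[str, str]  # (agent name, request)
Planner = Callable[[str, list[str]], Optional[Step]]


def dax_agent(query: str) -> str:
    """Stub: a real agent would run the DAX query against Microsoft Fabric."""
    return f"rows for: {query}"


def mcp_agent(resource: str) -> str:
    """Stub: a real agent would fetch the resource over an MCP connection."""
    return f"document: {resource}"


AGENTS: dict[str, Callable[[str], str]] = {"dax": dax_agent, "mcp": mcp_agent}


def orchestrate(task: str, planner: Planner, max_steps: int = 15) -> list[str]:
    """Run planner-chosen steps in sequence until the planner returns None."""
    history: list[str] = []
    while True:
        step = planner(task, history)
        if step is None:
            return history
        # Assumed safeguard: cap the number of agent calls per task.
        if len(history) >= max_steps:
            raise RuntimeError("step budget exhausted")
        agent, request = step
        if agent not in AGENTS:
            raise ValueError(f"unknown agent: {agent}")
        history.append(AGENTS[agent](request))


def scripted_planner(task: str, history: list[str]) -> Optional[Step]:
    """Stand-in for the model: replays a fixed two-step plan."""
    plan = [
        # Hypothetical tables and columns.
        ("dax", "EVALUATE SUMMARIZECOLUMNS('Course'[Department], "
                "\"Seats\", SUM('Section'[Seats]))"),
        ("mcp", "advising-policy"),  # hypothetical resource name
    ]
    return plan[len(history)] if len(history) < len(plan) else None


results = orchestrate("Summarize seats by department", scripted_planner)
for line in results:
    print(line)
```

Passing the history back to the planner lets each step depend on earlier results. It also shows why reliability over long sequences matters, since an error at one step feeds into every step after it.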

The most visible product of this work is Clementine, a natural language class search tool that launched this semester. The old system was keyword-based: a student typing “AI” would get painting classes because the letters “ai” appear inside the word “painting.” Clementine uses Claude Opus 4.6 to query millions of rows of enterprise data, so a student can ask for an AI class on Wednesday afternoons and get results tailored to their schedule and career goals. Later phases will integrate transcripts and graduation requirements. “Your data is what makes AI yours,” Joncas said. “It differentiates your organization’s abilities to do things that other organizations can’t.”
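
A small sketch shows the difference between the two kinds of search, assuming the old system matched substrings and that a model first turns the request into structured filters. The catalog, field names, and noon-to-5-p.m. definition of “afternoon” are hypothetical, and the filters are written by hand here in place of a model call. It is not Clementine’s actual design.

```python
from dataclasses import dataclass


@dataclass
class Course:
    """Hypothetical catalog row."""
    title: str
    topic: str
    day: str
    start_hour: int  # 24-hour clock


# Hypothetical sample data.
CATALOG = [
    Course("Painting I", "art", "Wed", 14),
    Course("Intro to Machine Learning", "ai", "Wed", 15),
    Course("AI Ethics", "ai", "Mon", 10),
]


def keyword_search(query: str) -> list[str]:
    """Case-insensitive substring match on the title only."""
    return [c.title for c in CATALOG if query.lower() in c.title.lower()]


def filtered_search(topic: str, day: str, hours: range) -> list[str]:
    """Match on structured fields instead of the letters in the title."""
    return [
        c.title
        for c in CATALOG
        if c.topic == topic and c.day == day and c.start_hour in hours
    ]


print(keyword_search("AI"))  # ['Painting I', 'AI Ethics']

# Assumed translation of "an AI class on Wednesday afternoons".
print(filtered_search("ai", "Wed", range(12, 17)))  # ['Intro to Machine Learning']
```

The substring match fails in both directions: it returns the painting class and misses the machine learning class, whose title never contains “AI.”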

Building the platform was the straightforward part. Getting the university’s data ready for it was not. Few people fully understand the data relationships and rules that have accumulated over decades. “The groups we’re working with have never been asked to define the university through its data and through its processes before,” Joncas said. His team addressed this by recording departmental meetings where staff debated the rules governing their own data and feeding the transcripts into Claude so it could learn the governing logic.
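
One plausible way to use such transcripts is to extract each stated rule, keep the definitions that departments agree on, and send disputed ones back to people. The reconciliation step in this sketch is an assumption, not something the team described, and the departments, terms, and definitions are invented placeholders for what a model might extract.

```python
from collections import defaultdict
from dataclasses import dataclass


@dataclass(frozen=True)
class Rule:
    """Hypothetical record of one rule stated in a meeting transcript."""
    term: str
    definition: str
    department: str


def reconcile(rules: list[Rule]) -> tuple[dict[str, str], dict[str, list[Rule]]]:
    """Split terms into agreed definitions and disputes needing review."""
    by_term: dict[str, list[Rule]] = defaultdict(list)
    for rule in rules:
        by_term[rule.term].append(rule)

    agreed: dict[str, str] = {}
    disputed: dict[str, list[Rule]] = {}
    for term, stated in by_term.items():
        # A term is agreed only if every statement uses identical wording.
        if len({r.definition for r in stated}) == 1:
            agreed[term] = stated[0].definition
        else:
            disputed[term] = stated
    return agreed, disputed


def as_context(agreed: dict[str, str]) -> str:
    """Render agreed rules as plain text to include in a model prompt."""
    return "\n".join(f"{term}: {text}" for term, text in sorted(agreed.items()))


# Invented placeholders, not real university rules.
extracted = [
    Rule("full-time student", "12 or more credits", "Department A"),
    Rule("full-time student", "9 or more credits", "Department B"),
    Rule("active donor", "gave in the last 24 months", "Department C"),
]
agreed, disputed = reconcile(extracted)
print(as_context(agreed))  # active donor: gave in the last 24 months
print(list(disputed))      # ['full-time student']
```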

One soon-to-be-released project, which took about three months of data preparation, lets deans pull donor reports filtered by geography and giving history in minutes. Another connects Claude to the university’s security infrastructure, which ingests roughly a terabyte of log data daily. “We’re just taking all the data, putting AI in front of it, and getting results in minutes,” Joncas said.
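
Once the data is clean, a report filtered by geography and giving history can reduce to one parameterized query. The following is a minimal sketch under that assumption. An in-memory SQLite database stands in for the university’s data platform, and the schema, donors, and thresholds are hypothetical.

```python
import sqlite3

conn = sqlite3.connect(":memory:")
# Hypothetical schema and sample rows.
conn.executescript("""
    CREATE TABLE donors (id INTEGER PRIMARY KEY, name TEXT, state TEXT);
    CREATE TABLE gifts (
        donor_id INTEGER REFERENCES donors(id), amount REAL, year INTEGER
    );
    INSERT INTO donors VALUES
        (1, 'Donor A', 'NY'), (2, 'Donor B', 'NY'), (3, 'Donor C', 'CA');
    INSERT INTO gifts VALUES
        (1, 500, 2023), (1, 700, 2024), (2, 5000, 2015),
        (2, 100, 2024), (3, 2000, 2024);
""")


def donor_report(
    db: sqlite3.Connection, state: str, since_year: int, min_total: float
) -> list[tuple[str, float]]:
    """List donors in a state whose gifts since since_year reach min_total."""
    sql = """
        SELECT d.name, SUM(g.amount) AS total
        FROM donors AS d
        JOIN gifts AS g ON g.donor_id = d.id
        WHERE d.state = ? AND g.year >= ?
        GROUP BY d.id, d.name
        HAVING SUM(g.amount) >= ?
        ORDER BY total DESC
    """
    # Placeholders bind the values as data, so they are never parsed as SQL.
    return db.execute(sql, (state, since_year, min_total)).fetchall()


print(donor_report(conn, "NY", 2020, 1000))  # [('Donor A', 1200.0)]
```

In a setup like this, the model would only need to fill in three parameters from a dean’s question. Keeping the query fixed limits what a request can reach, which is a reasonable precaution for donor records.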

“Anthropic looked at us as a partner. The ethical side, the safety, the values, those align with what we want to do within higher ed.”
Jeff Rubin, Senior Vice President and Chief Digital Officer, Syracuse University

The outcome

Growing adoption across the institution

On the adoption side, every category of user showed steady growth from October through April, with student peak daily active users up 394%, staff up 214%, and faculty up 146%. Adoption reached the top of the organization as well: 123 of 139 university leadership team members are active users. Ryan Elstad, Senior Director and Architect for the Data and AI team, pointed to the rapid adoption of Claude connectors like Microsoft 365, Confluence, and Jira. The majority of conversations now include file uploads.
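
To put those percentages in scale, the sketch below converts each one into a multiple of the starting level and an implied monthly rate. It assumes the figures are cumulative, that October through April spans six monthly intervals, and that growth compounded evenly, which real usage probably did not. The function names are illustrative.

```python
def multiplier(growth_pct: float) -> float:
    """Convert percentage growth to a multiple of the starting value."""
    return 1 + growth_pct / 100


def implied_monthly_pct(growth_pct: float, months: int) -> float:
    """Constant monthly rate that compounds to the same total growth."""
    return (multiplier(growth_pct) ** (1 / months) - 1) * 100


MONTHS = 6  # assumption: October to April counted as six intervals
GROWTH = {"students": 394, "staff": 214, "faculty": 146}  # reported figures

for group, pct in GROWTH.items():
    monthly = implied_monthly_pct(pct, MONTHS)
    print(f"{group}: {multiplier(pct):.2f}x, about {monthly:.1f}% per month")
# students: 4.94x, about 30.5% per month
# staff: 3.14x, about 21.0% per month
# faculty: 2.46x, about 16.2% per month

print(f"leadership: {123 / 139:.1%}")  # leadership: 88.5%
```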

On the technical side, the tools are spreading faster than expected. Developers and non-developers alike picked up Claude Code as soon as it was released. One classroom development specialist with no Python experience used it to prototype control system software. “I went by the conference room, and the monitor outside said ‘Claude Code session on writing Extron control system software,’” Joncas recalled. “It had been one week.”

A budget planning officer told Elstad that work that had previously taken hours now took minutes with Claude. “I asked, ‘So did you go home early?’” Elstad said. “His answer was, ‘No, I got more work done.’” Another staff member commented, “I can now make my vision happen,” describing their ability to convey an idea directly rather than waiting for an IT team to implement it.

Looking ahead, the class search and registration project has five more phases planned, and each major project is making the next one faster as departments across the university articulate their data rules for the first time.

For Rubin, the momentum reinforces the original bet: that preparing students to work with AI is as important as any single product the university builds on it. “AI is going to be a life skill,” Rubin said of the university’s decision to push forward with Claude. “When a professor redesigns an exam and scores jump 12 points, when a budget officer finishes in minutes what used to take hours, when a dean pulls a donor report that used to take two weeks, that’s when you know it’s working. AI isn’t just a tool we hand our community, it’s a skill we teach them to use well. That’s what we’re building toward across the university.”
