Q&A | Claude Enterprise

Why Syracuse University gave Claude to 30,000 students, faculty, and staff

Over the past two years, Jeff Rubin, Senior Vice President and Chief Digital Officer at Syracuse University, has led a rollout of Claude to every student, faculty member, and staff member at the university. Syracuse is now launching a new way for students to search for classes. Instead of running keyword searches, students can ask questions in natural language and get answers aligned with their career goals. The system runs on Claude Opus and queries millions of rows of enterprise data in real time.

We talked to Rubin about the class search launch, what he’s learned from redesigning how professors teach, and why he’s optimistic about AI in education.

You’ve been teaching at Syracuse for 30 years. How did you end up leading AI adoption for the whole university?

Jeff Rubin: About five years ago, I started working with the chancellor on a digital transformation strategy. Then, two years ago, I was appointed the university’s inaugural Chief Digital Officer. In this role, I oversee enterprise security, applications, academic computing, research computing, and the newest area: data and AI. As we started building out that strategy, it was clear that AI was central to every one of our endeavors. I’m not sure there’s anything we plan to do where AI doesn’t play a role in some way.

I said early on: we’re not just going to adopt AI. We’re going to equip our people to use AI effectively. That meant giving everyone access to this tool. Just like we do with Microsoft Office or any other operating system.

Why did you choose Claude and Anthropic?

Rubin: What stood out about Anthropic was, first, the quality of the models. But perhaps more importantly, it was mission alignment with higher education. When you look at who Anthropic is, the high ethical standard, the safety, the values—those align with what we want to do. We understand you’re a corporation, but the way you’ve gone about it to date is impressive and distinguishes you in the marketplace.

From the beginning, Anthropic looked at us as a partner, not a customer. That was a big deal, because we believe Syracuse is on the leading edge of implementing AI, and we wanted somebody who would listen to us and align their offerings with our evolving needs.

And they have. My team told Anthropic we needed help with Claude Code quotas at an enterprise scale. There wasn’t a way to set individual spending limits. Within a week, we were in a beta program. And we implemented it immediately. That’s the difference between being viewed as a partner, not a customer.

What’s the biggest thing you’re trying to do with Claude?

Rubin: Fundamentally change pedagogy. The way teachers teach and the way students learn haven’t changed in over a hundred years. Teachers go into the classroom and lecture. Students take notes, maybe on a computer instead of by hand, but it’s still largely the same classroom experience as when I was a student. Then there’s an assessment: projects, reports, exams. That really hasn’t been challenged.

I teach a class with a couple hundred students. Whether there are 200 or 15, the problem is always reaching every student where they are. Some students believe the content is moving too fast, some too slow. This project was too easy; this homework was too hard. You can’t individualize it. But AI is going to let you do that.

So what I’m trying to do is have professors lecture, then put out a case study challenge based on the material. As students respond, Claude assesses where each one is and gives tailored feedback. All of that feeds back into learning analytics, so the professor has a real picture of where students stand. And it changes every class. A student might struggle with one topic and excel at the next. That’s the beauty of it.
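The analytics half of the loop Rubin describes can be sketched in a few lines. This is a minimal illustration, not Syracuse’s system. It assumes each case study response has already been scored from 0 to 1 (in Rubin’s description, by Claude). The student names, topics, scores, the 0.6 threshold, and the function names are all hypothetical.

```python
from collections import defaultdict
from statistics import mean

# Hypothetical data: (student, topic, score), with scores assumed to be in [0, 1].
records = [
    ("student_a", "databases", 0.9),
    ("student_a", "networking", 0.4),
    ("student_b", "databases", 0.5),
    ("student_b", "networking", 0.8),
]

THRESHOLD = 0.6  # Assumed cutoff between "needs review" and "ready for more".


def next_step(score):
    """Choose a feedback track for one student on one topic."""
    return "review" if score < THRESHOLD else "stretch"


def summarize(records):
    """Return the professor's per-topic averages and a per-student plan."""
    by_topic = defaultdict(list)
    plans = defaultdict(dict)
    for student, topic, score in records:
        by_topic[topic].append(score)
        plans[student][topic] = next_step(score)
    class_view = {topic: round(mean(s), 2) for topic, s in by_topic.items()}
    return class_view, dict(plans)


class_view, plans = summarize(records)
print(class_view)
print(plans)
```

Tracking each student per topic, rather than keeping one overall grade, is what lets the same student land in “review” for one class and “stretch” for the next.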

How’s that going in practice?

Rubin: Let me tell you about a challenge I had and how Claude helped me identify a solution. I created a Claude-based practice exam for my class: 20 multiple-choice questions. I was excited about it. Then I looked at the data, and the results were actually bad. Using the AI-generated practice exam was barely moving the needle on scores. Maybe a point above average.

So I went back to some experts at our School of Education, and they basically told me I wasn’t doing it right. Multiple choice wasn’t testing recall. Students were just clicking through answers without really engaging with the material.

So I changed it. I used Claude to redesign the practice exam so students get a term and have to type in a definition. Based on actual words that I said during class, Claude grades their response, tells them what they got right, and where they could be stronger. I just gave the real exam and scored it. Exam scores were 12 points higher than they’ve ever been. And I’ve been teaching this class for a long, long time.

The problem wasn’t the tool. It was how I was using it. And that’s what I mean by changing pedagogy: we have to change how we teach, not just hand our community a new tool.
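A recall-style practice exam like the one Rubin describes might be wired up roughly as follows. This is a sketch under stated assumptions, not his implementation: the prompt wording, the JSON fields, the 0 to 10 scale, and the names `build_prompt`, `grade`, and `call_model` are hypothetical, and a canned `fake_model` stands in for a real call to Claude.

```python
import json


def build_prompt(term, lecture_excerpt, answer):
    """Ground the grading in what the professor actually said in class."""
    return (
        f"Term: {term}\n"
        f"Lecture excerpt: {lecture_excerpt}\n"
        f"Student definition: {answer}\n"
        "Grade the definition against the excerpt only. Reply with JSON "
        'containing "score" (0-10), "correct", and "improve".'
    )


def grade(term, lecture_excerpt, answer, call_model):
    """Send the prompt to the model and check that the reply has every field."""
    reply = json.loads(call_model(build_prompt(term, lecture_excerpt, answer)))
    missing = {"score", "correct", "improve"} - reply.keys()
    if missing:
        raise ValueError(f"model reply is missing fields: {sorted(missing)}")
    return reply


def fake_model(prompt):
    # Hypothetical stand-in: ignores the prompt and returns a fixed reply.
    return json.dumps({
        "score": 6,
        "correct": "Identifies that it uniquely labels a row.",
        "improve": "Mention that the value cannot be empty.",
    })


result = grade(
    "primary key",
    "A primary key uniquely identifies each row and can never be null.",
    "A column that uniquely labels a row.",
    fake_model,
)
print(result["score"], result["improve"])
```

The design point is that the student has to produce the definition from memory, while the lecture excerpt keeps the feedback tied to the course’s own language.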

“As an educational institution, we can either ignore AI, or we can prepare our students to be successful within this new environment and teach our faculty to use it effectively.”
Jeff Rubin, Senior Vice President and Chief Digital Officer, Syracuse University

You’re also about to launch a new class search tool powered by Claude. What problem does that solve?

Rubin: The way students search for classes today is broken. It’s keyword-based. If you type “AI,” you get painting classes because the letters A-I are in the word. There’s no way for a student to say, “I’ve taken these classes, and I have this internship, what’s next?” That just wasn’t possible in our current environment.
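The painting example is consistent with plain substring matching, which a short sketch can reproduce. It assumes the existing search behaves like a case-insensitive substring test; the course titles and function names are hypothetical.

```python
import re

# Hypothetical course titles, for illustration only.
titles = ["Painting Studio", "Ethics of AI", "Machine Learning"]


def substring_search(query, titles):
    """Match the query anywhere in a title, even inside another word."""
    return [t for t in titles if query.lower() in t.lower()]


def whole_word_search(query, titles):
    """Match the query only when it appears as a standalone word."""
    pattern = re.compile(rf"\b{re.escape(query)}\b", re.IGNORECASE)
    return [t for t in titles if pattern.search(t)]


print(substring_search("AI", titles))   # ['Painting Studio', 'Ethics of AI']
print(whole_word_search("AI", titles))  # ['Ethics of AI']
```

Whole-word matching removes the painting class, but both versions still miss “Machine Learning,” because neither one considers meaning or the student’s situation.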

This week, we launched a system called Clementine that uses Claude Opus 4.6 to query our enterprise data in real time through custom MCPs. Students ask a question in natural language and get an answer that’s specific to their situation. It’s sitting on top of millions of rows of data.

At the end of the day, we’re concerned about career outcomes. This helps ensure they’re taking the right classes aligned to the careers they want to pursue. It gives you information tailored to the individual, not just a list of course numbers with no context and no “why.”
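One way to picture this kind of setup is a narrow query function that a model can call as a tool to answer “what’s next for me?” The sketch below is not Clementine’s code: the schema, course codes, career tags, and the name `next_courses` are hypothetical, an in-memory SQLite database stands in for enterprise data, and the MCP layer that would expose the function to Claude is omitted.

```python
import sqlite3

db = sqlite3.connect(":memory:")
# Hypothetical schema and rows, for illustration only.
db.executescript("""
    CREATE TABLE courses (code TEXT PRIMARY KEY, title TEXT, career TEXT);
    CREATE TABLE prereqs (code TEXT, requires TEXT);
    CREATE TABLE completed (student TEXT, code TEXT);
    INSERT INTO courses VALUES
        ('C100', 'Intro to Programming', 'data'),
        ('C200', 'Databases', 'data'),
        ('C300', 'Machine Learning', 'data'),
        ('A100', 'Painting Studio', 'art');
    INSERT INTO prereqs VALUES ('C200', 'C100'), ('C300', 'C200');
    INSERT INTO completed VALUES ('s1', 'C100');
""")


def next_courses(student, career):
    """List untaken courses on a career track whose prerequisites are all met."""
    rows = db.execute(
        """
        SELECT c.code, c.title
        FROM courses AS c
        WHERE c.career = ?
          AND c.code NOT IN
              (SELECT d.code FROM completed AS d WHERE d.student = ?)
          AND NOT EXISTS (
              SELECT 1 FROM prereqs AS p
              WHERE p.code = c.code
                AND p.requires NOT IN
                    (SELECT d.code FROM completed AS d WHERE d.student = ?))
        ORDER BY c.code
        """,
        (career, student, student),  # Bound parameters, never string-built SQL.
    )
    return rows.fetchall()


print(next_courses("s1", "data"))  # [('C200', 'Databases')]
```

In a design like this, the model would translate the student’s question into arguments and explain the result, while the eligibility facts come from the database.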

A lot of educators are worried AI is going to harm learning and education. You clearly don’t share that view.

Rubin: I just got off the phone with somebody at a pretty big institution and they are trying to determine whether to adopt AI at all. And I talked to a senior graduating from another university, a computer science student, who told me his school won’t embrace it. And I think: what are they doing to him? What’s he going to do when he graduates?

We can all look at the clickbait of people who are doom and gloom. Or we can talk to psychologists, education PhDs, and people who’ve studied cognitive behavior. When we started talking to that community, we realized there is a real opportunity here. AI is part of our ecosystem now. We have to learn to work with it.

That doesn’t mean there aren’t risks. There are real concerns, and we need guidelines and guardrails. But as an educational institution, we can either ignore it, which is what a lot of institutions are doing, or we can prepare our students to be successful within this new environment and teach our faculty to use it effectively. Because AI is going to be a life skill. Not just a career skill. A life skill.

A lot of people in education are concerned about AI being used for cheating. How do you address that argument?

Rubin: If you just give a written assignment, “write me a paper on this aspect of World War II,” you are begging for people to use AI to answer it. I don’t mean that as a criticism. We have to show faculty how to change assessment in the age of AI. That’s where our educational series comes in, and I’ve done it in my own classes. It works.

We also created Communities of Practice: open forums where any faculty or staff can come talk about cheating, mental health, sustainability, or whatever concerns them about AI. We have psychologists, education researchers, and technologists. Their charge is to help us create guidance and inform the community.

One of our biggest detractors, someone who was genuinely worried that this would ruin education, recently sent us a note saying she’s excited about the future. I think it’s because she was heard. She realized this is as much about educating her as it is about educating the students. People are so focused on the students, they’re forgetting: we’ve got to educate the educators.

Cheating is not new. It’s been around as long as education. I don’t think we should teach to the group that wants to cheat. We should teach to the students who want to learn. And for those students, AI means they can learn even more, faster. One of our budget planning officers told my team that what used to take him hours, he now does in minutes with Claude. My colleague asked him if he had gone home early. He said no. He got more work done.

What’s next for Syracuse?

Rubin: Claude Code is the number one request we get from our community every single day. We just turned it on for our IT staff as a pilot, and the uptake has been immediate. We’re working with Anthropic on a consumption-based licensing model so the entire university can use whatever Anthropic releases, without having to renegotiate each time something new comes out.

And it’s not just developers using it. One of our classroom development people, who doesn’t know Python, shut his conference room door and started a Claude Code session to prototype control system software. It had been one week since we turned it on. That’s the kind of thing that makes you think: “Okay, this is real.”

When I grew up in the late ’70s and ’80s, I had an encyclopedia. That was it. That was the boundary of what you could know about an aardvark or anything else. Then you got Google, Wikipedia, and now AI. In my household, my boys are 20 and 18, and I don’t allow the words “I don’t know” anymore. There’s no reason not to know. You have access to so much more than any previous generation ever had, and I think that’s an incredible thing.
