Case study | Claude Platform
Tabnine solves developers’ pain points and enhances productivity with Claude
Tabnine, an AI coding assistant, uses Claude to provide explanations, suggestions, and code generation to over 1 million developers every month, while maintaining high customer privacy standards.
With Claude, Tabnine:
- Handles hundreds of thousands of messages per hour, delivering answers up to 50% faster than other models
- Helps with compliance and assures customers their data is safe by using Claude in Amazon Bedrock
- Saw a 20% increase in free-to-paid user conversions
Tabnine helps developers with tasks like debugging code and deciphering API documentation. Brandon Jung, VP of Ecosystem, says, “Think of it as delivering the right suggestion at the right time in the right place. It can help you write, explain, and test code.”
Claude’s versatility allows Tabnine to support developers across various aspects of the software development lifecycle. In addition to helping them understand the codebase they’re working with, Tabnine handles tedious tasks like test generation, refactoring, and migrating code to new versions or languages.
Claude’s security and performance meet Tabnine’s high standards
Tabnine prioritizes privacy, security, and personalization. Initially, the company used a proprietary in-house LLM, but that was a temporary measure. To improve the developer experience, the team searched for a more sophisticated LLM, a search that led them to Claude.
Jung says that during evaluation, the team was impressed by the quality of Claude 3.5 Sonnet’s code explanations and the accuracy of its code completions. Claude also excelled in test generation, covering tricky edge cases buried deep in the code. After evaluating competitors, the team found that Claude delivered superior performance in real-world developer scenarios.
But it was Claude’s security posture that sealed the deal. When evaluating LLMs, Tabnine applies strict criteria for safeguarding customers’ data, a must for users in regulated industries and the EU. Access to Claude in Amazon Bedrock was also key. It enables Tabnine to comply with customers’ security practices, and partnering with a trusted infrastructure provider gives customers additional peace of mind.
Higher conversion rates and lower churn since adding Claude
By integrating Claude, Tabnine has enhanced the value it delivers to individual developers and engineering organizations. The team measures Claude’s impact through real-world usage data on tasks like generating summaries of code or documentation, which Claude completes 50% faster than other models they’ve tested.
Since integrating Claude, Tabnine has seen a 20% increase in free-to-paid user conversions and a 20-30% decrease in monthly customer churn. Customers have shared stories with Jung and his team about Tabnine’s impact, calling it best-in-class. In fact, once customers see its value for coding, they often expand usage into customer service and internal knowledge management, making Tabnine “stickier” within organizations.
Tabnine’s vision for AI in software development
Tabnine envisions a future where development teams use multiple specialized AI models for different coding tasks. The company aims to be the intelligent interface orchestrating these models, with Claude playing a central role. Jung predicts, “In a year, big banks and large companies will have 10+ different specialized Claude models.”
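One simple way to picture that orchestration layer is a router that sends each coding task to a specialized model and falls back to a general-purpose one. Here is a minimal sketch, assuming a plain lookup table keyed by task name. The `ModelRouter` class, the task names, and the stub models are all hypothetical and do not describe Tabnine’s actual architecture.

```python
from typing import Callable, Dict

# Assumption: a "model" is any callable that maps a prompt to a response.
Model = Callable[[str], str]


class ModelRouter:
    """Hypothetical router that picks a model based on the task name."""

    def __init__(self, default: Model) -> None:
        self._default = default  # handles tasks with no specialist
        self._specialists: Dict[str, Model] = {}

    def register(self, task: str, model: Model) -> None:
        """Assign a specialized model to a task, replacing any earlier one."""
        self._specialists[task] = model

    def run(self, task: str, prompt: str) -> str:
        """Send the prompt to the task's specialist, or to the default model."""
        model = self._specialists.get(task, self._default)
        return model(prompt)


def stub_model(name: str) -> Model:
    """Hypothetical stand-in for a real model call; echoes its name and the prompt."""
    return lambda prompt: f"[{name}] {prompt}"


# Hypothetical setup: two specialists plus a general-purpose fallback.
router = ModelRouter(default=stub_model("general"))
router.register("test_generation", stub_model("tests"))
router.register("refactoring", stub_model("refactor"))

print(router.run("test_generation", "cover parse_date"))  # [tests] cover parse_date
print(router.run("documentation", "explain parse_date"))  # [general] explain parse_date
```

Because developers talk only to the router, a team could add or swap a specialized model without changing how requests are made.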
Tabnine is excited about using Claude across the development process, from code generation to documentation. The team is particularly interested in exploring Claude’s latest capabilities, such as its enhanced performance in understanding and generating code. With Claude, Tabnine is at the forefront of AI-assisted software development, driving innovation in how developers and teams work with AI to build better software more efficiently.
