Case study | Claude Enterprise

Tahoe Lead Removal Project cleans up Lake Tahoe with Claude

Industry: Beneficial Deployments
Company size: Small
Product: Claude Enterprise
Location: North America

75% cost savings vs. traditional mining campaign

6 miles of toxic lead cable removed from Lake Tahoe

The Tahoe Lead Removal Project used Claude to analyze decades of technical documentation and regulatory requirements, successfully demonstrating community readiness and convincing AT&T to remove six miles of toxic lead cable from Lake Tahoe.

Key results with Claude:

  • Built comprehensive research foundation from centuries of technical documentation in weeks
  • Analyzed complex environmental reports and legal filings to extract key takeaways without sorting through dozens of pages of legalese
  • Generated environmental reports used in the permitting process across seven regulatory agencies
  • Gathered 832 petition signatures through informed community engagement
  • Demonstrated a feasible removal path, leading AT&T to complete the project in November 2024

Breaking through decades of dense technical documentation

When residents discovered six miles of decommissioned lead telecommunications cables running through Lake Tahoe, they faced a daunting challenge. The cables were laid in 1955 and had been unused since the 1980s, leaving a complex environmental and regulatory puzzle that was compounded by a lawsuit filed in 2021.

The Tahoe Lead Removal Project needed to understand the historical context of these cables, navigate regulatory frameworks across seven agencies, build a deep understanding of the environmental considerations, and present a compelling case for removal.

Critical information existed in historical Bell Systems documents from the 1920s, but the technical papers presented a formidable barrier. ā€œThese technical papers are incredibly dense, and the language used isn’t intuitive to modern readers,ā€ explained project organizer Evan Dreyer. ā€œWe’re talking about extremely long and complex documents where I was essentially looking for a needle in a haystack.ā€

Instead of seeking confrontation, the project adopted a collaborative philosophy focused on steering all parties toward a productive path forward. As its mission statement emphasized: “We don’t blame AT&T, and they are not a villain in this situation. In reviewing the old Bell Labs Technical Journals, we developed a deep respect for the incredible technological innovation these cables represented at the time.”

Selecting Claude for comprehensive document analysis

The team chose Claude for its ability to process large volumes of technical content and provide reliable analysis for stakeholder communications. “When I tried other models, the quality was much lower, especially when it came to report creation. It wasn’t even close,” said Dreyer.

Claude’s document processing capabilities were essential for understanding the cables’ origins and building an objective case for removal. “Claude enabled me to conduct almost all our research by analyzing Bell’s historical papers on submarine telephone lines,” said Dreyer. “Projects were also key, helping me upload multiple papers and compare/crosscheck/demonstrate how Bell Labs thinking changed over time. I used Artifacts to present an objective analysis of this work on our website.”

This historical perspective was crucial for the project’s collaborative approach. Rather than attacking past decisions, the team could present the removal as completing a technological transition that began decades ago. “We needed to maintain complete objectivity in our analysis since any inaccuracies could expose us to legal challenges,” said Dreyer. “Claude’s capabilities were transformative for creating defensible, fact-based research.”
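
One way a group might keep AI-assisted research defensible is to pair each claim with a supporting quote and confirm that the quote appears in the cited paper. The minimal sketch below illustrates that idea; it is not the project’s documented process, and the function names, record fields, and sample text are all hypothetical.

```python
import re


def normalize(text: str) -> str:
    """Lowercase and collapse whitespace so line breaks don't block a match."""
    return re.sub(r"\s+", " ", text).strip().lower()


def unsupported_claims(claims: list[dict], sources: dict[str, str]) -> list[str]:
    """Hypothetical helper: return ids of claims whose quote can't be found."""
    flagged = []
    for claim in claims:
        quote = normalize(claim["quote"])
        source_text = sources.get(claim["source"])
        # Flag an empty quote, an unknown source, or a quote absent from the source.
        if not quote or source_text is None or quote not in normalize(source_text):
            flagged.append(claim["id"])
    return flagged


# Assumption: placeholder text, not taken from any real Bell System paper.
sources = {"paper_a": "The cable core is protected\nby an outer sheath."}
claims = [
    {"id": "c1", "source": "paper_a", "quote": "protected by an outer sheath"},
    {"id": "c2", "source": "paper_a", "quote": "requires no maintenance"},
    {"id": "c3", "source": "paper_b", "quote": "laid in deep water"},
]

print(unsupported_claims(claims, sources))  # ['c2', 'c3']
```

A text match only shows that a quote exists in the source; a person still needs to judge whether it supports the claim.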

Accelerating research and community engagement through AI

Claude transformed the Tahoe Lead Removal Project’s approach to technical analysis and community mobilization, enabling rapid progress across multiple fronts:

  • Historical research: Claude processed Bell Systems technical papers from the 1920s, extracting information about cable design, choice of materials, and original environmental considerations
  • Legal document analysis: Claude helped review complex and convoluted legal filings from both sides, allowing the team to understand arguments and differences in opinion without having to draw their own conclusions or be overly influenced by partisan writing
  • Regulatory preparation: The AI helped synthesize requirements from seven different agencies into comprehensive permit applications, demonstrating removal feasibility
  • Community education: Claude helped translate complex technical information into accessible materials for public engagement and petition drives
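
The regulatory preparation step can be pictured as merging per-agency requirement lists into one checklist that shows which items several agencies share. The rough sketch below assumes the requirements have already been extracted as short labels; the agency names, requirement labels, and function name are hypothetical placeholders rather than the project’s actual permit items.

```python
from collections import defaultdict


def merge_requirements(by_agency: dict[str, list[str]]) -> list[tuple[str, list[str]]]:
    """Hypothetical helper: map each requirement to the agencies that ask for it."""
    agencies_for = defaultdict(set)
    for agency, requirements in by_agency.items():
        for requirement in requirements:
            # Trim and lowercase so differently capitalized labels merge.
            agencies_for[requirement.strip().lower()].add(agency)
    merged = [(req, sorted(names)) for req, names in agencies_for.items()]
    # Most widely shared requirements first, ties broken alphabetically.
    return sorted(merged, key=lambda item: (-len(item[1]), item[0]))


# Assumption: invented agencies and requirements, for illustration only.
by_agency = {
    "Agency A": ["site map", "water quality plan"],
    "Agency B": ["Site map", "disposal plan"],
    "Agency C": ["water quality plan", "site map"],
}

checklist = merge_requirements(by_agency)
for requirement, agencies in checklist:
    print(f"{requirement}: {', '.join(agencies)}")
# site map: Agency A, Agency B, Agency C
# water quality plan: Agency A, Agency C
# disposal plan: Agency B
```

Listing shared items first suggests which documents could be prepared once and reused across applications.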

“Claude helped us decode bureaucracy across 7 agencies, lawsuits, and environmental reports,” said Dreyer. “This was so complex and convoluted across so many disparate sources - but we had one constant tool that allowed us to analyze everything, and move fast in doing so.”

Building bridges through informed advocacy

Claude’s technical analysis enabled the Tahoe Lead Removal Project to achieve what seemed impossible—convincing a major corporation to voluntarily remove environmental hazards after decades of inaction. Using Claude to rapidly analyze complex historical Bell Systems documents and prepare comprehensive permit applications—work that would have taken months manually and been prohibitively expensive to hire professionals for—the project gathered 832 petition signatures demonstrating broad community support.

In September 2024, just days after receiving their first regulatory authorization, AT&T announced plans to proceed with removal. Two months later, the company completed the physical removal of over six miles of lead cable in less than two weeks—ending a 70-year environmental issue.

By using Claude to turn dense 1920s technical papers into actionable insights and regulatory documentation, the project demonstrated that a small community group could match corporate expertise. This preparation allowed the team to approach AT&T as informed stakeholders offering viable solutions rather than adversaries making demands, which made it easier for the company to act decisively.

Democratizing expertise for environmental collaboration

The Tahoe Lead Removal Project’s success with Claude points to a shift in how communities can tackle environmental challenges. By democratizing access to sophisticated technical analysis, AI tools like Claude enable grassroots groups to draw on a level of expertise once exclusive to well-funded organizations.

“Claude transforms your ability to quickly develop expertise on complex issues,” said Dreyer. “For those curious about environmental challenges, these AI tools make sophisticated analysis accessible.” This capability allows communities to move beyond emotional appeals to data-driven advocacy, transforming them from protesters into informed stakeholders who can propose viable solutions.

The project’s methodology of using Claude to synthesize historical documents, regulatory requirements, and technical specifications offers a replicable framework for other communities. “Instead of getting mad, get involved,” said Dreyer. When communities can match corporate expertise with AI-enabled research, environmental challenges become opportunities for collaborative problem-solving rather than prolonged adversarial battles.