Voice of the CEO

TAMKO puts AI to work on its biggest manufacturing problems with Claude

TAMKO Building Products has made asphalt roofing shingles for 82 years, mostly for homes, from its headquarters in Galena, Kansas, and plants across the country. Since January, active Claude users at TAMKO have grown from 26 to 503, more than half the company. Chairman and CEO David Humphreys talked with us about the production line that convinced him to go big on AI, why the real value is in improving how the plants run rather than in office tasks, and the data work that was necessary to let Claude see across every plant.

With AI and Claude, TAMKO:

  • Cut restarts on a key production line by 95%, avoiding about $60 million in new plant capital
  • Gained 5 points of uptime across its roofing lines in 12 months, without extraordinary capital or added maintenance staffing
  • Grew from 26 to 503 active Claude users this year, after a test group of 10 moved its daily work to Claude within weeks
  • Connected Claude to SAP, Salesforce, plant historians (the systems that record plant sensor data), and 47,000 documents through six enterprise Model Context Protocol (MCP) integrations, so Claude sees only what each employee can already see

Anthropic: A roofing manufacturer isn’t the first company people think of when it comes to AI. Where did this start for you?

David Humphreys, TAMKO: It started long before AI. For decades, TAMKO’s culture has been built on the quality teachings of W. Edwards Deming and on Six Sigma. The idea behind both is simple: in manufacturing, variation is the enemy, and data is how you fight it. A line that runs the same way every day makes a good product at a good cost, and a line that drifts doesn’t.
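
The interview does not say which statistical tools TAMKO uses, but one standard way to tell a steady line from a drifting one is a Shewhart individuals control chart. Here is a minimal sketch; the readings and function names are hypothetical.

```python
from statistics import fmean


def individuals_limits(baseline):
    """Return (lower, center, upper) limits for an individuals chart."""
    center = fmean(baseline)
    # Average moving range between consecutive readings estimates short-term noise.
    mr_bar = fmean([abs(b - a) for a, b in zip(baseline, baseline[1:])])
    spread = 2.66 * mr_bar  # standard constant for a moving range of two points
    return center - spread, center, center + spread


def out_of_control(readings, limits):
    """Return the indices of readings outside the control limits."""
    lower, _, upper = limits
    return [i for i, x in enumerate(readings) if x < lower or x > upper]


# Hypothetical readings from a stable period, then from a new shift.
baseline = [100, 101, 99, 100, 102, 98, 100, 100]
limits = individuals_limits(baseline)
print(out_of_control([101, 103, 106, 99], limits))  # [2]
```

The limits come from the line’s own history, so ordinary noise is ignored and only the unusual reading is flagged.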

So we didn’t see generative AI as something separate from how we already run the company. In 2022, we set ourselves a goal of plant processes that largely run themselves: you start a process, and it adjusts and corrects itself toward its target. We had years of data and the discipline to use it, but we were missing an engine that could make sense of such complex data. When I saw what large language models could do in early 2024, I knew that was the missing piece. It’s the most powerful tool for fighting variation we’ve ever had.
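
A process that corrects itself toward a target is, at its simplest, a feedback loop. The sketch below uses a textbook proportional-integral (PI) controller on a simulated first-order process. It is not TAMKO’s control scheme; the gains, time constant, and disturbance are all assumed values.

```python
def run_loop(target, steps=300, dt=1.0, kp=0.8, ki=0.1, tau=10.0, drift=-5.0):
    """Simulate PI control of a first-order process (all parameters assumed)."""
    value, integral = 0.0, 0.0
    history = []
    for step in range(steps):
        error = target - value
        integral += error * dt
        # Proportional term reacts now; integral term removes lasting offset.
        command = kp * error + ki * integral
        # Halfway through, a constant disturbance pushes the process off target.
        disturbance = drift if step >= steps // 2 else 0.0
        value += (dt / tau) * (command + disturbance - value)
        history.append(value)
    return history


history = run_loop(target=50.0)
print(round(history[149], 1), round(history[-1], 1))  # 50.0 50.0
```

The simulated value reaches the target, dips when the disturbance arrives, and returns without anyone changing a setting.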

Was there a moment when you knew this was going to work?

Humphreys: Yes, at our plant in Columbus, Kansas. That plant makes the polyester mat that reinforces our high-end shingles. It melts polyester pellets, pushes them out as thousands of fine filaments, and lays them into a sheet. When a filament breaks, the line must stop and restart. In the winter of 2023 to 2024, we were running as many as 130 restarts a day. It was the most persistent problem in that plant’s history.

The answer was buried in information no one had time to read together: years of process data, engineering drawings, equipment models, and operating manuals, many of them in Italian, because an Italian company built the plant. So the team gave all of it to AI and changed the question they were asking.

We had always found one problem, fixed it, and moved to the next. This time we asked: what should we do? What are the best settings for this whole line, and what are we missing? Then our people took the best ideas to the floor and did the hard work: optimizing production settings, installing new equipment, and adding automated controls.

AI showed us what we had been missing. For example, we had been watching extrusion pressure in the line, and it turned out pressure was really an analog for polyester characteristics and other key factors. This year, Claude went a step further and found that a pump we already owned could act as a real-time gauge of polyester viscosity, which gives us about an hour of warning before a break.

Today that line runs at 95 percent uptime and faster than before, and restarts have dropped to about one for every 1.2 million square feet of mat. We were running out of capacity there and had planned to build another plant. We don’t need to now, which avoids about $60 million of capital. And AI didn’t replace the people who know that line. Our people made the changes. AI did the heavy lifting of figuring out what to change.

Once you went through a pivotal moment with AI, how did you decide where to point to next?

Humphreys: Columbus taught us that the real value of AI is in improving the processes that run our business, not in office productivity. If you’re using AI mostly to write emails and summarize reports, you’re leaving money on the table. So, we picked four business levers with the biggest payback: reliability, inventory, R&D, and pricing.

Reliability comes first, because every point of uptime on one of our roofing lines is worth about a million dollars a year when we’re sold out. We improved five points in the last twelve months, without extraordinary capital or a meaningful change in maintenance staffing. For example, Claude reads our process data along with the notes operators and technicians type up during each shift, sorts out which alarms actually matter, and gives each plant leader the top three issues every morning instead of making them dig. It also worked out how long each equipment component typically lasts before it fails, something we had wanted for years, in about 24 hours. Outside help would have taken months.
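
The interview does not describe how Claude does either analysis. As a rough stand-in, this sketch ranks alarms by the downtime that followed them (a Pareto ranking) and estimates typical component life as a Kaplan-Meier median, which accounts for parts that are still running. All tags, numbers, and function names are hypothetical.

```python
from collections import defaultdict
from fractions import Fraction


def top_issues(alarms, n=3):
    """Rank alarm tags by total downtime; drop tags that cost no downtime."""
    lost = defaultdict(float)
    for tag, downtime_minutes in alarms:
        lost[tag] += downtime_minutes
    ranked = sorted(lost, key=lost.get, reverse=True)
    return [tag for tag in ranked if lost[tag] > 0][:n]


def median_life(records):
    """Kaplan-Meier median from (hours, failed) pairs; None if never reached."""
    at_risk, survival = len(records), Fraction(1)
    # At tied times, failures are processed before still-running (censored) parts.
    for hours, failed in sorted(records, key=lambda r: (r[0], not r[1])):
        if failed:
            survival *= Fraction(at_risk - 1, at_risk)
            if survival <= Fraction(1, 2):
                return hours
        at_risk -= 1
    return None


# Hypothetical data: the most frequent alarm costs no downtime at all.
alarms = [("oven_temp", 0), ("oven_temp", 0), ("oven_temp", 0), ("web_break", 35),
          ("coater_level", 12), ("web_break", 20), ("cutter_jam", 18), ("granule_feed", 4)]
records = [(900, True), (1100, False), (1300, True),
           (1500, True), (1800, False), (2100, True)]
print(top_issues(alarms))    # ['web_break', 'cutter_jam', 'coater_level']
print(median_life(records))  # 1500
```

Neither function reads free-text shift notes, which is the part a language model would add.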

Inventory is the second lever. For example, Claude helped us set smarter reorder points for raw materials than our ERP system could, which cut inventory by $2.5 million in our pilot group, with $5 to $6 million more expected. For maintenance parts, a problem we had tried to solve for more than 50 years, our people analyzed 61,000 part numbers across every plant to find duplicates and items we no longer need. Non-programmers are now building their own tools to move parts between plants and cancel orders we don’t need.
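
TAMKO’s actual methods are not described, but both tasks have textbook starting points. This sketch uses the standard reorder point formula (lead-time demand plus safety stock, assuming independent, roughly normal demand and lead time) and flags duplicate candidates by normalizing manufacturer part numbers. The inputs and function names are hypothetical.

```python
import re
from collections import defaultdict
from math import sqrt
from statistics import NormalDist


def reorder_point(demand, demand_sd, lead_days, lead_sd, service_level):
    """Expected lead-time demand plus safety stock (normality assumed)."""
    z = NormalDist().inv_cdf(service_level)
    # Variation in both daily demand and lead time adds to the needed buffer.
    lead_demand_sd = sqrt(lead_days * demand_sd**2 + demand**2 * lead_sd**2)
    return demand * lead_days + z * lead_demand_sd


def duplicate_candidates(parts):
    """Group internal IDs whose manufacturer numbers match after normalizing."""
    groups = defaultdict(list)
    for internal_id, manufacturer_number in parts:
        key = re.sub(r"[^A-Z0-9]", "", manufacturer_number.upper())
        groups[key].append(internal_id)
    return {key: ids for key, ids in groups.items() if len(ids) > 1}


# Hypothetical inputs: 40 units/day, 9-day lead time, 95% cycle service level.
print(round(reorder_point(40, 6, 9, 1, 0.95)))  # 432
parts = [("P-1001", "6205-2RS"), ("P-7734", "6205 2rs"), ("P-8120", "B42")]
print(duplicate_candidates(parts))  # {'62052RS': ['P-1001', 'P-7734']}
```

Less variation in demand or lead time lowers the reorder point directly, which is one way steadier processes free up inventory.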

In R&D, Claude acts as a thought partner. When we developed HailGuard, our newest shingle, the team considered two and a half times as many raw materials as it did for the product it replaces, tested 50 percent more formulations, and cut the development cycle in half. Pricing is where we’re headed next.

How did you bring people along, from the plant floor to the lab?

Humphreys: We treated it as a team sport from the start, because our people range from high school graduates running production crews to people with advanced degrees, and we needed all of them. In January 2025, our manufacturing VP gave a simple mandate: use it ten times a day and get used to it. That July we held our first virtual AI Summit, with 16 of our own people presenting real use cases and more than 200 employees dialed in. Every summit asks the same three questions: what was the business problem, how did we apply AI, and what was the value? We’ve run five, and the most recent was our first to feature agents doing real work.

Late last year, we gave Claude to a test group of ten people, and within weeks they had moved nearly all of their daily work to it, so we rolled Claude out company-wide in January. Some people on the floor were nervous about it at first, but now they see how much easier it makes their jobs. I’ve never had so little resistance to a new thing in my life.

The hardest habit to change is how we were all taught to look things up. We learned the card catalog method: go to the library, find the books, take notes, write the outline. With AI, you hand that work to an intern and tell them where to look. The bigger shift is letting AI tell you what to do, instead of assuming you already know.

We also rewarded the people who led the way. I like to say the prize for winning the pie-eating contest is more pie. Columbus had an assistant general manager who was part of that breakthrough, so I took him out of the plant and made him our evangelist. Today he’s leading our AI Operations Task Force, going plant by plant to show people how it’s done.

“Our people made the changes. AI did the heavy lifting of figuring out what to change.”
David Humphreys, Chairman and CEO, TAMKO

Beyond the people, what structure did you put in place to make it stick?

Humphreys: We gave AI real owners, the same way we would any other operational priority. An AI Architect inside IT builds and secures the connections to our systems, and an executive steering committee meets monthly to make sure we spend first on the work with the biggest payback. Our Six Sigma black belts, mostly quantitative people, became AI and Six Sigma leads, because they were the best equipped to drive it, and the AI Operations Task Force works with engineers and operators plant by plant.

Training runs from two hours for the basics to about 40 hours for people building with Claude Code, with lunch and learns every two weeks and a monthly session for our most advanced users.

What’s the practical first step you’d recommend?

Humphreys: Data. Because AI is only as useful as what it can see. We connected Claude to SAP, Salesforce, the systems that record sensor data from our plants, and the SharePoint libraries that hold our manuals and procedures, using the Model Context Protocol and Retrieval Augmented Generation. Behind that sits a single knowledge base across every plant, with about 350,000 sensor tags and 47,000 documents. It’s secure by design, so Claude can only see what the employee using it can already see.
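
One common way to get that property is to filter documents by the employee’s permissions before retrieval ranks anything. The sketch below assumes group-based access and swaps in simple keyword overlap for a real search index. It is not TAMKO’s design or an MCP API, and the documents, groups, and names are hypothetical.

```python
from dataclasses import dataclass


@dataclass(frozen=True)
class Doc:
    title: str
    text: str
    allowed_groups: frozenset  # assumption: access is granted by group


def retrieve(query, user_groups, docs, k=2):
    """Return titles of the top k matching documents the user may read."""
    # Filter first, so restricted text never reaches ranking or the model.
    visible = [d for d in docs if d.allowed_groups & user_groups]
    terms = set(query.lower().split())
    scored = [(len(terms & set(d.text.lower().split())), d) for d in visible]
    scored.sort(key=lambda pair: pair[0], reverse=True)
    return [d.title for score, d in scored[:k] if score > 0]


# Hypothetical knowledge base.
docs = [
    Doc("Pump manual", "pump maintenance schedule and torque limits",
        frozenset({"maintenance", "engineering"})),
    Doc("Pump quote", "pump supplier pricing", frozenset({"procurement"})),
    Doc("Safety SOP", "lockout procedure before pump maintenance",
        frozenset({"maintenance"})),
]
print(retrieve("pump maintenance", {"maintenance"}, docs))  # ['Pump manual', 'Safety SOP']
print(retrieve("pump maintenance", {"procurement"}, docs))  # ['Pump quote']
```

The same question returns different sources for different employees because access is enforced in code rather than left to the model.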

We first built those connections one plant at a time, and it became clear that would take too long, because our plants have so much in common. So we built six shared connections for the whole company instead. When AI knows your plants, you stop telling it what to do. It starts telling you.
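
A shared connection can work when plants measure the same things under different local names. As a minimal sketch, assuming a lookup table from common metric names to each plant’s sensor tags, one function serves every plant. The plants, tags, values, and function name are hypothetical, and a dictionary stands in for the sensor database.

```python
# Assumption: each plant's local tags are mapped once to common metric names.
TAG_MAP = {
    "plant_a": {"line_speed": "A.L1.SPD", "oven_temp": "A.L1.TMP"},
    "plant_b": {"line_speed": "B_LINE1_SPEED"},
}
# Hypothetical stand-in for the system that records sensor data.
LATEST = {"A.L1.SPD": 610.0, "A.L1.TMP": 205.0, "B_LINE1_SPEED": 585.0}


def read_metric(metric, plants=None):
    """Return {plant: latest value}, skipping plants that lack the metric."""
    selected = TAG_MAP if plants is None else plants
    return {
        plant: LATEST[TAG_MAP[plant][metric]]
        for plant in selected
        if metric in TAG_MAP[plant]
    }


print(read_metric("line_speed"))  # {'plant_a': 610.0, 'plant_b': 585.0}
print(read_metric("oven_temp"))   # {'plant_a': 205.0}
```

In this arrangement, adding a plant means adding mapping entries rather than building another connection, and cross-plant comparisons take a single call.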

With all of that in place, how do you know it’s actually paying off?

Humphreys: It shows up in the plants and on the balance sheet: a plant we don’t have to build, five more points of uptime, millions of dollars out of inventory, and a new shingle developed in half the time. We’ve also retired three software tools whose work Claude now does.

We compete against companies many times our size, and we’ve stayed competitive because we’ve used automation and data for 25 or 30 years. This is how we keep competing with scale. Claude lets us analyze complexity in our manufacturing systems that would have taken many people years of work, if we could have done it at all.

What is your advice to other CEOs?

Humphreys: Commit to it, burn the ships, and don’t look back. Put dedicated people on it, connect your data first, and aim it at your most important problems. Don’t automate a bad process; fix the process first. Celebrate the wins loudly and share what works between teams. Then train people, build their trust, and teach Claude the specifics of your business, because that’s when it stops being a lookup tool and starts telling you how to run.

“Commit to it, burn the ships, and don’t look back. Put dedicated people on it, connect your data first, and aim it at your most important problems. Don’t automate a bad process; fix the process first. Celebrate the wins loudly and share what works between teams.”
David Humphreys, Chairman and CEO, TAMKO