Case study | Claude Platform

How Tasklet built 24/7 business automation with Claude

Industry: Software
Company size: Startup
Product: Claude Platform
Location: North America

450,000 agent actions per day, executed across thousands of customer agents

160% revenue growth, month over month

Most workflow automation tools require users to think like programmers: map every branch, handle every edge case, start over when something unexpected happens. Productivity startup Tasklet takes a different approach. Users describe what they want an agent to do and the agent reasons through how to get it done. And because everything runs in the cloud, the agents keep working 24x7 even when you close your laptop.

With Claude, Tasklet achieved:

  • 160% month-over-month revenue growth, reaching over $2.5M ARR within five months of launch
  • 450,000 agent actions executed per day across all customer agents
  • 2,000 new agents created daily by users automating everything from email triage to revenue reconciliation
  • The ability to connect to any SaaS product or API via 3,000+ pre-built integrations, the Model Context Protocol (MCP), browser use, and an AI-powered feature that builds API connectors for new services on demand
  • A five-engineer team shipping production code 4+ times per day, supported by Claude Code

The challenge

From email triggers to a general-purpose agent

Tasklet grew out of Shortwave, an AI-powered email client the same team started building in 2022. Shortwave users kept asking for one thing: “Can the AI just run automatically?” They wanted their inbox to trigger a HubSpot update, a Notion edit, or a Slack message, without having to open a chat window every time.

The team started building that, then realized the idea was bigger than email. If an agent could trigger on inbox events, it could trigger on anything: webhooks, schedules, RSS feeds, form submissions. And if it was running unattended in the cloud, it didn’t need to live inside an email client at all. In June 2025 the team started writing Tasklet from scratch. By July they had their first paying customers, and by October they launched publicly.

By the time the team started on Tasklet, they had years of production experience with every major model family. They found that most models handle single-turn questions well; the gap between models shows up when a task requires iteration.

The solution

Selecting Claude for multi-step reasoning

From the start, the team made a deliberate architectural choice: let the model reason through the workflow rather than constrain it with predefined logic. “What if the workflow goes away and you just let the agent reason about what to do?” said Andrew Lee, Tasklet’s CEO and a co-founder of Firebase. “The argument in the past was that this approach isn’t reliable enough because the models aren’t smart enough. But the models are smart enough now.”
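
To make that choice concrete, here is a minimal sketch of an agent loop in which the model, not a fixed branch diagram, picks each next step. It is not Tasklet’s code or Claude’s API. The names Step, run_agent, read_email, and lookup_contact, the step budget, and the sample data are all hypothetical, and a scripted function stands in for the model call.

```python
from dataclasses import dataclass, field
from typing import Optional


@dataclass
class Step:
    """Hypothetical model output: a tool call, or a final answer if tool is None."""
    tool: Optional[str] = None
    args: dict = field(default_factory=dict)
    answer: Optional[str] = None


def run_agent(model, tools, goal, max_steps=10):
    """Ask the model for a step, run the tool, record the result, and repeat."""
    history = [("goal", goal)]
    for _ in range(max_steps):  # assumed budget so an unattended run always ends
        step = model(history)
        if step.tool is None:
            return step.answer, history
        try:
            result = tools[step.tool](**step.args)
        except Exception as exc:
            # Record the failure in the history so the model can react to it.
            result = f"error: {exc}"
        history.append((step.tool, result))
    raise RuntimeError("step budget exhausted")


def scripted_model(history):
    """Stand-in for an LLM: chooses the next step from the latest history entry."""
    last_name, last_result = history[-1]
    if last_name == "goal":
        return Step(tool="read_email")
    if last_name == "read_email":
        return Step(tool="lookup_contact", args={"email": last_result["from"]})
    return Step(answer=f"Draft a reply to {last_result}")


# Hypothetical tools and data.
CONTACTS = {"ada@example.com": "Ada"}
TOOLS = {
    "read_email": lambda: {"from": "ada@example.com"},
    "lookup_contact": lambda email: CONTACTS[email],
}

answer, history = run_agent(scripted_model, TOOLS, "triage my inbox")
print(answer)  # Draft a reply to Ada
```

In this sketch, run_agent knows nothing about email or contacts. The order of operations comes entirely from the model’s decisions, so the quality of those decisions determines whether the task succeeds.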

“For tasks where it’s not just one question and one response, but where you need to call a tool, think, and iterate, the other models get off track after a few iterations,” Lee said. “Claude can just iterate a lot longer at a high quality level.”

That difference compounds in practice. A Tasklet agent might make dozens or hundreds of tool calls to complete a single task: reading an email, looking up a contact in a CRM, drafting a reply, checking a calendar, updating a spreadsheet. A small reliability gap at each step becomes a large success-rate gap over a full workflow.
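
A rough calculation shows the scale of the effect. This sketch assumes each step succeeds independently with the same probability and that one failed step sinks the whole workflow, which is a simplification. The per-step rates, step counts, and the name workflow_success are illustrative assumptions, not measurements of any model.

```python
def workflow_success(step_success: float, steps: int) -> float:
    """Probability that all steps succeed, assuming independent steps and no retries."""
    return step_success ** steps


# Hypothetical per-step success rates and workflow lengths.
for rate in (0.99, 0.999):
    for steps in (10, 100):
        total = workflow_success(rate, steps)
        print(f"{rate:.1%} per step, {steps} steps: {total:.0%} end to end")
```

Under these assumptions, a 99% per-step rate finishes a 100-step workflow about 37% of the time, while 99.9% finishes it about 90% of the time. A gap of less than one percentage point per step grows to more than 50 points end to end.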

Every LLM call in Tasklet’s product goes to a Claude model. Standard business workflows run on Claude Sonnet 4.6; users tackling complex, multi-step reasoning can step up to Claude Opus 4.6 with extended thinking. The team found Claude particularly reliable in unattended operation because it takes careful, considered actions when uncertain. “Safety and reliability matter a lot when agents are running autonomously without human oversight,” Lee noted.

The outcome

Connected agents that run overnight

Every Tasklet agent is a long-lived Claude conversation built around three core capabilities. Connections give it reach: 3,000+ pre-built integrations, plus the ability to have Claude read API documentation on the fly and construct a working connector for any HTTP service. Triggers give it autonomy: the agent fires automatically on a schedule or in response to events like a new email, a webhook, or a calendar entry. And computer use gives it a fallback: when no API exists, Claude spins up a browser in a cloud VM and navigates the web interface directly.
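
One way to picture how the three capabilities fit together is the minimal sketch below. It is not Tasklet’s implementation: Service, Agent, choose_route, the event names, and the sample services are hypothetical. Explicit rules stand in here for decisions the model would reason through.

```python
from dataclasses import dataclass, field
from typing import Optional


@dataclass
class Service:
    """Hypothetical description of an external product the agent must reach."""
    name: str
    has_prebuilt_integration: bool = False
    has_http_api: bool = False


def choose_route(service: Service) -> str:
    """Pick how to reach a service."""
    if service.has_prebuilt_integration or service.has_http_api:
        return "connection"  # pre-built integration or generated connector
    return "browser"  # computer use, when no API exists


@dataclass
class Agent:
    """Hypothetical long-lived agent whose conversation persists across events."""
    triggers: set
    conversation: list = field(default_factory=list)

    def handle(self, event: str, service: Service) -> Optional[str]:
        if event not in self.triggers:
            return None  # ignore events this agent is not subscribed to
        route = choose_route(service)
        self.conversation.append((event, service.name, route))
        return route


agent = Agent(triggers={"new_email", "webhook"})
agent.handle("new_email", Service("crm", has_prebuilt_integration=True))
agent.handle("webhook", Service("legacy_portal"))
agent.handle("calendar_entry", Service("crm", has_prebuilt_integration=True))
print(agent.conversation)
```

The conversation records two entries because the third event matches no trigger. The legacy portal has neither an integration nor an API, so it falls through to computer use.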

Computer use, along with the recently launched Instant Apps feature, is where Lee sees Claude’s latest models pulling furthest ahead. Instant Apps lets agents generate live, interactive web applications connected to the user’s real data. A user can ask for a marketing dashboard and get one in minutes, wired directly to their accounts. The feature relies on Claude’s code generation to produce functional UI rather than static output, something Lee says wasn’t possible with earlier models.

The Tasklet team also uses Claude Code for all internal development. With five engineers, the team has shipped major architectural releases roughly every three weeks since launch. “It’s amazing what we can do with five engineers and Claude Code,” Lee said.

Five months in, Tasklet is growing revenue 160% month over month. Customer agents are executing 450,000 tool calls per day, and users are creating roughly 2,000 new agents daily. Use cases include intelligent email triage, revenue reconciliation across tools like Stripe and Ramp, multi-source research, deal desk pipelines, and competitor monitoring. One customer built an entire multi-agent back-office system for a venture capital firm in under a week.

What stands out in customer feedback is speed to value. Users report working automations in minutes, not the days or weeks a traditional workflow build would take.

Tasklet’s roadmap is shaped by the same bet that started the company: every model improvement from Anthropic makes the product better without a rewrite. Near-term work includes team workspaces, shared agents, and faster, cheaper computer use. The longer-term vision is what Lee calls the “Cloud Agent OS”: a primary workspace where business users consume other software through agents rather than switching between interfaces.

“2025 was the year of coding agents,” Lee said. “We think 2026 will be the year of general-purpose knowledge work agents.”

“Claude can just iterate a lot longer at a high quality level.”
Andrew Lee, CEO, Tasklet