TELUS, a leading communications technology company headquartered in Canada, is empowering team members by integrating Claude into everyday workflows, unlocking new levels of experimentation, creativity and productivity across the organization.
“In just a couple of years, we’ve transformed how 57,000 team members work — with teams creating over 13,000 custom AI solutions and engineering shipping code 30% faster. Our partnership with Anthropic has been invaluable. Their commitment to building reliable, ethical AI aligns perfectly with our vision for democratizing AI access while maintaining trust and safety,” said Jaime Tatis, Chief AI Officer, TELUS.
Key AI results at TELUS:
- 13,000+ custom AI solutions created by team members across all departments
- 57,000 team members actively using generative AI in their work
- 40 minutes saved per AI interaction, with 500,000+ hours saved to date
- 47 large-scale GenAI solutions that have driven over $90 million in benefits to date
- 30% faster code shipping by engineering teams
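To put these figures in proportion, here is a rough back-of-the-envelope sketch. It assumes that all reported hours come from interactions saving 40 minutes each, and that usage and benefits are spread evenly. TELUS does not state either assumption, so the outputs are illustrative averages rather than reported results.

```python
# Figures from the results list ("+" and "over" values are treated as lower bounds).
HOURS_SAVED = 500_000
MINUTES_SAVED_PER_INTERACTION = 40
ACTIVE_USERS = 57_000
BENEFITS_DOLLARS = 90_000_000  # the currency is not specified in the article
LARGE_SOLUTIONS = 47

# Assumption: every saved hour comes from 40-minute-per-interaction savings.
implied_interactions = HOURS_SAVED * 60 // MINUTES_SAVED_PER_INTERACTION

# Assumption: usage and benefits are evenly distributed (simple averages).
interactions_per_user = implied_interactions / ACTIVE_USERS
benefit_per_solution = BENEFITS_DOLLARS / LARGE_SOLUTIONS

print(f"{implied_interactions:,} interactions")             # 750,000 interactions
print(f"{interactions_per_user:.1f} per team member")       # 13.2 per team member
print(f"${benefit_per_solution / 1e6:.2f}M per solution")   # $1.91M per solution
```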
Solving the enterprise complexity challenge
As a company serving 20 million global customers across telecommunications, healthcare, agriculture, security and digital solutions, TELUS operates in a complex ecosystem of hundreds of specialized and vastly different technology systems. This fragmentation initially created barriers to innovation and collaboration.
“Imagine trying to orchestrate a symphony where each musician speaks a different language,” explained Justin Watts, Distinguished Engineer at TELUS. “Before generative AI, connecting these systems required complex custom integrations that were prohibitively expensive and time-consuming. AI now serves as a universal translator between systems, understanding their different languages and creating connections that weren’t possible before. This breakthrough has eliminated silos, transforming how our teams collaborate and share information.”
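A simple count suggests why custom integrations become so expensive. The sketch below compares wiring every pair of systems directly with connecting each system once to a shared translation layer. The system counts are hypothetical (the article says only "hundreds"), and the all-pairs case is an upper bound, since in practice not every system needs to talk to every other.

```python
from math import comb


def point_to_point(n: int) -> int:
    """One custom integration per pair of systems: n * (n - 1) / 2."""
    return comb(n, 2)


def shared_layer(n: int) -> int:
    """One connector per system to a common translation layer."""
    return n


# Hypothetical system counts, chosen only for illustration.
for n in (10, 100, 200):
    print(n, point_to_point(n), shared_layer(n))
# 10 45 10
# 100 4950 100
# 200 19900 200
```

Pairwise integrations grow quadratically with the number of systems, while connectors to a shared layer grow linearly.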
Building Fuel iX
Rather than simply adopting publicly available AI tools when GenAI first came to market, TELUS built Fuel iX, a proprietary generative AI platform that has become the backbone of the company’s AI transformation. Fuel iX was designed with a “choice-first” philosophy: it gives team members a secure, flexible environment in which to pick the cutting-edge AI model best suited to each task, including Anthropic’s Claude models.
“When TELUS gave our team access to multiple AI models through Fuel iX, Claude became the overwhelming choice,” said Watts. “The platform processes 100 billion tokens monthly, and Claude is the preferred model for some of our most complex and creative tasks.”
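One way to picture a “choice-first” platform is as a gateway that suggests a default model per task, lets the user override it and tallies usage per model. The following is a minimal sketch of that pattern, not Fuel iX’s actual design. The `ModelGateway` class, the model labels, the task names and the stub backends are all hypothetical, and word counts stand in for real tokenization.

```python
from collections import Counter
from dataclasses import dataclass, field
from typing import Callable, Dict, Optional

# A backend takes a prompt and returns a reply.
Backend = Callable[[str], str]


@dataclass
class ModelGateway:
    """Hypothetical multi-model gateway; not the Fuel iX API."""

    backends: Dict[str, Backend]
    defaults: Dict[str, str]  # task name -> suggested model
    usage: Counter = field(default_factory=Counter)

    def complete(self, prompt: str, task: str, model: Optional[str] = None) -> str:
        # An explicit user choice takes priority over the task default.
        name = model or self.defaults.get(task)
        if name not in self.backends:
            raise ValueError(f"no approved model for task {task!r}")
        reply = self.backends[name](prompt)
        # Assumption: word count is a crude stand-in for token count.
        self.usage[name] += len(prompt.split()) + len(reply.split())
        return reply


# Stub backends that echo the prompt instead of calling a real model.
gateway = ModelGateway(
    backends={
        "claude": lambda p: f"[claude] {p}",
        "model-b": lambda p: f"[model-b] {p}",
    },
    defaults={"coding": "claude", "summary": "model-b"},
)

gateway.complete("Refactor this function", task="coding")                 # default
gateway.complete("Summarize this memo", task="summary")                   # default
gateway.complete("Summarize this memo", task="summary", model="claude")   # override
print(gateway.usage.most_common())  # [('claude', 14), ('model-b', 7)]
```

Routing every request through one entry point restricts access to approved models and shows which models people actually choose.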
Fuel iX proved so successful internally that TELUS made it available to customers as well. TELUS’ GenAI Customer Support tool, powered by Fuel iX, became the first in the world to achieve ISO 31700-1 Privacy by Design certification, reflecting the company’s commitment to building AI solutions that prioritize data protection and user trust from the ground up.
Why TELUS chose Claude to power innovation
Claude’s appeal came from its seamless integration into existing workflows and its strong instruction-following capabilities. Developers could use Claude within the tools they already preferred, such as GitHub Copilot, Cline and VS Code. “Developers don’t want to abandon the tools they already love and switch to something completely new. Claude enhances these existing tools, making them more powerful without disrupting the creative process,” Watts explained.
As a global leader in the ethical and human-centric use of AI, TELUS is proud to partner with organizations that share its philosophy. Like TELUS, Anthropic understands that success depends on embedding responsibility into data architecture, governance and workflows. Earlier this year, TELUS and Anthropic were among the first organizations in the world to submit reports under the Hiroshima AI Process (HAIP) Reporting Framework, sharing proven approaches and best practices for safe and trustworthy AI development in alignment with the G7 AI Code of Conduct.
From code assistance to custom AI solutions
TELUS puts Claude to work in two main ways. Developers use it through tools such as GitHub Copilot, Cline and Claude Code for software development, while team members in every department use Fuel iX to create custom AI solutions tailored to their specific needs.
The results have been remarkable. Team members have built AI solutions that look up HR policies, translate in real time, surface brand guidelines and provide conversation coaching.
This scale of grassroots innovation is powered in part by the Model Context Protocol (MCP), an open standard for connecting AI models to external tools and data sources, which Watts described as “the most transformative technology to impact TELUS in decades.” MCP enables Claude to connect previously incompatible business systems, eliminating the complex integration work that would otherwise have put these team-built solutions out of reach.
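MCP works by wrapping each business system in a server that describes its tools and answers JSON-RPC 2.0 requests such as `tools/list` and `tools/call`. The sketch below shows the shape of that exchange using only the standard library. It is a simplification rather than TELUS’ implementation: the `lookup_hr_policy` tool and its data are hypothetical, and the initialization handshake, transport and authentication are omitted.

```python
import json

# Hypothetical stand-in for an internal HR system.
HR_POLICIES = {"vacation": "Placeholder text for the vacation policy."}

# Hypothetical tool definition; inputSchema is a JSON Schema object.
TOOL = {
    "name": "lookup_hr_policy",
    "description": "Return the HR policy text for a topic.",
    "inputSchema": {
        "type": "object",
        "properties": {"topic": {"type": "string"}},
        "required": ["topic"],
    },
}


def handle(raw: str) -> str:
    """Answer one JSON-RPC request with a JSON-RPC response."""
    request = json.loads(raw)
    response = {"jsonrpc": "2.0", "id": request["id"]}
    params = request.get("params", {})

    if request["method"] == "tools/list":
        # Lets the client discover what this system can do.
        response["result"] = {"tools": [TOOL]}
    elif request["method"] == "tools/call":
        if params.get("name") != TOOL["name"]:
            response["error"] = {"code": -32602, "message": "Unknown tool"}
        else:
            topic = params.get("arguments", {}).get("topic")
            text = HR_POLICIES.get(topic)
            # A failed lookup is reported in the result so the model can see it.
            response["result"] = {
                "content": [{"type": "text", "text": text or "No such policy."}],
                "isError": text is None,
            }
    else:
        response["error"] = {"code": -32601, "message": "Method not found"}
    return json.dumps(response)


call = {
    "jsonrpc": "2.0",
    "id": 1,
    "method": "tools/call",
    "params": {"name": "lookup_hr_policy", "arguments": {"topic": "vacation"}},
}
reply = json.loads(handle(json.dumps(call)))
print(reply["result"]["content"][0]["text"])
```

Because every server exposes the same discovery and call methods, a system wrapped once can be reused by any MCP-compatible client. A production server would normally be built on an official MCP SDK.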
Transforming how team members work and innovate
Claude has turned TELUS’ “everyone should be a builder” philosophy from aspiration into reality. Previously, team members with breakthrough ideas often faced technical barriers that took months of support from development teams to overcome. Now, innovation happens in real time.
With AI, engineering teams are shipping code 30% faster and removing bottlenecks across development, planning and resource allocation. Meanwhile, team members across the company are building their own AI solutions that drive business results and improve the customer experience. Senior leaders who haven’t written code in decades are now creating Slack applications that streamline daily operations, and some even include dad jokes.
Watts shared, “This democratized access to AI creates a ripple effect: when every team member can be an innovator, our customers greatly benefit from improved products and services.”
Building the future of enterprise AI
As TELUS extends Claude into operational areas such as finance, planning and program management, it remains guided by a commitment to responsible innovation, which includes deliberately choosing partners that share its ethical standards.
“We’re rooting for Anthropic because we believe responsible AI development must win out in the market,” said Watts. This commitment extends beyond TELUS’ own operations. The company is actively shaping Canada’s AI future and driving nationwide adoption by helping businesses of all sizes unlock their AI potential with Fuel iX, a safe, secure and flexible solution that offers access to cutting-edge models like Claude.
Looking ahead, TELUS envisions Claude enabling seamless information flow across its complex organization, creating new opportunities for collaboration and helping team members work more productively and find innovative ways to solve business challenges. With more than 13,000 custom AI solutions already deployed and the number still growing, TELUS aims to build a workforce where AI amplifies human creativity at every level, proving that large organizations can embrace transformative technology without compromising their fundamental values.
