Case study | Claude Platform

Thomson Reuters enhances tax guidance with Claude in Amazon Bedrock

Industry: Legal
Company size: Large
Product: Claude Platform
Partner: AWS
Location: North America

3,000+ subject matter experts' knowledge delivered
150 years of authoritative content leveraged

Thomson Reuters uses Claude in Amazon Bedrock as part of its strategy for powering CoCounsel, the AI platform that helps legal and tax professionals synthesize expert knowledge and deliver comprehensive advice to clients.

With Claude, Thomson Reuters:

  • Powers AI features that deliver expertise from 3,000+ subject matter experts to users across all domains
  • Runs a comprehensive Retrieval-Augmented Generation (RAG) architecture it built for tax and legal analysis
  • Processes complex contracts and tax documents on the secure, extensive, and reliable AWS Global Cloud Infrastructure
  • Maintains rigorous accuracy through expert validation
  • Implements prompt caching for efficient processing
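
The case study does not describe how the RAG architecture is built, but the general pattern can be sketched as follows: retrieve expert-written passages, place them in the prompt, and flag citations that do not trace back to a retrieved passage. Everything here is an illustrative assumption rather than Thomson Reuters' design: the Passage record, the function names, the prompt wording, and the placeholder corpus are hypothetical, and simple keyword overlap stands in for the embedding or search index a production system would likely use.

```python
import re
from dataclasses import dataclass


@dataclass(frozen=True)
class Passage:
    """Hypothetical record for one piece of expert-authored content."""
    source_id: str
    text: str


def keywords(text: str) -> set[str]:
    # Keep lowercase words longer than three characters as a crude stop-word filter.
    return {w for w in re.findall(r"[a-z0-9]+", text.lower()) if len(w) > 3}


def retrieve(question: str, corpus: list[Passage], k: int = 2) -> list[Passage]:
    # Assumption: keyword overlap replaces a real embedding or search index.
    query = keywords(question)
    scored = [(len(query & keywords(p.text)), p) for p in corpus]
    scored.sort(key=lambda pair: pair[0], reverse=True)
    # Return at most k passages, dropping any with no overlap at all.
    return [p for score, p in scored[:k] if score > 0]


def build_prompt(question: str, passages: list[Passage]) -> str:
    # Label each passage so the model can cite it; the wording is hypothetical.
    context = "\n".join(f"[{p.source_id}] {p.text}" for p in passages)
    return (
        "Answer using only the sources below and cite them as [id].\n\n"
        f"{context}\n\nQuestion: {question}"
    )


def unknown_citations(answer: str, passages: list[Passage]) -> set[str]:
    # Cited ids that were never retrieved; these would be flagged for an expert.
    cited = set(re.findall(r"\[([^\]]+)\]", answer))
    return cited - {p.source_id for p in passages}


# Placeholder content only, not real tax or legal guidance.
corpus = [
    Passage("doc-1", "Placeholder note about depreciation schedules for equipment."),
    Passage("doc-2", "Placeholder note about indemnification clauses in contracts."),
]
hits = retrieve("How do depreciation schedules work?", corpus)
print([p.source_id for p in hits])  # ['doc-1']
```

A citation check like this only confirms that a cited source was retrieved; whether the source supports the claim is the kind of judgment left to expert validation.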

Building AI solutions that exceed professional standards

Thomson Reuters needed an AI solution that could draw on their vast professional knowledge base while meeting strict accuracy and reliability requirements. The goal was to help users discover expertise from more than 3,000 domain experts and over 150 years of authoritative content without lowering those standards.

"We combine real expert human knowledge with advanced technology," said Joel Hron, CTO at Thomson Reuters. "We have experts across many different domains generating content and workflows. For us, AI is a tool to facilitate the distribution of that expertise through our software."

Choosing Claude in Amazon Bedrock for enterprise AI

After extensive evaluation against automated and human expert benchmarks, Thomson Reuters selected Claude. Their choice to deploy Claude in Amazon Bedrock emerged from three key factors:

To start, Anthropic's focus on safety aligned with their values. Hron said, "What drew me to Anthropic early on was their stance on safety and ethics—that really aligned with our core ideologies."

In addition, Claude consistently met their rigorous standards. Hron explained, "The risk of providing wrong advice is substantial, so our quality thresholds are extraordinarily high. The partnership with Anthropic has been exceptional—their guidance and support have helped our engineering teams maximize the models."

Finally, deploying Claude in Amazon Bedrock provided significant enterprise advantages. Amazon Bedrock enables Thomson Reuters to rapidly test and deploy new Claude models while maintaining strict security standards. Hron noted, "The continuity of services for our engineering teams is helpful—they can leverage data easily and use existing AWS playbooks. From a security and governance standpoint, it allows us to be more transparent with customers about how we're controlling AI."

The integration with Amazon Bedrock also streamlined development. Hron said, "We're a very close partner of AWS as well, so leveraging that partnership has been a helpful synergy for us." Their engineering teams can now test new models and features quickly, with Bedrock providing the security infrastructure that sensitive professional data requires. "Amazon Bedrock lets us test new models the day they're released. It's essential to our development process," he added.
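
One reason same-day testing can be practical is that a shared request format reduces trying a new model to changing its ID. The sketch below assumes the Bedrock Converse API as exposed by a boto3 "bedrock-runtime" client; the case study does not say which API Thomson Reuters uses. The function names, the phrase-matching grader, and the 0.95 threshold are hypothetical stand-ins for a real automated benchmark.

```python
def ask(client, model_id: str, question: str) -> str:
    # Assumption: client is boto3.client("bedrock-runtime") or an equivalent stub.
    response = client.converse(
        modelId=model_id,
        messages=[{"role": "user", "content": [{"text": question}]}],
        inferenceConfig={"maxTokens": 512},
    )
    # The first content block isn't always the answer, so keep only the text blocks.
    blocks = response["output"]["message"]["content"]
    return "".join(block["text"] for block in blocks if "text" in block)


def pass_rate(client, model_id: str, cases: list[tuple[str, str]]) -> float:
    # Hypothetical grader: a case passes if the required phrase is in the answer.
    passed = sum(
        1
        for question, phrase in cases
        if phrase.lower() in ask(client, model_id, question).lower()
    )
    return passed / len(cases)


def ready_for_expert_review(
    client,
    candidate_id: str,
    baseline_id: str,
    cases: list[tuple[str, str]],
    threshold: float = 0.95,  # hypothetical quality bar
) -> bool:
    # The candidate must clear the threshold and not regress against the baseline.
    candidate = pass_rate(client, candidate_id, cases)
    baseline = pass_rate(client, baseline_id, cases)
    return candidate >= threshold and candidate >= baseline
```

In this arrangement the automated check only screens candidates, and a model that passes would still go on to human expert evaluation.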

Amazon Bedrock's enterprise-grade infrastructure enabled Thomson Reuters to build a consistent technology stack, supporting rapid AI innovation while maintaining the strict governance their professional customers require.

How Claude transforms professional analysis

After selecting Claude in Amazon Bedrock, Thomson Reuters developed a comprehensive AI architecture to serve their diverse professional users. They strategically deployed different Claude models across their product suite, using Claude 3 Haiku for rapid processing and Claude 3.5 Sonnet for more complex analysis. "We've been able to leverage a number of Claude's features, such as prompt caching, for features we've been deploying," explained Hron.
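
A minimal sketch of how model selection and prompt caching might fit together, assuming the request format of the Bedrock Converse API: quick tasks go to the faster model, everything else goes to the more capable one, and the long reference text that repeats across requests is marked as cacheable. The task names, the routing rule, and the model ID placeholders are hypothetical, not details from Thomson Reuters' system. Caching support and minimum prompt length vary by model, so the cache point is optional here.

```python
# Hypothetical placeholders; substitute real Bedrock model IDs.
MODELS = {
    "fast": "CLAUDE_3_HAIKU_MODEL_ID",
    "deep": "CLAUDE_3_5_SONNET_MODEL_ID",
}

# Hypothetical routing rule: these task types go to the faster model.
FAST_TASKS = {"classify", "extract"}


def build_request(
    task: str, reference_text: str, question: str, use_cache: bool = True
) -> dict:
    """Return keyword arguments for a Bedrock Converse call."""
    tier = "fast" if task in FAST_TASKS else "deep"

    # Stable content goes first so the prompt prefix is identical across requests.
    system = [{"text": reference_text}]
    if use_cache:
        # Assumption: the chosen model supports prompt caching on Bedrock.
        # The cache point marks the content before it as the reusable prefix.
        system.append({"cachePoint": {"type": "default"}})

    return {
        "modelId": MODELS[tier],
        "system": system,
        # The question changes on every call, so it comes after the cache point.
        "messages": [{"role": "user", "content": [{"text": question}]}],
    }


request = build_request("analyze", "Placeholder contract text.", "Summarize the risks.")
print(request["modelId"])  # CLAUDE_3_5_SONNET_MODEL_ID
```

With a boto3 "bedrock-runtime" client, the result could be passed as client.converse(**request). Caching tends to help most when many questions are asked about the same long contract or tax document, since the shared prefix can be reused.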

Making expert knowledge more accessible

By integrating Claude in Amazon Bedrock, Thomson Reuters helps professionals deliver higher-quality work more efficiently. Hron explained, "There's tremendous value in giving professionals multiple sides and perspectives of complex problems. We're not just providing faster information access; we're delivering a more complete and comprehensive view of all sides of an issue."

For tax professionals, this means understanding multiple perspectives on complex issues. For lawyers, it means having deeper insights for contract negotiations and legal strategy. This comprehensive analysis helps professionals make better decisions for their clients.

The impact of these AI solutions is already evident across Thomson Reuters' customer base. Greg Siskind, Founder of Siskind Susser PC, describes CoCounsel as "Outstanding... It's like having an associate lawyer ready to take on an endless number of delegated tasks and deliver it all in minutes."

For many firms, the efficiency gains are transformative. "From a time-saving perspective, I can easily see it cutting the time in half, maybe even more," notes Pete Mayolo, Owner and President of Mayolo and Associates. Colin Calvert, Partner at Fisher Phillips, adds that "CoCounsel will become a foundational tool for our firm. Its efficiency is staggering and frees up more of my time to focus on higher-level, more strategic work."

Advancing the future of professional services

Thomson Reuters continues to expand their use of Claude, exploring agent frameworks for complex tax workflows and computer vision capabilities that help their editorial teams curate content more efficiently. The recent acquisition of Materia AI will help drive this work by bringing agentic AI to CoCounsel for Tax, Audit, and Accounting customers.

"We've been vocal about our AI investment as a strategic part of our products going forward," said Hron. "Our editorial workforce spends significant time building and curating content—we see tremendous potential to accelerate these processes with Anthropic’s computer vision and tool use capabilities."

Thomson Reuters aims to fundamentally transform how legal and tax professionals work by combining Claude's capabilities with their deep domain expertise. Their vision focuses on automating routine tasks while enhancing professionals' ability to deliver strategic insights. Through their ongoing partnership with Anthropic and AWS, they continue pushing the boundaries of what's possible in professional services.
