Q&A | Claude Cowork

Thomson Reuters CTO on piloting Cowork with Claude Enterprise

Case Study: Thomson Reuters

Thomson Reuters uses Claude in Amazon Bedrock as part of its strategy to power its legal AI platform, CoCounsel.

Cowork

Give Claude access to your local files and let it complete tasks autonomously. Agentic capabilities for non-technical knowledge work.

Thomson Reuters builds the software and research tools that legal, tax, accounting, and compliance professionals rely on. The company’s AI-powered platform, CoCounsel, recently crossed one million users, making it one of the most widely adopted AI tools in professional services.

Internally, Thomson Reuters has added Claude Enterprise as a core AI capability for its teams. More recently, the company began piloting Cowork to explore how agentic AI can support everyday enterprise workflows across documents, spreadsheets, and internal processes.

Joel Hron, CTO of Thomson Reuters, sat down with Anthropic to discuss how the company is approaching Claude Enterprise, what it is learning from piloting Cowork, and how large enterprises can roll out these systems responsibly. The following conversation has been edited for length and clarity.

Anthropic: How did Thomson Reuters first start using Cowork? Was it adopted top-down, or did individuals start experimenting on their own?

Joel Hron: We’ve been strong believers in Claude Enterprise. It gives us the security posture, administrative controls, and reliability you need in a global enterprise environment.

When Cowork became available in early access, we saw it as a natural extension of that investment. Rather than pushing it enterprise-wide immediately, we piloted it with a small group of employees who were already sophisticated Claude users. That gave us a controlled way to evaluate how agentic workflows perform against real enterprise tasks.

From the start, we connected it to real systems like Microsoft 365 so teams could work against live documents and spreadsheets, not sandbox examples. For us, the question was not whether it was interesting. It was whether it delivered value under real conditions.

Anthropic: You’ve said that a portion of your Claude usage comes from non-developers. Is Cowork influencing that?

Joel Hron: Claude Enterprise already enabled strong adoption beyond engineering. We have seen product, operations, and business teams using it heavily.

What Cowork adds is structured workflow capability. Non-developers can now move further into automation and light prototyping using the documents and data they already work with every day.

For example, a product manager can describe a workflow, attach relevant files, and generate a first-draft structure or analysis that the broader team can review. That shortens the distance between idea and execution.

We are still in pilot mode, but the early signals are strong.

Anthropic: Walk us through a specific Cowork workflow that’s become part of a team’s regular routine at Thomson Reuters. What do they give Claude as input, what comes out, and how much of the output is usable versus needing rework?

Joel Hron: A good example is product analytics around NPS data.

The inputs are straightforward: an Excel file with survey scores and written feedback, along with a clear prompt such as, “Compare performance across quarters, identify major themes in the comments, highlight what is changing, and draft a summary for a leadership readout.”

Cowork can analyze the structured data and synthesize qualitative feedback into themes tied to what the numbers show. The output is a structured analysis and draft narrative that can be shaped into a memo or presentation.

It is not publish-without-review. Teams validate the numbers and refine the narrative. But instead of spending hours manually stitching together spreadsheets and comments, they begin with a reviewable draft and focus their time on judgment and interpretation.

That shift is important. The human role does not disappear. It moves up the stack.
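
The step where teams validate the numbers can be illustrated with a minimal sketch, which is not part of the conversation and not a Thomson Reuters or Cowork tool. It recomputes NPS per quarter with the standard definition (percentage of promoters scoring 9 or 10 minus percentage of detractors scoring 0 to 6) and flags any quarter where a drafted figure disagrees. It assumes the Excel file has been exported to CSV; the column names, function names, tolerance, and sample values are all hypothetical.

```python
import csv
import io
from collections import defaultdict


def nps(scores):
    """Return percent promoters (9-10) minus percent detractors (0-6)."""
    if not scores:
        raise ValueError("NPS is undefined without responses")
    promoters = sum(score >= 9 for score in scores)
    detractors = sum(score <= 6 for score in scores)
    return 100 * (promoters - detractors) / len(scores)


def nps_by_quarter(csv_text):
    """Group scores by quarter. Assumes hypothetical 'quarter' and 'score' columns."""
    grouped = defaultdict(list)
    for row in csv.DictReader(io.StringIO(csv_text)):
        grouped[row["quarter"]].append(int(row["score"]))
    return {quarter: nps(scores) for quarter, scores in grouped.items()}


def mismatches(recomputed, drafted, tolerance=0.5):
    """List quarters missing on either side or differing by more than tolerance."""
    # The 0.5-point default is an assumption that allows for rounding in a draft.
    return [
        quarter
        for quarter in sorted(recomputed.keys() | drafted.keys())
        if quarter not in recomputed
        or quarter not in drafted
        or abs(recomputed[quarter] - drafted[quarter]) > tolerance
    ]


# Invented sample rows for illustration only, not real survey data.
SAMPLE = """quarter,score
Q1,10
Q1,9
Q1,7
Q1,3
Q2,10
Q2,9
Q2,9
Q2,8
"""

recomputed = nps_by_quarter(SAMPLE)
drafted = {"Q1": 25, "Q2": 70}  # hypothetical figures copied from a draft summary
print(recomputed)  # {'Q1': 25.0, 'Q2': 75.0}
print(mismatches(recomputed, drafted))  # ['Q2']
```

A check like this covers only the arithmetic. Whether the themes drawn from written feedback are fair remains a matter for the reviewer.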

Anthropic: Are there tasks that teams at Thomson Reuters have stopped doing manually since adopting Cowork?

Joel Hron: We think about this less as a replacement and more as a shift in where humans spend judgment. Cowork helps teams do work at a scale that was hard to justify before. For example, teams producing survey-based insights can now tailor analyses and client-ready materials to different audiences far more efficiently.

That used to be manual, which limited how many tailored outputs you could produce. Now, Cowork can help parallelize the effort. The human role becomes validation, refinement, and decision-making. Not repetitive rework. We’re starting to experience these shifts in our engineering processes with Claude Code—and Cowork has the potential to drive a similar change in various other aspects of our business.

Anthropic: Thomson Reuters has a deep focus on trust, IP protection, and accuracy. How does Cowork fit within those requirements? Are there specific guardrails you’ve put in place?

Joel Hron: Trust is foundational for us. That is true in our customer-facing products, and it is true internally.

Claude Enterprise gave us confidence in areas like data isolation, security controls, and administrative oversight. With Cowork, we approached it the same way we approach any significant capability: structured evaluation, limited rollout, and clear governance expectations.

We reinforce least-privilege access through approved connectors, strong data handling standards, and human validation for consequential outputs. We also maintain an active partnership with Anthropic, providing enterprise feedback and collaborating on readiness for environments like ours.

Governance is not an afterthought. It is part of adoption.
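
Two of the guardrails Hron names, least-privilege access through approved connectors and human validation for consequential outputs, could be combined in a single policy check. The following is a minimal sketch, not part of the conversation and not how Claude Enterprise, Cowork, or Thomson Reuters implements these controls. The connector identifiers, scope names, and decision labels are hypothetical.

```python
from dataclasses import dataclass

# Hypothetical allowlist: each approved connector maps to its granted scopes.
APPROVED_SCOPES = {
    "microsoft365": frozenset({"read", "draft"}),
}


@dataclass(frozen=True)
class Request:
    """A hypothetical description of one action an agent wants to take."""

    connector: str
    scope: str
    consequential: bool  # assumed to be set by the team that owns the workflow


def decide(request):
    """Return 'deny', 'needs_review', or 'allow' for a request."""
    # Deny by default: unknown connectors have no granted scopes.
    granted = APPROVED_SCOPES.get(request.connector, frozenset())
    if request.scope not in granted:
        return "deny"
    # Permitted but consequential work is routed to a human before use.
    if request.consequential:
        return "needs_review"
    return "allow"


print(decide(Request("microsoft365", "read", False)))  # allow
print(decide(Request("microsoft365", "draft", True)))  # needs_review
print(decide(Request("unlisted_app", "read", False)))  # deny
```

The order matters in this sketch: access is checked first, so review never becomes a way around the allowlist.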

Anthropic: What’s surprised you most about how people at Thomson Reuters have used Cowork?

Joel Hron: One surprise has been how strong Cowork is with everyday enterprise files, especially spreadsheets and presentations. What we have seen is that Cowork’s ability to analyze, transform, and generate outputs in those formats is extremely impressive, even early on.

We have had people who were skeptical at first. Then a couple hours later they come back and say, “I’m converted.” In an enterprise environment, that kind of credibility is earned through real workflows, not demos.

Anthropic: Where do you see the most untapped potential for Cowork at Thomson Reuters?

Joel Hron: The biggest untapped potential is moving from person-by-person learning to reusable internal capabilities. So far, we have let individuals and teams build skills organically, prove value, and share within their groups. The next step is to systematize it: shared plugins, standard workflows for common tasks, and a way to distribute “how we work” patterns across the enterprise.

In engineering, we have norms like code review and shared practices. We think the same idea applies here. Teams develop strong patterns for using Cowork, and we create lightweight mechanisms so the best approaches spread quickly and safely.

Anthropic: What advice would you give to another large enterprise thinking about rolling out Cowork?

Joel Hron: A few lessons stand out.

First, start with a focused group of capable early adopters. Let them pressure-test real workflows.

Second, pick meaningful use cases. Trust builds when the system proves itself on consequential tasks.

Third, treat governance as an enabler. Clear guardrails, approved connectors, and explicit expectations around human validation allow you to move faster, not slower.

And finally, measure value beyond time savings. Some of the most important gains come from enabling higher-quality work and new workflows that were previously impractical.

“Cowork helps teams do work at a scale that was hard to justify before. The human role becomes validation, refinement, and decision-making. Not repetitive rework.”
Joel Hron, CTO, Thomson Reuters