Tidio enables e-commerce businesses to resolve up to 90% of customer inquiries automatically with Lyro, its Claude-powered AI agent.
With Claude, Tidio:
- Achieved 71% automation of its own customer support across live chat and email channels
- Grew Lyro adoption by 700% in just one year
- Resolved over 2 million customer conversations through AI automation
- Offers a risk-free guarantee: customers pay nothing if their automation rate is below 50%
How Tidio tackled repetitive customer support questions
Tidio, founded in 2015, started as a live chat solution and evolved into a comprehensive customer service platform focused on e-commerce. As the company scaled, it observed that support teams spent an enormous amount of time answering the same questions.
“Live chat is used when customers feel the issue is easy—like login problems, system bugs, or discount code failures,” explained Marcin Gwizdała, CTO at Tidio. These inquiries required quick responses and consumed valuable agent time.
Email support posed different challenges. Gwizdała noted, “In e-commerce, customers mostly ask about issues requiring action. ‘I want to return, what should I do?’” These interactions demanded deeper understanding and often needed to trigger specific business processes.
Why Tidio selected Claude to power its AI agent
When evaluating AI models, Tidio found that Claude stood apart on ease of integration, safety, and reliability.
“ChatGPT wasn’t a good solution for us. We needed something more sophisticated and developer-friendly that we could integrate into our system. Then we found Claude and fell in love,” said Tytus Gołas, CEO of Tidio. “We loved the quality, design, and attention to building a solution for SaaS creators.”
Safety and reliability were Tidio’s main concerns in selecting an AI partner. “Claude consistently follows instructions and adheres to prompts better than alternatives we tested,” explained Gwizdała. “Its built-in safety guardrails make it extremely difficult to jailbreak, and with our additional security layers, we’re confident our Lyro agent won’t generate harmful or inappropriate responses to customers.”
Claude’s capabilities have helped Tidio stand out in Poland, its home market. “We did extensive testing of all solutions and really care about quality for our end users. We know they won’t be happy if our chatbot hallucinates or promises impossible outcomes,” added Gwizdała.
How Claude powers comprehensive customer service automation
In mid-2023, Tidio became the second company worldwide to release a Claude-powered conversational AI product. Its Lyro agent handles customer interactions across multiple channels:
- For live chat, Lyro answers common questions accurately within 5-20 seconds, a speed that is critical for e-commerce engagement.
- For email, Claude’s reasoning capabilities tackle complex issues that require specific actions. “Function calling in Claude models helped understand constraints and make plans,” said Gwizdała.
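As a rough illustration of how function calling can turn an email such as “I want to return, what should I do?” into a business action, here is a minimal sketch of the application side of the exchange. The `start_return` tool, the order data, and the 30-day return window are hypothetical, and the model’s tool request is hard-coded rather than fetched from an API.

```python
import json
from datetime import date

# Hypothetical order data and return policy (assumptions for illustration).
ORDERS = {"A-1001": {"delivered": date(2024, 5, 1)}}
RETURN_WINDOW_DAYS = 30

# Tool description the model would receive: name, purpose, and input schema.
TOOLS = [{
    "name": "start_return",
    "description": "Open a return for a delivered order if policy allows it.",
    "input_schema": {
        "type": "object",
        "properties": {"order_id": {"type": "string"}},
        "required": ["order_id"],
    },
}]


def start_return(order_id: str, today: date) -> dict:
    """Hypothetical business process: check the policy, then open the return."""
    order = ORDERS.get(order_id)
    if order is None:
        return {"ok": False, "reason": "order not found"}
    if (today - order["delivered"]).days > RETURN_WINDOW_DAYS:
        return {"ok": False, "reason": "return window closed"}
    return {"ok": True, "return_id": f"R-{order_id}"}


HANDLERS = {"start_return": start_return}


def run_tool(block: dict, today: date) -> dict:
    """Execute the tool the model asked for and wrap the result to send back."""
    handler = HANDLERS.get(block["name"])
    if handler is None:
        result = {"ok": False, "reason": "unknown tool"}
    else:
        result = handler(today=today, **block["input"])
    return {
        "type": "tool_result",
        "tool_use_id": block["id"],
        "content": json.dumps(result),
    }


# Hard-coded stand-in for a tool request produced by the model.
request = {
    "type": "tool_use",
    "id": "call_1",
    "name": "start_return",
    "input": {"order_id": "A-1001"},
}
print(run_tool(request, today=date(2024, 5, 20))["content"])
# {"ok": true, "return_id": "R-A-1001"}
```

In a design like this, the model decides which action to request while the policy check stays in ordinary code, so a refusal such as “return window closed” goes back to the model as a constraint it can explain to the customer.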
Tidio has also developed a system of agents in which separate Claude instances work together behind the scenes. “One agent rates the conversation, another summarizes it, creating a network of specialized AI processes,” explained Gwizdała.
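One simple way to picture this pattern is a set of narrow agents that share a model but each have their own instructions. The sketch below assumes the rating and summary tasks are independent and can run in parallel; the prompts, the `Agent` class, and the canned `fake_model` are hypothetical stand-ins.

```python
from concurrent.futures import ThreadPoolExecutor
from dataclasses import dataclass
from typing import Callable

# Assumed interface: a model takes (system prompt, transcript) and returns text.
Model = Callable[[str, str], str]


@dataclass(frozen=True)
class Agent:
    """Hypothetical specialized agent, defined by a single narrow prompt."""
    name: str
    system_prompt: str

    def run(self, model: Model, transcript: str) -> str:
        return model(self.system_prompt, transcript)


# Illustrative prompts for the two roles.
AGENTS = [
    Agent("rating", "Rate this support conversation from 1 to 5."),
    Agent("summary", "Summarize this support conversation in one sentence."),
]


def analyze(transcript: str, model: Model) -> dict:
    """Run every agent on the same transcript concurrently and collect results."""
    with ThreadPoolExecutor() as pool:
        futures = {a.name: pool.submit(a.run, model, transcript) for a in AGENTS}
        return {name: future.result() for name, future in futures.items()}


def fake_model(system_prompt: str, transcript: str) -> str:
    """Canned replies standing in for real model calls."""
    if system_prompt.startswith("Rate"):
        return "5"
    return "A password reset fixed the login issue."


print(analyze("Customer: I cannot log in. Agent: Try a password reset.", fake_model))
# {'rating': '5', 'summary': 'A password reset fixed the login issue.'}
```

Keeping each prompt narrow tends to make an agent easier to test, and a new role can be added by appending one entry to the list.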
To address API capacity challenges, Tidio routes requests across two providers. “We implemented a dynamic routing system that automatically selects between native Anthropic API and Google Cloud’s Vertex AI based on performance metrics from the past 30 minutes, ensuring optimal response times.”
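A router of this kind might be sketched as a sliding window over recent requests. Only the two providers and the 30-minute window come from Tidio’s description; the metric (mean latency plus a fixed penalty for failures), the penalty value, and the `Router` class are assumptions.

```python
from collections import deque

WINDOW_SECONDS = 30 * 60        # metrics from the past 30 minutes
FAILURE_PENALTY_SECONDS = 30.0  # assumed extra cost of a failed request


class Router:
    """Hypothetical router that picks the provider with the lowest recent cost."""

    def __init__(self, providers):
        # Each provider keeps (timestamp, cost) samples, oldest first.
        self.samples = {provider: deque() for provider in providers}

    def record(self, provider, now, latency, ok):
        """Store one request outcome; timestamps are assumed to be non-decreasing."""
        cost = latency if ok else latency + FAILURE_PENALTY_SECONDS
        self.samples[provider].append((now, cost))

    def _score(self, provider, now):
        window = self.samples[provider]
        # Drop samples that have aged out of the window.
        while window and now - window[0][0] > WINDOW_SECONDS:
            window.popleft()
        if not window:
            return 0.0  # no recent data: score it best so it gets retried
        return sum(cost for _, cost in window) / len(window)

    def choose(self, now):
        return min(self.samples, key=lambda provider: self._score(provider, now))


router = Router(["anthropic", "vertex"])
router.record("anthropic", now=0, latency=2.0, ok=False)  # cost 32.0
router.record("vertex", now=10, latency=4.0, ok=True)     # cost 4.0
print(router.choose(now=60))    # vertex
print(router.choose(now=1805))  # anthropic (its failure has left the window)
```

Scoring an idle provider optimistically means a provider that was avoided after a bad spell is tried again once its samples expire, rather than being ignored indefinitely.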
Transforming support operations and boosting revenue
Claude-powered automation has transformed both Tidio’s operations and its customers’ businesses.
Tidio’s own support team achieved a 71% automation rate across live chat and email. “We didn’t reduce our workforce. Our support agents now have more ambitious tasks than answering for the 341st time why someone cannot log in,” noted Gwizdała.
Although Tidio’s platform was built primarily for commerce businesses, Claude’s flexibility allowed the company to achieve remarkable results on email, a channel with more complex challenges than live chat. “Emails contain multi-paragraph explanations and require more nuanced understanding. The problems are more complicated and convoluted.”
Tidio’s Product Recommendation Engine uses Claude to analyze vague requests, search thousands of products, and make personalized recommendations that match a shopper’s subtle requirements. One Tidio customer, Belasante, generated over $60,000 in additional revenue using this capability.
“People visit a website selling thousands of RC toys and ask ‘I’m looking for something for my eight-year-old niece.’ With just these details, Claude can understand the request, search products, verify age-appropriateness, and recommend matches in six to nine seconds,” Gwizdała shared.
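The steps Gwizdała lists (understand the request, search, check age, recommend) can be sketched as a small pipeline. The catalog, tags, and tag-overlap ranking are hypothetical, and `fake_extract` returns a fixed answer in place of a model call that would turn the message into structured needs.

```python
from dataclasses import dataclass


@dataclass(frozen=True)
class Product:
    name: str
    min_age: int
    tags: frozenset


# Hypothetical catalog entries.
CATALOG = [
    Product("Mini RC Buggy", 6, frozenset({"beginner", "outdoor"})),
    Product("RC Stunt Car", 8, frozenset({"beginner", "gift"})),
    Product("Nitro Racing Truck", 14, frozenset({"beginner", "gift"})),
    Product("RC Sailboat", 8, frozenset({"outdoor"})),
]


def fake_extract(message: str) -> dict:
    """Stand-in for the model step that maps a vague request to structured needs."""
    return {"age": 8, "tags": {"beginner", "gift"}}


def recommend(message, catalog, extract, limit=2):
    needs = extract(message)
    # Age is a hard filter: unsuitable products are never ranked.
    suitable = [p for p in catalog if p.min_age <= needs["age"]]
    # Assumed ranking: most matching tags first, ties broken by name.
    suitable.sort(key=lambda p: (-len(p.tags & needs["tags"]), p.name))
    return [p.name for p in suitable[:limit]]


message = "I'm looking for something for my eight-year-old niece."
print(recommend(message, CATALOG, fake_extract))
# ['RC Stunt Car', 'Mini RC Buggy']
```

The truck matches both tags but is excluded by its minimum age, which shows why a safety-related check is usually a filter rather than a ranking signal.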
Building the future of customer service with Claude
Tidio aims to reach an 80% automation rate and to expand into a comprehensive multi-channel help desk solution. “The revolution happened. Now comes evolution,” said Gwizdała. “We expect Claude models to improve, enabling more complex tasks.”
The company is developing self-learning loops in which Claude analyzes past interactions, extracts reusable knowledge, and feeds it back into the knowledge base. “If a question and answer look repeatable, we extract it as knowledge and put it into the agent to create a continuously improving system,” explained Gwizdała.
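A minimal sketch of such a loop might look like the following. Word-overlap (Jaccard) similarity is swapped in for Claude’s judgment of what looks repeatable, and the thresholds, function names, and sample conversations are all assumptions.

```python
import re

MIN_OCCURRENCES = 2    # assumed: a question seen twice counts as repeatable
MIN_SIMILARITY = 0.5   # assumed Jaccard threshold for "the same question"


def words(text: str) -> set:
    return set(re.findall(r"[a-z']+", text.lower()))


def similar(a: str, b: str) -> bool:
    """Jaccard word overlap, standing in for a model's comparison."""
    wa, wb = words(a), words(b)
    union = wa | wb
    return bool(union) and len(wa & wb) / len(union) >= MIN_SIMILARITY


def learn(history: list, knowledge_base: dict) -> list:
    """Add repeatable question/answer pairs that the knowledge base lacks."""
    added = []
    for question, answer in history:
        # The count includes the question itself.
        occurrences = sum(similar(question, other) for other, _ in history)
        known = any(similar(question, entry) for entry in knowledge_base)
        if occurrences >= MIN_OCCURRENCES and not known:
            knowledge_base[question] = answer
            added.append(question)
    return added


# Hypothetical past interactions.
history = [
    ("How do I reset my password?", "Use the reset link on the login page."),
    ("how can I reset my password", "Click the reset link when logging in."),
    ("Do you ship to Norway?", "Yes, we do."),
]
kb = {}
print(learn(history, kb))  # ['How do I reset my password?']
print(learn(history, kb))  # [] (nothing new on a second pass)
```

Checking against existing entries keeps near-duplicates out of the knowledge base, so the loop can be rerun on each new batch of conversations.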
Beyond automation, Tidio sees AI as a tool for deeper customer understanding. “We can help our customers understand their customers better, ensuring end users are happy with the services they choose.” As an early Claude adopter, Tidio remains committed to innovation in customer experience while maintaining its focus on quality, safety, and exceptional service.
