Case study | Claude Platform

Tines transforms workflow automation with Claude in Amazon Bedrock

Industry: Software
Company size: Medium
Product: Claude Platform
Partner: AWS
Location: Europe

10–100x improvement in complex data transformations

100x faster time-to-value with agents

Tines is a workflow orchestration and automation platform that security and IT teams use to build, run, and monitor their most important workflows. The company uses Claude in Amazon Bedrock to make complex automation accessible to non-technical users while maintaining enterprise-grade flexibility and security.

With Claude as a foundational part of its platform, Tines delivers:

  • 10–100x usability improvement in complex data transformations
  • 100x faster time-to-value in one case study, which converted a 120-step workflow into a single-step agent
  • Less time spent building workflows, because agents handle the workflow logic at run time

Breaking through the automation accessibility barrier

Traditional automation tools force security and IT teams into a hard trade-off: powerful platforms that require engineering expertise, or simple tools that can’t handle complex, multi-step security operations. Tines eliminates this trade-off by combining no- and low-code simplicity with enterprise-grade power, security, and flexibility.

“Previously, security analysts needed to consult or collaborate with a security engineer to solve a complex data transformation,” said Stephen O’Brien, who leads the Product team at Tines. “Our mission is to power the world’s most important workflows, which means helping teams across the full lifecycle—allowing them to build and iterate workflows, operationally run them in the background, and monitor them over time to ensure things are healthy.”

Choosing Claude for security-first AI capabilities

Tines needed an AI solution that would make workflows more accessible without compromising the security and reliability its enterprise customers required. Claude offered both strong model performance and a deployment path that met those security requirements.

“We love the Claude family of models—they’ve consistently topped the leaderboards, with particularly impressive capabilities in code authoring and tool use,” said O’Brien. The deciding factor was Claude’s availability in Amazon Bedrock, which addressed Tines’ strict security requirements. “We run on Amazon Web Services (AWS), where Claude is conveniently offered. This enables us to build on AI models without networking over the public Internet, or introducing additional subprocessors of our users’ data.”

The integration validated their choice. “Amazon Bedrock made integration straightforward from a technical, security, and infrastructure perspective,” O’Brien noted. “We love that it didn’t expand our risk envelope.”
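To make the networking point concrete, here is a minimal sketch of calling a model through Amazon Bedrock’s Converse API with boto3. It is not Tines’ code. It assumes the request is routed through a VPC interface endpoint, which is one way to keep traffic off the public Internet; the case study does not say how Tines configures this. The function names are hypothetical, and the region, endpoint URL, and model ID are left for the caller to supply.

```python
def make_bedrock_client(region, endpoint_url=None):
    """Hypothetical helper: create a Bedrock runtime client.

    Assumption: endpoint_url points at a VPC interface endpoint.
    """
    import boto3  # imported lazily so ask() also works with a stub client

    return boto3.client(
        "bedrock-runtime", region_name=region, endpoint_url=endpoint_url
    )


def ask(client, model_id, prompt, max_tokens=512):
    """Hypothetical helper: send one user message and return the reply text."""
    response = client.converse(
        modelId=model_id,
        messages=[{"role": "user", "content": [{"text": prompt}]}],
        inferenceConfig={"maxTokens": max_tokens},
    )
    # The reply is a list of content blocks; keep only the text blocks.
    blocks = response["output"]["message"]["content"]
    return "".join(block["text"] for block in blocks if "text" in block)
```

In this sketch the network path is decided where the client is created, so the code that sends prompts stays the same whichever endpoint is used.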

Three ways Claude powers intelligent workflow automation at Tines

Tines integrated Claude across its platform to change how teams create and manage workflows:

  • Automatic Transform Mode: Haiku lets users compose complex data transformations in natural language instead of code, removing the dependency on engineering resources.
  • Workbench: Sonnet drives Tines’ universal AI copilot, a secure chat environment that gives teams conversational access to the platform’s full connectivity and workflow capabilities.
  • Agents: Sonnet enables fully or partially agentic workflows with reasoning and tool use. Launched in late June 2025 as Tines’ latest tier 1 product, agents can handle workflow logic dynamically during execution, reducing complex multi-step processes to single operations.
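The idea behind a natural-language transform can be sketched as follows. This is an illustration, not how Automatic Transform Mode is built: it assumes the model turns a plain-English request into a small JSON plan, which ordinary code then applies to the records. The plan format, the function names, and the alert data are all hypothetical, and a stub with a fixed answer stands in for the model call.

```python
import json


def fake_model(request):
    """Hypothetical stub for a model call; always returns the same JSON plan."""
    return json.dumps([
        {"op": "filter", "field": "severity", "equals": "high"},
        {"op": "pick", "fields": ["host", "severity"]},
    ])


def apply_step(records, step):
    """Apply one step of the assumed plan format and reject unknown operations."""
    if step["op"] == "filter":
        return [r for r in records if r.get(step["field"]) == step["equals"]]
    if step["op"] == "pick":
        return [{f: r.get(f) for f in step["fields"]} for r in records]
    raise ValueError(f"unsupported operation: {step['op']}")


def transform(records, request, model=fake_model):
    """Ask the model for a plan, then run its steps in order."""
    for step in json.loads(model(request)):
        records = apply_step(records, step)
    return records


# Hypothetical sample data.
alerts = [
    {"host": "web-1", "severity": "high", "source": "edr"},
    {"host": "db-2", "severity": "low", "source": "siem"},
]
result = transform(alerts, "Keep high-severity alerts; show host and severity")
print(result)  # [{'host': 'web-1', 'severity': 'high'}]
```

Limiting the model to a fixed set of operations is a design choice of this sketch: any operation outside that set raises an error instead of running.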

Transforming productivity and workflow creation

Claude has changed how Tines’ customers create and manage workflows. The impact is clearest in data transformations, where Claude has helped create what O’Brien calls “a profound usability gain of our product, around 10–100x improvement.” Security analysts can now complete transformations on the spot that previously required help from a security engineer.

The Agents feature represents an even more dramatic efficiency gain. “Our Agents feature can reduce the time spent building workflows because the AI can do the plumbing on the fly when running,” O’Brien explained. “In one case study, a 120-step workflow was converted to a single-step agent, with comparable results. This corresponds to a 100x time-to-value improvement.”
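One way to picture doing the plumbing on the fly is a generic tool-use loop, sketched below. It is not Tines’ implementation. Instead of a builder wiring every step and branch in advance, the model picks the next tool based on the results so far. The tools, the action format, and the IP addresses are hypothetical, and a scripted function stands in for the model’s decisions.

```python
def lookup_ip(ip):
    """Hypothetical tool: flag one hard-coded documentation address."""
    return {"ip": ip, "malicious": ip == "203.0.113.7"}


def open_ticket(summary):
    """Hypothetical tool: pretend to open a ticket."""
    return {"ticket": summary}


TOOLS = {"lookup_ip": lookup_ip, "open_ticket": open_ticket}


def scripted_model(task, history):
    """Stand-in for the model: choose the next action from prior results."""
    if not history:
        return {"tool": "lookup_ip", "args": {"ip": task["ip"]}}
    last_tool, last_result = history[-1]
    if last_tool == "lookup_ip" and last_result["malicious"]:
        summary = "Block " + last_result["ip"]
        return {"tool": "open_ticket", "args": {"summary": summary}}
    return {"done": True}


def run_agent(task, model, tools, max_turns=10):
    """Run tools chosen by the model until it reports that it is done."""
    history = []
    for _ in range(max_turns):  # cap the loop so it always terminates
        action = model(task, history)
        if action.get("done"):
            return history
        result = tools[action["tool"]](**action["args"])
        history.append((action["tool"], result))
    raise RuntimeError("agent did not finish within max_turns")


bad = run_agent({"ip": "203.0.113.7"}, scripted_model, TOOLS)
ok = run_agent({"ip": "198.51.100.1"}, scripted_model, TOOLS)
print([tool for tool, _ in bad])  # ['lookup_ip', 'open_ticket']
print([tool for tool, _ in ok])   # ['lookup_ip']
```

The same single call takes a different path for each input, because the branching lives in the model’s choices rather than in the loop.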

These improvements change how Tines’ customers operate. Teams that once needed specialized technical knowledge can now build sophisticated workflows independently, and complex multi-step processes become single-agent operations that adapt to changing conditions.

Building the future of AI-powered automation

Tines envisions its automation platform as the backbone of enterprise AI operations. “We see Tines as being a core solution that enables businesses to harness the full power of AI,” O’Brien said. “Our goal, quite simply, is to maximize enterprise AI adoption and drive unparalleled return on customers’ investments in AI.”

Beyond platform expansion, Tines is exploring ways to embed its capabilities directly into the AI tools teams already use, including through the Model Context Protocol (MCP). “Right now, one trend is MCP, and we’re looking at how we might offer the connectivity power of Tines in more remote places, like Claude Code or third-party AI chat tools that teams have adopted,” O’Brien explained. This approach would bring Tines’ workflow automation to the places where teams already talk to AI, making it as accessible as a chat interface. Tines sees its collaboration with Anthropic as central to that vision.

“Our work with Anthropic is essential in this regard and we can’t wait to see where it goes next.”
