Case study | Claude Platform

tl;dv boosts revenue 500% from AI-powered meeting intelligence with Claude

Industry: Software
Company size: Small
Product: Claude Platform
Location: Europe

300% growth in new customer sign-ups

500% increase in revenue

tl;dv, a meeting intelligence platform, transformed its offering by integrating Claude, growing from a meeting recap tool into an AI-powered analytics engine.

With Claude, tl;dv saw:

  • 300% growth in new customer sign-ups
  • 500% increase in revenue
  • 20-30% decrease in monthly customer churn
  • 50% faster summary generation

The Challenge: Modernize technology and business operations for a digital world

In the wake of the 2020 remote work boom, tl;dv emerged to meet the growing need for efficient virtual meeting management. The company initially offered automated recording, transcription, and summarization of video meetings, and soon saw that AI could take the platform much further. However, it struggled to deliver insights that were fast, accurate, and actionable.

Enter Claude: Advanced AI to improve the user experience

That’s when tl;dv turned to Claude to power its next generation of meeting intelligence.

“At first, our platform helped make meetings more efficient by automating follow-up resources. When we incorporated Claude into our platform, we were able to synthesize insights across multiple meetings, delivering actionable recommendations and driving tangible business outcomes for our customers,” said Raphael Allstadt, Co-founder and CEO. “With Claude, our platform evolved from a meeting recap tool to a powerful intelligence engine.”

Immediate impact: 50% increase in speed and reliability

Claude’s impact on tl;dv’s product was immediate. Summary generation speed increased by 50%, so users reached key meeting insights sooner. This shorter “time to aha moment” significantly boosted customer satisfaction.
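To put the speed figure in terms of waiting time, here is a short worked sketch. It assumes “speed” means throughput; the symbols s (summaries per unit of time) and t (time per summary) are introduced only for illustration.

$$
s_{\text{new}} = 1.5\, s_{\text{old}}
\quad\Longrightarrow\quad
t_{\text{new}} = \frac{1}{s_{\text{new}}} = \frac{t_{\text{old}}}{1.5} = \frac{2}{3}\, t_{\text{old}}
$$

Under that reading, each summary arrives in about a third less time. If the figure instead refers to halving the wait, throughput would have doubled; the case study does not say which measurement was used.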

“Anthropic is the undisputed winner for us because Claude allows us to serve our users without any interruptions or delays. We see consistently fast response times, high uptime, and excellent documentation and SDKs.”

— Yalin Gunayer, AI Engineer at tl;dv.

Providing customers with advanced analysis and actionable insights

But speed was just the beginning. Claude’s analysis capabilities enabled tl;dv to draw deeper, more actionable insights from meeting data. Instead of simple summaries, customers now received customized reports that identified trends across weeks’ worth of meetings and offered concrete recommendations. This depth of analysis turned tl;dv from a basic transcription service into an indispensable business intelligence tool.

[Image: tl;dv AI report]
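One way to picture cross-meeting trend analysis is a two-step flow: extract topics from each meeting, then keep the ones that recur and ask the model for recommendations. The following is a minimal sketch, not tl;dv’s pipeline. It assumes the topics have already been extracted, and the Meeting type, function names, threshold, prompt wording, and sample data are all hypothetical.

```python
from collections import Counter
from dataclasses import dataclass


@dataclass
class Meeting:
    """Hypothetical record; topics are assumed to be extracted upstream."""
    title: str
    topics: list[str]


def recurring_topics(
    meetings: list[Meeting], min_meetings: int = 2
) -> list[tuple[str, int]]:
    """Return topics raised in at least min_meetings meetings (assumed cutoff)."""
    counts: Counter[str] = Counter()
    for meeting in meetings:
        # A set counts each topic once per meeting, however often it came up.
        counts.update({topic.strip().lower() for topic in meeting.topics})
    frequent = [(t, n) for t, n in counts.items() if n >= min_meetings]
    # Most common first; ties are broken alphabetically for stable reports.
    return sorted(frequent, key=lambda item: (-item[1], item[0]))


def build_report_prompt(trends: list[tuple[str, int]], total: int) -> str:
    """Format the trends as a prompt (illustrative wording only)."""
    lines = [f"- {topic}: {n} of {total} meetings" for topic, n in trends]
    return "Recommend one next step for each trend:\n" + "\n".join(lines)


# Hypothetical sample data.
meetings = [
    Meeting("Call A", ["Pricing", "SSO"]),
    Meeting("Call B", ["pricing", "onboarding"]),
    Meeting("Call C", ["SSO", "pricing", "pricing"]),
]
trends = recurring_topics(meetings)
print(trends)  # [('pricing', 3), ('sso', 2)]
```

Counting in code and leaving the recommendations to the model keeps the numbers in a report reproducible.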

New Claude-powered features

Perhaps the most exciting development was tl;dv’s ability to build new features on Claude. Its automated sales playbook monitoring system, a first of its kind, analyzes sales calls against established methodologies like MEDDIC or a team’s own custom playbook. Sales managers can now track team performance across up to 30 meetings at once, identify areas for improvement, and provide data-driven coaching, all through an intuitive dashboard.

“Sales teams have shown significant interest in this application of AI for a critical sales workflow, as it allows them to scale coaching in ways that would have taken hours of manual effort before,” said Allstadt.

[Image: tl;dv AI coaching hub]
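Playbook monitoring can be sketched as a coverage calculation: for each playbook step, what share of calls addressed it? This example assumes a model has already labeled each call with the steps it covered. The six MEDDIC steps are the standard ones and the 30-meeting cap comes from the case study; the function names, the 50% coaching threshold, and the sample calls are hypothetical.

```python
# The six standard MEDDIC steps; any custom playbook can be passed instead.
MEDDIC = (
    "metrics",
    "economic_buyer",
    "decision_criteria",
    "decision_process",
    "identify_pain",
    "champion",
)
MAX_MEETINGS = 30  # Batch limit stated in the case study.


def coverage(
    calls: list[set[str]], playbook: tuple[str, ...] = MEDDIC
) -> dict[str, float]:
    """Hypothetical helper: fraction of calls that covered each playbook step."""
    if not 0 < len(calls) <= MAX_MEETINGS:
        raise ValueError(f"expected between 1 and {MAX_MEETINGS} calls")
    return {
        step: sum(step in call for call in calls) / len(calls)
        for step in playbook
    }


def coaching_gaps(rates: dict[str, float], threshold: float = 0.5) -> list[str]:
    """Steps below an assumed threshold, weakest first."""
    weak = [step for step, rate in rates.items() if rate < threshold]
    return sorted(weak, key=lambda step: rates[step])


# Hypothetical labels, assumed to come from a model reading each transcript.
calls = [
    {"metrics", "identify_pain", "champion"},
    {"metrics", "identify_pain", "decision_criteria"},
    {"identify_pain", "economic_buyer", "decision_criteria"},
    {"metrics", "identify_pain", "decision_process", "champion"},
]
rates = coverage(calls)
print(coaching_gaps(rates))  # ['economic_buyer', 'decision_process']
```

Because the playbook is a parameter, a custom methodology only needs a different tuple of steps.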

A better user experience with AI

The improved quality and consistency of Claude’s output also allowed tl;dv to integrate AI-generated insights into more sophisticated user interfaces, including graphs and dashboards.

“Reliability and consistency really matter for the Product Team. Embedding AI into more sophisticated user interfaces requires the AI to deliver consistent, well-formatted results. Anthropic is the only AI that satisfies our requirements,” said Aranzazu del Castillo Figueruelo, Designer and Researcher at tl;dv.
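Format matters here because a graph can only render data in the shape it expects. A common pattern, sketched here under assumptions rather than taken from tl;dv’s code, is to request JSON, validate it, and retry on failure. The labels/values schema, the function names, and the complete callable (a stand-in for any model call, not an Anthropic SDK function) are hypothetical.

```python
import json
from typing import Callable


def parse_chart(raw: str) -> dict:
    """Validate a hypothetical schema: {"labels": [str], "values": [number]}."""
    data = json.loads(raw)  # JSONDecodeError is a subclass of ValueError.
    if not isinstance(data, dict):
        raise ValueError("expected a JSON object")
    labels, values = data.get("labels"), data.get("values")
    if not isinstance(labels, list) or not isinstance(values, list):
        raise ValueError("labels and values must be lists")
    if len(labels) != len(values):
        raise ValueError("labels and values must have the same length")
    if not all(isinstance(label, str) for label in labels):
        raise ValueError("labels must be strings")
    # Exact type check, since bool would otherwise pass as an int.
    if not all(type(value) in (int, float) for value in values):
        raise ValueError("values must be numbers")
    return {"labels": labels, "values": values}


def chart_with_retry(
    complete: Callable[[str], str], prompt: str, attempts: int = 3
) -> dict:
    """Call a hypothetical model function until its output validates."""
    last_error = None
    for _ in range(attempts):
        try:
            return parse_chart(complete(prompt))
        except ValueError as err:
            last_error = err
    raise RuntimeError("no valid chart data returned") from last_error


# Stub model: the first reply is malformed, the second is valid.
replies = iter(["Here is your chart!", '{"labels": ["pricing"], "values": [3]}'])
chart = chart_with_retry(lambda prompt: next(replies), "Return chart JSON.")
print(chart)  # {'labels': ['pricing'], 'values': [3]}
```

Every retry adds latency, so a model that gets the format right on the first attempt keeps a dashboard both faster and simpler to build.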

ROI and business impact

The business impact of these improvements was substantial, reflecting the added value users were getting from the platform:

  • 300% growth in new customer sign-ups
  • 500% increase in revenue
  • 20-30% decrease in monthly customer churn
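Percentages above 100% are easy to misread, so a quick conversion to multipliers may help. This sketch assumes each figure is a relative change against a baseline the case study does not state; the symbols x (a metric), p (its percent increase), c (monthly churn), and r (its fractional reduction), as well as the 5% starting churn, are hypothetical.

$$
x_{\text{new}} = x_{\text{old}}\left(1 + \frac{p}{100}\right):
\qquad p = 300 \Rightarrow x_{\text{new}} = 4\,x_{\text{old}},
\qquad p = 500 \Rightarrow x_{\text{new}} = 6\,x_{\text{old}}
$$

$$
c_{\text{new}} = c_{\text{old}}\,(1 - r),\quad r \in [0.2,\, 0.3]:
\qquad c_{\text{old}} = 5\% \Rightarrow c_{\text{new}} \in [3.5\%,\, 4.0\%]
$$

On that reading, sign-ups quadrupled and revenue grew sixfold.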

Looking to the future: Using Claude to revolutionize knowledge transfer

Looking ahead, tl;dv plans to build on Claude’s expanding capabilities, particularly longer context windows that could raise the number of meetings analyzed at once from 30 to hundreds. Allstadt envisions a future where AI changes how organizations onboard people and transfer knowledge.

“Imagine joining a new company: With a few summaries, you’re up to speed on everything you need to know. Or you take over a customer account and instantly understand the full context as if you’ve been serving them for years. That’s the future we’re building with Anthropic.”

— Raphael Allstadt, Co-founder and CEO
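The move from 30 to hundreds of meetings is, at least in part, a question of how much text fits in one request. A minimal sketch using greedy batching shows the effect. The larger window of 1M tokens matches the context window of the latest Claude models. The function name is hypothetical, and the smaller window, reserve, and per-meeting token count are hypothetical round numbers, not tl;dv’s measurements.

```python
def batch_meetings(
    token_counts: list[int], window: int, reserve: int
) -> list[list[int]]:
    """Hypothetical helper: greedily group meeting indices, in order, so that
    each group fits in the window minus a reserve for prompt and response."""
    budget = window - reserve
    batches: list[list[int]] = []
    current: list[int] = []
    used = 0
    for index, tokens in enumerate(token_counts):
        if tokens > budget:
            raise ValueError(f"meeting {index} exceeds the budget on its own")
        if used + tokens > budget:
            # Close the full batch and start a new one.
            batches.append(current)
            current, used = [], 0
        current.append(index)
        used += tokens
    if current:
        batches.append(current)
    return batches


# Assumed figures for illustration only: 300 meetings of 3,000 tokens each.
sizes = [3_000] * 300
small = batch_meetings(sizes, window=100_000, reserve=10_000)
large = batch_meetings(sizes, window=1_000_000, reserve=10_000)
print(len(small), len(large))  # 10 1
```

With a single batch, the model can compare all meetings directly instead of merging partial results from separate requests.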

By integrating Claude, tl;dv has strengthened its core product and positioned itself at the forefront of AI-driven meeting intelligence. As virtual meetings remain central to business operations, tl;dv’s Claude-powered platform stands ready to turn hours of conversation into actionable business insights.