Case study | Claude Platform

Tome uncovers strategic insights for sales teams with Claude

Industry: Software
Company size: Small
Product: Claude Platform
Location: North America

Hours saved researching accounts daily

Improved conversion rates for emails and calls

Tome uses Claude to power its AI sales assistant, which quickly synthesizes large amounts of information and uncovers key strategic insights about target accounts. With Claude, Tome enables sales reps to:

  • Save hours researching accounts
  • Improve email and call conversion rates
  • Generate more qualified pipeline

Evolving from presentations to sales enablement

Tome started as a presentation software company, offering an alternative to PowerPoint and Google Slides. As generative AI emerged, Tome added AI features such as automatic slideshow generation, which drove strong user growth.

Tome found that sales and marketing teams relied heavily on presentations but spent more time researching the content of those decks than building them. “As we dug deeper into their needs, we realized they spend more time researching what to include in the presentation rather than making the presentation itself,” explained Ves Stoyanov, Head of AI at Tome.

Synthesizing data to uncover strategic insights

Tome pulls data from a company’s sales and marketing stack alongside external sources like financial filings, websites, and news. Claude analyzes this information to generate:

  • A concise summary of the target account
  • A list of the account’s key strategic initiatives
  • Recommendations for positioning the product based on those initiatives
  • Suggestions for key decision makers to contact
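
The flow above (gather sources, then ask the model for four outputs) can be illustrated with a minimal sketch. This is not Tome’s implementation: SourceDoc, BRIEF_FIELDS, build_prompt, research_account, the prompt wording, the JSON reply format, and the sample data are all hypothetical, and ask_model is an assumed placeholder for whatever function sends a prompt to Claude and returns its text.

```python
import json
from dataclasses import dataclass
from typing import Callable


@dataclass
class SourceDoc:
    """Hypothetical container for one input document."""
    origin: str  # e.g. "CRM note", "financial filing", "news"
    text: str


# Hypothetical field names, one per output in the list above.
BRIEF_FIELDS = ("summary", "strategic_initiatives", "positioning", "decision_makers")


def build_prompt(account: str, product: str, docs: list) -> str:
    """Number each source so the model can refer back to it."""
    sources = "\n\n".join(
        f"[{i}] ({doc.origin})\n{doc.text}" for i, doc in enumerate(docs, start=1)
    )
    return (
        f"Research the account {account} for a rep selling {product}.\n"
        f"Use only these sources:\n\n{sources}\n\n"
        f"Reply with a JSON object with keys: {', '.join(BRIEF_FIELDS)}."
    )


def research_account(account: str, product: str, docs: list,
                     ask_model: Callable[[str], str]) -> dict:
    """Request a brief and reject replies that omit any expected field."""
    # Assumption: the model replies with bare JSON, as the prompt requests.
    brief = json.loads(ask_model(build_prompt(account, product, docs)))
    missing = [field for field in BRIEF_FIELDS if field not in brief]
    if missing:
        raise ValueError(f"brief is missing fields: {missing}")
    return brief


def stub_model(prompt: str) -> str:
    """Hypothetical stand-in for a real model call; returns a canned reply."""
    return json.dumps({
        "summary": "ExampleCo is expanding its field sales team [1].",
        "strategic_initiatives": ["Grow field sales [1]"],
        "positioning": ["Emphasize faster onboarding for new reps"],
        "decision_makers": ["Head of Sales"],
    })


# Made-up sample input, for illustration only.
docs = [SourceDoc("news", "ExampleCo plans to expand its field sales team.")]
brief = research_account("ExampleCo", "a sales assistant", docs, stub_model)
```

Passing the model call in as a parameter keeps prompt assembly and validation testable without a network connection.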

“We need to understand the owners’ strategic priorities and initiatives, how our product relates to them, and the usual approaches to potential clients,” said Ves. “But you can imagine that this is a process that takes in the order of a few hours if you have to do it manually, in the depth that you would go for your important clients.”

[Image: Tome product screenshot]

Claude outperforms in accuracy, context, and coherence

When evaluating AI models for its sales use case, Tome found that Claude delivered better results than the alternatives it explored.

“When we compared Claude to other models for generating sales strategies, Claude consistently delivered better results. It was better at citing specific information from the source documents instead of making things up. Claude could also handle a larger volume of input data through its longer context window. Most importantly, the quality of the sales strategies Claude generated was higher: they were more coherent and actionable. So for helping reps strategize how to approach target accounts, Claude was the winner.”

— Ves Stoyanov, Head of AI
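
The case study does not say how Tome measured whether a model cited its sources or made things up. One simple way to approximate such a check, sketched here under the assumption that the model returns verbatim supporting quotes, is to test whether each quote appears in a source document. The functions normalize and unsupported_quotes and the sample text are hypothetical.

```python
def normalize(text: str) -> str:
    """Lowercase and collapse whitespace so formatting differences are ignored."""
    return " ".join(text.lower().split())


def unsupported_quotes(quotes: list, sources: list) -> list:
    """Hypothetical check: return the quotes found in none of the sources."""
    normalized_sources = [normalize(source) for source in sources]
    return [
        quote for quote in quotes
        if not any(normalize(quote) in source for source in normalized_sources)
    ]


# Made-up sample input, for illustration only.
sources = ["ExampleCo plans to  expand its\nfield sales team."]
quotes = ["expand its field sales team", "acquire a competitor"]
flagged = unsupported_quotes(quotes, sources)
```

Substring matching only verifies verbatim quotes; paraphrased claims, along with qualities such as coherence and actionability, would still need human or model-based review.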

Driving sales productivity and relevance

By automating the research process, Tome enables sales reps to engage accounts faster. “Time savings is huge,” noted Sarin Devraj, a Tome executive. Tome expects to improve key sales metrics such as emails sent, calls made, and conversion rates.

More importantly, Claude’s insights allow reps to reach out with messaging relevant to the account’s most pressing priorities. Sarin explained, “At the end of the day, what signals whether a company needs your product is their overall strategic initiatives happening at that business.”

Looking forward

Tome sees an opportunity to close the loop between research, strategy, and execution. The company envisions starting with deep research capabilities powered by Claude, then expanding to support sales teams through the entire journey, from identifying opportunities to creating compelling presentations and understanding prospect engagement. “We strongly believe that AI isn’t a moment, it’s the future,” said Ves.

Tome is pioneering an approach that serves sales teams by extracting and synthesizing insights rather than just generating content. The company is moving beyond simple intent signals, such as job changes or website visits, to uncover true strategic alignment between companies and products. By combining its sales domain expertise and technical excellence with Claude’s advanced capabilities, Tome is poised to make modern sales teams more strategic, more efficient, and ultimately more successful in delivering value to their customers.