Case Study

Deepening risk expertise through AI

Results

  • Nearly 25K: Employees with Claude assistants
  • 50%: Reduction in time to merge code

Background

Over the past decade, Travelers has built its innovation skill set into a competitive advantage. Now it is applying that hard-won know-how to deploy AI broadly and strategically across its business. “From the very beginning, we wanted to partner with leading AI organizations,” said Lefebvre. In January 2026, Travelers equipped nearly 10,000 engineers, data scientists, analysts and product owners with Claude assistants. That access has since expanded to nearly 25,000 employees, with meaningful impact.

Impact

Among other initiatives, Travelers is integrating AI throughout the software development lifecycle, spanning discovery, design, build, test and deployment. Claude supports faster prototyping and smarter analysis across the enterprise, while Claude Code advances modern engineering practices, including code generation and analysis, documentation and testing. Travelers teams are writing more code, committing it more frequently and merging it into the company’s environment faster.

“Our partnership with Anthropic is important to how we execute on AI at scale. We pair their leading assistants and models with Travelers’ proprietary data and expertise to help drive our agenda across the enterprise.”
Matt Gorman, Chief AI Officer, Travelers