Case Study

A conversation with Jaclyn Rice Nelson and Pooja Brown about scaling Tribe AI on Claude

Industry: Software
Company size: Startup
Location: North America

Under 5 days for a new engineer to ship a first code change, down from months

About 1 month to a production agent in a customer’s environment, down from six months

Tribe AI builds AI products and agents for some of the world’s largest companies in regulated industries like financial services, healthcare, legal, and insurance. This year, Tribe expects to grow its enterprise business sixfold and its team fivefold, with Claude helping the company scale while preserving the speed of a much smaller team. New engineers who once took three to four months to onboard now ship code within five days. Customers get a production agent running in about a month instead of six. Tribe proves everything on itself first, then brings it to customers, combining those proven patterns with deep AI expertise.

We spoke with co-founder and CEO Jaclyn Rice Nelson and CTO Pooja Brown about being both an Anthropic partner and a Claude customer, managing risk for regulated customers, and what enterprise leaders can take from Tribe’s experience.

What does Tribe do?

Jaclyn Rice Nelson: We build AI products for the largest companies in the world. When I started Tribe, it was because I saw that AI would be the future of every business. I also saw how hard it could be to adopt these technologies, because they were so new and so dynamic. So I set out to build Tribe to fill the gap between the AI technology coming out of companies like Anthropic and enterprises’ ability to not just use it, but actually get value out of it. The question I ask any of our customers is this: if you were to rebuild your company today with all of the capabilities of AI, would you operate the way you operate today? The answer is always no. Customers want us to deliver value with Claude, but they also want to know how to do this themselves.

Pooja Brown: We’re not here to sell AI. We’re here to sell outcomes. How can I do things faster? How can I do things better? How can I differentiate myself with my customer? How can I reduce cost? A lot of companies take little pieces and automate them with Claude. What we want to do is change your entire development lifecycle, from the minute you finish a meeting to shipping the outcome of that meeting to production. Gone are the debates of monolith versus microservices. Those have become Claude’s problem. What’s left is human judgment, human experience, and understanding the real problem you’re trying to solve.

Tribe is both an Anthropic partner and a Claude customer. What does that mean in practice?

Jaclyn Rice Nelson: We’ve been using Claude since the beginning. Anthropic was one of our early customers. Tribe has gone from working for Anthropic, to working with Anthropic, to working with Anthropic’s customers.

Working together on customer engagements feels so natural because we have that shared DNA: the focus on speed and outcomes, underpinned by a belief in what the technology can do. We try to operate a bit ahead of the market. That helps us find the gaps when we implement in large enterprises. Then it’s on Tribe to build solutions that fill those gaps.

How fast is Tribe growing, and what slowed you down?

Pooja Brown: As we scaled, the challenge became getting the right context to the right person without relying on more meetings, handoffs, or what happened to be in someone’s head. The engineers we hire are extremely skilled, but the time it took to get them productive would be months. We would measure time of joining to time to first PR, and you’d look at three to four months. Think of how many meetings, how many conversations, how much tapping on somebody’s shoulder you’d have to do just to figure out whether the change you’re about to make is going to produce the value you need. Now they are shipping in days, because frontier models like Claude have given us the tools and access to give engineers the right context they need to be productive in their jobs.

We built a shared knowledge system, which is essentially a Git-based brain. As you make decisions as an engineer, we record them. If you join the project, you can just plug yourself into my brain. So now you plug engineers into a team, into an account. Day three, they know exactly what they need to be doing. In less than five days, they’re producing code changes. Every time we walk into a new account, we’re not starting from zero. We’re already starting from 60 because we bring the patterns, tooling and lessons from everything we’ve already built.
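
Brown doesn’t describe how the system is built, so the following is only a minimal sketch of the general idea, not Tribe’s implementation: record each decision as a file in a Git repository, then gather an account’s history into one block of context for a new engineer. The directory layout, the file format, and all three function names are hypothetical. It also assumes git is installed and the folder is already an initialized repository with a committer identity configured.

```python
import re
import subprocess
from datetime import date
from pathlib import Path


def record_decision(repo: Path, account: str, title: str,
                    rationale: str, author: str, day: date) -> Path:
    """Hypothetical helper: save one decision as a Markdown file."""
    # Assumed layout: decisions/<account>/<date>-<slug>.md
    slug = re.sub(r"[^a-z0-9]+", "-", title.lower()).strip("-")
    path = repo / "decisions" / account / f"{day.isoformat()}-{slug}.md"
    path.parent.mkdir(parents=True, exist_ok=True)
    path.write_text(
        f"# {title}\n\nAuthor: {author}\nDate: {day.isoformat()}\n\n{rationale}\n",
        encoding="utf-8",
    )
    return path


def commit_decision(repo: Path, path: Path) -> None:
    """Hypothetical helper: commit the file so Git keeps its history."""
    # Assumes repo is already a Git repository with user.name and user.email set.
    rel = str(path.relative_to(repo))
    subprocess.run(["git", "-C", str(repo), "add", "--", rel], check=True)
    subprocess.run(
        ["git", "-C", str(repo), "commit", "-m",
         f"Record decision: {path.stem}", "--", rel],
        check=True,
    )


def account_context(repo: Path, account: str) -> str:
    """Hypothetical helper: join one account's decisions, oldest first."""
    # ISO dates at the start of each filename make name order match date order.
    files = sorted((repo / "decisions" / account).glob("*.md"))
    return "\n".join(f.read_text(encoding="utf-8") for f in files)
```

In this sketch, the text returned by account_context could be read directly by a new engineer or passed to a model as background. Plain files keep each decision readable by both, and Git records who changed it and when.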

How did Claude change the way Tribe worked with a Fortune 100 retailer?

Jaclyn Rice Nelson: A global consumer brand came to Anthropic with a high-priority, customer-facing flagship use case backed by senior leadership. We met with the Anthropic sales team and walked into a two-day on-site, using the first day to go deep into requirements. Overnight, we used Claude to build a fully functioning prototype that was exactly what the customer had imagined in their own words but had never seen brought to life. It was no longer theoretical. Within two months of that first conversation, we kicked off the project.

How did Tribe use AI to capture the way one of America’s largest private companies thinks?

Jaclyn Rice Nelson: In many enterprises, the knowledge, the judgment, is actually not documented. So it’s not a problem of, “Hey Claude, go connect to my Google Drive.” It’s, “Hey Claude, we need to capture what’s in people’s heads.”

One of the largest privately held companies in America has a deeply codified set of operating principles that govern how they make decisions. They have a full team of coaches who push employees to think bigger and take calculated swings. We codified that judgment, which used to be coached individually, in a public Socratic coaching app. It was a way of democratizing access to this way of thinking. Now we’re using Claude to bring that judgment into where work gets done every day, for every employee.

How has Claude changed the way you lead?

Jaclyn Rice Nelson: CEOs can create a lot of chaos for their teams. I’m constantly tempted to send Slack messages asking for things. So we built a go-to-market analyst with Claude. I now just talk to my little agent. I can run into my next investor meeting with all the data at my fingertips. It’s about preserving team focus.

Watch the full video interview with Tribe AI’s Jaclyn Rice Nelson and Pooja Brown to hear how they’re scaling with Claude, in their own words.

“Now we’re using Claude to bring that judgment into where work gets done every day, for every employee.”
Jaclyn Rice Nelson, Co-founder and CEO, Tribe AI