Case study | Claude Platform

Triple Whale drives business growth with Claude

Industry: Ecommerce
Company size: Small
Product: Claude Platform
Location: North America

50%+ KPI increase

in north star metrics for early customers

70% time savings

on reporting

Triple Whale uses Claude to power AI agents that help brands of all sizes automate complex analyses and uncover valuable insights, changing how they manage customer acquisition, retention, conversion, and operations.

With Claude, Triple Whale’s agents:

  • Process up to 150,000 tokens of complex financial and marketing data
  • Plan and execute up to 1,000 analytical steps autonomously
  • Have helped early customers increase north star KPIs by upwards of 50% while reducing reporting time by over 70%

Meeting the commerce analytics challenge

According to Triple Whale, brands struggle with data fragmented across multiple platforms, which keeps them from seeing their business as a whole and, ultimately, from making confident decisions.

“Our founders faced these challenges running a brand firsthand, and, since our origin, believed AI would be the unlock to solving them,” explains Anthony DelPizzo, Director of Product Marketing at Triple Whale.

Triple Whale first built a consolidated data platform with proprietary pixel technology to capture comprehensive customer journey data, then optimized that architecture for AI applications. On this foundation the company developed MOI (Metrics, Optimization, and Intelligence) AI, which evolved into its current suite of Claude-powered agents.

Why Triple Whale chose Claude for agent intelligence

After extensive testing, Triple Whale selected Claude 3.7 Sonnet as its default agent model because of the model's ability to maintain context and accuracy across large, complex numerical datasets.

“Our agent workflows require analyzing massive amounts of data—up to 150,000 tokens worth of dashboards and metrics,” explains Maksim Gorev, AI Engineer at Triple Whale. “Most AI models lose context when processing large volumes of numerical data, but Claude consistently maintains accuracy and provides trustworthy insights. During our evaluations, Claude produced the most reliable results without distorting figures.”

This accuracy is essential for Triple Whale’s customers, who rely on these metrics for critical business decisions about marketing spend, inventory management, and growth strategies.

How Claude powers intelligent agent workflows

Triple Whale has built an AI agent system with Claude at its core that gives customers proactive, automated analysis:

  • Agent Library: Pre-built, customizable agents for acquisition, retention, website conversion, and business operations. Brands can schedule them to run at different cadences, keeping insights fresh without manual effort.
  • Deep Dive Agent Swarm: A multi-agent orchestration system that splits complex analytics tasks across parallel sub-agents, then relies on Claude to synthesize results from specialized tools including TextToSQL, code interpreter, vision analysis, web search, marketing mix modeling (MMM), and forecasting. Claude detects anomalies and refines its approach mid-analysis, switching analytical methods or recalibrating parameters to get the most from each tool without human intervention.
  • Step Planner: A Claude-powered component that determines the analytical strategy best suited to each business question.
  • MOI Chat: A reactive component that handles about 3,000 natural-language analytics requests per day, letting users quickly query business metrics.
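The plan, parallelize, refine, and synthesize pattern described above can be illustrated with a minimal sketch. It is not Triple Whale's implementation: every function name, the sample data, and the 3x-median anomaly threshold are assumptions. Keyword rules and simple statistics stand in for the planning and synthesis that Claude would perform.

```python
from concurrent.futures import ThreadPoolExecutor
from statistics import mean, median

# Hypothetical daily revenue with one outlier (illustrative data only).
REVENUE = [100, 104, 98, 102, 900, 101, 99]


def plan_steps(question):
    """Hypothetical planner: keyword rules stand in for a model call."""
    steps = ["total"]
    if "forecast" in question.lower():
        steps.append("forecast")
    return steps


def has_anomaly(values, ratio=3.0):
    """Flag any value above `ratio` times the median (assumed threshold)."""
    return any(v > ratio * median(values) for v in values)


def total_agent(values):
    return {"method": "sum", "value": sum(values)}


def forecast_agent(values):
    # Switch methods when an outlier would skew the mean.
    if has_anomaly(values):
        return {"method": "median", "value": median(values)}
    return {"method": "mean", "value": mean(values)}


AGENTS = {"total": total_agent, "forecast": forecast_agent}


def run_swarm(question, values):
    """Submit each planned step to a thread pool and collect the results."""
    steps = plan_steps(question)
    with ThreadPoolExecutor() as pool:
        futures = {step: pool.submit(AGENTS[step], values) for step in steps}
        return {step: future.result() for step, future in futures.items()}


def synthesize(results):
    """Hypothetical synthesis: join sub-agent outputs into one summary."""
    return "; ".join(
        f"{step}={r['value']} ({r['method']})" for step, r in results.items()
    )


summary = synthesize(run_swarm("Forecast tomorrow's revenue", REVENUE))
print(summary)  # total=1504 (sum); forecast=101 (median)
```

Because each sub-agent reports the method it used, the summary shows that the forecast fell back to the median once the outlier was detected.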

Claude enables Triple Whale’s agents to deliver insights in three formats simultaneously: text analysis, data visualization, and interactive data presentations built with React components. This multi-format approach helps users understand complex data and act on insights that would otherwise require specialized analysts.
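One plausible way to produce three formats at once is to derive them all from a single result, so the figures stay consistent. The sketch below assumes a simple payload shape; the field names, the `MetricTable` component name, and the sample numbers are hypothetical rather than Triple Whale's actual schema.

```python
import json
from dataclasses import asdict, dataclass


@dataclass(frozen=True)
class Point:
    label: str
    value: float


def render(title, points):
    """Build text, chart, and component outputs from the same data points."""
    top = max(points, key=lambda p: p.value)
    return {
        # Format 1: a short written analysis.
        "text": f"{title}: {top.label} leads at {top.value:.1f}.",
        # Format 2: a chart description (assumed shape).
        "chart": {
            "type": "bar",
            "x": [p.label for p in points],
            "y": [p.value for p in points],
        },
        # Format 3: props for a hypothetical React component.
        "component": {
            "name": "MetricTable",
            "props": {"title": title, "rows": [asdict(p) for p in points]},
        },
    }


# Illustrative return-on-ad-spend figures, not customer data.
points = [Point("Search", 3.2), Point("Social", 2.1), Point("Email", 4.5)]
payload = render("ROAS by channel", points)
print(payload["text"])  # ROAS by channel: Email leads at 4.5.
print(json.dumps(payload, indent=2))
```

The payload is plain JSON, so a front end could pass the `props` object to a React component while showing the text and chart alongside it.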

Transforming business operations with AI-powered insights

Triple Whale’s Claude-powered agents have changed how brands analyze their data. One customer used the Creative Analysis agent to review 600 marketing assets, cutting a five-hour process to just 10 minutes and freeing the team to focus on strategy rather than manual review.
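Working through those figures gives a rough sense of scale. The per-asset numbers assume the time was spread evenly across all 600 assets, which is a simplification.

$$
\text{speedup} = \frac{5 \times 60\ \text{min}}{10\ \text{min}} = 30\times, \qquad \text{time saved} = 1 - \frac{10}{300} \approx 96.7\%
$$

$$
\text{per asset: } \frac{18{,}000\ \text{s}}{600} = 30\ \text{s} \;\longrightarrow\; \frac{600\ \text{s}}{600} = 1\ \text{s}
$$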

Another customer achieved its highest-revenue day ever, beating the previous record by $200,000, after following an agent’s recommendation to scale specific areas of marketing spend.

These agents uncover insights that would otherwise remain hidden due to resource constraints. DelPizzo explains, “Our AI agents automatically identify trends and opportunities in the data that brands couldn’t find manually. This gives even small teams with limited resources the ability to make data-backed decisions that previously required teams of dedicated analytics specialists.”

The ability to schedule agents for regular analysis represents a fundamental shift in operations. Instead of reactively investigating issues, brands receive proactive morning briefings with fresh insights across their business. This keeps teams informed without manual effort, allowing them to spot opportunities and address problems before they escalate.
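A scheduled briefing of this kind can be sketched as a check for which agents are due, followed by a run of only those agents. The cadences, class and function names, dates, and placeholder findings below are assumptions for illustration, not Triple Whale's scheduler.

```python
from dataclasses import dataclass
from datetime import date, timedelta
from typing import Optional

# Assumed cadences; a real product might offer others.
CADENCES = {"daily": timedelta(days=1), "weekly": timedelta(days=7)}


@dataclass
class ScheduledAgent:  # hypothetical name
    name: str
    cadence: str
    last_run: Optional[date] = None

    def is_due(self, today):
        """An agent is due if it never ran or its interval has elapsed."""
        if self.last_run is None:
            return True
        return today - self.last_run >= CADENCES[self.cadence]


def morning_briefing(agents, today, run):
    """Run every due agent, record the run date, and collect its finding."""
    lines = []
    for agent in agents:
        if agent.is_due(today):
            lines.append(f"{agent.name}: {run(agent.name)}")
            agent.last_run = today
    return lines


agents = [
    ScheduledAgent("acquisition", "daily", date(2025, 3, 9)),
    ScheduledAgent("retention", "weekly", date(2025, 3, 6)),
    ScheduledAgent("operations", "weekly"),
]
# The lambda is a placeholder for a real agent run.
briefing = morning_briefing(agents, date(2025, 3, 10), lambda name: "report ready")
print(briefing)  # ['acquisition: report ready', 'operations: report ready']
```

Recording `last_run` means a second call on the same day runs nothing, so retries do not produce duplicate briefings.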

Building an AI-augmented future for brands everywhere

Triple Whale initially optimized its platform for ecommerce and retail, and now plans to expand to other industries while deepening its Claude integration. The company is actively transitioning from GPT-4 to Claude 3.7 across its systems, including MOI Chat, which handles thousands of analytics questions daily.

“Our long-term vision is to expand beyond ecommerce and retail, powering more efficient growth for businesses in any vertical,” explains DelPizzo.

Together, Triple Whale and Anthropic are democratizing sophisticated business intelligence, turning complex data into growth opportunities for companies of any size.