Case study | Claude Enterprise

TRY accelerates creative excellence with Claude

Industry: Professional services
Company size: Small
Product: Claude Enterprise
Location: Europe

30% time savings on routine tasks

40% faster proposals, improving competitiveness

TRY, Norway’s largest communications group, uses Claude Enterprise to cut the time spent on routine tasks and redirect it toward strategic work, enabling their 400+ creative professionals to focus on delivering breakthrough work for clients.

With Claude, TRY achieved:

  • 30% reduction in time spent on routine tasks, freeing teams for higher-value client work
  • 40% faster proposal development, improving competitiveness
  • Over 50 use cases implemented across creative, strategy, and technical teams
  • Seamless creation of internal AI agents across the organization

As Norway’s leading advertising and marketing group, TRY faced the challenge of delivering higher-quality work more efficiently. Their diverse portfolio, which includes TRY Reklame, TRY Råd, TRY Opt, TRY Dig, TRY Design, and TRY Studio, among others, serves clients who increasingly demand faster turnaround and more comprehensive deliverables.

Proposal writing, research, and routine tasks were consuming much of their creative talent’s time. Given TRY’s entrepreneurial culture, they needed a solution that would enhance rather than constrain creative autonomy.

“We were already experimenting with AI tools across the organization, but recognized the need for a more structured, enterprise-wide approach,” said Kaare Øystein Trædal, CCO at TRY.

Selecting Claude for superior creative output and enterprise reliability

TRY evaluated several AI solutions and selected Claude Enterprise based on a few critical factors. Claude’s output quality and reliability stood out: its responses were more nuanced, creative, and trustworthy for client-facing work than those of the other models they tested.

Enterprise-grade security was also essential for handling confidential client information, and Claude’s adaptability meant it could serve multiple departments with different creative and strategic needs.

What distinguished Claude from competitors was Anthropic’s collaborative approach to implementation and ongoing support, which offered the potential for a strategic partnership aligned with TRY’s entrepreneurial culture and focus on quality over quantity.

How Claude transforms creative workflows

TRY has strategically integrated Claude across nearly every aspect of their operations, with applications spanning:

  • Creative strategy and development: AI sparring partner for client strategy development, creative brief enhancement, concept testing and refinement, market and competitive analysis
  • Project management and client service: Meeting summaries and action item tracking, extracting key insights from complex client documents, translating technical information into clear client communications, automating routine client communications
  • Proposal development and new business: Proposal writing assistance, RFP response optimization, competitive differentiation strategy, budget justification and presentation
  • Content development: Content strategy development, multi-channel content adaptation, media analysis and trend identification, tone of voice generation and consistency
  • Digital and technical applications: Code debugging and optimization, technical documentation creation, UX writing and digital content, data analysis and visualization narratives
  • Knowledge management: Creation of internal knowledge libraries, training material development, process documentation and improvement, research synthesis and sharing

Empowering creativity while delivering business results

Implementing Claude has delivered clear operational gains for TRY. Teams now spend 30% less time on routine tasks, allowing them to focus on higher-value creative and strategic work. Research that previously took days is now completed in hours, and higher-quality first drafts require fewer revisions.

In business development, TRY now creates more competitive proposals with deeper insights and a clearer articulation of value. Their increased capacity to respond to RFPs and new business opportunities has strengthened their position as a forward-thinking agency partner. The lighter administrative burden on creative and strategic staff has opened up professional development in AI-augmented workflows, and spending more time on meaningful work has increased job satisfaction.

For TRY’s clients, this transformation means quicker insights, a deeper and broader range of strategic and creative options, and faster responses to requests and market changes. The impact extends beyond efficiency: Claude enables TRY to maintain their creative excellence while scaling operations to meet growing demand.

Building the future of AI-enhanced creativity

TRY sees Claude as a strategic asset in their growth and development. The successful implementation has led to widespread adoption across teams, with employees creating numerous specialized AI agents for creative, strategic, and operational functions. “So many agents have been created across the company that we need to group them or implement a naming convention so people can orient themselves towards the right ones,” said Trædal.

Looking ahead, TRY envisions integrating Claude more deeply with other tools and platforms, developing custom AI agents for specialized workflows, and exploring multimodal applications involving text, image, and potentially audio. They’re also creating new AI-powered services for clients and developing educational resources to help those clients implement AI themselves.

The organization continues to expand AI literacy programs across all teams, develop specialized AI expertise in creative, strategic, and technical areas, and refine AI workflows to improve efficiency and quality. TRY’s implementation shows that, with the right approach, AI can enhance human creativity rather than replace it, a principle that drives their vision for the future of the creative industry.