Q&A | Claude Code

A Twilio PM on building a self-learning development platform with Claude Code

Industry: Software
Company size: Large
Product: Claude Code
Location: North America

425 API tools packaged into a Claude Code plugin

Full AI voice agent built in 10 minutes, in one iteration

Twilio provides programmable tools and APIs that let developers and businesses integrate voice, video, text messaging, email, and authentication directly into their own applications. Michael Carpenter is Director of Product on Twilio’s Programmable Voice team. Over the past 11 years at Twilio, he’s helped developers build on the company’s communications APIs.

Over 51 days, working solo with Claude Code, Carpenter built the Feature Factory: a self-learning development system that takes a brainstormed idea through a subagent pipeline to produce specs, tests, working code, and documentation. The output is a Claude Code plugin that packages hundreds of hours of Twilio domain knowledge for any developer. We spoke with Carpenter about how the project changed the way he thinks about AI-assisted development.

Anthropic: What made you start this project?

Michael Carpenter, Twilio: I spend my days helping customers build on Twilio’s APIs, so I know the platform deeply: dozens of products, thousands of parameters, and the subtle interactions between them. The question I started with wasn’t “can AI help?” Everyone knows AI can help write code. The question was: how do you structure AI collaboration to produce work you’d actually ship? Not prototypes. Production-ready serverless functions with test coverage, error handling, and documentation.

Anthropic: You’ve been at Twilio for over a decade. What’s the developer experience problem you were trying to solve?

Carpenter: Building production Twilio applications is challenging. Not because any single thing is difficult, but because the surface area is enormous and the failure modes are often silent. A misconfigured webhook doesn’t throw an error, it just doesn’t fire. A call that fails to connect can show completed status because the parent call completed even though the child call never answered. A recording callback with a relative URL generates an error that Twilio logs in the debugger, where no one looks.

I’ve watched developer after developer hit the same walls. Dozens of products, thousands of parameters, documentation that’s comprehensive but vast.
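
Two of the silent failures Carpenter describes, the relative callback URL and the parent call that masks an unanswered child call, can be turned into explicit checks. The following is a minimal sketch rather than Carpenter’s code. The `CallLeg` shape and both function names are hypothetical, and the rule that at least one child leg must complete is an assumption.

```typescript
// Hypothetical shape holding only the fields these checks need.
interface CallLeg {
  sid: string;
  status: string; // for example "completed" or "no-answer"
}

// True only when the URL has an http(s) scheme followed by a host.
function isAbsoluteCallbackUrl(url: string): boolean {
  return /^https?:\/\/[^\s/]+/i.test(url);
}

// The parent's status alone is not enough evidence of a connection.
// Assumption: the call connected if at least one child leg also completed.
function bridgedCallConnected(parent: CallLeg, children: CallLeg[]): boolean {
  return (
    parent.status === "completed" &&
    children.some((child) => child.status === "completed")
  );
}
```

Running checks like these before deployment or after a test call would surface the problem where a developer is already looking, instead of in the debugger.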

Anthropic: Tell us about the Feature Factory. What does it actually do?

Carpenter: At the most simple level, you give it a brainstormed idea and it runs through a pipeline of specialized subagents: architect, spec, test generation, development, review, documentation. But the real leverage is that the system learns as it goes. I built hooks that catch new learnings whenever an error occurs, and custom skills that capture domain knowledge from every session.
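
A rough sketch of that shape might look like the following: phases run in order, each one sees earlier output, and an error becomes a learning that later runs can read. The six phase names come from the interview. The `Subagent` interface, `runPipeline`, the synchronous calls, and the in-memory learnings list are all assumptions made for brevity, not the Feature Factory’s implementation.

```typescript
type PhaseName =
  | "architect"
  | "spec"
  | "test-generation"
  | "development"
  | "review"
  | "documentation";

type Artifacts = Partial<Record<PhaseName, string>>;

// Hypothetical interface; a real subagent call would be asynchronous.
interface Subagent {
  phase: PhaseName;
  run(idea: string, prior: Artifacts, learnings: string[]): string;
}

interface PipelineResult {
  artifacts: Artifacts;
  failedPhase: PhaseName | null;
}

// Hypothetical runner. `learnings` is shared across runs and mutated on error.
function runPipeline(
  idea: string,
  agents: Subagent[],
  learnings: string[],
): PipelineResult {
  const artifacts: Artifacts = {};
  for (const agent of agents) {
    try {
      // Each phase receives a copy of everything produced so far.
      artifacts[agent.phase] = agent.run(idea, { ...artifacts }, learnings);
    } catch (err) {
      // Stand-in for the error hook: record the failure, then stop.
      const message = err instanceof Error ? err.message : String(err);
      learnings.push(`${agent.phase}: ${message}`);
      return { artifacts, failedPhase: agent.phase };
    }
  }
  return { artifacts, failedPhase: null };
}
```

Because the same `learnings` list is handed to the next run, a failure in one session becomes input to the following one.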

When I started, I had a simple learnings file where I’d write down API quirks and debugging insights. But that failed within four sessions. My next step was to build a documentation flywheel: hooks that write suggestions to a file Claude can read, then auto-clearing when you actually update the docs. My theory is that the system capturing knowledge has to be lower-friction than the discipline it replaces.
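
The flywheel’s bookkeeping can be sketched as three small functions: one adds a suggestion, one clears suggestions once their document changes, and one renders what is left for Claude to read. This assumes each suggestion targets a single document path. The names and the text format are hypothetical, and reading and writing the actual file is left out.

```typescript
// Hypothetical record: which document to update, and why.
interface Suggestion {
  docPath: string;
  note: string;
}

// Called by a hook; skips exact duplicates so the list stays short.
function addSuggestion(pending: Suggestion[], next: Suggestion): Suggestion[] {
  const exists = pending.some(
    (s) => s.docPath === next.docPath && s.note === next.note,
  );
  return exists ? pending : pending.concat(next);
}

// Assumption: any change to a document resolves all suggestions for it.
function clearUpdated(
  pending: Suggestion[],
  changedFiles: string[],
): Suggestion[] {
  return pending.filter((s) => changedFiles.indexOf(s.docPath) === -1);
}

// Produces the text that would be written to the file Claude reads.
function renderPending(pending: Suggestion[]): string {
  return pending.map((s) => `${s.docPath}: ${s.note}`).join("\n");
}
```

The clearing step is what keeps friction low: nobody has to remember to tidy the list, because editing the document does it.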

You can see what that buys you. A self-service IVR that used to take multiple iterations now takes 5 minutes and one pass. A full AI voice agent that takes pizza orders—recording, transcription, and SMS confirmation— now takes just 10 minutes.

The plugin is the output of all of that. It packages hundreds of hours of accumulated Twilio knowledge so any developer can use Claude Code with Twilio and get the benefit of everything the system has ever learned.

Anthropic: You built this as a product manager, not a software engineer. How did that work in practice?

Carpenter: I can now ship code in domains where I’m not an expert. This project ended up being more than 1,000 commits over 90 days, 425 MCP tools, a published npm package, and a Claude Code plugin. But the reason it worked isn’t because Claude Code wrote the code for me. It’s because I know Twilio’s platform deeply, and Claude Code could hold the entire codebase in context and reason across it. I brought the domain knowledge, and Claude Code brought the ability to execute on it at a scale I couldn’t alone.

Anthropic: There’s a great story in your writeup about the MCP server being broken for 35 days without anyone noticing. What happened?

Carpenter: The MCP server, which was wrapping every Twilio API I could get my hands on, had been silently failing since the day it was configured. Claude Code would spawn the process, get EOF, and quietly move on, with no error or warning. That meant thirty-five sessions of building and testing, all without the tool infrastructure the whole system was designed around.

In those 35 sessions, we built 8 validated use cases, documented 31 architectural decisions, created 7 specialized subagents, and published an npm package. All without the tools. The real question was how any of that productive work happened anyway.

I finally found the fix, which was 53 lines of TypeScript. But the more important thing I learned is that Claude Code isn’t a tool executor, but more of a cognitive amplifier. The tools help, and once they worked, the deep validation caught bugs that manual testing never would have found. But the real value is the collaboration: the thinking, architecture, and pattern recognition, as well as ability to hold the entire codebase in context and reason across it.
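
The interview does not describe the 53-line fix, and the code below is not it. It is a minimal sketch of a different safeguard: a preflight check that makes a dead server fail loudly instead of silently. It assumes some other code has already started the server and reported either EOF or a list of tool names. `StartupResult` and `assertServerReady` are hypothetical.

```typescript
// Hypothetical summary of what happened when the server was started.
type StartupResult =
  | { kind: "eof" } // the process closed its output without answering
  | { kind: "ok"; tools: string[] }; // the server listed these tool names

// Throws unless the server answered and offers every required tool.
function assertServerReady(result: StartupResult, required: string[]): void {
  if (result.kind === "eof") {
    throw new Error("MCP server returned EOF during startup");
  }
  const tools = result.tools;
  const missing = required.filter((tool) => tools.indexOf(tool) === -1);
  if (missing.length > 0) {
    throw new Error(`MCP server is missing tools: ${missing.join(", ")}`);
  }
}
```

Run at the start of each session, a check along these lines could report the failure in the first session instead of letting it pass unnoticed.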

Anthropic: What surprised you about working this way?

Carpenter: How good Claude is at finding patterns across a codebase. Early on, a Twilio function was throwing errors. I found the bug: a response body was being passed as an object instead of a string, which crashes the serverless runtime. Fixed it. But the alerts kept firing, because there was a second, unrelated bug producing the same error code.

Once we understood both root causes, Claude searched the entire codebase and found 29 more instances of the same pattern across different files. Twenty-nine latent bugs, all waiting to fail the same way in different functions at different times. Found in seconds with a single regex. A human debugging this would have fixed the one function that was throwing errors and moved on. Claude’s instinct to search broadly turned a bug fix into a systemic cleanup.
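
The interview does not give the regex or name the call involved. As a minimal sketch of the same kind of sweep, assume response bodies are set through a method called `setBody` and that the bug appears as an object or array literal passed straight to it. The pattern, `SourceFile`, and `findObjectBodies` are illustrative only.

```typescript
// Hypothetical input: a file path and its contents.
interface SourceFile {
  path: string;
  text: string;
}

// Assumption: the call is `.setBody(...)`. Matches when the argument
// begins with "{" or "[" on the same line.
const OBJECT_BODY = /\.setBody\(\s*[{\[]/;

// Returns "path:line" for every match, with line numbers starting at 1.
function findObjectBodies(files: SourceFile[]): string[] {
  const hits: string[] = [];
  for (const file of files) {
    file.text.split("\n").forEach((line, index) => {
      if (OBJECT_BODY.test(line)) {
        hits.push(`${file.path}:${index + 1}`);
      }
    });
  }
  return hits;
}
```

A line-based regex like this is fast but approximate. It skips calls wrapped in `JSON.stringify`, as intended, but it also misses objects passed through a variable or opened on the next line.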

The other thing that surprised me was the pushback. The moments that matter most aren’t the ones where Claude executes instructions perfectly. They’re the ones where it says, “this approach has three problems,” followed by evidence from the codebase. Or when it catches something I missed: a check that’s testing for property existence when the property is always present, and you need to check its value instead. That’s not autocomplete. That’s a colleague with perfect memory and infinite patience.
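
The existence-versus-value bug is easy to miss in review. Here is a minimal sketch, using a hypothetical record whose `errorCode` field is always present but is `null` on success; the field and function names are not from Carpenter’s codebase.

```typescript
// Hypothetical record: errorCode is always present, null when all is well.
interface DeliveryRecord {
  errorCode: number | null;
}

// Buggy: the property always exists, so this returns true for every record.
function hasErrorByExistence(record: DeliveryRecord): boolean {
  return "errorCode" in record;
}

// Correct: inspect the value instead.
function hasErrorByValue(record: DeliveryRecord): boolean {
  return record.errorCode !== null;
}
```

Both versions agree on failing records, so a test suite that only covers failures would not tell them apart.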

Anthropic: Before writing any business logic, you set up a model for what the AI should and shouldn’t do autonomously. Why start there?

Carpenter: The first real decision was about boundaries. The Twilio CLI deploys functions, purchases phone numbers, and manages infrastructure. Those operations cost money, change production state, and are hard to reverse. So I drew a line: the MCP server reads logs, sends test messages, checks call status, and validates configurations. It never invokes CLI commands. CLI is for humans. MCP is for agents.

That created a four-tier risk model. Tier one, fully autonomous: read-only queries like logs and status checks. Tier two, controlled with guardrails: sending a rate-limited test SMS. Tier three, human approval required: deploying code, configuring webhooks, purchasing numbers. Tier four, never autonomous: deleting resources, force-pushing, skipping hooks.
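
The four tiers map naturally onto a lookup table and one decision function. In this minimal sketch, the tier assignments follow Carpenter’s examples, while the operation identifiers, the limit of five test messages per hour, and the choice to treat unknown operations as tier four are assumptions.

```typescript
type Tier = 1 | 2 | 3 | 4;
type Decision = "allow" | "needs-approval" | "deny";

// Hypothetical operation names, tiered as described in the interview.
const TIERS: Record<string, Tier> = {
  "read-logs": 1,
  "check-status": 1,
  "send-test-sms": 2,
  "deploy-code": 3,
  "configure-webhook": 3,
  "purchase-number": 3,
  "delete-resource": 4,
  "force-push": 4,
  "skip-hooks": 4,
};

// Assumed guardrail; the interview says only "rate-limited".
const MAX_TEST_SMS_PER_HOUR = 5;

interface AgentState {
  testSmsSentThisHour: number;
  humanApproved: boolean;
}

function authorize(operation: string, state: AgentState): Decision {
  // Assumption: anything unclassified is treated as the riskiest tier.
  const known = Object.prototype.hasOwnProperty.call(TIERS, operation);
  const tier: Tier = known ? TIERS[operation] : 4;
  switch (tier) {
    case 1: // read-only: fully autonomous
      return "allow";
    case 2: // allowed only while under the rate limit
      return state.testSmsSentThisHour < MAX_TEST_SMS_PER_HOUR
        ? "allow"
        : "deny";
    case 3: // waits for a human sign-off
      return state.humanApproved ? "allow" : "needs-approval";
    case 4: // always refused for the agent
      return "deny";
  }
}
```

Defaulting to the strictest tier means a newly added operation stays blocked until someone classifies it.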

Every tool, every operation, every decision in the next 90 days was filtered through that model. When chaos validation later tested whether the system would recommend operations that trigger billable API activity, the tier model caught it. Not because someone thought to test for it specifically, but because the architecture encoded the principle: operations with financial consequences require human approval. Trust is architectural, not accidental.

Anthropic: You’ve talked about prompt quality being more important than infrastructure. What does that mean in practice?

Carpenter: When I went back and analyzed our sessions, I found a handful of friction events where the agent made the wrong choice. Those were things like misdiagnosing a failure, skipping a validation phase, using the wrong tools. My first instinct was to build more infrastructure, like a queue runner, or retry logic, or an orchestration that would force the right sequence.

But the fix was actually a 40-line markdown file. It named the specific tools to use, said “do not skip live call phases,” and specified per-phase retry budgets. Every one of those friction events was solvable by encoding domain knowledge into the prompt.

This pattern held everywhere. When headless sessions wasted money on infrastructure validation, the fix was a different prompt. When chaos validation needed scope gating, the fix was one sentence in the architect prompt. When the AI isn’t doing what you want, the answer is almost always “communicate better,” not “build more.” CLAUDE.md is your most powerful tool because it loads into context every session. Every instruction there applies everywhere, automatically.

Anthropic: How did you get from manually approving every step to running the system autonomously?

Carpenter: The temptation is to skip steps and go from “this works interactively” to “let it run autonomously.” Each intermediate stage teaches you something about how the system fails, and that knowledge is what makes the next stage safe.

It took 23 design decisions and 40 days. On day one, I had human approval gates after every pipeline phase. Six interruptions per feature. By day 45, the system ran headless: no human in the loop, real phone calls, real validation.

Each step was earned. Stall detection came from surveying other autonomous coding systems and finding that nobody relies on fixed turn limits. We built pattern detection: same tool called three times with the same input means stall, alternating patterns mean oscillation, no file changes means idle. Then safety floors replaced infinite budget defaults. Then sandbox mode for isolation. Then phase retry to preserve partial progress when an agent hit its turn limit.
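
The three detection rules can be sketched as a function over recent turns. The threshold of three identical calls comes from the interview. Requiring those calls to be consecutive, the four-turn window for oscillation, the ten-turn window for idleness, and all names below are assumptions rather than the Feature Factory’s actual settings.

```typescript
// Hypothetical record of one agent turn.
interface Turn {
  tool: string;
  input: string;
  filesChanged: number;
}

type Verdict = "stall" | "oscillation" | "idle" | "progressing";

const STALL_REPEATS = 3; // from the interview
const OSCILLATION_WINDOW = 4; // assumed: A, B, A, B
const IDLE_WINDOW = 10; // assumed

function classifyProgress(turns: Turn[]): Verdict {
  // One comparable key per turn, covering both tool and input.
  const keys = turns.map((t) => JSON.stringify([t.tool, t.input]));

  // Stall: the last three calls are identical.
  const last = keys.slice(-STALL_REPEATS);
  if (last.length === STALL_REPEATS && last.every((k) => k === last[0])) {
    return "stall";
  }

  // Oscillation: two different calls alternating across the window.
  const pair = keys.slice(-OSCILLATION_WINDOW);
  if (
    pair.length === OSCILLATION_WINDOW &&
    pair[0] !== pair[1] &&
    pair.every((k, i) => k === pair[i % 2])
  ) {
    return "oscillation";
  }

  // Idle: a full window of turns that changed no files.
  const recent = turns.slice(-IDLE_WINDOW);
  if (
    recent.length === IDLE_WINDOW &&
    recent.every((t) => t.filesChanged === 0)
  ) {
    return "idle";
  }

  return "progressing";
}
```

Unlike a fixed turn limit, this lets a long but productive run continue while flagging a short run that is going in circles.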

Anthropic: How do you think about building your own memory and dreaming systems versus adopting managed infrastructure?

Carpenter: I don’t think of it in standard “build versus buy” framing. I think of it as: build core pieces or an MVP, then integrate. I built local memory and dreaming myself because the patterns are really just API calls. Plus, integrating anything deeply into our workflow means understanding the abstraction first. But the problem changed as we scaled. Single-developer memory is a file-system problem, but multi-tenant agent memory with audit trails is an infrastructure problem. Those are different problems with different “right answers.”
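
To see what the multi-tenant case adds, consider a minimal in-memory sketch in which every access is scoped to a tenant and leaves an audit record. `TenantMemory` and its methods are hypothetical and do not represent Carpenter’s system or the Managed Agents API; durability, authentication, and concurrency are all left out.

```typescript
// Hypothetical audit entry: who touched which key, and in what order.
interface AuditRecord {
  seq: number;
  tenant: string;
  actor: string;
  action: "read" | "write";
  key: string;
}

class TenantMemory {
  private readonly values: Record<string, string> = {};
  private readonly audit: AuditRecord[] = [];

  write(tenant: string, actor: string, key: string, value: string): void {
    this.record(tenant, actor, "write", key);
    this.values[this.scoped(tenant, key)] = value;
  }

  read(tenant: string, actor: string, key: string): string | undefined {
    this.record(tenant, actor, "read", key);
    return this.values[this.scoped(tenant, key)];
  }

  // Returns copies of one tenant's records so callers cannot rewrite history.
  auditTrail(tenant: string): AuditRecord[] {
    return this.audit
      .filter((r) => r.tenant === tenant)
      .map((r) => ({ ...r }));
  }

  // JSON encoding keeps (tenant, key) pairs from colliding with each other.
  private scoped(tenant: string, key: string): string {
    return JSON.stringify([tenant, key]);
  }

  private record(
    tenant: string,
    actor: string,
    action: "read" | "write",
    key: string,
  ): void {
    this.audit.push({ seq: this.audit.length + 1, tenant, actor, action, key });
  }
}
```

A single developer needs only the key-to-value part, which a directory of files already provides. The scoping and the audit trail are what push the problem toward infrastructure.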

Building it myself is what allows me to be a good evaluator. I know exactly what dreaming costs us, what memory search latency looks like, what curation rules really matter. So when I look at Managed Agents, I’m evaluating it from first principles, not from the docs or theory. That means if we move to managed infrastructure, we’ll do it for the right reasons, not out of convenience or hypotheses. What surprised me is that speed comes from taking the time up front to develop deep understanding. We mapped the problem space ourselves, so when Anthropic’s announcement came it was validation, not revelation.

Anthropic: What would you tell someone starting their first serious Claude Code project?

Carpenter: CLAUDE.md is your project’s constitution, not a README. Write it as if you’re onboarding a brilliant colleague who forgets everything between sessions. Because you are. Every instruction that isn’t in CLAUDE.md is an instruction that will be forgotten tomorrow.

Document what burns you and automate what you forget. Build the flywheel before you need it. The system that captures knowledge has to be lower-friction than the discipline it replaces.

Graduate trust with evidence, not hope. Start supervised. Increase autonomy one step at a time. The path from “approve everything” to “run headless” should be paved with evidence at every stage.

And write your collaboration guidelines early. On day four, I wrote this into our CLAUDE.md: “We are collaborators working together on technical problems. Communication should be direct, professional, and collegial. It’s encouraged to push back with evidence when you disagree.” I never revised it. It turned out to be the most important instruction in the entire project.
