Case Study

Strengthening the foundations of global infrastructure

Results

  • 20,000: Associates training on Claude worldwide
  • 50–70%: Reduction in chip validation cycle time
  • 4 → 2 days: Standard validation turnaround
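
As a rough check on how the last two figures relate, the reduction can be worked out from the turnaround times. This assumes that "cycle time" and "turnaround" measure the same interval, which the case study does not state; the symbols are introduced here for illustration.

$$
\text{reduction} = \frac{T_{\text{before}} - T_{\text{after}}}{T_{\text{before}}} = \frac{4 - 2}{4} = 50\%
$$

Under that assumption, the move from 4 days to 2 days sits at the low end of the 50–70% range.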

Background

UST is a global digital transformation company that builds and runs technology for the world’s banks, telecoms, healthcare organizations, and manufacturers. It works on its clients’ hardest problems at the intersection of software and the physical world: silicon validation, network operations, and claims processing. In this work, reliability and safety have historically depended on manual test scripting and specialist review. UST is putting Claude to work inside these high-stakes engineering environments.

Impact

UST first proved out Claude inside its own engineering organization. On UST’s hardware validation platform, Claude Code, running Opus 4.8, reads chip schematics directly, then generates and runs regression tests to check downstream effects. Claude also compares live equipment data against a digital twin (a virtual replica of the hardware) and flags signal-integrity issues before they reach production. UST has cut chip validation cycle time by 50–70% and aims to make its pipeline faster still.
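
The digital-twin comparison can be pictured as a tolerance check: each live measurement is set against the value the twin predicts, and anything outside its allowed band is flagged. The following is a minimal sketch, not UST’s or Claude’s actual method. The function name, the metric names, the sample values, and the use of fixed absolute tolerances are all assumptions made for illustration.

```python
def flag_signal_issues(live, twin, tolerances):
    """Hypothetical helper: return (metric, reason) pairs that need review.

    live, twin, and tolerances each map a metric name to a number.
    Assumption: tolerances are absolute and share the metric's unit.
    """
    flags = []
    for metric, expected in twin.items():
        if metric not in live:
            # A missing reading is flagged rather than treated as a pass.
            flags.append((metric, "no live reading"))
            continue
        deviation = abs(live[metric] - expected)
        # Written as "not <=" so that a NaN reading is also flagged.
        if not deviation <= tolerances[metric]:
            flags.append((metric, "out of tolerance"))
    return flags


# Illustrative metric names and values only; these are not UST data.
twin = {"eye_height_mv": 400.0, "jitter_ps": 10.0, "rise_time_ps": 30.0}
tolerances = {"eye_height_mv": 40.0, "jitter_ps": 1.0, "rise_time_ps": 3.0}
live = {"eye_height_mv": 340.0, "jitter_ps": 10.5}

issues = flag_signal_issues(live, twin, tolerances)
for metric, reason in issues:
    print(f"{metric}: {reason}")
```

In this sample, eye height is 60 mV from the twin’s value against a 40 mV tolerance, so it is flagged; jitter stays within its band, and the absent rise-time reading is flagged as missing.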

UST now embeds Claude in the systems it builds and runs for clients. In healthcare, UST CarePath uses Claude to turn scattered claims and care data into clear next steps, with human approval required before any member-facing recommendation. In telecom, UST IntelliOps uses Claude to predict cellular network failures and cut alert noise for operations teams. In banking, UST FinX places Claude-powered agents directly in bank operations for intelligent case handling, servicing automation, and decision support. In each industry, UST pairs Claude with human approval steps and audit controls.
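
One way to picture the pairing of human approval and audit controls is a gate that holds each model-drafted recommendation until a reviewer signs off, and records every step. This is a minimal sketch under stated assumptions, not the design of CarePath, IntelliOps, or FinX. The class, its methods, the status names, and the in-memory log are hypothetical.

```python
from datetime import datetime, timezone


class ApprovalGate:
    """Hypothetical gate: nothing is released without a human decision."""

    def __init__(self):
        self._items = {}     # rec_id -> {"text": ..., "status": ...}
        self.audit_log = []  # Assumption: a plain list stands in for durable storage.

    def _record(self, rec_id, action, actor):
        # Every event is logged with a UTC timestamp and the responsible actor.
        timestamp = datetime.now(timezone.utc).isoformat()
        self.audit_log.append((timestamp, rec_id, action, actor))

    def submit(self, rec_id, text):
        # Model output always starts in the pending state.
        self._items[rec_id] = {"text": text, "status": "pending"}
        self._record(rec_id, "submitted", "model")

    def review(self, rec_id, reviewer, approved):
        status = "approved" if approved else "rejected"
        self._items[rec_id]["status"] = status
        self._record(rec_id, status, reviewer)

    def release(self, rec_id):
        item = self._items[rec_id]
        if item["status"] != "approved":
            # Blocked attempts are logged too, so they remain auditable.
            self._record(rec_id, "release_blocked", "system")
            raise PermissionError(f"{rec_id} lacks human approval")
        self._record(rec_id, "released", "system")
        return item["text"]


# Illustrative identifiers and text only.
gate = ApprovalGate()
gate.submit("rec-1", "Schedule a follow-up visit.")
gate.review("rec-1", reviewer="reviewer-a", approved=True)
message = gate.release("rec-1")
```

Putting the check inside the release step means a pending or rejected recommendation cannot pass through the gate, regardless of what the model drafted.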

UST is training 20,000 of its engineers, architects, consultants, and industry specialists worldwide on Claude, and it is building specialized teams to deploy Claude for its clients. Through this partnership, UST is bringing Claude to physical AI: intelligence built into the equipment and engineering processes that produce the things people use.

“Combining Claude with UST’s engineering and industry expertise lets us bring industry-specific platforms to market that help clients operationalize AI-led decisions safely and securely.”
Krishna Sudheendra, Chief Executive Officer, UST