Case study | Claude Platform

Vambe powers conversational commerce across Latin America with Claude

Industry: Software
Company size: Small
Product: Claude Platform
Location: Latin America

95%+ multi-agent reliability

Up from 30% with previous models, enabling agents to handle multi-step workflows that drive 40-60% higher conversion rates for customers

1,500+ businesses

Across Latin America using Vambe’s Claude-powered platform to automate sales conversations on WhatsApp and Instagram

Vambe is a Chilean startup building conversational AI for mid-sized businesses across Latin America. The platform turns customer interactions into revenue by automating sales conversations, qualifying leads, and completing transactions directly within WhatsApp and Instagram.

With Claude, Vambe achieved:

  • 95%+ multi-agent reliability, up from 30%, enabling multi-agent workflows
  • 40-60% higher conversion rates compared to customers’ previous sales processes, including both manual workflows and prior AI models
  • 60% reduction in healthcare clinic no-shows
  • Customer onboarding time reduced from 7 days to 3 days
  • Engineering debugging time dropped from 40% to 10%, freeing 120 hours per month

The challenge

Mid-sized businesses across Latin America face a common challenge: top-tier enterprise automation tools are too expensive and complex, while basic software cannot keep pace with growth. Sales teams spend entire days answering repetitive questions—“What are your hours?” “Do you have this in stock?” “How much does it cost?”—instead of closing deals.

Vambe set out to solve this with a platform that qualifies leads, schedules appointments, and completes transactions directly within messaging apps, connecting to existing CRMs, booking tools, and payment processors.

Before integrating Claude, Vambe faced three technical barriers. First, previous AI models would lose context mid-conversation, repeat information, or struggle with regional language variations. That is a significant problem when a customer in Mexico City uses different expressions than one in Buenos Aires and the model needs to understand both fluently. Second, lead qualification required nuanced judgment that other models couldn’t deliver: distinguishing a customer ready to buy from one just browsing, then responding appropriately. Third, as the platform evolved beyond chat to executing real business actions (updating CRMs, processing payments, scheduling appointments), Vambe needed a model that could follow complex instructions reliably.
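
To make the lead-qualification barrier concrete, here is a minimal sketch of one way an application could act on a model’s judgment. It assumes the model has been prompted to reply with JSON containing an intent and a confidence score. The labels, the next-step names, the `route_lead` helper, and the 0.7 threshold are all hypothetical, not details of Vambe’s platform.

```python
import json

# Hypothetical intent labels and next steps, invented for illustration.
NEXT_STEP = {
    "ready_to_buy": "offer_checkout",
    "browsing": "share_catalog",
}
FALLBACK = "ask_clarifying_question"


def route_lead(model_reply: str, min_confidence: float = 0.7) -> str:
    """Map the model's JSON verdict to the next action in the conversation."""
    try:
        verdict = json.loads(model_reply)
        intent = str(verdict["intent"])
        confidence = float(verdict["confidence"])
    except (ValueError, KeyError, TypeError):
        # Malformed or incomplete output should never trigger a sales action.
        return FALLBACK
    # Reject scores below the (assumed) threshold or outside the valid range.
    if not min_confidence <= confidence <= 1.0:
        return FALLBACK
    return NEXT_STEP.get(intent, FALLBACK)


print(route_lead('{"intent": "ready_to_buy", "confidence": 0.92}'))  # offer_checkout
```

In this arrangement the routing code is trivial, so the quality of the outcome depends almost entirely on how well the model reads the customer’s intent.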

Why Vambe selected Claude

Vambe’s team tested multiple AI models during development. Claude consistently outperformed the alternatives on the tasks that mattered most for commercial automation: checking inventory databases, calculating pricing, booking appointments, updating CRMs, and processing payments.

“The main difference was function calling reliability,” says Diego Chahuán, Co-founder of Vambe. “Vambe’s platform needs to execute real business actions. When an AI model misunderstands a function call or executes it incorrectly, it doesn’t just break the conversation—it costs the customer money or damages their reputation. Claude got this right far more consistently than other models.”
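
In function calling, the model emits a tool name and arguments, and the application performs the action. The sketch below shows that boundary for a booking request. The tool definition, `tool_use`, and `tool_result` shapes follow Anthropic’s tool use format; the `book_appointment` tool, its fields, the `handle_tool_use` helper, and the dictionary standing in for a calendar are hypothetical rather than Vambe’s code.

```python
from datetime import datetime

# Hypothetical tool, described to the model with a JSON Schema.
BOOK_APPOINTMENT = {
    "name": "book_appointment",
    "description": "Book an appointment slot for a customer.",
    "input_schema": {
        "type": "object",
        "properties": {
            "customer_id": {"type": "string"},
            "slot": {"type": "string", "description": "ISO 8601 start time"},
        },
        "required": ["customer_id", "slot"],
    },
}


def handle_tool_use(block: dict, calendar: dict) -> dict:
    """Check a tool call from the model, then execute it or report an error."""

    def result(content: str, is_error: bool = False) -> dict:
        return {
            "type": "tool_result",
            "tool_use_id": block["id"],
            "content": content,
            "is_error": is_error,
        }

    if block["name"] != BOOK_APPOINTMENT["name"]:
        return result("unknown tool", True)
    args = block["input"]
    required = BOOK_APPOINTMENT["input_schema"]["required"]
    # Both required fields are strings in the schema above.
    bad = [key for key in required if not isinstance(args.get(key), str)]
    if bad:
        return result(f"missing or invalid fields: {bad}", True)
    try:
        slot = datetime.fromisoformat(args["slot"])
    except ValueError:
        return result("slot is not a valid ISO 8601 time", True)
    if slot in calendar:
        return result("slot already taken", True)
    calendar[slot] = args["customer_id"]  # the only line with a side effect
    return result(f"booked {slot.isoformat()}")


calendar = {}
call = {
    "type": "tool_use",
    "id": "toolu_def456",
    "name": "book_appointment",
    "input": {"customer_id": "c-42", "slot": "2025-03-10T15:00"},
}
first = handle_tool_use(call, calendar)
print(first["content"])  # booked 2025-03-10T15:00:00
```

Checks like these catch malformed calls, but not a well-formed call for the wrong day or the wrong customer. That gap is one reason the model’s own accuracy matters.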

Claude also handled the nuances of Latin American Spanish. The language varies significantly among Mexico, Colombia, Argentina, and Chile, with different slang and different ways of asking the same question. Claude maintained conversation quality across regions without requiring separate models or extensive fine-tuning.
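
One way to serve several regions from a single model is to vary only the system prompt. The sketch below assumes the customer’s phone country code is a usable proxy for region; the hint wording and the `build_system_prompt` helper are hypothetical, and the case study does not say that Vambe uses this approach.

```python
# Keys are international dialing codes; the hints are illustrative assumptions.
REGION_HINTS = {
    "+52": "The customer is likely in Mexico.",
    "+57": "The customer is likely in Colombia.",
    "+54": "The customer is likely in Argentina, where vos is common.",
    "+56": "The customer is likely in Chile.",
}
BASE_PROMPT = "You are a sales assistant. Match the customer's variety of Spanish."


def build_system_prompt(phone: str) -> str:
    """Append a regional hint when the number has a known country code."""
    for prefix, hint in REGION_HINTS.items():
        if phone.startswith(prefix):
            return f"{BASE_PROMPT} {hint}"
    # Unknown region: let the model infer register from the messages alone.
    return BASE_PROMPT


print(build_system_prompt("+5491100000000"))  # placeholder number
```

Under this design, supporting another country would mean adding a line of configuration instead of training and hosting another model.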

“Context retention made a practical difference,” Chahuán says. “Claude could pick up a conversation from three days ago and remember what was discussed, what prices were quoted, what objections came up. This meant fewer lost deals.”
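
Anthropic’s Messages API is stateless, so resuming a conversation days later generally means the application stores earlier turns and sends them again with the new message. A minimal sketch of that storage step follows, assuming SQLite; the `ConversationStore` class, its table layout, and the sample dialogue are hypothetical and not a description of Vambe’s system.

```python
import sqlite3


class ConversationStore:
    """Hypothetical per-customer message log."""

    def __init__(self, path: str = ":memory:") -> None:
        # Pass a file path instead of ":memory:" to persist across restarts.
        self.db = sqlite3.connect(path)
        self.db.execute(
            "CREATE TABLE IF NOT EXISTS turns ("
            "id INTEGER PRIMARY KEY, customer TEXT, role TEXT, content TEXT)"
        )

    def append(self, customer: str, role: str, content: str) -> None:
        with self.db:  # commits on success, rolls back on error
            self.db.execute(
                "INSERT INTO turns (customer, role, content) VALUES (?, ?, ?)",
                (customer, role, content),
            )

    def history(self, customer: str) -> list:
        """Return one customer's turns, oldest first, as role/content dicts."""
        rows = self.db.execute(
            "SELECT role, content FROM turns WHERE customer = ? ORDER BY id",
            (customer,),
        )
        return [{"role": role, "content": content} for role, content in rows]


# Invented dialogue: a quote, then a follow-up that arrives days later.
store = ConversationStore()
store.append("c-42", "user", "How much is the small unit?")
store.append("c-42", "assistant", "It is 50 per month.")
store.append("c-42", "user", "Is that price still available?")
messages = store.history("c-42")
print(len(messages))  # 3
```

Storage only makes the old turns available. The model still has to find the quoted price and the earlier objections in that history and use them correctly.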

Vambe automates sales conversations with Claude

Vambe had built its entire product vision around function calling: AI agents that could execute actions, not just respond to messages. But existing models weren’t accurate enough. Error rates were high enough that customers couldn’t trust the AI to handle real transactions without supervision.

“When Sonnet 3.5 launched and we saw it was significantly better at coding, where function calling is a critical skill, we were thrilled. From the very first moment we tried it, it felt like discovering fire,” says Chahuán. Vambe’s developers now use Claude Opus 4.5 and Claude Code.

Function calls that had previously failed or required multiple attempts suddenly worked reliably. The team could chain multiple API calls together, handle edge cases they had written off as impossible, and trust the AI to process payments or book appointments without human verification at every step.
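
Chaining calls is commonly done with a loop: run the tools the model requests, return the results, and repeat until it answers in plain text. This sketch uses a scripted stand-in for the model so it runs offline. The `run_agent` function, the `check_stock` and `charge` tools, the step limit, and the sample data are assumptions for illustration, not Vambe’s implementation.

```python
def run_agent(model, tools: dict, messages: list, max_steps: int = 10) -> str:
    """Alternate between the model and its requested tools until it replies."""
    for _ in range(max_steps):
        content = model(messages)
        messages.append({"role": "assistant", "content": content})
        calls = [b for b in content if b["type"] == "tool_use"]
        if not calls:
            return "".join(b["text"] for b in content if b["type"] == "text")
        results = []
        for call in calls:
            try:
                output, failed = str(tools[call["name"]](**call["input"])), False
            except Exception as exc:
                # Report the failure to the model so it can recover.
                output, failed = repr(exc), True
            results.append({
                "type": "tool_result",
                "tool_use_id": call["id"],
                "content": output,
                "is_error": failed,
            })
        messages.append({"role": "user", "content": results})
    raise RuntimeError("agent exceeded the step limit")


# Hypothetical business tools.
tools = {
    "check_stock": lambda sku: {"A1": 3}.get(sku, 0),
    "charge": lambda amount: f"charged {amount}",
}

# Scripted replies standing in for real model responses.
script = iter([
    [{"type": "tool_use", "id": "t1", "name": "check_stock", "input": {"sku": "A1"}}],
    [{"type": "tool_use", "id": "t2", "name": "charge", "input": {"amount": 50}}],
    [{"type": "text", "text": "Your order is confirmed."}],
])
messages = [{"role": "user", "content": "I'll take one A1."}]
reply = run_agent(lambda _messages: next(script), tools, messages)
print(reply)  # Your order is confirmed.
```

Each step builds on the previous result, so one wrong call early in the chain carries through to the payment at the end.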

Implementation moved quickly. Vambe had Claude running in production within two weeks and went from decision to full deployment in three.

Claude now powers Vambe’s conversational AI platform across multiple industries:

  • In the automotive sector, dealerships use Claude-powered agents to qualify leads and guide customers through vehicle selection, financing options, and test-drive scheduling, all within WhatsApp.
  • In healthcare, clinics use Claude to manage appointment scheduling, reminders, and patient follow-ups, with some clinics reducing no-shows by up to 60%.
  • In e-commerce and retail, Claude supports personalized product recommendations and real-time order assistance.
  • In education, institutions rely on Claude-integrated agents to guide prospective students through program discovery, enrollment, and financial aid queries.

Aki KB, a Chilean storage rental company, saw response times drop from between two and three hours to seconds. “One of our biggest fears was losing our personal touch; we’ve always been known for that,” the Aki KB team explained. “That’s why it was so important to find the right mix between technology and human service, and Vambe delivers that perfectly.”

One pattern stands out: businesses give their AI assistants names such as Francisca, María, or Pedro, and most customers don’t realize they’re speaking with AI. Some customers even show up at physical offices asking to speak with the assistant.

The outcome

The most significant improvement with Claude was reliable AI-to-AI handoffs. Previously, handoffs between agents failed 30% of the time. With Claude, reliability improved to over 95%, and the average number of agents per platform increased from 1.0 to 2.3.
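
A rough calculation suggests why handoff reliability limits how many agents are practical. It assumes, as a simplification, that each handoff succeeds independently with the same probability p, and that a workflow with n handoffs needs all of them to succeed. The symbols and the choice of n = 3 are illustrative; the two values of p are the 70% success rate implied by handoffs failing 30% of the time and the 95% figure, both from the paragraph above.

$$
P(\text{workflow completes}) = p^{\,n}
$$

$$
p = 0.70:\; 0.70^{3} = 0.343 \qquad\qquad p = 0.95:\; 0.95^{3} \approx 0.857
$$

Under these assumptions, a three-handoff workflow would go from completing about 34% of the time to about 86% of the time, before any retries or human fallback.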

This drove measurable business impact across Vambe’s customer base: 40-60% higher conversion rates compared to previous sales approaches, 60% fewer no-shows in healthcare settings, and the ability to handle two to three times more customer volume with the same team size.

For Vambe’s engineering team, debugging time dropped from 40% of their workload to 10%, freeing 120 hours per month for feature development. Customer onboarding went from seven days to three days.
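
As a quick check on how those debugging figures fit together, assume both percentages are shares of the same total monthly engineering time H (a symbol introduced here, not a number Vambe reports).

$$
(0.40 - 0.10)\,H = 120 \;\Rightarrow\; H = \frac{120}{0.30} = 400 \text{ hours per month}
$$

On that assumption, debugging would have fallen from roughly 160 hours to 40 hours per month.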

“Claude turned our multi-agent architecture from a technical limitation into our main competitive advantage,” says Chahuán.

Vambe’s immediate focus is Brazil, Latin America’s largest market. Beyond geographic expansion, the company is exploring predictive customer insights, voice interactions for phone-based sales, and agentic workflows that coordinate both customer-facing and internal operations.

“We don’t see Anthropic as just a model provider,” Chahuán says. “We’re making advanced AI accessible to businesses that have historically been left behind by technology. Latin America represents 650 million people and millions of businesses that have been underserved by enterprise software. With Anthropic, we’re building that future now.”