Case study | Claude Platform

Vanta streamlines compliance remediation with Claude

Industry: Cybersecurity
Company size: Small
Product: Claude Platform
Location: Asia Pacific

Weeks to days: accelerated implementation timeframe

113% increase in developer AI tool adoption in 2 months

Vanta, a leading trust management platform, uses Claude to generate compliance remediation instructions automatically. Customers can quickly fix security issues with precise, code-based solutions that previously required manual research and implementation.

With Claude, Vanta:

  • Accelerated implementation timeframe from weeks to just a few days
  • Expanded internal developer adoption of AI tools by 113% in just 2 months
  • Gained a competitive advantage with remediation instructions that customers describe as “the bee’s knees”

Making compliance intuitive and actionable

Vanta’s trust management platform helps over 10,000 customers automate compliance with frameworks like SOC 2 and ISO by running tests that verify security controls. When these tests fail, however, customers can struggle to work out how to fix the underlying issues, and their security posture stays weakened until they do.

“Customers had failing tests and didn’t know how to fix them, compromising their security and compliance postures,” said Iccha Sethi, VP of Engineering at Vanta.

Vanta decided to go beyond detecting compliance issues and give customers clear, actionable remediation steps they could implement immediately. But with thousands of controls spread across multiple cloud providers, writing and maintaining those instructions by hand was impractical for the Vanta team at scale.

To solve this, Vanta built an AI-powered remediation system that automatically generates custom fix instructions when compliance tests fail. The system uses Claude to analyze the compliance issue, determine the customer’s cloud environment, and produce tailored step-by-step instructions or code snippets that customers can implement immediately.
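
To make that flow concrete, here is a minimal sketch of how a failed test might become a remediation request. It is not Vanta’s implementation: the FailedTest fields, the customer-to-provider lookup, the prompt wording, and the rule for choosing code over written steps are all assumptions, and the generate parameter is a hypothetical stand-in for a call to Claude.

```python
from dataclasses import dataclass
from typing import Callable, Dict, Optional


@dataclass(frozen=True)
class FailedTest:
    """Hypothetical record of a failed compliance test (fields are assumed)."""
    customer_id: str
    control: str
    finding: str
    resource: Optional[str] = None  # set when a specific cloud resource failed


def build_prompt(test: FailedTest, provider: str) -> str:
    # Assumed rule: resource-level failures get code, all others get steps.
    if test.resource:
        task = f"a code snippet that fixes {test.resource}"
    else:
        task = "numbered step-by-step instructions"
    return (
        f"Control: {test.control}\n"
        f"Finding: {test.finding}\n"
        f"Cloud provider: {provider}\n"
        f"Write {task}."
    )


def remediate(
    test: FailedTest,
    providers: Dict[str, str],       # hypothetical customer -> provider lookup
    generate: Callable[[str], str],  # hypothetical stand-in for a model call
) -> str:
    provider = providers.get(test.customer_id, "unknown")
    return generate(build_prompt(test, provider))


# Illustrative data; the lambda echoes the prompt instead of calling a model.
failure = FailedTest("acme", "Encryption at rest", "Bucket is unencrypted", "logs-bucket")
print(remediate(failure, {"acme": "aws"}, lambda prompt: prompt))
```

Passing the model call in as a parameter keeps the prompt logic testable and lets one model be swapped for another without touching the rest of the pipeline.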

Selecting Claude for superior code generation and easy implementation

Vanta uses an “eval driven framework” to select AI models, running extensive tests against golden datasets (inputs paired with known-good answers) to find the best model for each customer problem. When Vanta evaluated models for its remediation instructions feature, Claude stood out.

“We ran eval tests and comparisons of Claude versus other models, and it outperformed them by approximately 15% for the test remediation use case focused on generating Terraform outputs,” said Sethi. This advantage in code generation made Claude the clear choice for Vanta’s compliance remediation needs.
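
A comparison of this kind can be sketched as scoring each candidate model against a golden dataset and keeping the best one. Vanta has not described its scoring method here, so this sketch assumes a simple check: an output passes if it contains every Terraform identifier the fix should use. The dataset entries, the two stub models, and all function names are hypothetical, and the scores they produce do not reflect Vanta’s results.

```python
from typing import Callable, Dict, List, Tuple

Model = Callable[[str], str]
Case = Tuple[str, List[str]]  # (finding, strings the Terraform output must contain)

# Hypothetical golden dataset with two entries.
GOLDEN: List[Case] = [
    ("S3 bucket allows public access",
     ["aws_s3_bucket_public_access_block", "block_public_acls"]),
    ("S3 bucket versioning is disabled",
     ["aws_s3_bucket_versioning", "Enabled"]),
]


def pass_rate(model: Model, golden: List[Case]) -> float:
    """Fraction of cases whose output contains every required string."""
    passed = 0
    for finding, required in golden:
        output = model(finding)
        if all(token in output for token in required):
            passed += 1
    return passed / len(golden)


def pick_best(models: Dict[str, Model], golden: List[Case]) -> str:
    """Name of the model with the highest pass rate."""
    return max(models, key=lambda name: pass_rate(models[name], golden))


# Stub models (assumptions) returning canned fragments, not full Terraform.
def model_a(finding: str) -> str:
    if "public" in finding:
        return "aws_s3_bucket_public_access_block block_public_acls = true"
    return 'aws_s3_bucket_versioning status = "Enabled"'


def model_b(finding: str) -> str:
    return "aws_s3_bucket_public_access_block block_public_acls = true"


print(pick_best({"a": model_a, "b": model_b}, GOLDEN))  # prints "a"
```

Substring matching is deliberately crude. A production harness would likely also check that the generated configuration is valid, for example by running terraform validate on it.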

Another critical factor was implementation speed. Sethi noted, “Switching to Claude was easy. It took us less than a week to complete the process—from evaluation and testing to implementation—and the transition was seamless.”

Beyond core remediation, Vanta also saw dramatic improvements in developer productivity using Claude 3.7 Sonnet and Cursor. “Our team had previously tried alternatives and remained skeptical of code generation tools,” explained Sethi. “The high-quality code produced by Claude 3.7 Sonnet has built genuine trust among our engineers in AI coding tools, showing these solutions are truly effective.”

Transforming compliance remediation with AI-generated solutions

When a compliance test fails, the remediation system Vanta built with Claude determines the customer’s cloud provider and generates precise solution templates or AWS CLI instructions that the customer can use to fix the violation.

“An engineer had a breakthrough insight: we already track which cloud provider each customer uses,” said Sethi. “We realized we could leverage this knowledge to automatically generate tailored solution templates or specific AWS CLI commands that customers could immediately apply to resolve their compliance violations.”
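
The sketch below shows why knowing the provider matters: the same failing control calls for a different fix on each cloud. In Vanta’s system Claude generates the fix; here a fixed lookup table stands in for that step so the dispatch is easy to see. The control name, the function name, the choice of Google Cloud as the second provider, and the bucket location are assumptions for illustration.

```python
import shlex
from string import Template

# Hypothetical table: (provider, control) -> fix. A model would generate these.
FIXES = {
    ("aws", "block-public-storage"): Template(
        "aws s3api put-public-access-block --bucket $bucket "
        "--public-access-block-configuration "
        "BlockPublicAcls=true,IgnorePublicAcls=true,"
        "BlockPublicPolicy=true,RestrictPublicBuckets=true"
    ),
    # Terraform template; the "US" location is an assumed value.
    ("gcp", "block-public-storage"): Template(
        'resource "google_storage_bucket" "fixed" {\n'
        '  name                     = "$bucket"\n'
        '  location                 = "US"\n'
        '  public_access_prevention = "enforced"\n'
        "}"
    ),
}


def render_fix(provider: str, control: str, bucket: str) -> str:
    """Return the provider-specific fix, or raise if none is known."""
    template = FIXES.get((provider, control))
    if template is None:
        raise LookupError(f"no fix for {control} on {provider}")
    # The AWS fix is a shell command, so quote the value before inserting it.
    value = shlex.quote(bucket) if provider == "aws" else bucket
    return template.substitute(bucket=value)


print(render_fix("aws", "block-public-storage", "example-logs"))
```

A table like this would need an entry for every control on every provider, which is the maintenance burden that generating fixes with Claude avoids.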

“Vanta is continually improving to ensure our software and company practices are secure and compliant, making the auditing process very easy. I love how it provides steps for remediation of non-compliance. I check in on Vanta several times a day to keep up to date. We’re REALLY loving Vanta AI, and are excited to see what’s added to that next.”

– Vanta Healthcare customer

Winning customers and building market leadership

Claude-powered remediation instructions have become a competitive differentiator for Vanta. One customer reported, “Vanta’s remediation instructions are significantly more intuitive, so it’s a no-brainer to choose them as the market leader,” while another stated, “We selected Vanta over competitors because their generated remediation instructions are a huge timesaver and an invaluable tool for our team.”

The feature has changed how Vanta’s customers approach compliance, turning a burdensome requirement into a streamlined, automated process. By shortening the time between identifying a security or compliance issue and fixing it, Vanta helps customers maintain stronger security postures while spending less time on manual research and trial-and-error remediation.

This innovation has strengthened Vanta’s position as the market leader, with over 10,000 customers relying on its platform for trust management. The success with Claude has also driven internal adoption of AI tools: the team’s Slack channel for AI experimentation has grown rapidly from 30 members to more than 130.

Building towards a proactive compliance future

Looking ahead, Vanta is building its next generation of compliance tooling with Claude through the Model Context Protocol (MCP), an open protocol for connecting AI applications to external tools and data. After deploying an internal prototype that instantly answers questions about failing controls and remediation steps, Vanta is developing a public MCP server to extend these capabilities.

“We’re exploring how to expand our MCP server integration to consumer-facing APIs and existing developer tools,” said Sethi. “We envision workflows where agentic coding tools could automatically fetch remediation instructions or highlight compliance issues needing attention.”
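
To illustrate what “fetching remediation instructions” could look like over MCP, here is a minimal sketch of the two JSON-RPC messages involved: tools/list, which advertises a tool, and tools/call, which invokes it. The get_remediation tool, its schema, and the sample data are hypothetical and do not describe Vanta’s server. The sketch also leaves out the initialization handshake, transport, and authentication that a real server needs.

```python
import json

# Hypothetical remediation store and tool definition.
REMEDIATIONS = {"s3-versioning": "Enable versioning on the affected S3 bucket."}
TOOL = {
    "name": "get_remediation",
    "description": "Return fix instructions for a failing control.",
    "inputSchema": {
        "type": "object",
        "properties": {"control_id": {"type": "string"}},
        "required": ["control_id"],
    },
}


def handle(raw: str) -> str:
    """Answer one JSON-RPC 2.0 request for tools/list or tools/call."""
    request = json.loads(raw)
    reply = {"jsonrpc": "2.0", "id": request["id"]}
    params = request.get("params", {})

    if request["method"] == "tools/list":
        reply["result"] = {"tools": [TOOL]}
    elif request["method"] != "tools/call":
        reply["error"] = {"code": -32601, "message": "Method not found"}
    elif params.get("name") != TOOL["name"]:
        reply["error"] = {"code": -32602, "message": "Unknown tool"}
    else:
        control_id = params.get("arguments", {}).get("control_id")
        text = REMEDIATIONS.get(control_id)
        # Failures inside the tool are reported in the result via isError.
        reply["result"] = {
            "content": [{"type": "text", "text": text or "Unknown control."}],
            "isError": text is None,
        }
    return json.dumps(reply)


call = {
    "jsonrpc": "2.0", "id": 1, "method": "tools/call",
    "params": {"name": "get_remediation",
               "arguments": {"control_id": "s3-versioning"}},
}
print(handle(json.dumps(call)))
```

Because the tool describes its own input schema, an agentic coding tool can discover it and call it without an integration written specifically for that server.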

This vision transforms compliance from a retroactive burden into a seamless part of development. Sethi said, “We’re just scratching the surface of what generative AI can do in compliance and security. This represents a shift-left approach, where compliance merges with security to become real-time and proactive.”

By making security information accessible through AI, Vanta isn’t just automating compliance. It is reimagining compliance as a set of guardrails that let organizations move faster while staying secure. With Claude, Vanta is creating an approach to trust management that removes the traditional friction of compliance.