Case study | Claude Platform

Vapi turns natural language into production voice agents with Claude

Industry: Software
Company size: Startup
Product: Claude Platform, Claude Agent SDK, Claude Code
Partner: AWS
Location: North America

~3x higher deep activation rate

for users who build voice agents through Vapi’s Claude-powered AI agent

3x recovery rate after a failed first call

for users guided by Vapi’s AI-powered setup agent

Vapi is an enterprise platform for building, deploying, and managing voice agents. The platform is API-native and deeply configurable, from audio ingestion and endpointing (detecting when a caller has finished speaking) to tool-call structure and fallback logic.

With Claude, Vapi:

  • Took Composer, its assistant for building and configuring voice AI agents through natural conversation, from prototype to general availability in 2.5 months with a team of five engineers
  • Made users nearly 3x more likely to reach 100 call minutes, Vapi’s milestone for sustained platform usage, when they build voice agents through Vapi’s Claude-powered AI agent
  • Tripled the recovery rate for users who engage Claude-powered guidance after a failed first call
  • Doubled initial activation, defined as 10 call minutes, for users onboarded through natural language
  • Enabled natural-language debugging of live agents, compressing hours of engineering time into minutes

The challenge

Strong signups, soft activation

Vapi gives teams a platform to build AI-powered voice agents that handle real customer calls without a human on the line. The platform exposes more than a dozen configuration points because the use cases demand it: a healthcare company handling 250,000 patient calls a month under strict data residency requirements and a labor marketplace screening 50,000 applicants a month have almost nothing in common architecturally, but both run on Vapi. That depth of configurability cut both ways. Technical users could reach a prototype in a day or two. Everyone else hit a wall.

“If you were technical enough to read our API reference and wire up a call, you could reach a prototype in a day or two,” said Jordan Dearsley, CEO and Co-founder. “If you were not, you were either in a support channel, a sales conversation, or you logged out.”

New customer activation depended on documentation, example code, and Vapi’s field engineering team. That was expensive in both directions: lost self-serve revenue from users who never activated, and engineering time spent on basic setup instead of strategic customer work. The goal was concrete: get a non-technical user from signup to a working voice agent in under 30 minutes through natural language alone.

The solution

Selecting Claude for function-calling reliability

To close that gap, Vapi built Composer, a Claude-powered AI agent that lets anyone create voice agents through natural language conversation. The team ran production experiments across Claude Opus, Sonnet, and Haiku, alongside models from other providers. They used feature flags to split live traffic between models and measured tool success rate, error classes, and user-level outcomes.
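An experiment like this needs stable user-to-model assignment and per-model outcome counts. The following is a minimal sketch, assuming hash-based bucketing stands in for a feature-flag service; the arm names, weights, error classes, and function names are hypothetical, not Vapi’s.

```python
import hashlib
from collections import Counter, defaultdict

# Hypothetical arms and traffic weights (percent of users); must sum to 100.
ARMS = [("opus", 25), ("sonnet", 25), ("haiku", 25), ("other_provider", 25)]


def assign_arm(user_id, experiment="model-test"):
    """Map a user to the same arm on every request by hashing their ID."""
    digest = hashlib.sha256(f"{experiment}:{user_id}".encode()).digest()
    bucket = int.from_bytes(digest[:8], "big") % 100
    for arm, weight in ARMS:
        if bucket < weight:
            return arm
        bucket -= weight
    raise ValueError("arm weights must sum to 100")


def summarize(events):
    """Aggregate (arm, error_class) pairs; error_class is None on success."""
    totals, errors = Counter(), defaultdict(Counter)
    for arm, error in events:
        totals[arm] += 1
        if error is not None:
            errors[arm][error] += 1
    return {
        arm: {
            "success_rate": 1 - sum(errors[arm].values()) / n,
            "errors": dict(errors[arm]),
        }
        for arm, n in totals.items()
    }


# Made-up events for illustration only.
events = [("sonnet", None)] * 3 + [("sonnet", "bad_schema")]
print(summarize(events))
# {'sonnet': {'success_rate': 0.75, 'errors': {'bad_schema': 1}}}
```

Assigning by user rather than by request keeps each person on one model, which is what allows user-level outcomes to be attributed to that model.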

For Composer, the criteria that mattered most were function-calling reliability, output consistency under tool orchestration, and latency. Cost mattered once the first three were satisfied.
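One way to read that ordering is as a gate followed by a tiebreaker: a model must clear all three quality bars before its price is considered. The sketch below assumes hard thresholds; the field names, thresholds, model names, and figures are all hypothetical.

```python
from dataclasses import dataclass


@dataclass(frozen=True)
class Candidate:
    name: str
    tool_success: float    # share of tool calls that succeed
    consistency: float     # share of runs with consistent output
    p95_latency_ms: float
    cost_per_turn: float


def pick_model(candidates, min_success=0.98, min_consistency=0.95, max_p95_ms=2000):
    """Return the cheapest candidate that passes every gate, or None."""
    # The default thresholds above are assumptions, not Vapi's criteria.
    qualified = [
        c for c in candidates
        if c.tool_success >= min_success
        and c.consistency >= min_consistency
        and c.p95_latency_ms <= max_p95_ms
    ]
    return min(qualified, key=lambda c: c.cost_per_turn, default=None)


# Made-up candidates: model_b is cheapest but fails the reliability gate.
candidates = [
    Candidate("model_a", 0.990, 0.97, 1500, 0.030),
    Candidate("model_b", 0.930, 0.96, 900, 0.005),
    Candidate("model_c", 0.985, 0.96, 1800, 0.020),
]
print(pick_model(candidates).name)  # model_c
```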

“Claude’s function-calling behavior under the kinds of agentic workloads Composer runs is meaningfully more reliable than alternatives we have tested,” Dearsley explained. “When Composer needs to invoke a tool to update an assistant’s prompt, add a new squad member, run a simulation, or pull a call log, Claude gets the schema right on the first try more consistently.”
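Getting the schema right means the arguments the model emits match the tool’s declared input schema. Here is a minimal sketch of such a check, covering only a small subset of JSON Schema; the tool name, its fields, and the checker itself are hypothetical rather than part of Vapi’s API.

```python
# Hypothetical tool definition with a JSON Schema for its input.
TOOL = {
    "name": "update_assistant_prompt",
    "description": "Replace an assistant's system prompt.",
    "input_schema": {
        "type": "object",
        "properties": {
            "assistant_id": {"type": "string"},
            "prompt": {"type": "string"},
        },
        "required": ["assistant_id", "prompt"],
        "additionalProperties": False,
    },
}

# Only the JSON types this sketch handles.
JSON_TYPES = {"string": str, "boolean": bool, "object": dict, "array": list}


def schema_errors(tool, args):
    """List missing, unknown, and mistyped top-level arguments."""
    schema = tool["input_schema"]
    errors = [f"missing: {key}" for key in schema["required"] if key not in args]
    for key, value in args.items():
        spec = schema["properties"].get(key)
        if spec is None:
            if schema.get("additionalProperties") is False:
                errors.append(f"unknown: {key}")
        elif not isinstance(value, JSON_TYPES[spec["type"]]):
            errors.append(f"wrong type: {key}")
    return errors


print(schema_errors(TOOL, {"id": "a1", "prompt": "Be brief."}))
# ['missing: assistant_id', 'unknown: id']
```

A call that returns an empty list on the first attempt needs no retry, so first-try accuracy also saves a round trip to the model.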

The Claude Agent SDK was the second factor. Dearsley built the original Composer prototype on the SDK, which reduced the amount of agent-loop and context-management code the team had to write. “That let us move faster, and it let us reach a level of agentic reliability earlier than we would have otherwise,” he noted.

Composer turns natural language into working voice agents

Dearsley built the first working Composer prototype in a single evening. Going from that build to general availability took 2.5 months with a team of five engineers, led by Dev Seth, Manager, Product Engineering. A user types what they want (“build me an outbound agent that qualifies real estate leads, transfers hot ones to my sales team, and logs the call in HubSpot”) and Composer takes over. Claude has access to a tool suite that mirrors the full Vapi API. It selects and invokes the right tools and streams results back, with an approve/deny step on any action that mutates state. The loop is multi-turn and persists across sessions.
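The approval gate can be sketched as a flag on each tool: read-only calls run immediately, while mutating calls wait for the user’s decision. This is a minimal illustration, assuming an in-memory store and a callback in place of the UI prompt; the tool names and result format are hypothetical.

```python
from dataclasses import dataclass
from typing import Callable


@dataclass(frozen=True)
class Tool:
    fn: Callable
    mutates: bool  # True if the call changes state and needs approval


# Hypothetical in-memory stand-in for the platform's API.
assistants = {"a1": {"prompt": "Qualify real estate leads."}}


def get_assistant(assistant_id):
    return dict(assistants[assistant_id])


def update_prompt(assistant_id, prompt):
    assistants[assistant_id]["prompt"] = prompt
    return {"updated": assistant_id}


TOOLS = {
    "get_assistant": Tool(get_assistant, mutates=False),
    "update_prompt": Tool(update_prompt, mutates=True),
}


def run_tool_calls(calls, approve):
    """Yield one result per call; denied mutations are never executed."""
    for name, args in calls:
        tool = TOOLS[name]
        if tool.mutates and not approve(name, args):
            yield {"tool": name, "status": "denied"}
            continue
        yield {"tool": name, "status": "ok", "result": tool.fn(**args)}


calls = [
    ("get_assistant", {"assistant_id": "a1"}),
    ("update_prompt", {"assistant_id": "a1", "prompt": "Transfer hot leads."}),
]
statuses = [r["status"] for r in run_tool_calls(calls, lambda name, args: False)]
print(statuses)  # ['ok', 'denied']
```

Returning the denial as a result, rather than raising an error, lets the model see the user’s decision and propose something else on the next turn.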

Scaling that to production meant solving a real architectural problem. “Our first version was a single giant system prompt with tools bolted on,” said Seth. “The system prompt was consuming more than 50 percent of our context window before a single user message came in.” The fix was a modular architecture with a runtime router, a shared chat kernel, and a pluggable UI shell. As a result, the frontend code needed to add Composer to a new product surface dropped from around 700 lines to around 30. Claude provides the intelligence layer; the team built everything else, including the architecture, the observability, and the fallback logic between the direct Anthropic API and Amazon Bedrock.

Composer now draws on more than 10 skills and a catalog of more than 100 tools that reaches beyond agent setup. From a chat thread, Composer can search the web to fill in missing prompt details, provision a new phone number, run a simulation against a proposed change, analyze a transcript, or compute fleet-wide metrics like p95 latency. Claude reaches the catalog through tool search rather than loading every definition upfront, so only the tools relevant to the current turn enter the context window.
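The idea behind tool search can be sketched as a retrieval step over the catalog. This example swaps in simple keyword-overlap ranking for whatever search method is used in production; the tool names, descriptions, and search function are hypothetical.

```python
import re

# Hypothetical catalog entries: tool name -> short description.
CATALOG = {
    "web_search": "search the web for missing prompt details",
    "provision_phone_number": "provision a new phone number",
    "run_simulation": "run a simulation against a proposed change",
    "analyze_transcript": "analyze a call transcript",
    "compute_fleet_metrics": "compute fleet metrics such as p95 latency",
}
STOPWORDS = {"a", "as", "for", "is", "my", "the", "what"}


def tokens(text):
    """Lowercase alphanumeric words, minus stopwords."""
    return set(re.findall(r"[a-z0-9]+", text.lower())) - STOPWORDS


def search_tools(query, k=2):
    """Return up to k tool names ranked by keyword overlap with the query."""
    wanted = tokens(query)
    scored = [
        (len(wanted & tokens(f"{name} {description}")), name)
        for name, description in CATALOG.items()
    ]
    matches = [item for item in scored if item[0] > 0]
    matches.sort(key=lambda item: (-item[0], item[1]))
    return [name for _, name in matches[:k]]


print(search_tools("What is the p95 latency across my fleet?"))
# ['compute_fleet_metrics']
```

Only the definitions of the returned tools would be added to the request, so context cost tracks the number of matches rather than the size of the catalog.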

“The accuracy gap between Claude and the other models we tested widens with chain length and tool specialization,” Seth said. “Composer often picks the right tool, chains a dozen of them in the right order, and tunes an assistant’s settings across many interdependent configs. Claude gets the full chain right far more often.”
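A simple model suggests why a gap can grow with chain length. Assuming each step succeeds independently with probability p, a chain of n steps succeeds with probability p to the power n. The per-step rates below are made up for illustration and are not measured results for any model.

```python
def chain_success(per_step, steps):
    """Probability that every step succeeds, assuming independent steps."""
    return per_step ** steps


# Hypothetical per-step accuracies, four points apart.
stronger, weaker = 0.99, 0.95

for steps in (1, 6, 12):
    a, b = chain_success(stronger, steps), chain_success(weaker, steps)
    print(f"steps={steps}: {a:.3f} vs {b:.3f}, gap {a - b:.3f}")
# steps=1: 0.990 vs 0.950, gap 0.040
# steps=6: 0.941 vs 0.735, gap 0.206
# steps=12: 0.886 vs 0.540, gap 0.346
```

Under these assumptions, a four-point difference per step becomes a difference of roughly 35 points across a dozen chained calls.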

Beyond Composer, customers building voice agents on Vapi can select Claude Sonnet or Opus, via the direct Anthropic API or Amazon Bedrock, to power the intelligence layer of their agents. Claude models are among the most heavily used across Vapi’s enterprise customer base.
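Two routes to Claude are also what make Composer’s fallback logic possible. A minimal sketch of the pattern follows, using stub functions instead of real SDK clients; the exception type and the function names are placeholders.

```python
class ProviderUnavailable(Exception):
    """Hypothetical error for transient failures such as overload or timeout."""


def call_with_fallback(providers, request):
    """Try each (name, send) pair in order and return the first success."""
    failures = []
    for name, send in providers:
        try:
            return name, send(request)
        except ProviderUnavailable as exc:
            failures.append(f"{name}: {exc}")
    raise ProviderUnavailable("; ".join(failures))


# Stubs standing in for real clients; the first simulates an outage.
def primary(request):
    raise ProviderUnavailable("overloaded")


def secondary(request):
    return f"reply to {request}"


providers = [("primary", primary), ("secondary", secondary)]
print(call_with_fallback(providers, "hello"))  # ('secondary', 'reply to hello')
```

Catching only transient failures matters here: a malformed request would likely fail on both routes, so it is better surfaced immediately.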


The outcome

3x more likely to reach deep activation

Compared to users who don’t engage Composer, Composer users are 2x more likely to reach initial activation (10 call minutes) and nearly 3x more likely to reach deep activation (100 call minutes). The recovery metric is especially telling: users who engage Composer after a failed first call are 3x more likely to reach deep activation rather than churn.
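Multipliers like these are typically ratios of activation rates between two cohorts. The sketch below assumes that definition and uses the 10-minute and 100-minute thresholds; the cohort data is synthetic and does not reproduce Vapi’s figures.

```python
def activation_rate(call_minutes, threshold):
    """Share of users whose total call minutes reach the threshold."""
    return sum(m >= threshold for m in call_minutes) / len(call_minutes)


def lift(treated, baseline, threshold):
    """Ratio of the treated cohort's rate to the baseline cohort's rate."""
    return activation_rate(treated, threshold) / activation_rate(baseline, threshold)


# Synthetic total call minutes per user, for illustration only.
with_composer = [5, 30, 120, 200]
without_composer = [2, 8, 15, 110]

print(lift(with_composer, without_composer, 10))   # 1.5
print(lift(with_composer, without_composer, 100))  # 2.0
```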

Vapi’s solutions engineers now stand up customer-specific demo agents in real time during prospect calls. Composer can also read call transcripts, diagnose why a call went sideways, and suggest or apply a fix directly, compressing what used to be hours of debugging into minutes.

One moment captures the shift well: a customer flagged a configuration option that was exposed in Vapi’s API but didn’t yet have a UI surface. A team member asked Composer to make the change, and it worked, updating the configuration through the underlying API without anyone waiting for a UI to ship.

“We knew that if we could compress the time from ‘I signed up’ to ‘I have a working voice agent,’ we would materially change the trajectory of the business,” Dearsley said.
