Case study | Claude Platform

Vega's cyber defense platform returns 67% of analysts' time with Claude

Industry: Cybersecurity
Company size: Startup
Product: Claude Agent SDK
Partner: AWS
Location: North America

Completes investigations up to 44 times faster, with up to 82% lower data costs than legacy SIEMs
Cuts triage from 25 minutes to less than 3 minutes at a Fortune 500 company

Vega is an agentic cyber defense platform for enterprises, including Fortune 200 companies, global banks, and leading healthcare providers. The platform runs a loop of detection, triage, investigation, and optimization directly on security data where it lives, without ingesting or centralizing it, with Claude as a reasoning engine behind the loop.
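
One common way to work on data where it lives is to push the same query out to each source and bring back only the matches. The following is a minimal sketch of that pattern, not Vega's implementation: the connector interface, source names, and events are all hypothetical, and in-memory lists stand in for remote stores.

```python
from concurrent.futures import ThreadPoolExecutor
from typing import Callable

Event = dict[str, str]
# Hypothetical connector interface: filter at the source, return only matches.
Search = Callable[[str, str], list[Event]]


def make_source(events: list[Event]) -> Search:
    """Wrap an in-memory list so it behaves like a remote, queryable store."""
    def search(field: str, value: str) -> list[Event]:
        return [event for event in events if event.get(field) == value]
    return search


def federated_search(sources: dict[str, Search], field: str, value: str) -> dict[str, list[Event]]:
    """Run one query against every source in parallel and collect the hits."""
    with ThreadPoolExecutor() as pool:
        futures = {name: pool.submit(search, field, value) for name, search in sources.items()}
        return {name: future.result() for name, future in futures.items()}


# Hypothetical sources and events, for illustration only.
sources = {
    "cloud_audit": make_source([{"ip": "203.0.113.7", "action": "login"},
                                {"ip": "198.51.100.2", "action": "login"}]),
    "network_flows": make_source([{"ip": "203.0.113.7", "action": "connect"}]),
    "email": make_source([{"ip": "198.51.100.9", "action": "send"}]),
}

hits = federated_search(sources, "ip", "203.0.113.7")
print({name: len(found) for name, found in hits.items()})
```

Only matching events cross the source boundary, so data movement tracks what a query returns rather than everything the environment produces.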

With Claude, Vega:

  • Completes investigations up to 44 times faster, with up to 82% lower data costs than legacy SIEMs
  • Cuts triage from 25 minutes to under 3 minutes for a Fortune 500 company
  • Reclaims roughly 67% of a cyber defense engineering team's time

The challenge

Security teams could defend and reason across only what they could afford to ingest

Most large enterprises have security data spread across dozens of tools and cloud environments. In theory, they could ingest everything into a security information and event management (SIEM) platform, but at enterprise scale this is often too complex and too expensive. Security teams typically ingest only the fraction they can afford, and everything outside it becomes a blind spot. That can make it difficult to run queries, detections, or investigations at scale.

AI made the tradeoff sharper. "AI agents are only as effective as the data they can access, and most security architectures are either too fragmented or too slow to support agentic cyber defense at scale," explained Eli Rozen, Vega's co-founder and CTO. A security operations center (SOC) that sees only a sampled slice of the environment inherits every blind spot the sampling created. For one top-four global bank, Amazon VPC Flow Logs, AWS CloudTrail, and Microsoft 365 telemetry sat out of reach because ingesting that data into a legacy SIEM would have cost an additional $6 million.
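
A rough model shows how sampling turns into blind spots. This sketch assumes each event is kept independently at its source's sampling rate, so an attack goes entirely unseen only when every event it leaves is dropped. The function name, rates, and event counts are hypothetical, not measurements.

```python
from math import prod


def miss_probability(footprint: list[tuple[float, int]]) -> float:
    """Chance that none of an attack's events is ingested.

    Each pair is (sampling rate of a source, events the attack left there).
    Assumption: every event is kept or dropped independently.
    """
    return prod((1.0 - rate) ** events for rate, events in footprint)


# Hypothetical case: five events in a source sampled at 10%.
sampled = miss_probability([(0.10, 5)])
# Hypothetical case: many events, all in a source that is never ingested.
excluded = miss_probability([(0.0, 1000)])

print(round(sampled, 2), excluded)  # 0.59 1.0
```

Under these assumptions, light sampling still misses a quiet attack more often than not, and a source left out for cost reasons misses it every time, however noisy the attack is.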

The solution

One model family, the right depth at every layer

Vega set out to build agentic cyber defense: agents that detect cyberattacks, triage and investigate them, and optimize themselves, all against the whole environment. The team chose Claude to power those agents in production. "As an AI-native company, we built Vega to work with best-in-class frontier models like Claude from day one, establishing that level of reasoning as the baseline for our platform," Rozen said.

Reasoning that a security team will act on has to clear a high bar. Vega set its accuracy baseline with the most capable Claude model, then worked backward to optimize for cost and efficiency without losing quality.
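
That baseline-first approach can be sketched as a small selection rule: score every tier on the same labeled alerts, then take the cheapest tier that stays within a tolerance of the most capable one. The function names, tolerance, labels, and predictions here are hypothetical placeholders, not Vega's evaluation method or results.

```python
def accuracy(predictions: list[str], labels: list[str]) -> float:
    """Fraction of verdicts that match the analyst labels."""
    return sum(p == y for p, y in zip(predictions, labels)) / len(labels)


def cheapest_tier(tiers: list[str], predictions: dict[str, list[str]],
                  labels: list[str], tolerance: float) -> str:
    """Return the first tier that stays within `tolerance` of the baseline.

    Assumption: `tiers` is ordered from cheapest to most capable,
    so the last entry sets the accuracy baseline.
    """
    floor = accuracy(predictions[tiers[-1]], labels) - tolerance
    # The baseline tier always clears the floor, so a match is guaranteed.
    return next(t for t in tiers if accuracy(predictions[t], labels) >= floor)


TIERS = ["haiku", "sonnet", "opus"]
# Hypothetical labels and predictions, for illustration only.
labels = ["real", "noise", "real", "real", "noise"]
predictions = {
    "haiku": ["real", "real", "noise", "real", "noise"],
    "sonnet": ["real", "noise", "real", "real", "noise"],
    "opus": ["real", "noise", "real", "real", "noise"],
}

choice = cheapest_tier(TIERS, predictions, labels, tolerance=0.0)
print(choice)  # sonnet
```

Running the rule once per task, rather than once for the whole platform, lets easy tasks settle on a lighter tier while hard ones stay at the baseline.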

The deciding factor was the range of the model family. "Claude gives us the ability to work within a single model family and apply the right level of intelligence exactly where it's needed across Haiku, Sonnet, and Opus," Rozen explained.

Vega matches each layer of the pipeline to the Claude model tier that fits it: the deepest reasoning goes to confirmed alerts, where the stakes are highest, while high-volume work like log analysis and summarization runs on lighter, faster tiers. "Customers feel this as speed and precision at scale; our own team feels it as being able to keep unit economics reasonable, while ensuring cyber defense engineers have frontier-level answers where it counts," Rozen noted.
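
A minimal sketch of that kind of routing follows. The task names and the exact split between Haiku and Sonnet are assumptions; the only principle carried over is that confirmed alerts get the deepest reasoning while high-volume work runs on lighter tiers.

```python
# Hypothetical task names; the real pipeline layers may differ.
HIGH_VOLUME_TASKS = {"log_analysis", "summarization"}


def pick_tier(task: str, alert_confirmed: bool = False) -> str:
    """Map a unit of work to a model tier."""
    if task in HIGH_VOLUME_TASKS:
        return "haiku"   # Assumption: bulk work goes to the lightest tier.
    if alert_confirmed:
        return "opus"    # Highest stakes, deepest reasoning.
    return "sonnet"      # Assumption: everything else uses the middle tier.


jobs = [("log_analysis", False), ("triage", False), ("investigation", True)]
routes = [pick_tier(task, confirmed) for task, confirmed in jobs]
print(routes)  # ['haiku', 'sonnet', 'opus']
```

Checking the high-volume tasks first keeps bulk work cheap even when it supports a confirmed alert, so spend on the largest model scales with incidents rather than with log volume.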

Building on Agent Skills

Within the platform, Vega built on Anthropic's Agent Skills format to introduce detection skills, an open standard that lets cyber defense engineers codify their expertise as an agentic loop. A skill describes how to triage, investigate, and optimize a detection; it is written when the detection is authored and applied to every alert that follows. Vega released the standard at detectionskills.io, so security teams on any platform can encode their judgment and share it with the community.
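
An Agent Skill centers on a SKILL.md file: YAML frontmatter with a name and description, followed by Markdown instructions. The sketch below renders one such file with a section per stage of the loop. The section layout, the helper, and the sample detection are hypothetical and are not the detectionskills.io schema.

```python
import json
import re


def render_skill(name: str, description: str, stages: dict[str, list[str]]) -> str:
    """Build SKILL.md text: frontmatter, then numbered steps for each stage."""
    if not re.fullmatch(r"[a-z0-9]+(-[a-z0-9]+)*", name):
        raise ValueError("use lowercase letters, digits, and single hyphens")
    # json.dumps quotes the value so colons in it cannot break the YAML.
    lines = ["---", f"name: {name}", f"description: {json.dumps(description)}", "---"]
    for stage, steps in stages.items():
        lines += ["", f"## {stage}"]
        lines += [f"{i}. {step}" for i, step in enumerate(steps, start=1)]
    return "\n".join(lines) + "\n"


# Hypothetical detection and hypothetical section layout.
skill_md = render_skill(
    "unusual-console-login",
    "Use when a console login alert fires from a new location.",
    {
        "Triage": ["Check the location against the user's history.",
                   "Escalate unless a change ticket explains it."],
        "Investigate": ["List the user's actions after the login."],
        "Optimize": ["Propose an exclusion only for approved benign verdicts."],
    },
)
print(skill_md)
```

Keeping the three stages in one plain-text file means the judgment can be versioned and reviewed alongside the detection it belongs to.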

When a detection fires, the loop runs on that judgment. Triage skills decide whether the alert escalates to an incident, with the reasoning attached. Investigation skills analyze the incident before a human looks at it: they form a hypothesis, gather evidence, and draft an explainable conclusion with recommended next actions. Optimization skills write approved verdicts back into the detection, so it fires more precisely next time. Engineers sign off on every change, so the judgment stays theirs while the repetitive work finishes before they arrive.
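
The control flow of that loop might look like the following minimal sketch. Every name and field is hypothetical, and simple rules stand in for the model calls a skill would drive; the point is the ordering of the stages and the sign-off gate in front of any change to the detection.

```python
from dataclasses import dataclass, field
from typing import Callable, Optional

Alert = dict[str, str]  # Hypothetical fields: user, action, optional ticket.


@dataclass
class Detection:
    name: str
    benign: set[tuple[str, str]] = field(default_factory=set)  # approved (user, action) pairs


@dataclass
class Report:
    hypothesis: str
    evidence: list[str]
    verdict: str
    next_actions: list[str]


def triage(detection: Detection, alert: Alert) -> tuple[bool, str]:
    """Decide whether to escalate, and say why. Stand-in for a model call."""
    if (alert["user"], alert["action"]) in detection.benign:
        return False, "matches an approved benign verdict"
    return True, "no approved benign verdict"


def investigate(alert: Alert) -> Report:
    """Draft a conclusion from evidence. Stand-in for a model call."""
    hypothesis = f"{alert['user']} ran {alert['action']} without authorization"
    if "ticket" in alert:
        return Report(hypothesis, [f"change ticket {alert['ticket']}"], "benign", ["close"])
    return Report(hypothesis, ["no change ticket found"], "suspicious", ["contact owner"])


def handle_alert(detection: Detection, alert: Alert,
                 approve: Callable[[Report], bool]) -> tuple[str, Optional[Report]]:
    escalate, reason = triage(detection, alert)
    if not escalate:
        return reason, None
    report = investigate(alert)
    # Optimization: the detection changes only after an engineer signs off.
    if report.verdict == "benign" and approve(report):
        detection.benign.add((alert["user"], alert["action"]))
    return reason, report


detection = Detection("role-change")
alert = {"user": "svc-deploy", "action": "update_role", "ticket": "CHG-1"}
first = handle_alert(detection, alert, approve=lambda report: True)
second = handle_alert(detection, alert, approve=lambda report: True)
print(first[0], "|", second[0])
```

The second, identical alert stops at triage because the approved verdict was written back; had the engineer declined, it would have escalated again.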

Running it in production: Amazon Bedrock, EU residency, and resilience

Inference reaches customers through Amazon Bedrock, with zero data retention, no training on customer data, VPC endpoints keeping traffic off the public internet, and pass-through pricing; the direct Claude API runs alongside it for internal tooling and Claude Code. As usage has scaled, Amazon Bedrock's cross-region inference has absorbed load spikes without Vega having to build that capacity itself.
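
On the calling side, such a setup might resemble this minimal sketch, which assumes boto3 and the Amazon Bedrock Converse API. Cross-region inference is requested by passing a geography-prefixed inference profile ID as the model ID, and a VPC endpoint URL can be supplied when the client is created. The helper names are hypothetical, the model ID and endpoint URL are left for the caller to supply, and this is not Vega's code.

```python
from typing import Any, Optional


def make_client(region: str, vpc_endpoint_url: Optional[str] = None) -> Any:
    """Create a Bedrock runtime client, optionally through a VPC endpoint."""
    import boto3  # Imported here so the other helpers work without it.

    return boto3.client("bedrock-runtime", region_name=region, endpoint_url=vpc_endpoint_url)


def profile_id(geography: str, model_id: str) -> str:
    """Assumption: the model has a cross-region profile named '<geography>.<model_id>'."""
    return f"{geography}.{model_id}"


def ask(client: Any, geography: str, model_id: str, prompt: str, max_tokens: int = 512) -> str:
    """Send one user turn and join the text blocks of the reply."""
    response = client.converse(
        modelId=profile_id(geography, model_id),
        messages=[{"role": "user", "content": [{"text": prompt}]}],
        inferenceConfig={"maxTokens": max_tokens},
    )
    blocks = response["output"]["message"]["content"]
    return "".join(block.get("text", "") for block in blocks)
```

With a profile ID in place, Bedrock chooses which region in that geography serves each request, so the caller needs no load-spreading logic of its own.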

As a global company, Vega needs to serve organizations with compliance, privacy, and data sovereignty requirements in every region. When a customer needed EU data residency for GDPR, Vega stood up a dedicated control plane in Frankfurt, running Amazon Bedrock's EU-hosted Claude models, in under three weeks. 
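
One way to enforce residency in code is to pin each tenant to a control plane and refuse any request that cannot be placed. In this sketch, eu-central-1 is the AWS region code for Frankfurt; the tenant names, the second control plane, and the lookup tables are hypothetical rather than Vega's design.

```python
from dataclasses import dataclass


@dataclass(frozen=True)
class ControlPlane:
    region: str             # Where the control plane runs.
    profile_geography: str  # Geography that inference is restricted to.


# Hypothetical deployment table; eu-central-1 is Frankfurt.
PLANES = {
    "eu": ControlPlane("eu-central-1", "eu"),
    "us": ControlPlane("us-east-1", "us"),
}
# Hypothetical tenants and their residency requirements.
TENANT_RESIDENCY = {"tenant-a": "eu", "tenant-b": "us"}


def plane_for(tenant: str) -> ControlPlane:
    """Fail closed: never fall back to a default region."""
    residency = TENANT_RESIDENCY.get(tenant)
    if residency not in PLANES:
        raise PermissionError(f"no approved control plane for {tenant}")
    return PLANES[residency]


print(plane_for("tenant-a").region)  # eu-central-1
```

Failing closed matters here because a silent default would send a misconfigured EU tenant's data outside the EU without any visible error.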

"As an AI-native company, we built Vega to work with best-in-class frontier models like Claude from day one, establishing that level of reasoning as the baseline for our platform."
Eli Rozen, Co-founder & CTO, Vega

The outcome

Two-thirds of analyst time back

Across production deployments, customers reclaim roughly 67% of analyst time, complete investigations up to 44 times faster, and pay up to 82% less for data than with legacy SIEM ingestion. One Fortune 500 insurer cut mean time to triage from 25 minutes to under 3, and the top-four global bank gained visibility into the telemetry that would have cost an additional $6 million to ingest. Behind those numbers is full coverage: the Vega platform scans more than 1 billion CloudTrail logs across 17 AWS regions in 41 seconds, against a 30-minute manual baseline, so frontier AI can reason across the entire environment rather than a sample of it.
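
A quick back-of-the-envelope check relates these figures to one another. It uses only the numbers reported above and treats "more than 1 billion" and "under 3 minutes" as their boundary values.

```python
# Reported figures; open-ended ones are taken at their boundary (assumption).
manual_seconds = 30 * 60
scan_seconds = 41
logs_scanned = 1_000_000_000
triage_before_minutes, triage_after_minutes = 25, 3

scan_speedup = manual_seconds / scan_seconds
logs_per_second = logs_scanned / scan_seconds
triage_speedup = triage_before_minutes / triage_after_minutes

print(f"{scan_speedup:.1f}x")                 # 43.9x
print(f"{logs_per_second / 1e6:.1f}M logs/s")  # 24.4M logs/s
print(f"{triage_speedup:.1f}x")               # 8.3x
```

Because the log count is a floor and the triage time a ceiling, the throughput and triage figures are lower bounds.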

"Scaling frontier reasoning to every detection is the ultimate win for our customers,” Rozen explained. "With adversaries using AI to bypass static rules in legacy SIEMs, we’re bringing the judgement of your best cyber defense engineers to every alert, in real time.” At a leading cybersecurity company, Vega uncovered a live malware infection that signature-based tools had missed entirely. An investment banking firm ran a proof of value and decided to replace its legacy SIEM with Vega's platform. A Fortune 500 technology manufacturer brought Vega in to monitor a large-scale Claude Code deployment for AI agent-specific risks such as prompt-based privilege escalation and unauthorized MCP installations.

Next, Vega is shipping agentic search, which lets AI agents execute complete multi-step threat hunts across an organization's entire security environment. "Choose the right model for each task instead of defaulting to the largest model," Rozen advised. "Rigorously measure quality in production, and build durable platform capabilities that outlast any single foundation model."

"Claude gives us the ability to work within a single model family and apply the right level of intelligence exactly where it’s needed."
Eli Rozen, Co-founder & CTO, Vega