Q&A | Claude

How Vercel built an ecosystem on the open skills standard

Industry: Software
Company size: Large
Location: North America

~100 skills power Vercel’s internal data science agent

Some of skills.sh’s most popular skills are written by non-developers

Vercel is a platform developers use to build and deploy web applications and agents. Its Chief of Software, Andrew Qu, built skills.sh, a registry on top of Anthropic’s open Skills spec, where developers discover and install agent skills.

Andrew sat down with Anthropic to talk through how Vercel runs on skills internally, what surprised him about who’s building them, and where the ecosystem is heading.

Anthropic: Vercel was one of the first companies to build a skill for Claude’s directory. What made you want to move early, and what does the Deploy to Vercel skill actually do?

Andrew Qu, Vercel: Our Deploy to Vercel skill, which we shipped for Claude Code and Claude Desktop, is an easy way for people to go from clicking and prompting around to having a full production app deployed on Vercel. We’ve always wanted to shorten the time from idea to production. People are already doing most of their creative process in Claude, so it makes sense to meet them where they are and let them deploy directly from Claude to Vercel.

With any deployment provider before the skill, people went from idea to prototype/design very quickly, but then ended up spending a lot of time downloading a zip, signing up for a new account, and figuring out how to deploy.

With the skill, you can go from having your work in Claude to saying “I want this on the web” and instantly get back a shareable link. You can claim it into your own Vercel account later, or discover that Vercel is the hosting provider underneath and sign up to do more.

Do you remember the first skill you built, and what you started with?

Qu: One of our web engineers decided one night to write down everything he knows about performance and making things feel fast. By the end he had a whole “web bible,” and we were trying to figure out the right form factor to distribute it. Publishing it as docs on our blog felt too slow. An MCP server felt too heavy for what was basically documentation. Skills had come out only a couple of months earlier, so I helped rebundle the contents as a skill with nested directories. We announced it as a React best practices skill, and it was clear from the millions of impressions that the community was looking for skills to uplevel their agents. People wanted the best practices in a portable, quick format. I didn’t create skills inside Claude itself. Anthropic published Skills as a spec, and skills.sh is the part I built on top: a place to discover skills and pull a local copy into your own codebase.
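
To make “a skill with nested directories” concrete, here is a minimal Python sketch, not Vercel’s actual packaging. A skill is a folder containing a SKILL.md file whose YAML frontmatter carries a name and a description. The `bundle_skill` helper, the skill name, the `references` folder layout, and the topic text are all hypothetical.

```python
import tempfile
from pathlib import Path


def bundle_skill(root: Path, name: str, description: str, topics: dict[str, str]) -> Path:
    """Hypothetical helper: write SKILL.md plus one nested file per topic."""
    skill_dir = root / name
    refs_dir = skill_dir / "references"  # assumed folder name for the nested docs
    refs_dir.mkdir(parents=True)

    links = []
    for slug, text in sorted(topics.items()):
        (refs_dir / f"{slug}.md").write_text(text, encoding="utf-8")
        links.append(f"- [{slug}](references/{slug}.md)")

    # Assumes name and description need no YAML quoting.
    frontmatter = f"---\nname: {name}\ndescription: {description}\n---\n\n"
    (skill_dir / "SKILL.md").write_text(frontmatter + "\n".join(links) + "\n", encoding="utf-8")
    return skill_dir


with tempfile.TemporaryDirectory() as tmp:
    skill = bundle_skill(
        Path(tmp),
        "react-best-practices",  # hypothetical name
        "Use when writing or reviewing React components for performance.",
        {"waterfalls": "Start independent requests together.", "use-effect": "Placeholder notes."},
    )
    files = sorted(p.relative_to(skill).as_posix() for p in skill.rglob("*.md"))
    skill_md = (skill / "SKILL.md").read_text(encoding="utf-8")

print(files)  # ['SKILL.md', 'references/use-effect.md', 'references/waterfalls.md']
```

Keeping SKILL.md as a short index means an agent can open only the topic file it needs instead of reading the whole “web bible.”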

Once you started building skills internally, what changed on your own team?

Qu: A lot of our focus on how to work faster, how to make agents perform better, and how to get people up to speed sooner started to center on skills. How do you do this migration? How do you debug this on-call issue? How do you match the design system? All of that became skills we built internally, checked into mini repos dedicated to internal agent skills. Anecdotally, it makes us move a lot faster.

A good example is a data science agent I maintain, named d0. I went through all the phases (subagents, file systems), and the version we serve today runs on roughly 100 skills: aggregation, customer metrics, product metrics, time series data. Every scenario it handles is now encoded as a skill, because once we’ve done something accurately, we can capture it and turn it into something the agent can recall later. Skills have changed how we work with agents at Vercel.

With around 100 skills behind one agent, how does it know which skill to use when?

Qu: That’s an ongoing thing we’re figuring out. We haven’t hit a ceiling where there are so many skills that the agent reaches for the wrong one. Being very descriptive with the title and the description matters a lot. We’ll literally name a skill something like “aggregating product metrics month over month.” So when someone in our Slack channel asks the data science agent for total user growth over the past month, that usually gets mapped to the right skill. We’ve found that Opus, specifically Opus 4.8, is very good at matching intent to skills. We honestly haven’t reached a point where skills collide and we have to remove one, though I’m sure we’ll get there eventually.
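
In d0 the model does the matching. The Python sketch below swaps in a much cruder technique, keyword overlap, only to show why a descriptive title and description give a matcher more to work with. The descriptions, the second and third skills, the stopword list, and the `rank` function are hypothetical.

```python
import re

# Hypothetical catalog mapping skill name to description.
SKILLS = {
    "aggregating-product-metrics-month-over-month":
        "Use for total user growth and other product metrics compared across months.",
    "customer-metrics-lookup": "Use for revenue or plan details about one named customer.",
    "metrics": "Metrics helper.",  # deliberately vague
}
STOPWORDS = {"use", "for", "and", "or", "the", "about"}  # assumed, not exhaustive


def tokens(text: str) -> set[str]:
    """Lowercase the text, split it into words, and drop stopwords."""
    return set(re.findall(r"[a-z]+", text.lower())) - STOPWORDS


def rank(request: str, skills: dict[str, str]) -> list[tuple[int, str]]:
    """Score each skill by the words it shares with the request, best first."""
    wanted = tokens(request)
    scored = [(len(wanted & tokens(f"{name} {desc}")), name) for name, desc in skills.items()]
    return sorted(scored, key=lambda pair: (-pair[0], pair[1]))


ranking = rank("total user growth over the past month", SKILLS)
print(ranking[0])  # (5, 'aggregating-product-metrics-month-over-month')
```

The vaguely named skill scores zero here. In this toy setup, two skills tying for the top score would be the kind of collision Qu expects to run into eventually.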

For a team that wants to start building this way, where should they begin?

Qu: Figure out something you do a lot. When you open up Claude Code and you’re about to implement a new feature or run some analysis, ask yourself whether you’ve done something similar before. In front-end design, say you’re building a new page that needs authentication behind it and a header from somewhere else. It’s like a loose template, because it’s been done in a few places and you have to string the pieces together. That can become a skill: what to lay out, what to reuse, what to reference, how data fetching works, all embedded as a skill for how your codebase works.
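
One way to write down such a loose template is to give each of the four questions its own section in a SKILL.md file. This Python sketch renders one; the `render_skill` helper, the skill name, and every file path and instruction in it are hypothetical stand-ins for whatever your codebase uses.

```python
def render_skill(name: str, description: str, sections: dict[str, list[str]]) -> str:
    """Hypothetical helper: build SKILL.md text from headed lists of steps."""
    lines = ["---", f"name: {name}", f"description: {description}", "---"]
    for heading, steps in sections.items():  # dicts keep insertion order
        lines += ["", f"## {heading}", ""]
        lines += [f"- {step}" for step in steps]
    return "\n".join(lines) + "\n"


# All paths and instructions below are assumptions for illustration.
page_skill = render_skill(
    "adding-an-authenticated-page",
    "Use when adding a new page that sits behind sign-in and shows the shared header.",
    {
        "What to lay out": ["Header on top, page content below it."],
        "What to reuse": ["Import the header from components/header.tsx."],
        "What to reference": ["Follow the auth check in app/settings/page.tsx."],
        "How data fetching works": ["Fetch on the server after the auth check passes."],
    },
)
print(page_skill)
```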

The lower-lift option is to go to something like skills.sh and find skills relevant to your stack. There are good skills out there for the libraries and technologies people use, including Anthropic’s official front-end design skill.

Some people describe skills as a kind of package manager for AI coding assistants. How do you see them fitting alongside things like MCP and memory?

Qu: I don’t think any of these are replacements for each other. For us, we ship a Vercel plugin for Claude Code that combines the Vercel MCP with skills for our libraries and platform, plus sub agents built in. They all ladder up into providing more context for coding agents so people can work faster with the tools they already know.

Skills are great right now. Honestly, we hope a lot of them eventually become obsolete. Today a React best practices skill talks about using useEffect correctly, or refactoring a component to prevent waterfalls so it’s quicker. In the future those won’t need to be in a skill at all, because they’ll be baked into the model’s preferences, and the skills we write will get more complex. The current ones are almost primitives that we’ll compose into fuller experiences. It’s like going from JavaScript and jQuery to React to Next.js: things get more advanced, and you stop having to worry about the layers underneath.
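
A waterfall is a chain of requests where each one waits for the previous one even though they don’t depend on each other. The sketch below shows the idea with Python’s asyncio rather than React (`asyncio.gather` plays roughly the role of `Promise.all`). The `fetch` function, the resource names, and the 0.1 second delay are hypothetical.

```python
import asyncio
import time


async def fetch(name: str) -> str:
    """Hypothetical request that takes an assumed 0.1 seconds."""
    await asyncio.sleep(0.1)
    return name


async def waterfall() -> list[str]:
    user = await fetch("user")
    posts = await fetch("posts")  # starts only after "user" finishes
    return [user, posts]


async def concurrent() -> list[str]:
    # Both requests are in flight at once; results keep argument order.
    return list(await asyncio.gather(fetch("user"), fetch("posts")))


def timed(make_coroutine):
    """Run a coroutine function and return its result and elapsed seconds."""
    start = time.perf_counter()
    result = asyncio.run(make_coroutine())
    return result, time.perf_counter() - start


slow_result, slow_seconds = timed(waterfall)
fast_result, fast_seconds = timed(concurrent)
print(f"waterfall {slow_seconds:.2f}s, concurrent {fast_seconds:.2f}s")
```

The waterfall takes about the sum of the two delays and the concurrent version about the longer of the two. The refactor applies only when the second request doesn’t need the first one’s result.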

How would having skills as an open standard change how people build?

Qu: I like that it’s open, that anyone can contribute, and that the best ideas win. About a month after we launched skills.sh, someone at Cloudflare published a spec for URL-based discovery of skills, so you could find them at something like a /.well-known/skills path on a domain. I thought it was a great idea, and because I maintain a popular installer, npx skills, I was able to implement it right away. In parallel, I watched it move up the official spec progression. When things are open and people can submit ideas, rather than everything being closed to a single-threaded roadmap, you get new and more ergonomic ways of doing things. If that person hadn’t been able to share the idea and I hadn’t seen it, we’d never have had that pattern for web discovery of skills.

What’s surprised you most about what people are building with skills?

Qu: The most surprising thing, and I think it’s amazing, is that some of the most popular skills are actually written by non-developers. Skills have opened up the door for non-technical people with a background in a specific field to contribute to the AI ecosystem. Some of my favorite skills come from a marketer who had never written a line of code until he got his hands on Claude Code, and then wrote a skill covering everything he knows about marketing: SEO, audits, backlinks, when to look for what. He has a couple of skills in the top 100 on skills.sh, and he’s one of the few authors who isn’t a developer-tools or framework person. I’ve seen legal skills, marketing skills, sales skills. Anything that’s a process someone wants to embed into an agent, I’ve seen people make a skill for. Those are some of the best, most novel use cases, especially as coding agents get so good at coding that they need to get better at other things too.

As LLMs start authoring and improving skills themselves, does that change what a registry like skills.sh is for?

Qu: I don’t think so. It’s actually in line with how I designed skills.sh from day one. I always imagined skills as a kind of mutable knowledge. Every time you install a skill from skills.sh, you get a local copy, and I’ve watched people edit it to fit their codebase. Take Anthropic’s front-end design skill. People pull the original into their own repo and modify it for the libraries they use. The skill talks about composing CSS classes, but some people prefer Tailwind, so they remove that part and replace it with how they compose classes in Tailwind. It becomes a personalized skill built on the best practices from the original version. That’s how we designed skills.sh from the start: you download knowledge that’s good by default, and over time it evolves to fit your needs better than the defaults would.
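
People usually make this kind of edit by hand or through their agent, but a short Python sketch shows how small the change to the local copy is: swap one section, keep the rest. The skill text and headings are invented placeholders, not the contents of Anthropic’s front-end design skill, and `replace_section` is a hypothetical helper.

```python
import re


def replace_section(markdown: str, heading: str, new_heading: str, new_body: str) -> str:
    """Hypothetical helper: swap one "## " section, leaving the others intact."""
    # Match from the heading up to the next "## " heading or the end of the text.
    pattern = re.compile(
        rf"^## {re.escape(heading)}\n.*?(?=^## |\Z)", re.MULTILINE | re.DOTALL
    )
    replacement = f"## {new_heading}\n\n{new_body}\n\n"
    # A lambda keeps backslashes in the new text from being read as escapes.
    updated, count = pattern.subn(lambda match: replacement, markdown, count=1)
    if count == 0:
        raise ValueError(f"section not found: {heading}")
    return updated


# Placeholder content standing in for the downloaded local copy.
original = (
    "## Typography\n\nPick a clear type scale.\n\n"
    "## Composing CSS classes\n\nWrite one class per component.\n\n"
    "## Motion\n\nKeep transitions short.\n"
)

personalized = replace_section(
    original,
    "Composing CSS classes",
    "Composing Tailwind classes",
    "Combine utility classes in the markup.",
)
print(personalized)
```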

Where do you see this heading? Are teams starting to build whole agents out of skills?

Qu: Internally, yes, though it still feels new. We’re releasing a framework for building agents, based on everything we’ve learned building agents at Vercel and shipping these experiences ourselves. It’s called eve, and one of the core pieces is skills. There are really four things that make up an agent: tools, the initial system instructions, skills, and channels, which are the interfaces for communicating with the agent. Skills are probably the biggest thing people customize. The system prompt will be dense, but the way people actually iterate, we think, is by adding and removing skills. A lot of what we’re doing is skill-based, building more markdown and resource-heavy agents. I don’t think it’s a big industry-wide thing yet, but I think it will be.
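
The four parts Qu lists can be pictured as one small data structure. This Python sketch is not eve’s API: the `Agent` class, its methods, the prompt format, and the sample values are all hypothetical, and listing skill descriptions in the prompt is an assumed design.

```python
from dataclasses import dataclass, field
from typing import Callable


@dataclass
class Agent:
    """Hypothetical container for the four parts of an agent."""
    instructions: str                       # initial system instructions
    tools: dict[str, Callable[[str], str]]  # callable actions, keyed by name
    channels: list[str]                     # interfaces for talking to the agent
    skills: dict[str, str] = field(default_factory=dict)  # name -> description

    def add_skill(self, name: str, description: str) -> None:
        self.skills[name] = description

    def remove_skill(self, name: str) -> None:
        self.skills.pop(name, None)  # no error if the skill is absent

    def system_prompt(self) -> str:
        """Assumed format: fixed instructions followed by the current skill list."""
        listing = [f"- {name}: {desc}" for name, desc in sorted(self.skills.items())]
        return "\n".join([self.instructions, "", "Skills:", *listing])


agent = Agent(
    instructions="You answer data questions.",
    tools={"echo": lambda text: text},  # placeholder tool
    channels=["slack"],
)
agent.add_skill("time-series", "Analyze a metric over time.")
agent.add_skill("draft-idea", "An experiment that did not work out.")
agent.remove_skill("draft-idea")
print(agent.system_prompt())
```

In this arrangement the instructions, tools, and channels stay fixed while the skill set changes, which mirrors iterating by adding and removing skills.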