Case study | Claude Platform

Vibecode accelerates mobile app development with Claude

Industry: Software
Company size: Small
Product: Claude Platform
Location: North America

Build apps for $100 vs. traditional development typically costing $10K–$50K

Months to under 1 hour: time from idea to App Store publication

Vibecode is a platform that teaches people how to design, build, and publish production-ready apps entirely from their phone through natural conversation with Claude, without writing a single line of code.

With Claude, Vibecode:

  • Created the first mobile-native app builder, eliminating the need for computers or coding knowledge
  • Reduced average app development cost from $50,000 to $100
  • Compressed app development timelines from months to under one hour
  • Enabled software development 100% via mobile app—no desktop required

The challenge

The vast majority of people have never written a line of code, and mobile development is a more specialized skill still. A traditionally built mobile app costs $10,000 to $50,000 or more and takes months of work with a development team, which puts custom software out of reach for many small business owners, creators, and entrepreneurs.

Vibecode’s mission is to change that and democratize mobile app development by meeting users where they already are. “Most SMB owners run their business on their phone,” said Riley Brown, Vibecode co-founder and an early adopter of vibecoding. “It’s most convenient for them to build apps on their phone.” CEO and co-founder Ansh Nanda added: “For humans, 80% of their attention is on mobile. Building for mobile was obvious.”

Selecting Claude as the engine for mobile app creation

Vibecode’s journey with Anthropic began when the founding team observed early Claude models (Sonnet 3.5 through 3.7) generating high-quality web applications. If Claude could build for the web, they reasoned, it should be able to build for mobile too.

The team needed a model that could reliably produce clean React Native code, handle complex backend systems, and orchestrate multi-file projects, all while maintaining consistency on mobile devices. Claude’s strengths in code generation, multi-file reasoning, tool use, and agentic workflows matched those requirements for production-quality mobile app development.

After the team evaluated other leading AI models, the choice was clear. “Claude has consistently been the best AI model that we’ve used,” Brown said. “It’s not really close. Claude has always been the best for us, and we use it as the default model within the Vibecode app. Without it, people wouldn’t be able to build apps directly on their phone.”

Vibecode uses Claude to power end-to-end app creation

Under the hood, Vibecode runs Claude Code programmatically as the complete engine behind its app-building experience. The model handles:

  • React Native/Expo code generation for a production-ready front end
  • Backend creation for APIs, databases, and authentication
  • Multi-file code orchestration across complex project architectures
  • Tool-based workflows optimized for mobile interaction

The result is a polished interface where users describe what they want in plain language, and Claude translates that description into a working mobile application.
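
One common way to turn a plain-language request into a multi-file project is a tool-call loop: the model proposes one action at a time and an orchestrator applies it to a workspace. The following is a minimal sketch of that pattern, not Vibecode’s implementation. Every name in it (`ToolCall`, `Model`, `buildApp`, the `write_file` tool, the file paths) is hypothetical, and a scripted stub stands in for the real model.

```typescript
// Hypothetical types for illustration; not Vibecode's code or an Anthropic API.
type ToolCall =
  | { tool: "write_file"; path: string; contents: string }
  | { tool: "done"; summary: string };

// The model sees the user's request and the files written so far.
type Model = (request: string, existingFiles: string[]) => ToolCall;

interface BuildResult {
  files: Map<string, string>;
  summary: string;
}

function buildApp(request: string, model: Model, maxSteps = 20): BuildResult {
  const files = new Map<string, string>(); // in-memory workspace
  for (let step = 0; step < maxSteps; step++) {
    const call = model(request, Array.from(files.keys()));
    if (call.tool === "done") {
      return { files, summary: call.summary };
    }
    // Reject absolute paths and ".." segments so writes stay in the project.
    if (call.path.startsWith("/") || call.path.split("/").includes("..")) {
      throw new Error(`path escapes workspace: ${call.path}`);
    }
    files.set(call.path, call.contents);
  }
  throw new Error("step budget exhausted");
}

// Assumed plan covering front end, API, and database files.
const plan: Array<[string, string]> = [
  ["App.tsx", "export default function App() { return null; }"],
  ["server/api.ts", "export const routes = [];"],
  ["server/schema.sql", "CREATE TABLE listings (id INTEGER PRIMARY KEY);"],
];

// Scripted stub: writes the first missing file, then reports completion.
const stubModel: Model = (request, existingFiles) => {
  const next = plan.find(([path]) => !existingFiles.includes(path));
  return next
    ? { tool: "write_file", path: next[0], contents: next[1] }
    : { tool: "done", summary: `Built: ${request}` };
};

const result = buildApp("a marketplace for land listings", stubModel);
```

Passing the current file list back on each step is what lets a model keep front-end and backend files consistent with one another; a real system would likely also expose tools for reading files and running builds.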

Implementation moved quickly. Claude’s reliable code generation meant Vibecode didn’t need extensive error-handling infrastructure. The API integration was straightforward, with predictable outputs that allowed rapid movement from testing to production.

The outcome

Since adopting Opus 4.5 as its default model, Vibecode has grown its business 3x to $10M in annualized revenue. Users who would never have considered building software are now creating production-ready mobile apps. One user built a marketplace app for land sales in Australia with property listings and full transaction capabilities. Another created a virtual sensory board for children with autism or sensory processing needs, turning a phone into an accessible therapeutic tool.

Users have built wellness apps, internal business tools, AI-powered applications, health and fitness trackers, and retail platforms. Each represents a category that previously required professional development teams. “Business owners are building apps that directly support and grow their businesses,” Brown said. “Multiple users highlight how Vibecode and Claude let them build apps they never thought they could create.”

The platform has also cultivated a community where users share their creations, learn from each other, and push the boundaries of what’s possible with mobile-native development.

Looking ahead, Claude Managed Agents makes building on Vibecode even more accessible. “Before Claude Managed Agents, users would have to manually run LLMs in sandboxes, manage their lifecycle, equip them with appropriate tools, and oversee their execution, a process that could take weeks or months to set up,” Nanda said. “Now, with a few lines of code, users can spin up that same infrastructure at least 10x quicker than before.” He expects the shift to drive a new wave of AI-native applications built by developers and vibe coders alike.
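
The manual work Nanda lists (running the model in a sandbox, managing its lifecycle, equipping it with tools, overseeing execution) can be sketched as a single function. This is a rough outline of those responsibilities under simplifying assumptions, not the Claude Managed Agents API: `Sandbox`, `runAgent`, and the `upper` tool are hypothetical, and the in-memory `Sandbox` provides no real isolation.

```typescript
// Hypothetical names throughout; not the Claude Managed Agents API.
type ToolFn = (input: string) => string;
type AgentAction = { tool: string; input: string } | null; // null means finished
type Agent = (observations: string[]) => AgentAction;

// In-memory stand-in; a real sandbox would be a container or VM.
class Sandbox {
  private tools = new Map<string, ToolFn>();

  register(toolName: string, fn: ToolFn): void {
    this.tools.set(toolName, fn);
  }

  invoke(toolName: string, input: string): string {
    const fn = this.tools.get(toolName);
    if (!fn) throw new Error(`tool not allowed: ${toolName}`);
    return fn(input);
  }

  destroy(): void {
    this.tools.clear();
  }
}

function runAgent(
  agent: Agent,
  tools: Record<string, ToolFn>,
  audit: string[],
  maxSteps = 10,
): string[] {
  const sandbox = new Sandbox(); // lifecycle: create
  audit.push("created");
  try {
    // Equip: only registered tools can be invoked.
    for (const [toolName, fn] of Object.entries(tools)) {
      sandbox.register(toolName, fn);
    }
    // Oversee: log each call and cap the number of steps.
    const observations: string[] = [];
    for (let step = 0; step < maxSteps; step++) {
      const action = agent(observations);
      if (action === null) return observations;
      audit.push(`call ${action.tool}`);
      observations.push(sandbox.invoke(action.tool, action.input));
    }
    throw new Error("step budget exhausted");
  } finally {
    sandbox.destroy(); // lifecycle: tear down on success or failure
    audit.push("destroyed");
  }
}

// Scripted agent: makes one tool call, then stops.
const oneShot: Agent = (observations) =>
  observations.length === 0 ? { tool: "upper", input: "hello" } : null;

const auditLog: string[] = [];
const outputs = runAgent(oneShot, { upper: (s) => s.toUpperCase() }, auditLog);
```

Placing teardown in `finally` means the sandbox is released even when the agent requests a disallowed tool or runs out of steps.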

Vibecode is also using the Claude Agent SDK to let users create agentic apps: applications with AI capabilities built directly into them. “We don’t want people to just be able to build apps with AI,” Nanda said. “We want people to push the edges of possibility and actually create agentic apps. We believe vibe coders will be pushing the boundary with what is possible, not just creating simple applications.”

As Anthropic releases new models, Vibecode plans to integrate them immediately. The company expects Claude to remain at the core of its product, where it will be used to create customized subagents and skills, and aims to show that the future of software development is fundamentally more accessible.

“Claude has consistently been the best AI model that we’ve used. It’s not really close.”
Riley Brown, Co-founder, Vibecode