Case study | Claude Platform

Warp rebuilds the terminal for AI coding with Claude

Industry: Software
Company size: Startup
Product: Claude Platform
Location: North America

800K monthly developers build software using Warp

10M Claude Code sessions run inside Warp’s terminal to date, including 400K+ each week

Warp is building an agentic development environment: a workbench for running, managing, and scaling agents. Grounded in an open-source terminal with over 60K GitHub stars, Warp lets developers run coding agents like Claude Code and Warp Agent locally or in the cloud. Users can start agents from any surface via CLI, API, or SDK, and manage all of them in a central control plane. Warp defaults to Claude models for advanced coding and provides a modern environment for running Claude Code locally.

With Claude, Warp:

  • Serves 800K monthly developers through its agentic terminal
  • Has logged 40M Warp Agent conversations, with 65% of tokens routed to Claude models
  • Processes 55 billion Claude tokens per day on its platform
  • Has run 10M Claude Code sessions in its terminal to date, including 400K+ each week
  • Can spawn Claude Code as a sub-agent for parallel work across a codebase
  • Defaults its “auto-genius” mode to Claude for coding tasks when users want top intelligence

The challenge

A 40-year-old developer tool meets agentic coding

When Warp launched in 2021, the terminal hadn’t seen meaningful investment in three or four decades. The team started by trying to improve the fundamental UI of the terminal, and added AI capability as language models became readily available: natural-language-to-shell-command translation, a chat assistant panel, then “agent mode,” one of the first command-line agents with direct terminal access for running commands and reading files.

As agentic coding accelerated, teams trying to deploy autonomous coding agents into production ran into new problems. The terminal was the natural home for local development work, but it wasn’t built for agents. And running agents in the cloud required stitching together complex infrastructure: environments for agents to run in, visibility into agent actions, tools to steer agents, and ways to continue work locally.

“Warp’s mission has always been to help developers use great tools to ship great software, and that mission hasn’t changed,” said Olivia Johnston, Senior Product Marketer at Warp. “What’s changed is what supporting developers actually looks like today.”

The solution

A Claude-powered agent harness, then a cloud platform around it

In 2024, Warp began evolving its flagship product from a terminal into an agentic development environment, optimizing the Warp Agent for complex coding tasks and building support for multi-agent workflows and code editing directly into the terminal.

When Claude Sonnet 4 arrived, Warp’s team saw a step change in coding capability. Up to that point, Warp’s terminal agent had been strong at what the team called “shallow but broad” tasks: translating natural language commands, navigating CLIs, and helping developers find the right syntax. With Sonnet 4, the agent could take on work across the full software development lifecycle: writing code, running tests, reviewing diffs, and debugging across a codebase.

“There was an immediate, noticeable difference in what the agent was capable of, even as we were internally dogfooding,” said Zach Bai, Head of Product Engineering at Warp. “With Sonnet 4, the thing we built began working in a way it never had before.”

For coding tasks, Warp’s “auto” mode defaults to Claude. Most users who don’t manually configure a model end up on Claude Opus, Sonnet, or Haiku, depending on the complexity of their task. “Most of our users believe Claude models are at the frontier of coding intelligence and are the right fit for the development tasks at hand,” said Suraj Gupta, the engineer leading Agent Quality at Warp.
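
To make that default concrete, here is a minimal sketch of complexity-based routing in which a manual choice overrides the automatic one. Warp’s actual routing criteria aren’t described here, so the 1 to 10 complexity score, the cutoffs, the short model labels, and the pick_model function are all hypothetical.

```python
from typing import Optional

# Assumption: a hypothetical 1-10 complexity score with made-up cutoffs.
# Each entry is (highest score handled, model label), in ascending order.
TIERS = [(3, "haiku"), (7, "sonnet"), (10, "opus")]


def pick_model(complexity: int, user_choice: Optional[str] = None) -> str:
    """Hypothetical router: honor a manual choice, else route by complexity."""
    if user_choice is not None:
        return user_choice
    if not 1 <= complexity <= 10:
        raise ValueError("complexity must be between 1 and 10")
    # Take the first tier whose upper bound covers the score.
    return next(model for upper, model in TIERS if complexity <= upper)


print(pick_model(2))           # haiku
print(pick_model(9))           # opus
print(pick_model(2, "opus"))   # opus (the manual choice wins)
```

The threshold lookup is the easy part; a real system would also have to estimate a task’s complexity, which this sketch takes as an input.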

Warp’s recently launched cloud agent orchestration platform, Oz, lets users start cloud runs of popular coding agents, including the Warp Agent and Claude Code, directly from the terminal. Runs can also be triggered through first-party integrations with Slack, Linear, and GitHub, or programmatically via API or SDK. Teammates with the right permissions can jump into an active session to see what an agent is doing and steer it. Customers can self-host the platform, run it on Warp’s infrastructure, or mix both.

Warp lets users choose their preferred models and coding agents for each task. Customers can start and steer Claude Code agents or Warp Agents in the cloud through Oz, send comments directly to Claude Code in the terminal with Warp’s code review feature, and select the model that best meets their needs.

“We want to provide the best place to build with agents, and for a lot of our customers that means giving them the flexibility to choose their favorite coding agent,” Johnston said. “They’ve invested in tooling and want help building automations, but they want to keep using what they already have.”

“With Sonnet 4, the thing we built began working in a way it never had before.”
Zach Bai, Head of Product Engineering, Warp

The outcome

800K developers, a new audience for the terminal

Warp now serves 800K monthly developers. The terminal has run 10 million Claude Code sessions to date, with over 400,000 each week. Warp Agent has logged 40 million conversations total, with 65% of those tokens routed to Claude. Users at 56% of the Fortune 500 are now on Warp, including leading engineering teams like Ramp, Peloton, and Docker.

Warp is also picking up an audience no one expected. “People who didn’t know what a terminal was two years ago are now seeking Warp out and downloading it,” Bai said. Marketers and analysts use the terminal as a way into internal CLIs and data tools they otherwise couldn’t reach, with an agent handling the parts they don’t know. Johnston, a marketer herself, uses Warp’s agent with Claude to query internal data directly, getting answers in minutes that previously meant filing a request and waiting on the data team’s queue. “It can create dashboards and charts for me, then push them up onto our dashboard system so I can share them with everyone else,” she said.

Warp’s next focus is cross-agent memory, which extends its support for teams using multiple agent harnesses. The team plans to add a persistent memory layer to the cloud platform so agents don’t start every task from scratch. “We want it to be multi-harness,” Gupta said. “Whether you’re using Claude Code, our own harness, or another agent platform, your memories carry forward.”
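
The feature is still planned, so the following is only a rough sketch of what “multi-harness” memory could mean: notes are looked up by team rather than by the agent that wrote them. The MemoryStore class, the SQLite backing store, the per-team scope, and the sample data are assumptions made for illustration, not Warp’s design.

```python
import sqlite3


class MemoryStore:
    """Hypothetical memory layer shared by every agent harness."""

    def __init__(self, path: str) -> None:
        # Assumption: SQLite stands in for whatever store a real system uses.
        self.db = sqlite3.connect(path)
        self.db.execute(
            "CREATE TABLE IF NOT EXISTS memory ("
            "id INTEGER PRIMARY KEY, team TEXT, harness TEXT, note TEXT)"
        )

    def remember(self, team: str, harness: str, note: str) -> None:
        """Save a note, recording which harness wrote it."""
        with self.db:  # commits on success, rolls back on error
            self.db.execute(
                "INSERT INTO memory (team, harness, note) VALUES (?, ?, ?)",
                (team, harness, note),
            )

    def recall(self, team: str) -> list[str]:
        """Return a team's notes, oldest first, from any harness."""
        rows = self.db.execute(
            "SELECT note FROM memory WHERE team = ? ORDER BY id", (team,)
        )
        return [note for (note,) in rows]


# ":memory:" keeps the demo self-contained; a file path would persist notes.
store = MemoryStore(":memory:")
store.remember("payments", "claude-code", "Run tests with make test")
store.remember("payments", "warp-agent", "Staging deploys need approval")
print(store.recall("payments"))
# ['Run tests with make test', 'Staging deploys need approval']
```

The harness name is stored for provenance but is never used as a filter, which is what lets a note written by one agent carry forward to another.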

“Whether you’re using Claude Code, our own harness, or another agent platform, your memories carry forward.”
Suraj Gupta, Engineering Lead for Agent Quality, Warp