Case study | Claude Platform

Wedia Group advances digital asset management with Claude

Industry: Software
Company size: Small
Product: Claude Platform
Location: Europe

20-30k images processed monthly with automated metadata

90% time reduction in metadata tagging with Claude

Wedia Group, a leading provider of digital asset management (DAM) solutions, uses Claude to transform how its customers organize, search, and use their visual content. Wedia powers its platform with Claude in Amazon Bedrock to improve metadata generation, multilingual support, and the overall user experience for its clients.

With Claude, Wedia gained:

  • The ability to process 20,000-30,000 new images per month
  • A 90% reduction in image metadata tagging time
  • Support for 20+ languages in image descriptions

The challenge: Organizing vast libraries of visual content

Wedia’s clients, which include major enterprises and brands, generate thousands of images and videos each month, all of which must be tagged, organized, and made searchable in the DAM system. Tagging this volume of content by hand was time-consuming and led to inconsistent or incomplete metadata.

“We have clients who produce thousands of images per month, 20,000 to 30,000 images. And we need to allow everyone to access and promote them,” said Olivier Grenet, CTO and co-founder of Wedia. “The real issue is finding the image.”

Wedia needed a way to automatically generate accurate, detailed image metadata at scale, and in multiple languages to serve its global client base.

Wedia’s approach to AI security

Wedia also required robust, enterprise-level security to protect its customers’ data. “We partnered with Anthropic because privacy is paramount to us and our clients,” said Olivier. “With another LLM provider, we were told that images would remain private, but the communication was vague, and we couldn’t assure our customers that their data was secure. With Anthropic and Amazon Bedrock’s privacy-centric architecture and transparent approach, we trust there are no data leaks, and can communicate that trust to our clients.”

Using Claude to simplify metadata generation and provide multilingual support

Wedia integrated Claude into its DAM platform to automatically analyze and describe the images clients upload. With a single click, users can generate metadata including captions, detected objects, scene descriptions, and other attributes. Olivier said, “An image passes through Claude’s Vision model with the click of one small, magnificent button and brings back a lot of information.”
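As a rough illustration of what might sit behind such a button, here is a minimal sketch that packages an image into a Claude Messages request body for Amazon Bedrock and parses the reply into metadata. It is not Wedia’s implementation: the prompt, the field names (caption, objects, scene), the token limit, and both helper functions are hypothetical.

```python
import base64
import json

# Hypothetical field names and prompt, not Wedia's actual schema.
FIELDS = ("caption", "objects", "scene")
PROMPT = (
    "Describe this image. Reply with JSON only, using the keys "
    "caption (string), objects (list of strings), and scene (string)."
)


def build_request(image_bytes: bytes, media_type: str = "image/jpeg") -> str:
    """Hypothetical helper: return a JSON request body with one image and the prompt."""
    image_block = {
        "type": "image",
        "source": {
            "type": "base64",
            "media_type": media_type,
            "data": base64.b64encode(image_bytes).decode("ascii"),
        },
    }
    body = {
        "anthropic_version": "bedrock-2023-05-31",
        "max_tokens": 512,  # assumed budget for a short description
        "messages": [
            {
                "role": "user",
                "content": [image_block, {"type": "text", "text": PROMPT}],
            }
        ],
    }
    return json.dumps(body)


def parse_metadata(response_body: str) -> dict:
    """Hypothetical helper: extract the expected fields from a response body."""
    reply = json.loads(response_body)
    # Join the text blocks, then decode the JSON the model was asked to write.
    text = "".join(b["text"] for b in reply["content"] if b["type"] == "text")
    metadata = json.loads(text)
    missing = [field for field in FIELDS if field not in metadata]
    if missing:
        raise ValueError(f"missing fields: {missing}")
    # Keep only the known fields so stored records stay consistent.
    return {field: metadata[field] for field in FIELDS}
```

The request body could then be passed to the Bedrock runtime’s invoke_model call along with a model ID. Asking for fixed keys and rejecting incomplete replies is one way to avoid the inconsistent metadata that manual tagging produced.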

Claude can describe images with the domain-specific detail Wedia’s clients need. For automotive clients, Claude doesn’t just identify a truck in an image - it specifies the model, color, features, and positioning. Olivier adds, “Our customers were telling us, ‘Great, you’re telling me there are trucks in my images. I produce trucks, I’m aware of that. What interests me are the details like models, colors, and positioning. Exactly what Claude can provide.’”
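One plausible way to get that level of detail is to name the attributes each industry cares about in the prompt. The sketch below assumes this approach, which the case study does not confirm. The four automotive attributes come from the example above; their descriptions, the lookup table, and the helper functions are hypothetical.

```python
# Hypothetical per-industry attribute table; the descriptions are assumptions.
DOMAIN_FIELDS = {
    "automotive": {
        "model": "vehicle model name",
        "color": "main body color",
        "features": "list of visible equipment or options",
        "positioning": "angle and placement of the vehicle in the frame",
    },
}


def domain_prompt(domain: str) -> str:
    """Hypothetical helper: build a prompt listing the attributes to extract."""
    lines = [f"- {name}: {hint}" for name, hint in DOMAIN_FIELDS[domain].items()]
    return (
        "Describe this image as JSON with the keys below. "
        "Use null for anything you cannot determine from the image.\n"
        + "\n".join(lines)
    )


def fields_to_review(domain: str, metadata: dict) -> list:
    """Hypothetical helper: list attributes that are absent or null."""
    return [name for name in DOMAIN_FIELDS[domain] if metadata.get(name) is None]
```

Allowing null gives the model an alternative to guessing, and any empty attributes can be routed to a person for review.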

Claude’s multilingual capabilities were also a key factor for Wedia. The system can automatically generate image descriptions in over 20 languages, better serving multinational enterprise clients.

“Claude allows all this information to be brought together in several languages,” noted Olivier. “The translation tools provided through Claude automatically translate the caption and metadata into multiple languages.”
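To make the translation step concrete, here is a minimal sketch that asks for every target language in one prompt and checks that each translation keeps the original keys. The single-prompt design, the use of language codes such as fr and de, and both helper functions are assumptions rather than details of Wedia’s system.

```python
import json


def translation_prompt(metadata: dict, languages: list) -> str:
    """Hypothetical helper: request all target languages in a single prompt."""
    # ensure_ascii=False keeps accented characters readable in the prompt.
    source = json.dumps(metadata, ensure_ascii=False)
    return (
        f"Translate the values of this JSON into: {', '.join(languages)}. "
        "Keep the keys unchanged. Reply with one JSON object keyed by "
        f"language code.\n{source}"
    )


def parse_translations(reply_text: str, metadata: dict, languages: list) -> dict:
    """Hypothetical helper: verify each language is present with the same keys."""
    translations = json.loads(reply_text)
    for language in languages:
        if language not in translations:
            raise ValueError(f"missing language: {language}")
        if set(translations[language]) != set(metadata):
            raise ValueError(f"keys differ for language: {language}")
    return {language: translations[language] for language in languages}
```

Keeping the keys identical across languages means a single search schema can serve every locale. With 20 or more languages, it may be safer to split the list across several requests so each reply stays short.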

[Image: Wedia product screenshot]

Efficiency gains and quality improvements with Claude

Integrating Claude has improved both the efficiency and the quality of Wedia’s DAM solution. Metadata generation time has dropped by 90%, while image descriptions have become significantly more accurate and detailed. Clients report a 70% improvement in their ability to quickly find relevant images.

Wedia can now easily process 20,000-30,000 new client images per month, removing a major bottleneck in its workflow. The system also enables rapid ingestion of legacy image libraries: what previously took 6 months of manual work can now be completed in 2 weeks.
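A back-of-the-envelope calculation puts these figures in perspective. It assumes 6 months is about 26 weeks and a month is about 30 days; the symbols r (time reduction), s (speedup), and d (average images per day) are introduced here only for illustration.

```latex
% Assumptions: 6 months is about 26 weeks, 1 month is about 30 days
r = 1 - \frac{2}{26} \approx 0.92
\qquad
s = \frac{26}{2} = 13
\qquad
d_{\min} = \frac{20{,}000}{30} \approx 667
\qquad
d_{\max} = \frac{30{,}000}{30} = 1{,}000
```

Under those assumptions, legacy ingestion is roughly 13 times faster (about 92% less elapsed time), which is in line with the separately reported 90% reduction in tagging time, and the monthly volume averages roughly 670 to 1,000 images per day.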

The future of AI-powered DAM

Looking ahead, Wedia sees Claude as a key enabler of its product roadmap, with a focus on empowering creative professionals. The company plans to expand Claude’s role to include generating social media content, powering AI-assisted creative collaboration tools, and supporting more intuitive, conversational search interfaces. These advancements aim to free creatives to focus on higher-value tasks and reach their full potential.

“Claude lets clients do in seconds what used to take hours. It puts AI power in creatives’ and marketers’ hands through an intuitive experience they can trust. We are just beginning to unlock this incredible toolbox for the future of DAM with Claude.”

– Olivier Grenet, CTO and co-founder of Wedia
