Case study | Claude Platform

Windsurf enables collaborative software development agents with Claude

Industry: Software
Company size: Small
Product: Claude Platform
Location: North America

100M tokens processed per minute

Nearly half of code written by AI in companies

Windsurf, a leading AI coding platform, uses Claude to power both their AI-native IDE (integrated development environment) and Cascade, an AI coding assistant that helps developers write better code faster.

With Claude, Windsurf:

  • Reached hundreds of thousands of users within two weeks of launch
  • Achieved high retention, with users returning daily
  • Processes over 100M tokens per minute
  • Powers reasoning and planning capabilities in their Cascade agent
  • Helped companies use AI to write nearly half of their newly committed code

Making development more powerful and accessible

With 800,000+ active users and 1,000+ enterprise customers, Windsurf aims to transform traditional development tools. Their product combines a modern IDE with Cascade, an AI agent that serves as an intelligent coding partner.

“The goal was to determine the frontier—what was possible,” said Anshul Ramachandran of Windsurf. “How can we let every developer dream bigger? How can developers go bigger, better, faster than they could before?”

Choosing Claude for powerful reasoning capabilities

Windsurf’s background in machine learning (ML) infrastructure and years of enterprise experience positioned them to evaluate and implement AI models effectively. Through extensive work with large enterprises, they developed systems for parsing and understanding complex codebases. These systems complement Claude’s strengths and make it more effective on real codebases.

“Understanding the codebase and improving that technology over time led to a 38% improvement in how often developers accept our AI suggestions,” said Jeff Wang of Windsurf. The impact is significant: “In companies that install Windsurf, nearly half of all new committed code is written by our AI.”
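
Wang does not specify how the 38% figure was measured. A minimal sketch of one plausible reading follows, assuming acceptance rate means accepted suggestions divided by suggestions shown, and assuming the improvement is relative rather than in percentage points. The function names and counts are hypothetical, chosen only to illustrate the arithmetic; they are not Windsurf data.

```python
def acceptance_rate(accepted: int, shown: int) -> float:
    """Assumed definition: the share of shown suggestions that were accepted."""
    if shown <= 0:
        raise ValueError("shown must be positive")
    return accepted / shown


def relative_improvement(before: float, after: float) -> float:
    """Change expressed as a fraction of the starting value."""
    return (after - before) / before


# Hypothetical counts for illustration only, not Windsurf data.
baseline = acceptance_rate(accepted=250, shown=1000)
improved = acceptance_rate(accepted=345, shown=1000)

print(f"Relative gain: {relative_improvement(baseline, improved):.0%}")  # Relative gain: 38%
print(f"Absolute gain: {(improved - baseline) * 100:.1f} points")  # Absolute gain: 9.5 points
```

The two readings differ considerably: with these made-up counts, a 38% relative gain corresponds to 9.5 percentage points.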

Windsurf chose Claude specifically for its ability to understand and reason about long sequences of development activity. Claude’s extensive context window allows Cascade to maintain awareness of everything that’s happened in a development session, using this history to make better decisions about what to do next.

“Claude powers some of the reasoning and planning parts of Cascade,” said Ramachandran. “When a developer is working, Claude looks at everything that’s happened in their session and figures out the best next steps, maintaining that full context throughout the conversation.”
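
The pattern Ramachandran describes can be sketched as a session log that is sent in full with each planning request. This is a minimal illustration, not Cascade’s implementation: the SessionEvent type, the build_planning_request helper, the prompt wording, and the model name are all assumptions. The request uses the model, max_tokens, system, and messages fields of Anthropic’s Messages API.

```python
from dataclasses import dataclass


@dataclass
class SessionEvent:
    """Hypothetical record of one thing that happened in the editor."""
    kind: str    # e.g. "edit", "terminal", "chat"
    detail: str


def build_planning_request(events: list[SessionEvent], goal: str, model: str) -> dict:
    """Hypothetical helper: pack the whole session history into one request."""
    # Number the events so their chronological order is explicit in the prompt.
    history = "\n".join(
        f"{i}. [{event.kind}] {event.detail}"
        for i, event in enumerate(events, start=1)
    )
    return {
        "model": model,
        "max_tokens": 1024,  # assumed output budget
        # Assumed prompt wording, not Windsurf's.
        "system": "You are a coding agent. Propose the next steps.",
        "messages": [
            {
                "role": "user",
                "content": f"Session so far:\n{history}\n\nGoal: {goal}",
            }
        ],
    }


# Illustrative session: an edit followed by a failing test run.
session = [
    SessionEvent("edit", "Renamed get_user to fetch_user in users.py"),
    SessionEvent("terminal", "pytest failed: NameError in test_users.py"),
]
request = build_planning_request(session, "Make the tests pass", model="MODEL_NAME")
print(request["messages"][0]["content"])
```

Because the rename and the test failure arrive together, the model has what it needs to connect the two. The longer the context window, the more of this history fits before anything has to be trimmed or summarized.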

How Windsurf uses Claude to transform development

Windsurf transforms the AI coding experience by solving two fundamental challenges: speed and codebase understanding. While many AI assistants force developers to wait for responses, Windsurf’s infrastructure expertise enables instant interactions. “Most AI systems make you wait around for results,” said Ramachandran. “We made ours fast enough to feel like a real-time collaboration with the developer.”

This speed combines with Windsurf’s deep expertise in parsing enterprise-scale codebases, refined through years of working with large companies. Unlike typical AI assistants that struggle with complex applications, Cascade can effectively understand and work with production code. “Success with AI in production environments starts with understanding complex codebases,” said Ramachandran. “Without that foundation, even the best AI models will fall short.”
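
Windsurf’s parsing systems are not described in detail, but the general idea can be illustrated with a simple stand-in: a symbol index that maps names to their definitions, so that only relevant code is handed to the model. This sketch assumes a Python-only codebase and plain name matching with the standard ast module; the helper names and sample files are hypothetical.

```python
import ast
from collections import defaultdict


def index_definitions(files: dict[str, str]) -> dict[str, list[tuple[str, str]]]:
    """Hypothetical indexer: map each function or class name to (path, source)."""
    index = defaultdict(list)
    for path, source in files.items():
        for node in ast.walk(ast.parse(source, filename=path)):
            if isinstance(node, (ast.FunctionDef, ast.AsyncFunctionDef, ast.ClassDef)):
                index[node.name].append((path, ast.get_source_segment(source, node)))
    return dict(index)


def context_for(snippet: str, index: dict) -> list[tuple[str, str]]:
    """Return the definitions whose names appear in the snippet being edited."""
    names = set()
    for node in ast.walk(ast.parse(snippet)):
        if isinstance(node, ast.Name):         # bare names such as apply_tax
            names.add(node.id)
        elif isinstance(node, ast.Attribute):  # attributes such as billing.apply_tax
            names.add(node.attr)
    # Assumption: matching by name alone, with no scope or import resolution.
    return [entry for name in sorted(names) for entry in index.get(name, [])]


# Hypothetical two-file codebase.
files = {
    "billing.py": "def apply_tax(amount):\n    return amount * 1.2\n",
    "users.py": "class User:\n    pass\n",
}
context = context_for("total = apply_tax(subtotal)", index_definitions(files))
print([path for path, _ in context])  # ['billing.py']
```

Only the definition the snippet depends on is retrieved, and the unrelated file is left out. An enterprise-scale system would likely need far more than this, such as multi-language parsing and import resolution.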

Driving explosive growth and user engagement

Integrating Claude has driven rapid early adoption of Windsurf. Within two days of launch, Windsurf reached 10,000 users, and the count climbed into the hundreds of thousands by the end of week two. More importantly, users aren’t just trying the platform once; they’re staying and using it extensively.

“At first, we were afraid people would try this out as a novelty or demo, but after looking at the data, we are seeing very high retention numbers and users keep returning daily.”

The platform offers value both to experienced developers working on production codebases and to coding newcomers. Some users are even dropping their existing IDEs to switch to Windsurf full-time, a transition the company hadn’t expected so soon. “We hoped to get there someday, but perhaps not on day two,” said Ramachandran.

Equally validating is how their non-technical users have embraced the platform. “I had our recruiters who’ve never programmed try it. They started building games right away. It just worked,” said Wang. “It gets all the right libraries, creates the files and folders, even writes the documentation. Anybody can be a developer with this.”

Building the future of software development

Windsurf envisions a future where AI amplifies rather than replaces developers, enabling them to tackle bigger challenges and create more value. While developers’ roles may shift toward working closely with AI, Windsurf believes this will expand software development rather than shrink it.

“Software development isn’t about replacing people—it’s about creating value. When you give organizations the ability to build more, they’ll take full advantage of it,” said Ramachandran. “AI won’t reduce the number of developers. It will create more, working in partnership with AI to build bigger things faster.”

Since launch, Windsurf has continued to enhance their platform and Cascade with more of Claude’s capabilities, such as accepting image inputs through Claude’s multimodal features. Their vision goes beyond coding efficiency: it’s about democratizing software development and unleashing human creativity. By putting powerful AI tools in the hands of developers worldwide, Windsurf is helping build a future where anyone can turn their ideas into reality through code.
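
As a rough illustration of the image inputs mentioned above, a message to Claude can pair a base64-encoded image with a text instruction using the Messages API’s content blocks. This is a minimal sketch rather than Windsurf’s integration; the build_image_message helper, the mockup scenario, and the placeholder bytes are assumptions.

```python
import base64


def build_image_message(image_bytes: bytes, media_type: str, instruction: str) -> dict:
    """Hypothetical helper: one user message containing an image and a prompt."""
    return {
        "role": "user",
        "content": [
            {
                "type": "image",
                "source": {
                    "type": "base64",
                    "media_type": media_type,  # e.g. "image/png"
                    # Binary data is base64-encoded so it can travel in JSON.
                    "data": base64.standard_b64encode(image_bytes).decode("ascii"),
                },
            },
            {"type": "text", "text": instruction},
        ],
    }


# Placeholder bytes stand in for a real screenshot or design mockup file.
placeholder = b"not a real image"
message = build_image_message(placeholder, "image/png", "Build a page matching this mockup.")
print([block["type"] for block in message["content"]])  # ['image', 'text']
```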
