Case study | Claude Code

Wiz migrates a 50,000-line codebase with Claude Code, achieving 2x performance gains

Industry: Software
Company size: Large
Product: Claude Code
Partner: AWS
Location: EMEA

50,000 lines of Python to Go in ~20 hours

A migration estimated at 2–3 months of specialized engineering effort

1.5x increase in merged PRs

Among the top 100 contributors, with 90%+ of engineers using Claude Code daily

Claude Code

Anthropic's agentic coding tool. Claude Code understands your codebase, edits files, runs commands, and helps you ship faster.

Wiz is a cloud security company with over 2,000 employees. Its platform helps security teams gain visibility into their cloud environments, manage security posture, and remediate issues across the full development lifecycle. Wiz’s Data Security Posture Management (DSPM) team scans customer files in every environment and reads their contents to identify security issues such as exposed credentials or sensitive data.

With Claude, Wiz achieved:

  • ~1 day of active development to migrate a 50,000-line Python library to Go — a project estimated at 2-3 human months manually
  • 2x+ faster PDF processing in production, with the new Go library fully replacing the sandboxed Python solution
  • Full codebase ownership, enabling bug fixes and customizations impossible in the original open-source library (including Hebrew language support)
  • A 20,000-line C++ library migrated to Go in 2 days, with Claude Code generating Go assembly code as part of the process
  • 20-30x estimated output multiplication as the team integrates Claude Code across engineering workflows

The challenge: Parsing PDF files at scale

Wiz’s entire codebase is written in Go, a programming language known for its memory safety and security properties. But for one critical task, parsing PDF files, no adequate Go library existed. The PDF specification is decades old and has hundreds of differing implementations across applications and devices, which makes comprehensive parsing extremely complex. As Liron Levin, a software engineer on the DSPM team, explained: “If you go to Reddit or any other blog, you will see tons of questions like ‘how do I solve this in Go?’ and they will tell you, you can’t.”

The only reliable solution was pypdf, a Python library with over 20 years of development and more than 50,000 lines of code. But running Python inside a Go environment meant wrapping it in a resource-intensive sandbox (essentially a mini virtual machine) that hurt performance and couldn’t run everywhere. As a result, some environments used the sandboxed Python approach while others relied on incomplete Go packages, and different tools produced different results for the same file.

“We had a large discrepancy,” Levin said. “It made the code more complicated, and I never felt safe just running it. I wanted to fix this for two years, but the manual effort to port 50,000 lines of a 20-year-old Python library to Go would have taken two to three months of a highly specialized engineer’s time. No product manager would ever prioritize that.” The project stayed on the backlog.

The solution: From experiment to production in 20 hours

The team’s initial use of Claude Code was simple: understanding unfamiliar code faster. The use cases soon expanded, and engineers now use it to review code, plan architecture, and get up to speed on codebases they’ve never touched.

When Levin evaluated tools for the migration project specifically, Claude Code’s contextual understanding was the differentiator. “Its problem-solving abilities are on another level compared to other tools,” he said.

Levin tried the migration on a Saturday. Within one hour of prompting, the basic functionality was working against hundreds of test PDFs. After roughly ten hours of iterative development, the new Go library handled all 500 of his pathological test cases. “I was amazed,” Levin said. “It reminds me of the best developer in the world.”
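
Iterating against a corpus of pathological files implies some way to run every case and list what still fails. Here is a minimal sketch of such a harness, assuming the expected text for each file was recorded from the original library in advance. It is not Wiz’s test suite: Case, ExtractFunc, RunCorpus, toyExtract, the file names, and the whitespace-insensitive comparison are all hypothetical.

```go
package main

import (
	"fmt"
	"strings"
)

// Case (hypothetical) pairs an input file with the text recorded from the
// reference library.
type Case struct {
	Name     string
	Input    []byte
	Expected string
}

// ExtractFunc (hypothetical) is the ported text extractor under test.
type ExtractFunc func(input []byte) (string, error)

// safeExtract turns a panic into an error so one malformed file cannot
// abort the whole run.
func safeExtract(extract ExtractFunc, input []byte) (text string, err error) {
	defer func() {
		if r := recover(); r != nil {
			err = fmt.Errorf("panic: %v", r)
		}
	}()
	return extract(input)
}

// normalize collapses whitespace. Assumption: spacing differences are benign.
func normalize(s string) string {
	return strings.Join(strings.Fields(s), " ")
}

// RunCorpus returns one message per failing case.
func RunCorpus(extract ExtractFunc, cases []Case) []string {
	var failures []string
	for _, c := range cases {
		got, err := safeExtract(extract, c.Input)
		switch {
		case err != nil:
			failures = append(failures, fmt.Sprintf("%s: %v", c.Name, err))
		case normalize(got) != normalize(c.Expected):
			failures = append(failures, c.Name+": output differs")
		}
	}
	return failures
}

// toyExtract is a stand-in, not a PDF parser: it drops the first line and
// panics when the input has no second line.
func toyExtract(input []byte) (string, error) {
	return strings.SplitN(string(input), "\n", 2)[1], nil
}

func main() {
	cases := []Case{
		{"ok.pdf", []byte("%PDF-1.7\nhello  world"), "hello world"},
		{"truncated.pdf", []byte("%PDF-1.7"), ""},
		{"differs.pdf", []byte("%PDF-1.7\nabc"), "xyz"},
	}
	for _, f := range RunCorpus(toyExtract, cases) {
		fmt.Println(f) // reports truncated.pdf and differs.pdf
	}
}
```

Recovering from panics matters with malformed input: each run yields a complete failure list to work through instead of stopping at the first crash.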

Claude Code migrated the 50,000-line Python library into an 18,413-line Go codebase in roughly 20 hours—10 hours of active development and 10 hours of testing. Liran Benodis, the DSPM team lead, put it simply: “This project would never have happened without Claude Code. The amount of effort and time that we would have needed to invest—we just wouldn’t do it.”

But migrating the code was only part of the challenge. When Levin deployed the new library to production behind a feature flag, 99% of results matched the original, but the remaining 1% required debugging against real customer data. Because this sensitive data had to remain on-premises, Levin developed what his team calls “polymorphic zero-knowledge debugging.” He would ask Claude Code to generate a diagnostic tool that extracted only structural, non-sensitive information about a problematic file, run that tool in a secure sandbox, and feed the redacted output back to Claude.
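
A minimal sketch of what one such diagnostic might look like, assuming the useful signals are the header version, object counts, the end-of-file marker, and stream filter names. The Report fields, Diagnose, and the sample file are hypothetical; the case study does not describe what Wiz’s generated tools extract. The allowlist holds the standard filter names from the PDF specification.

```go
package main

import (
	"bytes"
	"fmt"
	"regexp"
)

// Report (hypothetical) holds only a version, counts, a flag, and allowlisted names.
type Report struct {
	Version  string
	ObjOpen  int
	ObjClose int
	HasEOF   bool
	Filters  map[string]int
}

// String renders the report; fmt prints map keys in sorted order.
func (r Report) String() string {
	return fmt.Sprintf("version=%s obj=%d endobj=%d eof=%t filters=%v",
		r.Version, r.ObjOpen, r.ObjClose, r.HasEOF, r.Filters)
}

var (
	versionRe = regexp.MustCompile(`^%PDF-(\d\.\d)`)
	objRe     = regexp.MustCompile(`\d+\s+\d+\s+obj\b`)
	// Captures a single filter, or only the first entry of a filter array.
	filterRe = regexp.MustCompile(`/Filter\s*\[?\s*/([A-Za-z0-9]+)`)

	// Standard PDF filter names; anything else is counted as "other".
	allowedFilters = map[string]bool{
		"ASCIIHexDecode": true, "ASCII85Decode": true, "LZWDecode": true,
		"FlateDecode": true, "RunLengthDecode": true, "CCITTFaxDecode": true,
		"JBIG2Decode": true, "DCTDecode": true, "JPXDecode": true, "Crypt": true,
	}
)

// Diagnose scans raw bytes and never copies free-form content into the report.
func Diagnose(data []byte) Report {
	r := Report{Version: "unknown", Filters: map[string]int{}}
	if m := versionRe.FindSubmatch(data); m != nil {
		r.Version = string(m[1])
	}
	r.ObjOpen = len(objRe.FindAll(data, -1))
	r.ObjClose = bytes.Count(data, []byte("endobj"))
	r.HasEOF = bytes.Contains(data, []byte("%%EOF"))
	for _, m := range filterRe.FindAllSubmatch(data, -1) {
		name := string(m[1])
		if !allowedFilters[name] {
			name = "other"
		}
		r.Filters[name]++
	}
	return r
}

// sample is a made-up, truncated file with sensitive-looking content.
const sample = "%PDF-1.7\n" +
	"1 0 obj\n<< /Title (Payroll for Jane Doe) >>\nendobj\n" +
	"2 0 obj\n<< /Filter /FlateDecode /Length 0 >>\nstream\nendstream\nendobj\n" +
	"3 0 obj\n<< /Filter /AcmeSecret >>\n"

func main() {
	fmt.Println(Diagnose([]byte(sample)))
	// version=1.7 obj=3 endobj=2 eof=false filters=map[FlateDecode:1 other:1]
}
```

The report suggests a truncated file (one unclosed object, no end-of-file marker) without revealing the title or the nonstandard filter name. An allowlist fails closed: anything unexpected collapses to “other” rather than leaking. A raw byte scan like this one cannot see objects stored inside compressed object streams.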

Through five to ten iterations per file, Claude could identify and fix bugs without ever seeing customer data. The team resolved 20 to 30 distinct issues this way.
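
One way a feature flag could surface the files worth debugging is a shadow comparison: keep serving the original result, run the new library alongside it, and record only the identifiers of files that disagree. The case study does not say how Wiz compared results, so this is a sketch under that assumption; Extractor, Shadow, and the toy extractors are hypothetical.

```go
package main

import (
	"fmt"
	"sync"
)

// Extractor (hypothetical) is any text extraction backend.
type Extractor func(data []byte) (string, error)

// Shadow (hypothetical) compares a candidate backend against the legacy one.
type Shadow struct {
	Legacy, Candidate Extractor
	Enabled           bool // the feature flag; set before use

	mu         sync.Mutex
	total      int
	mismatched []string // file IDs only, never file contents
}

// Extract always returns the legacy result. When the flag is on and the
// legacy call succeeds, it also runs the candidate and records disagreements.
func (s *Shadow) Extract(fileID string, data []byte) (string, error) {
	want, err := s.Legacy(data)
	if !s.Enabled || err != nil {
		return want, err
	}
	got, candErr := s.Candidate(data)

	s.mu.Lock()
	defer s.mu.Unlock()
	s.total++
	if candErr != nil || got != want {
		s.mismatched = append(s.mismatched, fileID)
	}
	return want, nil
}

// Summary reports the match rate and the IDs that need investigation.
func (s *Shadow) Summary() string {
	s.mu.Lock()
	defer s.mu.Unlock()
	if s.total == 0 {
		return "no comparisons"
	}
	matched := s.total - len(s.mismatched)
	rate := 100 * float64(matched) / float64(s.total)
	return fmt.Sprintf("%.1f%% matched, investigate %v", rate, s.mismatched)
}

// Toy backends: the candidate has a deliberate bug on one input.
func toyLegacy(data []byte) (string, error) { return string(data), nil }

func toyCandidate(data []byte) (string, error) {
	if string(data) == "body-42" {
		return "", nil
	}
	return string(data), nil
}

func main() {
	s := &Shadow{Legacy: toyLegacy, Candidate: toyCandidate, Enabled: true}
	for i := 0; i < 100; i++ {
		id, body := fmt.Sprintf("file-%d", i), fmt.Sprintf("body-%d", i)
		if _, err := s.Extract(id, []byte(body)); err != nil {
			panic(err)
		}
	}
	fmt.Println(s.Summary()) // 99.0% matched, investigate [file-42]
}
```

Because callers still receive the legacy result, a wrong answer from the new library shows up as a mismatch to investigate rather than as a wrong scan result.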

The results: Impact across the engineering organization

The new library was deployed to production within days. It now processes PDFs at least 2x faster than the original Python implementation and eliminates the resource-intensive sandboxing that had constrained the team.

The partnership with Anthropic spans several layers: the team uses Claude Code for engineering work, and Wiz’s broader AI offering (including its ASKI agentic platform and Mikaii assistant) is built on Claude models via Amazon Bedrock.

The migration gave the team full ownership of its PDF parsing for the first time. It consolidated fragmented implementations into a single codebase that runs consistently across all environments: CLI tools, cloud buckets, and virtual machines. For customers, this means faster, consistent scanning results regardless of where their files live, which is core to the DSPM promise. Issues the team previously could not fix in the open-source library, such as inadequate Hebrew language support, can now be patched directly.
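
One common way to run a single parser in many environments is to have it depend on Go’s io.ReaderAt interface instead of a file path. That suits PDF, where a reader typically starts at the end of the file to find the startxref offset of the cross-reference data. This is a sketch of the pattern, not Wiz’s design; StartXref, rangeFetcher, the 1024-byte tail window, and the sample file are assumptions.

```go
package main

import (
	"bytes"
	"errors"
	"fmt"
	"io"
	"strconv"
)

// tailSize is an assumed search window at the end of the file.
const tailSize = 1024

// StartXref (hypothetical) returns the offset that follows the last
// "startxref" keyword in the tail of the file.
func StartXref(r io.ReaderAt, size int64) (int64, error) {
	n := int64(tailSize)
	if size < n {
		n = size
	}
	tail := make([]byte, n)
	// ReadAt may return io.EOF with a full read, so check the count instead.
	if got, err := r.ReadAt(tail, size-n); int64(got) < n {
		return 0, fmt.Errorf("read tail: %w", err)
	}
	keyword := []byte("startxref")
	i := bytes.LastIndex(tail, keyword)
	if i < 0 {
		return 0, errors.New("startxref not found")
	}
	fields := bytes.Fields(tail[i+len(keyword):])
	if len(fields) == 0 {
		return 0, errors.New("missing offset after startxref")
	}
	return strconv.ParseInt(string(fields[0]), 10, 64)
}

// rangeFetcher (hypothetical) stands in for a ranged read from a cloud bucket.
type rangeFetcher func(off int64, n int) ([]byte, error)

// ReadAt adapts the fetcher to io.ReaderAt, reporting io.EOF on a short read.
func (f rangeFetcher) ReadAt(p []byte, off int64) (int, error) {
	b, err := f(off, len(p))
	n := copy(p, b)
	if err == nil && n < len(p) {
		err = io.EOF
	}
	return n, err
}

// sample is a made-up file; its offset value is illustrative only.
const sample = "%PDF-1.7\n% body omitted\nstartxref\n1234\n%%EOF\n"

func main() {
	size := int64(len(sample))
	bucket := rangeFetcher(func(off int64, n int) ([]byte, error) {
		return []byte(sample[off : off+int64(n)]), nil
	})
	for _, src := range []io.ReaderAt{bytes.NewReader([]byte(sample)), bucket} {
		off, err := StartXref(src, size)
		fmt.Println(off, err) // 1234 <nil> for both sources
	}
}
```

An *os.File also satisfies io.ReaderAt, so a local file, an in-memory buffer, and a remote object can all pass through the same parsing code and get the same answer.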

Levin then completed a second migration: converting fastText, a 20,000-line C++ data classification library, to Go in just two days—including Claude Code writing Go assembly code. The resulting 5,434 lines of verified Go code passed 100% of model validation tests. Across Wiz more broadly, the top 100 contributors have seen a 1.5x increase in merged PRs since adopting AI coding tools, with more than 90% of engineers now using Claude Code as part of their daily workflow.
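
Validating a ported classifier such as fastText differs from comparing extracted text, because floating-point results can shift slightly when operations are reordered, as hand-tuned assembly often does. A minimal sketch of one possible check, assuming ranked predictions were recorded from the C++ original: labels must match exactly and probabilities must agree within a tolerance. Prediction, Compare, the labels, and the 1e-4 tolerance are hypothetical and are not part of fastText or Wiz’s tests.

```go
package main

import (
	"fmt"
	"math"
)

// Prediction (hypothetical) is one ranked label with its probability.
type Prediction struct {
	Label string
	Prob  float64
}

// Compare returns nil when got has the same labels in the same order as ref
// and every probability is within tol of the reference.
func Compare(ref, got []Prediction, tol float64) error {
	if len(ref) != len(got) {
		return fmt.Errorf("got %d predictions, want %d", len(got), len(ref))
	}
	for i := range ref {
		if ref[i].Label != got[i].Label {
			return fmt.Errorf("rank %d: label %q, want %q", i, got[i].Label, ref[i].Label)
		}
		// Written as !(d <= tol) so that a NaN difference also fails.
		if d := math.Abs(ref[i].Prob - got[i].Prob); !(d <= tol) {
			return fmt.Errorf("rank %d: probability off by %g", i, d)
		}
	}
	return nil
}

func main() {
	// Made-up values; 1e-4 is an assumed tolerance.
	ref := []Prediction{{"credential", 0.9731}, {"other", 0.0269}}
	got := []Prediction{{"credential", 0.97311}, {"other", 0.02689}}
	fmt.Println(Compare(ref, got, 1e-4)) // <nil>
}
```

Requiring identical label order keeps the check strict where it affects classification outcomes, while the tolerance absorbs harmless rounding differences.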

“It enables us to do stuff that we wouldn’t even consider,” said Benodis. “Nowadays, when we’re planning our workload, we just multiply it. We can do 20 to 30 times the things we did before.”

Wiz’s engineers now consult Claude Code before reaching out to colleagues, use it to plan and execute new features, and review code with it as a standard part of their workflow. Some developers have moved away from traditional IDEs entirely, working primarily through Claude Code. The team has also built custom MCP connectors for their monitoring systems, enabling Claude Code to help detect and debug issues in production and test environments.

Benodis sees the current mission as embedding Claude Code into every part of the development process. The team is also building an agent powered by Claude that monitors code in production, detects bugs and anomalies, and surfaces issues before they escalate. Individual developers now run multiple Claude Code instances simultaneously, each working on separate features in parallel. “It can’t get any better than this,” said Levin. “It makes things that were impossible, possible.”

“This project would never have happened without Claude Code. The amount of effort and time that we would have needed to invest—we just wouldn’t do it.”
Liran Benodis, Team Lead, Data Security Posture Management, Wiz