Case study | Claude Platform

Wondr Health scales trusted health coaching with Claude

Industry: Software
Company size: Startup
Partners: AWS, Blank Metal
Location: North America

700+ questions tested by Wondr's team before any real participant met their AI coach
Onboarding time reduced from 30-60 minutes to a 10-minute guided conversation

Wondr Health is a digital health company whose behavior-based weight management program is offered to employees through their employer-sponsored benefits plans. The program combines a structured curriculum, human coaches, and accountability tools to help participants make lasting change. To bring that experience to more people, Wondr partnered with AI-native engineering firm Blank Metal on a three-sprint engagement to build Wonda, an AI-powered coaching layer that extends Wondr's human coaches rather than replacing them. Wonda is powered by Claude through Amazon Bedrock. Its first phase, now built, tested, and heading into a beta rollout, reshapes onboarding, one of the most critical moments in the program.

With Claude, Wondr Health built:

  • An AI coaching layer that reduces onboarding from 30-60 minutes to a 10-minute guided conversation, without shortening the relationship it leads into
  • A testing console that let clinical and coaching teams put 700+ questions through Wonda across six user personas, without engineering support
  • A parallel safety subagent that monitors every conversation turn and escalates to human coaches through Zendesk
  • Onboarding conversations grounded in Wondr's actual curriculum through a retrieval-augmented generation (RAG) pipeline
  • A coach that keeps improving through automated evaluators, scored human evaluation rounds, and full conversation tracing

The challenge

Earning trust in a 10-minute window

Weight loss journeys are complex and different for every participant, and Wondr's results rest on the coaching relationships that guide them. The company wanted to scale its programs to serve more people while making those relationships stronger, and onboarding was the place to start. Participants arrive at program launch with questions about what they signed up for and how the program will help them, and the trust-building that historically took a human coach 30 to 60 minutes now has to happen in a 10-minute digital window. Getting that window right matters for everyone: participants who don't find their footing early can drop off before the program has a chance to work, which is a loss for their health, for the employer paying for the benefit, and for Wondr's retention.

Coaches were stretched thin, fielding a high volume of repetitive questions while analyzing data across systems to understand a single participant's situation. And Wondr's existing Zendesk bot had surfaced something unexpected: participants were anonymously asking questions they wouldn't ask a human, which pointed to a need that a trusted AI coach could meet.

To build the answer, Wondr Health brought in Blank Metal, an AI-native engineering firm that helps enterprises take AI from pilot to production and runs its own operations on Claude before deploying anything for a client. "Wondr is a great service built on strong coaching relationships," said Elli Rader, the firm's Chief Revenue Officer. "They wanted to test how AI could help them scale their programs to serve more people without compromising the coaching quality that makes them who they are."

The solution

A model to trust with sensitive conversations

Blank Metal came in planning to build on Claude. Wondr needed "an AI coach that could stay clinically accurate and know when to hand off to a human," said Blank Metal's Healthcare practice lead, Jason Dehler. "That's not a task you can afford to get wrong."

Wondr's team selected Claude for its empathy. "We came in with a plan to use Claude from the start," the team said. "For a healthcare use case, we needed a model that could handle sensitive, emotionally loaded conversations with accuracy, empathy, and no hallucinations."

The infrastructure choice followed the team's guiding principle: pick proven tools for production reliability, not novelty. Running Claude on Amazon Bedrock fit that principle. "In healthcare, you're not running experiments on users," Dehler said. "You need a model you can trust to stay in bounds, respond with clinical accuracy, and escalate appropriately if something goes wrong."

The plan also called for a parallel safety agent monitoring every conversation turn, a design that depends on the primary model staying on task and the safety model receiving a clear signal. Claude's instruction-following provided both. Voice mattered just as much: Wonda needed to be warm, clinically grounded, and true to Wondr's coaching style, especially for someone asking sensitive questions about their weight.
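
To make the parallel design concrete, here is a minimal sketch of one conversation turn in which the coach and the safety agent run at the same time. It is not Wonda's code. All names (`coach_reply`, `safety_check`, `open_ticket`, `handle_turn`, `RISK_PHRASES`) are hypothetical, and a phrase match stands in for the safety model.

```python
import asyncio
from dataclasses import dataclass

# Hypothetical values for illustration only, not clinical guidance.
RISK_PHRASES = ("chest pain", "fainted")


@dataclass
class SafetyVerdict:
    escalate: bool
    reason: str = ""


async def coach_reply(history: list[str], message: str) -> str:
    """Stand-in for the primary coaching model call."""
    await asyncio.sleep(0)  # placeholder for network latency
    return f"Thanks for sharing. Let's talk about: {message}"


async def safety_check(history: list[str], message: str) -> SafetyVerdict:
    """Stand-in for the safety model: scans the history plus the new input."""
    await asyncio.sleep(0)  # placeholder for network latency
    text = " ".join(history + [message]).lower()
    for phrase in RISK_PHRASES:
        if phrase in text:
            return SafetyVerdict(escalate=True, reason=phrase)
    return SafetyVerdict(escalate=False)


def open_ticket(verdict: SafetyVerdict) -> None:
    """Stand-in for creating the Zendesk ticket for human coach follow-up."""
    print(f"Ticket opened: {verdict.reason}")


async def handle_turn(history: list[str], message: str) -> tuple[str, SafetyVerdict]:
    """Run both agents concurrently and wait for both before replying."""
    draft, verdict = await asyncio.gather(
        coach_reply(history, message),
        safety_check(history, message),
    )
    if verdict.escalate:
        open_ticket(verdict)
    return draft, verdict


if __name__ == "__main__":
    print(asyncio.run(handle_turn([], "How do I set a goal?")))
```

Because the two calls overlap, a turn takes roughly as long as the slower call rather than the sum of both.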

Production architecture with safety at the center

Wonda was designed to extend Wondr's human coaching, at scale, into a participant's first 10 minutes with the program. Wonda collects the participant's "My Why," guides goal setting, answers questions grounded in the curriculum, and starts building the trust that leads them to their human coach. "It's not a generic chatbot, but a purpose-built coaching presence," the Blank Metal team said.
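
One way to picture this flow is as a small state machine that moves from "My Why" to goals to questions to the human handoff. The sketch below assumes a strict order, one goal per participant, and a literal "done" message to end the question stage; a real agent would likely infer these transitions. `Stage`, `Onboarding`, `DONE_SIGNAL`, and `coach_brief` are hypothetical names.

```python
from dataclasses import dataclass, field
from enum import Enum

DONE_SIGNAL = "done"  # assumption: an explicit cue ends the question stage


class Stage(Enum):
    MY_WHY = "my_why"
    GOALS = "goals"
    QUESTIONS = "questions"
    HANDOFF = "handoff"


@dataclass
class Onboarding:
    """Hypothetical onboarding state for one participant."""
    stage: Stage = Stage.MY_WHY
    my_why: str = ""
    goals: list[str] = field(default_factory=list)
    questions: list[str] = field(default_factory=list)

    def record(self, message: str) -> Stage:
        """Store the message for the current stage and advance if it is complete."""
        text = message.strip()
        if not text:
            return self.stage  # empty input never advances the flow
        if self.stage is Stage.MY_WHY:
            self.my_why = text
            self.stage = Stage.GOALS
        elif self.stage is Stage.GOALS:
            self.goals.append(text)
            self.stage = Stage.QUESTIONS
        elif self.stage is Stage.QUESTIONS:
            if text.lower() == DONE_SIGNAL:
                self.stage = Stage.HANDOFF
            else:
                self.questions.append(text)
        return self.stage

    def coach_brief(self) -> dict:
        """Collect what a human coach could read before the first session."""
        return {
            "my_why": self.my_why,
            "goals": list(self.goals),
            "questions": list(self.questions),
        }


if __name__ == "__main__":
    session = Onboarding()
    for msg in ["Keep up with my kids", "Walk daily", "How long are lessons?", "done"]:
        session.record(msg)
    print(session.stage, session.coach_brief())
```

Keeping the answers as structured fields, rather than only as a transcript, would let a coach pick up the relationship without asking the same questions again.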

The architecture was designed for production from day one rather than as a prototype. The team established Wonda's behavior on synthetic data outside Wondr's systems, which kept real participant health information out of the build while surfacing the modernization work Wondr's environment would need for production. Claude sits at the center of an agentic architecture that handles participant conversations: personalized onboarding, goal setting, and answers grounded in Wondr's curriculum through a RAG pipeline.
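
The grounding step of a RAG pipeline can be sketched as: retrieve the most relevant curriculum passages, then build a prompt that confines the answer to them. The case study does not describe Wonda's retriever, so this minimal sketch swaps in bag-of-words cosine similarity where a production system might use embeddings. The passages are invented placeholders rather than Wondr content, and `retrieve`, `build_prompt`, `k`, and `min_score` are hypothetical.

```python
import math
import re
from collections import Counter
from typing import Optional

# Placeholder passages, invented for illustration (not Wondr's curriculum).
CURRICULUM = {
    "lesson-a": "Weekly lessons are short and can be completed at your own pace.",
    "lesson-b": "Your human coach reviews your goals and checks in on progress.",
    "lesson-c": "Logging meals helps you notice hunger patterns over time.",
}
STOPWORDS = {"a", "and", "are", "at", "be", "can", "in", "is", "my", "of",
             "on", "over", "the", "what", "who", "you", "your"}


def vectorize(text: str) -> Counter:
    """Count lowercase words, ignoring stopwords."""
    words = re.findall(r"[a-z]+", text.lower())
    return Counter(w for w in words if w not in STOPWORDS)


def cosine(a: Counter, b: Counter) -> float:
    """Cosine similarity between two word-count vectors."""
    dot = sum(count * b[word] for word, count in a.items())
    norm = math.sqrt(sum(v * v for v in a.values())) * math.sqrt(
        sum(v * v for v in b.values())
    )
    return dot / norm if norm else 0.0


def retrieve(question: str, k: int = 2, min_score: float = 0.1) -> list[str]:
    """Return up to k passage IDs scoring at least min_score (assumed cutoff)."""
    query = vectorize(question)
    scored = [(cosine(query, vectorize(text)), pid) for pid, text in CURRICULUM.items()]
    scored.sort(reverse=True)
    return [pid for score, pid in scored[:k] if score >= min_score]


def build_prompt(question: str) -> Optional[str]:
    """Build a grounded prompt, or return None when nothing relevant is found."""
    ids = retrieve(question)
    if not ids:
        return None
    context = "\n".join(f"[{pid}] {CURRICULUM[pid]}" for pid in ids)
    return (
        "Answer using only the passages below and cite their IDs.\n"
        f"{context}\nQuestion: {question}"
    )


if __name__ == "__main__":
    print(build_prompt("Who reviews my goals?"))
```

Returning `None` when retrieval comes up empty gives the caller a place to defer to a human coach instead of letting the model answer without a source.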

Claude Opus 4.5 powers the coaching agent's reasoning, Claude Sonnet detects escalation scenarios in the safety subagent, and Claude Haiku runs the automated evaluations as an LLM judge, all through Amazon Bedrock. At every conversation turn, the safety subagent checks the input and conversation history for clinical risk, off-topic behavior, and escalation triggers. When it flags a turn, it automatically creates a Zendesk ticket with the risk level and a full conversation summary, with human coach follow-up gated by severity.
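
As a rough illustration of severity-gated escalation, the sketch below turns a safety finding into a ticket payload and tags it for coach follow-up only at or above a threshold. The risk levels, the threshold, the tags, the priority mapping, and the names `Risk`, `Finding`, and `build_ticket` are all assumptions. The payload follows the general shape of a Zendesk ticket request and should be checked against Zendesk's API reference; nothing is sent over the network.

```python
from dataclasses import dataclass
from enum import IntEnum
from typing import Optional


class Risk(IntEnum):
    """Hypothetical severity scale; higher values are more severe."""
    NONE = 0
    LOW = 1
    MEDIUM = 2
    HIGH = 3


# Assumptions: the follow-up threshold and the risk-to-priority mapping.
FOLLOW_UP_AT = Risk.MEDIUM
PRIORITY = {Risk.LOW: "low", Risk.MEDIUM: "high", Risk.HIGH: "urgent"}


@dataclass
class Finding:
    risk: Risk
    category: str  # e.g. "clinical_risk", "off_topic", "escalation_trigger"
    summary: str   # full conversation summary from the safety subagent


def build_ticket(finding: Finding) -> Optional[dict]:
    """Return a ticket payload for a flagged turn, or None if nothing was flagged."""
    if finding.risk is Risk.NONE:
        return None
    level = finding.risk.name.lower()
    tags = [f"risk_{level}", finding.category]
    if finding.risk >= FOLLOW_UP_AT:
        tags.append("coach_follow_up")  # hypothetical routing tag
    return {
        "ticket": {
            "subject": f"Safety flag ({level}): {finding.category}",
            "comment": {"body": finding.summary},
            "priority": PRIORITY[finding.risk],
            "tags": tags,
        }
    }


if __name__ == "__main__":
    print(build_ticket(Finding(Risk.HIGH, "clinical_risk", "Synthetic summary.")))
```

Under these assumptions every flagged turn leaves a record, while only the more severe ones claim a coach's time.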

An API gateway screens every request, handling authentication, rate limiting, and participant data filtering before anything reaches the model. LangGraph handles orchestration and LangSmith captures full conversation traces, so every interaction is logged and inspectable. Custom automated evaluators check verbosity and score content accuracy. A Next.js testing console on Vercel let Wondr's clinical and coaching teams test Wonda's responses directly, without engineering support, across six user personas, each built with realistic simulated metadata.
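
The gateway's three checks can be sketched in order: authenticate, rate-limit, then filter. This is a simplified in-memory illustration, not Wonda's gateway. The token table, the sliding-window limiter, the limits, and the two regex filters are assumptions, and `Gateway`, `screen`, and `Rejected` are hypothetical names. Two regexes are far from sufficient for filtering real health data.

```python
import re
import time
from collections import defaultdict, deque

# Assumed filters: email addresses and US-style phone numbers only.
FILTERS = [
    (re.compile(r"[\w.+-]+@[\w-]+(?:\.[\w-]+)+"), "[EMAIL]"),
    (re.compile(r"\b\d{3}[-.\s]\d{3}[-.\s]\d{4}\b"), "[PHONE]"),
]


class Rejected(Exception):
    """Raised when a request must not reach the model."""


class Gateway:
    """Hypothetical request screen placed in front of the model."""

    def __init__(self, tokens, limit=5, window_s=60.0, clock=time.monotonic):
        self.tokens = tokens            # maps token -> participant ID
        self.limit = limit              # max requests per window (assumed)
        self.window_s = window_s
        self.clock = clock              # injectable for testing
        self.requests = defaultdict(deque)

    def screen(self, token: str, message: str) -> str:
        """Return the filtered message, or raise Rejected."""
        # 1. Authentication
        participant = self.tokens.get(token)
        if participant is None:
            raise Rejected("unauthenticated")

        # 2. Rate limiting: drop timestamps that have left the sliding window
        now = self.clock()
        recent = self.requests[participant]
        while recent and now - recent[0] >= self.window_s:
            recent.popleft()
        if len(recent) >= self.limit:
            raise Rejected("rate limited")
        recent.append(now)

        # 3. Participant data filtering
        for pattern, label in FILTERS:
            message = pattern.sub(label, message)
        return message


if __name__ == "__main__":
    gateway = Gateway({"demo-token": "persona-1"})
    print(gateway.screen("demo-token", "Email a.b@example.com or call 555-010-0199"))
```

Filtering at the gateway means downstream components, including the model and any tracing, see only the redacted text.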

Wondr accelerated the build by showing up prepared. The company came in with user personas, program content, escalation guidelines, and a personality document, which compressed weeks of discovery into days.

That preparation carried into evaluation. The hardest problem in the engagement was trust, on two fronts at once: end users would have to trust Wonda in sensitive conversations, and Wondr's clinical team had to trust Wonda enough to put it in front of those users. The persona and safety design addressed the first; the evaluation earned the second. Wondr employees adopted personas and put 700+ questions through the system, covering onboarding workflows, human escalations, and specific questions about Wondr content. Automated evaluators and two rounds of scored human evaluation ran alongside that testing. The testing console is what earned the clinical team's trust: "Getting them into the tool early, as a partner in evaluation, not a gate at the end, was what built that confidence," the team said.
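
A persona-based evaluation like this raises two bookkeeping questions: which persona and question-category pairs were never tested, and how did scores move between rounds? The sketch below is one way to answer them, assuming a numeric score per response. `Rating`, `compare_rounds`, `untested`, and the score scale are hypothetical, and the sample rows are toy values, not results from the engagement.

```python
from collections import defaultdict
from dataclasses import dataclass
from itertools import product
from statistics import fmean


@dataclass(frozen=True)
class Rating:
    """One human score for one response (hypothetical schema)."""
    round_no: int
    persona: str
    category: str  # e.g. "onboarding", "escalation", "content"
    score: int     # assumed scale: 1 (poor) to 5 (excellent)


def mean_scores(ratings, round_no):
    """Average score per (persona, category) pair within one round."""
    cells = defaultdict(list)
    for r in ratings:
        if r.round_no == round_no:
            cells[(r.persona, r.category)].append(r.score)
    return {cell: fmean(scores) for cell, scores in cells.items()}


def compare_rounds(ratings, before=1, after=2):
    """Change in mean score for pairs that were rated in both rounds."""
    first, second = mean_scores(ratings, before), mean_scores(ratings, after)
    return {cell: second[cell] - first[cell] for cell in first if cell in second}


def untested(ratings, personas, categories):
    """Pairs with no rating in any round."""
    seen = {(r.persona, r.category) for r in ratings}
    return [cell for cell in product(personas, categories) if cell not in seen]


# Toy values for illustration only.
SAMPLE = [
    Rating(1, "persona-1", "onboarding", 3),
    Rating(1, "persona-1", "onboarding", 4),
    Rating(2, "persona-1", "onboarding", 5),
    Rating(1, "persona-2", "escalation", 4),
    Rating(2, "persona-2", "escalation", 3),
]

if __name__ == "__main__":
    print(compare_rounds(SAMPLE))
    print(untested(SAMPLE, ["persona-1", "persona-2"], ["onboarding", "escalation"]))
```

Breaking scores out by pair matters because an overall average can rise while one persona's escalation handling gets worse.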

"You need a model you can trust to stay in bounds, respond with clinical accuracy, and escalate appropriately if something goes wrong."
Jason Dehler, Healthcare practice lead, Blank Metal

The outcome

Measured quality and trust earned on both fronts

Wonda delivers onboarding in a 10-minute conversation, compressing what historically took a coach 30 to 60 minutes and getting participants to human coaching more efficiently. Wonda's scored response quality improved between the two human evaluation rounds, and its tone, empathy, and personalization were well received by the coaching and clinical teams, the two groups who most needed to trust it.
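
As a back-of-the-envelope check using only those durations, the relative reduction in onboarding time can be worked out at both ends of the range. The symbols $R$, $t_{\text{coach}}$, and $t_{\text{Wonda}}$ are introduced here for illustration, and the calculation assumes the two formats are directly comparable.

$$
R = \frac{t_{\text{coach}} - t_{\text{Wonda}}}{t_{\text{coach}}}, \qquad
R_{30} = \frac{30 - 10}{30} \approx 67\%, \qquad
R_{60} = \frac{60 - 10}{60} \approx 83\%
$$

On those figures, onboarding is roughly two-thirds to five-sixths shorter.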

The deeper result echoes what the Zendesk data first revealed: evaluators told Wonda things they wouldn't tell a human coach. An AI coach that earns enough trust to surface those questions, and answers them accurately and safely, points to support participants weren't getting before, and to a new input into Wondr's care model.

The design also keeps coaches at the center: every repetitive onboarding question Wonda answers is meant to free a coach for the conversations that require a human. The coaches' expertise, empathy, and clinical judgment remain the core of the program. "The hybrid model was the design principle from day one: AI handles scale, humans handle depth," the team said.

Phase 1 was scoped to prove the experience works before putting it in front of real participants. Phase 2 takes that next step: a beta rollout measuring retention and activation. The published research behind Wonda's design suggests what's possible: in comparable programs, AI onboarding has shown completion rates 13.6 percentage points higher than traditional onboarding, and roughly 2x retention with empathetic persona design. Those are the outcomes Wonda is being built toward.
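
Those two research figures are different kinds of measure: one is an absolute difference and the other is a ratio. A short worked sketch shows the distinction. The symbols $c$ (completion rate) and $r$ (retention rate) are introduced for illustration, and the 50% baseline is a hypothetical value, not a reported one.

$$
c_{\text{AI}} = c_{\text{trad}} + 0.136, \qquad
\frac{c_{\text{AI}} - c_{\text{trad}}}{c_{\text{trad}}} = \frac{0.136}{c_{\text{trad}}}, \qquad
r_{\text{persona}} \approx 2\, r_{\text{base}}
$$

$$
c_{\text{trad}} = 0.50 \;\Rightarrow\; c_{\text{AI}} = 0.636, \qquad \frac{0.136}{0.50} = 27.2\%
$$

The relative size of the completion gain depends on the baseline, and a full doubling of retention is only possible when baseline retention is 50% or lower, so both figures are best read against the baselines of the programs they came from.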