Case study | Claude Code

Wordsmith uses Claude to transform legal operations from 4-day bottlenecks to 4-minute workflows

Industry: Legal
Company size: Small
Product: Claude Code
Location: Europe

4 minutes instead of 4 days

Complex 400-page contract reviews with 300-point compliance checks completed in minutes rather than days

20-30% faster feature development

Engineering velocity improvement using Claude Code across the development team

Wordsmith builds AI-powered legal technology for in-house legal teams, helping them serve their organizations more effectively through contract review, agreement drafting, and system integration. Founded by CEO Ross McNairn, a former lawyer turned CTO, the company serves thousands of legal teams, from Fortune 500 companies to leading technology firms.

Wordsmith chose Claude after a comprehensive evaluation across 40 use case categories. Claude scored approximately 30% better than alternatives in Wordsmith’s legal evaluation suite, a large jump for a team used to seeing single-digit improvements. Beyond technical performance, Claude’s trustworthy brand proved critical for risk-conscious legal departments, making it “a much easier sell,” according to McNairn.

With Claude, Wordsmith:

  • Transforms days into minutes: Processes 400-page contract bundles with 300-point compliance checks in 4-5 minutes
  • Produces professional legal documents: Creates properly structured agreements that follow the blueprint of good legal writing
  • Maintains jurisdiction compliance: Ensures data remains ephemeral and jurisdiction-locked for EU and US requirements
  • Accelerates development: Powers engineering workflows with 20-30% velocity improvements through Claude Code
  • Enables instant legal guidance: Provides immediate, accurate responses when legal teams aren’t available

The impossible balancing act

In-house legal teams faced a fundamental problem: business teams needed instant legal guidance, contract reviews, and document drafting, but legal departments remained understaffed and overwhelmed. A single contract review bundle could contain 400 pages across multiple agreements, taking paralegals three to four days to analyze against compliance playbooks. Meanwhile, business decisions waited.

The technical challenge proved equally daunting. Legal documents require precise formatting, specific language, and contextual understanding that general AI models couldn’t deliver. “Not all AI is created equally when you’re a lawyer and you care about the output,” explained Ross McNairn, CEO of Wordsmith. Existing solutions produced “homogenized” documents that looked AI-generated rather than professionally crafted.

Data privacy concerns, especially in the European Union, created additional barriers. Legal teams needed absolute clarity on data handling and jurisdiction controls, as well as the ability to provide detailed security documentation to their own clients. Without these guarantees, adoption remained impossible regardless of technical capabilities.

Wordsmith made Claude the core of its drafting engine after its model-agnostic evaluation framework “lit up green” across the board. Integrating through AWS Bedrock provided the infrastructure control the company needed: ephemeral data handling, jurisdiction locking, and scalability across regions.
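Two of these ideas can be sketched in a few lines: refuse any request whose target region falls outside the customer’s jurisdiction, and keep working files only for the life of the request. This is a minimal sketch, not Wordsmith’s code. The region allowlist, the function names, and the call_model stand-in for a Bedrock request are all assumptions for illustration.

```python
import tempfile
from pathlib import Path
from typing import Callable

# Hypothetical allowlist; which regions a given model runs in is an assumption.
ALLOWED_REGIONS = {
    "EU": {"eu-central-1", "eu-west-1"},
    "US": {"us-east-1", "us-west-2"},
}


class JurisdictionError(Exception):
    """Raised when a request would leave the customer's jurisdiction."""


def review_in_jurisdiction(
    text: str,
    jurisdiction: str,
    region: str,
    call_model: Callable[[str, Path], str],  # hypothetical stand-in for the model call
) -> str:
    # Fail closed: an unknown jurisdiction has no permitted regions.
    if region not in ALLOWED_REGIONS.get(jurisdiction, set()):
        raise JurisdictionError(f"{region} is not permitted for {jurisdiction}")

    # The directory and its contents are deleted when the block exits,
    # including when call_model raises.
    with tempfile.TemporaryDirectory() as workdir:
        path = Path(workdir) / "contract.txt"
        path.write_text(text, encoding="utf-8")
        return call_model(region, path)
```

Checking the region before anything is written means a misrouted request never stores or transmits the contract. This covers only the application side; retention on the model provider’s side would need its own configuration and contractual terms.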

The implementation transformed Wordsmith’s most complex workflows. The platform now processes email bundles containing hundreds of pages of contract data: it deconstructs the agreements, analyzes them against 300-point playbooks, scrapes linked documents, and produces fully marked-up Word documents with accuracy in the high-90% range. “This does what would have taken 3 or 4 days from a paralegal,” McNairn explained.
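The shape of that review workflow can be sketched as a small pipeline: split each agreement into clauses, pull in linked documents, and test the clauses against every playbook rule. This is an illustrative sketch rather than Wordsmith’s implementation. It assumes numbered clauses, every name and the sample data are hypothetical, a keyword match stands in for the model’s judgment, and the Word markup step is omitted.

```python
import re
from dataclasses import dataclass
from typing import Callable, Optional


@dataclass(frozen=True)
class Rule:  # hypothetical playbook entry
    rule_id: str
    requirement: str


@dataclass(frozen=True)
class Finding:
    agreement: str
    rule_id: str
    clause: Optional[str]  # None means no clause satisfied the rule


# Assumption: clauses start on a new line with "1. ", "2. ", and so on.
CLAUSE_START = re.compile(r"^(?=\d+\.\s)", re.MULTILINE)
LINK = re.compile(r"https?://\S+")


def split_clauses(text: str) -> list[str]:
    return [part.strip() for part in CLAUSE_START.split(text) if part.strip()]


def review_bundle(
    bundle: dict[str, str],
    playbook: list[Rule],
    fetch: Callable[[str], str],
    judge: Callable[[Rule, str], bool],
) -> list[Finding]:
    findings = []
    for name, text in bundle.items():
        clauses = split_clauses(text)
        # Treat linked documents as part of the agreement (one level deep).
        for url in LINK.findall(text):
            clauses.extend(split_clauses(fetch(url.rstrip(".,;)"))))
        for rule in playbook:
            # Record the first clause that satisfies the rule, if any.
            match = next((c for c in clauses if judge(rule, c)), None)
            findings.append(Finding(name, rule.rule_id, match))
    return findings


def keyword_judge(rule: Rule, clause: str) -> bool:
    # Placeholder: a real system would ask a model to assess the clause.
    return rule.requirement in clause.lower()


# Hypothetical sample data.
linked_docs = {"https://example.com/dpa": "1. Breach notification within 72 hours."}
bundle = {
    "MSA": "1. Governing law is England and Wales.\n"
           "2. Data terms: https://example.com/dpa."
}
playbook = [
    Rule("R1", "governing law"),
    Rule("R2", "breach notification"),
    Rule("R3", "liability cap"),
]

findings = review_bundle(bundle, playbook, linked_docs.__getitem__, keyword_judge)
gaps = [f.rule_id for f in findings if f.clause is None]
print(gaps)  # prints ['R3']
```

In this sample, rule R2 is satisfied only by the linked document, which is why following links matters: a review of the main agreement alone would wrongly flag it as missing.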

“If it’s spitting out a really average homogenized NDA, it’s not that helpful,” said McNairn. “But if you’re getting something that structurally understands the blueprint of what a good legal document looks like, that brings you into a whole different league of usefulness.”

The engineering team also adopted Claude Code extensively, dropping many existing licenses in favor of Claude’s development environment. The shift delivered a 20-30% improvement in developer velocity, accelerating feature development across the platform.

Beyond the technology, Claude’s positioning mattered to Wordsmith’s clients. “Claude’s got great positioning in terms of this ICP [ideal customer profile] and how trusted it is by lawyers because of how seriously they take the ethical components,” McNairn noted. A strong ethical stance and a lack of controversy made Claude easier to sell to risk-averse legal departments.

The outcome

Today, with Claude at its core, Wordsmith powers thousands of legal teams, fundamentally changing how in-house counsel operates. The drafting capability, previously “fairly useless,” became the platform’s most-used feature after Wordsmith implemented Claude. Usage frequency per user doubled within months of the upgrade.

The transformation extends beyond efficiency metrics. Legal teams now function as accelerators rather than bottlenecks. Product teams get instant legal guidance. Sales teams receive contract reviews in minutes. Engineering teams access compliance checks without waiting. The entire organization moves faster.

“We think that in-house legal is effectively going to become the tendrils that spread through the entire company and accelerate every single team,” predicted McNairn. “Imagine if you had a lawyer on demand, instantly available whenever you needed them, that was personalized perfectly and controlled for your company. The role of legal could be 100x more impactful than they currently are.”

The platform now serves organizations ranging from major UK PLCs to NASDAQ-listed companies and has passed stringent security reviews, including an evaluation by Anthropic’s own legal team. The combination of technical capability and enterprise-grade security enables legal teams to deploy AI assistance across their entire workflow while maintaining compliance standards.

Looking ahead, Wordsmith plans to use Claude for precise analysis across large bodies of data, relying on context windows that hold up without degradation during complex legal work.

“We’d love to provide them the rails to deploy that over the next couple of years,” McNairn said of empowering legal teams. “To do that in a way that doesn’t slow people down and actually accelerates them would make them far more effective.”

“Not all AI is created equally when you’re a lawyer and you care about the output.”
Ross McNairn, CEO of Wordsmith