Case study | Claude Platform

Workato connects enterprise AI agents to business systems with Claude

Industry: Software
Company size: Large
Product: Claude Platform
Location: North America

7x increase

In employee adoption after deploying MCP servers

800+ custom MCP servers

Created by customers in 8 months, with 150+ servers created in the last month alone

Workato is a leader in agentic orchestration. It connects AI agents across 14,000+ enterprise applications through 1,200+ connectors and custom integration tools, and offers 900,000+ pre-built workflows for rapid deployment. Organizations use the platform to deploy trusted AI agents that transform operations across their entire business.

With Claude, Workato:

  • Provides 100+ fully managed Model Context Protocol (MCP) server templates connecting Claude to enterprise systems like Salesforce, NetSuite, and Workday
  • Enables sales, IT, finance, and HR teams to connect AI agents to business data with enterprise-grade governance
  • Powers SaaS platforms to make their products agent-ready for thousands of customers
  • Saw customers create 800+ MCP servers in 8 months, with adoption accelerating rapidly
  • Drove significant efficiency gains through internal deployment, with sales teams reducing deal preparation time by 75%

The problem

Enterprise AI projects often stall before they deliver value. Teams want to connect Claude to their business systems (Salesforce for customer data, ServiceNow for IT tickets, Workday for employee information), but the path from proof of concept to production is riddled with obstacles. Multiple application-specific integrations overwhelm context windows, open-source connectors don’t meet security requirements, and there’s no clear way to give users access to corporate data without exposing credentials or creating compliance risks.

The governance challenge is particularly acute for enterprises. Organizations need policy-driven access controls, audit trails, and the ability to manage hundreds of agent connections across business units, all while meeting security and compliance standards.
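
A minimal sketch of how policy-driven access control and an audit trail can work together: every tool request is checked against a policy table and logged, whether or not it is allowed. The roles, tool names, and Gateway class are hypothetical and do not describe Workato’s implementation.

```python
from dataclasses import dataclass, field

# Assumption: hypothetical policy mapping each role to the tools it may call.
POLICY = {
    "sales": {"crm.read", "crm.update"},
    "finance": {"erp.read", "erp.post"},
}


@dataclass
class Gateway:
    """Hypothetical checkpoint between AI agents and business systems."""

    policy: dict
    audit_log: list = field(default_factory=list)

    def authorize(self, user: str, role: str, tool: str) -> bool:
        # Unknown roles get an empty set, so access is denied by default.
        allowed = tool in self.policy.get(role, set())
        # Record the decision either way, so denials are auditable too.
        self.audit_log.append(
            {"user": user, "role": role, "tool": tool, "allowed": allowed}
        )
        return allowed


gateway = Gateway(POLICY)
print(gateway.authorize("ana", "sales", "crm.read"))  # True
print(gateway.authorize("ana", "sales", "erp.post"))  # False
print(len(gateway.audit_log))  # 2
```

Keeping the policy in data rather than inside each agent means one table can govern many agent connections.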

SaaS platforms face parallel challenges. Building agent connectivity infrastructure diverts engineering resources from core product work, while supporting multiple AI providers requires constant adaptation. The result: projects with real business value get stuck in pilots and never reach production.

Choosing Claude

The selection of Claude as the foundation for these workflows was driven by performance and trust. “We’ve found Claude to be exceptional at maintaining context across complex workflows,” said Adam Seligman, Workato’s Chief Technology Officer. “It’s one of the few models we trust to handle sensitive, enterprise-grade actions safely—especially with financial approval and working with our Workato Enterprise MCP servers.”

The team has seen Claude generate and interpret structured outputs like diagrams, mockups, and summaries, and notes that large projects can cause other models to time out or lag. One approach has proven particularly effective: creating specialized MCP servers for specific business functions (like a Customer Success server that accesses four linked applications), which maximizes Claude’s performance while minimizing token usage.
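
The token savings can be illustrated with a small sketch: one function-specific tool gathers data from four sources and returns only the fields the model needs. The four applications, their fields, and the sample values are all hypothetical, and JSON character count stands in as a rough proxy for tokens.

```python
import json

# Assumption: made-up payloads from four hypothetical linked applications.
RAW = {
    "crm": {
        "account": "Acme",
        "renewal": "2026-03-01",
        "owner": "ana",
        "notes": ["kickoff done", "asked about pricing"],
    },
    "support": {
        "tickets": [
            {"id": 1, "open": True},
            {"id": 2, "open": False},
            {"id": 3, "open": True},
        ]
    },
    "usage": {"weekly_logins": [40, 42, 38, 51]},
    "calls": {"transcripts": ["long transcript one", "long transcript two"]},
}


def account_summary(raw: dict) -> dict:
    """Hypothetical tool: condense four payloads into one compact result."""
    return {
        "account": raw["crm"]["account"],
        "renewal": raw["crm"]["renewal"],
        "open_tickets": sum(t["open"] for t in raw["support"]["tickets"]),
        "latest_weekly_logins": raw["usage"]["weekly_logins"][-1],
        "call_count": len(raw["calls"]["transcripts"]),
    }


summary = account_summary(RAW)
# The condensed result takes less room than the four raw payloads.
print(len(json.dumps(summary)) < len(json.dumps(RAW)))  # True
```

Under this design the model also loads one tool definition instead of a separate set for each application.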

Claude and Workato enable secure enterprise AI agents

Workato Enterprise MCP provides fully managed, pre-built connections between Claude and critical business systems. Instead of overwhelming Claude’s context window with multiple application-specific integrations, Workato provides streamlined, composable MCP servers that efficiently access business data. The platform handles authentication, governance, and infrastructure so enterprises can move from pilot to production without building custom integrations.
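
One way a platform can handle authentication on an agent’s behalf is to keep credentials on the server side and attach them only when a tool runs. This is a sketch of that general pattern, assuming a per-user credential store; the ManagedServer class, tool names, and tokens are hypothetical rather than Workato’s API.

```python
# Assumption: hypothetical credential store keyed by (user, system).
VAULT = {("ana", "crm"): "secret-token-123"}


def crm_lookup(token: str, account: str) -> dict:
    """Hypothetical backend call that requires a valid token."""
    if token != "secret-token-123":
        raise PermissionError("invalid token")
    return {"account": account, "stage": "negotiation"}


class ManagedServer:
    """Runs tools for an agent while keeping credentials out of its view."""

    def __init__(self, vault: dict, tools: dict):
        self._vault = vault
        self._tools = tools  # tool name -> (system, handler)

    def call_tool(self, user: str, tool: str, args: dict) -> dict:
        system, handler = self._tools[tool]
        token = self._vault.get((user, system))
        if token is None:
            raise PermissionError(f"{user} has no access to {system}")
        # The token goes to the backend only; the caller gets just the result.
        return handler(token, **args)


server = ManagedServer(VAULT, {"lookup_account": ("crm", crm_lookup)})
result = server.call_tool("ana", "lookup_account", {"account": "Acme"})
print(result)  # {'account': 'Acme', 'stage': 'negotiation'}
```

The agent supplies only a tool name and arguments, so the secret never enters its context window.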

Workato customers are connecting Claude to their business systems across every major function. Sales and revenue operations teams use Claude to summarize account activity, update CRM records, and prepare quotes and proposals in real time. IT service management teams deploy Claude-powered agents that handle service tickets and perform basic diagnostics before escalating to humans, significantly reducing response times. Finance teams validate invoice data and move approved transactions into their ERP, saving hours of manual data entry. HR departments manage routine requests like PTO approvals, onboarding steps, and employee data lookups.
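
The finance workflow, for example, might look like this minimal sketch: validate each invoice, then move only valid, approved ones into the ERP. The validation rules, field names, and the list standing in for the ERP are assumptions made for illustration.

```python
from decimal import Decimal


def validate(invoice: dict) -> list:
    """Return a list of problems; the two rules here are hypothetical."""
    problems = []
    if not invoice.get("vendor"):
        problems.append("missing vendor")
    if sum(invoice["lines"]) != invoice["total"]:
        problems.append("line items do not match total")
    return problems


def post_approved(invoices: list, erp: list) -> dict:
    """Append valid, approved invoices to the ERP; return the rest for review."""
    held = {}
    for invoice in invoices:
        problems = validate(invoice)
        if not invoice["approved"]:
            problems.append("not approved")
        if problems:
            held[invoice["id"]] = problems
        else:
            erp.append(invoice["id"])
    return held


# Assumption: made-up invoices; Decimal avoids float rounding in money sums.
invoices = [
    {"id": "A", "vendor": "Acme", "approved": True,
     "lines": [Decimal("10.10"), Decimal("20.20")], "total": Decimal("30.30")},
    {"id": "B", "vendor": "Acme", "approved": True,
     "lines": [Decimal("5.00")], "total": Decimal("6.00")},
]
erp = []
held = post_approved(invoices, erp)
print(erp)   # ['A']
print(held)  # {'B': ['line items do not match total']}
```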

“MCP is quickly becoming the standard for how AI works with corporate applications. With Workato Enterprise MCP, organizations can instantly connect AI to business capabilities in a secure way from day one,” said Laurent Farci, Chief Information Officer at .monks. “Workato already orchestrates critical processes across our business—from sales opportunity management to employee onboarding and IT project management. With Enterprise MCP, we can now transform our business processes into AI-ready services at speed.”

The outcome

Internally, Workato has become one of its own most enthusiastic adopters, and the impact of MCP is measurable. After the company connected Claude to internal business systems through MCP, employee adoption of Claude increased by more than 700%, with usage spiking once MCP servers for Gong, Salesforce, and internal data systems were activated.
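
Growth multiples and percentage increases differ by one baseline unit, which matters when reading this figure alongside the 7x headline. A quick sketch of the conversion, using a hypothetical baseline of 100 users since actual counts are not given:

```python
def percent_increase(before: int, after: int) -> float:
    """Growth over the baseline, expressed as a percentage of the baseline."""
    return (after - before) * 100 / before


baseline = 100  # Assumption: hypothetical starting user count.
print(percent_increase(baseline, 7 * baseline))  # 600.0
print(percent_increase(baseline, 8 * baseline))  # 700.0
```

Reaching seven times the baseline is a 600% increase, while a 700% increase adds seven baselines and reaches eight times the starting level.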

“Claude Sonnet and Claude Code have really changed the way every employee works, from more seamlessly engaging customers to how we deliver new products,” Seligman explained. The company has built specialized MCP servers for specific roles, such as a Customer Success MCP server that provides efficient access across four linked applications, following the same patterns it sees among customers.

Customer adoption has accelerated rapidly. Customers created over 800 MCP servers in just eight months, 150+ of them in the last month alone, a sign of surging enterprise demand for AI-to-business connectivity.

“MCP is the universal bridge between AI and enterprise action—providing secure, governed, and instant access to business capabilities,” said Angela Stewart, Vice President of Enterprise Solutions at Nasdaq. “Workato is leading the charge in MCP by creating a standard for organizations to turn their systems, data, and processes into AI-ready services.”

These customer results mirror what Workato has experienced internally across multiple teams. The company’s own sales team provides one compelling example: preparing a comprehensive customer synthesis for a deal (analysis, strategy, dashboards, and demo videos) dropped from 3-4 hours to 45 minutes. Research that required 30 minutes of manual system checks per deal inquiry now happens in real time through Claude’s access to business systems. Similar efficiency gains have emerged across other functions, with teams creating sophisticated outputs that previously required specialized tools or manual effort.
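
A short calculation relates these times to the 75% reduction cited earlier. It is a sketch that takes the reported 3-hour, 4-hour, and 45-minute figures at face value; the helper name is hypothetical.

```python
def reduction(before_minutes: int, after_minutes: int) -> float:
    """Hypothetical helper: fraction of the original time that was saved."""
    return 1 - after_minutes / before_minutes


low = reduction(3 * 60, 45)   # 3-hour baseline
high = reduction(4 * 60, 45)  # 4-hour baseline
print(f"{low:.2%}")   # 75.00%
print(f"{high:.2%}")  # 81.25%
```

The 75% figure matches the 3-hour baseline, the conservative end of the range.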

Looking ahead, Workato is expanding how Claude and other AI agents can interact with its platform. The roadmap includes enabling Workato’s own AI agents (Genies) to consume MCP servers and to be exposed as MCP servers themselves, creating composable architectures where specialized agents become building blocks for complex workflows.
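
The composition idea can be sketched in a few lines: an agent calls tools on servers, and is itself wrapped so it looks like a server to the next agent. Plain Python objects stand in for the MCP protocol here, fixed logic stands in for model reasoning, and every class, tool, and value is hypothetical rather than a description of how Genies work.

```python
class Server:
    """Hypothetical stand-in for an MCP server: a set of named tools."""

    def __init__(self, tools: dict):
        self.tools = tools

    def call(self, name: str, arg: str) -> str:
        return self.tools[name](arg)


class Agent:
    """Hypothetical agent that consumes one server and can be exposed as one."""

    def __init__(self, name: str, upstream: Server, logic):
        self.name = name
        self.upstream = upstream
        self.logic = logic

    def run(self, arg: str) -> str:
        return self.logic(self.upstream, arg)

    def as_server(self) -> Server:
        # The whole agent becomes a single tool that other agents can call.
        return Server({self.name: self.run})


# Assumption: a made-up CRM tool that returns a fixed deal stage.
crm = Server({"stage": lambda account: "negotiation"})
research = Agent("research", crm, lambda s, a: f"{a}: {s.call('stage', a)}")
briefing = Agent(
    "briefing",
    research.as_server(),
    lambda s, a: f"Brief for {s.call('research', a)}",
)
print(briefing.run("Acme"))  # Brief for Acme: negotiation
```

Because agents and business systems share one calling interface, a workflow can stack agents without knowing what sits behind each tool.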

Enterprise governance is already built in: verified user access with role-based controls, rate limiting, and full recipe lifecycle management ensure Claude can operate safely at scale. The goal: making AI agents powered by Claude a natural extension of how enterprises already orchestrate their operations.
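
Rate limiting keeps an agent from flooding a business system with calls. The algorithm Workato uses is not specified, so this sketch swaps in a standard token bucket; the capacity, refill rate, and class name are assumptions.

```python
import time


class TokenBucket:
    """Hypothetical limiter: allows short bursts, then a steady call rate."""

    def __init__(self, capacity: int, refill_per_sec: float, clock=time.monotonic):
        self.capacity = capacity
        self.refill_per_sec = refill_per_sec
        self.clock = clock
        self.tokens = float(capacity)
        self.last = clock()

    def allow(self) -> bool:
        now = self.clock()
        # Add tokens for the elapsed time, never exceeding capacity.
        earned = (now - self.last) * self.refill_per_sec
        self.tokens = min(self.capacity, self.tokens + earned)
        self.last = now
        if self.tokens >= 1:
            self.tokens -= 1  # Each allowed call spends one token.
            return True
        return False


# Assumption: burst of 2 calls, 1 new call per second, driven by a fake clock.
now = [0.0]
bucket = TokenBucket(2, 1.0, clock=lambda: now[0])
burst = [bucket.allow() for _ in range(3)]
now[0] += 1.0  # One second passes, refilling one token.
later = bucket.allow()
print(burst)  # [True, True, False]
print(later)  # True
```

Keeping one bucket per verified user would stop a single busy agent from exhausting a shared limit.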

“Claude Sonnet and Claude Code have really changed the way every employee works.”
Adam Seligman, Chief Technology Officer, Workato