Case Study

World Wide Technology brings enterprise infrastructure customers faster quotes and sharper insight with Claude

Industry: Software
Company size: Large
Product: Claude Code
Location: North America

~9,000 employees a month using Claude, WWT’s most-used AI tool

75% faster to prepare a routine quote for review

World Wide Technology (WWT) is a privately held global technology solutions provider with more than 35 years of experience, delivering AI and data, cloud, cybersecurity, networking, data center and automation solutions to enterprises, public sector organizations and service providers. Much of the infrastructure it builds for Fortune 100 companies, hyperscalers and major telecom carriers is configured in WWT’s integration centers before it ships, but every project starts earlier, with a deal WWT must win. Claude now helps WWT’s teams prepare the quotes and research behind those deals. WWT also serves as its own customer zero for Claude, proving each use in its own business before bringing that experience to the organizations it serves.

Those uses emerged from the bottom up. WWT gave its employees Claude, encouraged them to experiment, and watched them start solving problems that had never made anyone’s priority list. Employees have since found hundreds of uses for Claude, from preparing quotes to researching customers.

With Claude, World Wide Technology:

  • Grew from a couple hundred Claude users in its first month to about 9,000 a month, more than any other AI tool at WWT
  • Prepares routine quotes for review in about 5 minutes instead of 20 to 30, across 300 to 400 quotes a month in an early pilot
  • Equips sales engineers with research for customer conversations through market scan, a tool WWT tried and failed to build twice under traditional delivery before business teams prototyped it with Claude
  • Moves ideas from prototype to production faster than before, backed by engineers who moved to agentic coding with Claude
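
The quoting times in this list can be checked against the 75% headline figure with a quick calculation. It assumes that “faster” means the reduction in preparation time relative to the old time, and that the 5-minute figure holds across the whole range; the symbols are introduced here for illustration.

$$
\text{reduction} = \frac{t_{\text{before}} - t_{\text{after}}}{t_{\text{before}}}, \qquad
\frac{20 - 5}{20} = 75\%, \qquad
\frac{30 - 5}{30} \approx 83\%
$$

Under that reading, 75% corresponds to the low end of the 20-to-30-minute range.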

The challenge

Every infrastructure deal is designed for one customer

As Chad Bockert, SVP of WWT’s AI Transformation Office, describes it, WWT’s business runs on large-scale buildouts of technology infrastructure, and demand for that work has climbed as enterprises take on AI and data center projects around the world. Each of those projects arrives with a design unique to the customer behind it, so the work of winning a deal starts over every time.

Quoting is where that custom work weighs the most. Sales operations owns WWT’s quoting process, and Greg Schloemann, VP in the AI Transformation Office, described selling hardware and software solutions to the largest accounts as “very complex and very customized when you’re dealing with Fortune 100 customers.” Even a routine quote took a sales operations advisor 20 to 30 minutes to assemble from supplier platforms and WWT’s own systems, and every manual step was another chance for an error to reach the customer.

The people closest to that work, sellers and sales operations, usually knew which tools would make it easier. Building those tools fell to IT, though, and IT’s list was already long. Since 2023, WWT’s CEO has asked every executive to own a plan for growing AI in their part of the business, with about 50 leaders reviewing progress every Monday morning, so requests for new tools kept arriving faster than IT could build them.

Some ideas never made it into the queue, and some that did still fell short. Market scan, a research tool WWT’s sales engineers wanted for preparing customer conversations, is the clearest example. “We tried and failed twice to build that application,” said Marc DeSantis, Senior Director responsible for WWT’s AI Center of Excellence. As long as business teams had to wait for IT to build their tools, the work behind each deal would stay as manual as it had always been.

The solution

Claude for engineers first, then everyone else

WWT’s engineers were the first to adopt Claude. When WWT began using Claude in February 2026, Claude Opus 4.5 had already changed what the company’s engineers expected from AI-assisted development, and WWT built an AI-native engineering summit around it. “All the things that we’ve been talking about for the last two years are actually real now,” DeSantis explained. “We can actually start to use agent coding, and not just line-by-line autocomplete.”

WWT’s case for Claude came down to two things. The first was the kind of work Claude could take on. The coding tools WWT’s engineers had tried before were falling short, DeSantis said, while Claude could work as an agent, carrying a coding task through many steps instead of suggesting code one line at a time. That difference quickly made it one of the engineers’ preferred tools. The second was that the same capability could reach everyone else at WWT. Claude Code gave engineers an agent for building software, and Claude gave sellers, sales operations, and every other team an agent for their own work. The company could therefore put one set of tools in front of engineers and business teams alike and govern access to company data in one place.

With engineering on board, WWT took Claude to the rest of the company in April, when a workforce AI summit gave every employee Claude Cowork, Claude Code, and Claude’s premium models. Access to Claude was only half of the rollout, because a tool that can’t reach company data can’t do much of the company’s work. WWT brings structured data in through endpoints and unstructured data through a dedicated platform, and both feed MCP servers that sit behind gateways controlling who can see what. Employees also got an environment where they can publish and host the applications they build, which meant a business team with an idea no longer had to wait in IT’s queue to see it working.
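
The gateway pattern described here can be sketched in a few lines. This is a minimal illustration rather than WWT’s actual design: the group-based policy, the source names, and every class and function below are hypothetical, and plain Python callables stand in for the MCP servers.

```python
from dataclasses import dataclass
from typing import Callable


class AccessDenied(Exception):
    """Raised when a user requests a source their groups do not grant."""


@dataclass(frozen=True)
class User:
    name: str
    groups: frozenset[str]  # assumption: access is granted by group membership


class Gateway:
    """Hypothetical single checkpoint in front of every data source."""

    def __init__(
        self,
        backends: dict[str, Callable[[str], str]],
        policy: dict[str, frozenset[str]],
    ) -> None:
        self._backends = backends  # stand-ins for MCP servers
        self._policy = policy      # source name -> groups allowed to use it

    def visible_sources(self, user: User) -> list[str]:
        # A source with no policy entry is hidden from everyone (deny by default).
        return sorted(
            name
            for name in self._backends
            if self._policy.get(name, frozenset()) & user.groups
        )

    def call(self, user: User, source: str, query: str) -> str:
        # Check the policy before the request ever reaches the backend.
        if source not in self.visible_sources(user):
            raise AccessDenied(f"{user.name} may not access {source}")
        return self._backends[source](query)


# Hypothetical sources: one structured, one unstructured.
gateway = Gateway(
    backends={
        "pricing": lambda q: f"pricing rows for {q}",
        "documents": lambda q: f"documents about {q}",
    },
    policy={
        "pricing": frozenset({"sales_ops"}),
        "documents": frozenset({"sales_ops", "sellers"}),
    },
)

seller = User("example-seller", frozenset({"sellers"}))
print(gateway.visible_sources(seller))  # ['documents']
```

Keeping the policy in the gateway rather than in each tool is one way to let business teams build freely while access rules stay in a single place.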

From idea to prototype to production

What followed was a new way for business teams and IT to work together. Business teams now prototype the tools they need in Claude, and IT takes the ones that prove themselves and hardens them into enterprise applications. Letting the people who own a process build the first version of the tool, Schloemann said, shows IT how the work really runs, and the question then becomes how to turn that prototype into something every employee can use.

Quoting shows the efficiency this path produces. Sales operations built Claude automations that work across supplier platforms and WWT’s own systems, starting with routine quotes, and in a pilot covering a few programs those automations now prepare 300 to 400 quotes a month. A quote that once took an advisor 20 to 30 minutes to assemble is ready for that advisor’s review in about 5 minutes. Built-in validation confirms that the bill of materials (the list of hardware and software in the configuration) matches what the customer asked for and carries the correct pricing from WWT’s vendors. “Claude is starting to change how our Sales Ops team spends its time,” Schloemann said. “With our initial launch, we’re automating routine quotes, which frees our advisors to focus on the complex, high-value work that needs a human touch, and to spend more time supporting our sellers and customers.”
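
The two validation checks, contents against the customer’s request and prices against the vendor’s, might look roughly like the sketch below. It is not WWT’s implementation: the data shapes, the SKUs, the prices, and the exact-match rule for pricing are all assumptions made for illustration.

```python
from collections import Counter
from dataclasses import dataclass
from decimal import Decimal


@dataclass(frozen=True)
class BomLine:
    """Hypothetical bill-of-materials line."""
    sku: str
    qty: int
    unit_price: Decimal  # Decimal avoids floating-point rounding on money


def validate_quote(
    bom: list[BomLine],
    requested: dict[str, int],
    vendor_prices: dict[str, Decimal],
) -> list[str]:
    """Return issues for an advisor to review; an empty list means none were found."""
    issues: list[str] = []
    quoted: Counter[str] = Counter()

    for line in bom:
        quoted[line.sku] += line.qty  # a SKU may appear on several lines
        expected = vendor_prices.get(line.sku)
        if expected is None:
            issues.append(f"{line.sku}: no vendor price on file")
        elif line.unit_price != expected:  # assumption: prices must match exactly
            issues.append(
                f"{line.sku}: quoted at {line.unit_price}, vendor price is {expected}"
            )

    # The union of SKUs catches missing items and extra items as well as wrong counts.
    for sku in sorted(set(quoted) | set(requested)):
        want, got = requested.get(sku, 0), quoted[sku]
        if want != got:
            issues.append(f"{sku}: quantity {got}, customer asked for {want}")

    return issues


# Made-up example data.
bom = [
    BomLine("SW-48", 2, Decimal("4200.00")),
    BomLine("PSU-1", 3, Decimal("310.00")),
]
requested = {"SW-48": 2, "PSU-1": 4}
vendor_prices = {"SW-48": Decimal("4200.00"), "PSU-1": Decimal("295.00")}

for issue in validate_quote(bom, requested, vendor_prices):
    print(issue)
# PSU-1: quoted at 310.00, vendor price is 295.00
# PSU-1: quantity 3, customer asked for 4
```

Returning a list of issues rather than a pass/fail flag suits a workflow in which an advisor still reviews each quote before it goes out.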

Market scan shows the growth side. On its third attempt the tool finally came together, because this time business teams shaped it with Claude the way they needed it to look. Market scan now handles the research behind each customer engagement, which gives WWT’s sales engineers more of their time for the conversation itself.

A new pre-sales application followed the same route. Business users built most of it with Claude, and WWT is now taking it through security review so it can reach sellers across the company. Bockert sees it as a growth story more than an efficiency one, because it gives sellers a different way to show up with their customers, and because it is exactly the kind of project that “would have never made a priority list.”

Engineering is what lets all of this scale. The same engineers who moved to agentic coding with Claude in February are the ones who harden business prototypes for company-wide use, so a tool that starts with one team can reach everyone who needs it. For Schloemann, that has been the biggest win: getting from idea to prototype to production much faster than WWT otherwise would.

“I don’t think we fully anticipated the adoption that we would see across the workforce with Claude.”
Chad Bockert, SVP, AI Transformation Office, World Wide Technology

The outcome

Sellers who arrive at customer meetings better prepared

For WWT’s customers, the change shows up in the deal itself. Routine quotes come back faster and with less room for human error, and the advisors who used to assemble them now spend more of their time on complex configurations and on the sellers and customers who depend on them. Sales engineers arrive at meetings already briefed by market scan, and as the pre-sales application reaches more of the company, more sellers will have a new way to engage the customers they serve.

Claude usage grew from a couple hundred people in the first month to about 9,000 a month, more than any other AI tool at WWT, and those employees have built more than 200 custom skills. “I don’t think we fully anticipated the adoption that we would see across the workforce with Claude, especially around Cowork,” Bockert said. The shift shows up across the company as well. In WWT’s most recent Great Place to Work survey, the share of employees using AI rose from 57% in 2025 to 80% in 2026, above the industry benchmark of 70%, and more employees said they are excited about AI, trust that it is used fairly, and find that AI tools help them.

With hundreds of uses now running, WWT’s next step is to focus on the ones that deliver the most value to the company and its customers. “This has been a year-long hackathon, for lack of a better term,” DeSantis said. “Now we’re trying to figure out what levers we pull, what constraints we put in place, and what kind of governance we add to really focus on the efforts that are providing the most value to the organization.”

“Claude is starting to change how our Sales Ops team spends its time. With our initial launch, we’re automating routine quotes, which frees our advisors to focus on the complex, high-value work that needs a human touch.”
Greg Schloemann, VP, AI Transformation Office, World Wide Technology