Case study | Claude Platform

WRTN pioneers AI entertainment and storytelling across Asia with Claude

Industry: Entertainment
Company size: Small
Product: Claude Platform
Location: Asia Pacific

4.5 million monthly active users

Closing the gap with larger competitors in the Asian market

WRTN, a leading consumer AI aggregator in South Korea and Japan, uses Claude to power natural, engaging character interactions and creative storytelling for millions of users across Asia.

With Claude, WRTN:

  • Serves 4.5 million monthly active users
  • Provides AI interactions in traditional Korean across entertainment, companionship, and productivity use cases
  • Is rapidly closing the gap with larger competitors in the Asian market

Meeting the need for accessible AI

AI adoption in South Korea is sharply divided. At one end are hyper-advanced users who spend hundreds of dollars a week on AI interactions, chatting with AI characters for hours through open-source clients and their own API keys. At the other end are the many people, particularly those over 40, who are unfamiliar with AI technology. As Djay Lee, CPO and co-founder at WRTN, explains, "There's a big gap between early adopters who are really into this technology and the masses who don't know how to use it properly. We focus on bridging that gap." By making sophisticated AI accessible to everyday users, WRTN is narrowing the divide between power users and the mainstream, and could reach millions of people in this densely populated, tech-savvy market who haven't yet embraced AI.

Building an AI platform for Asia

WRTN operates as a consumer AI aggregator, making advanced AI technology accessible to users in South Korea and Japan. Its approach follows a proven pattern in Asian markets, where local startups have competed successfully with global players by aggregating services and building deeply loyal customer bases in densely populated areas. "In the last couple of decades in Korea, Japan, and the broader Asian market, we've seen local tech startups outcompete big techs by aggregating and localizing services and creating high loyalty customers in a dense population," explained Lee.

WRTN's platform aggregates AI services across three domains: companionship, entertainment, and productivity. Together, these cover a wide range of user needs, from personal AI assistants to creative writing and productivity tools. This focus positions WRTN to meet growing demand across Asian markets for AI in daily life and at work.

Transforming digital entertainment and connection

In Korea's fast-paced cities, where traditional social connections are hard to maintain, AI fills a crucial role. "If you're living in the city, you want to have meaningful connections with your friends, families, and loved ones. But often, you can't be and you're very lonely," explained Lee. WRTN's platform addresses this need through interactive storytelling and AI companionship.

The platform has changed how users engage with creative content. Instead of passively reading web novels or comics, they now take an active part in stories that unfold as they chat. "Before this product, I spent 20 to 50 bucks a month for web novels and webtoons. Now I just use the character chat because it writes endless stories just for you," said Lee.

How Claude powers creative engagement

WRTN uses Claude across entertainment, companionship, and productivity. In entertainment, Claude powers hundreds of thousands of interactive story characters, creating experiences that go beyond traditional storytelling. "It's not just about adventure gaming and role play," said Lee. "A big part of it is consuming a story. You don't know exactly where Claude's taking you, but sometimes you end up in a really entertaining and cool plot and world."
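
WRTN has not described its implementation here, but one common way to run a story character is to send a fixed persona as the system prompt on every turn, along with the conversation so far. The minimal sketch below builds request bodies in the shape of Anthropic's Messages API without calling it. The CharacterChat class, the character Mira, the model ID, the token limit, and the sample reply are all hypothetical.

```python
from dataclasses import dataclass, field

MODEL = "your-model-id"  # Placeholder: the case study names no specific model.


@dataclass
class CharacterChat:
    """Hypothetical helper that tracks one user's story with one character."""

    persona: str
    history: list = field(default_factory=list)

    def next_request(self, user_text: str) -> dict:
        """Record the user's turn and return the request body to send."""
        self.history.append({"role": "user", "content": user_text})
        return {
            "model": MODEL,
            "max_tokens": 1024,  # Assumed limit on reply length.
            "system": self.persona,  # Same persona on every turn.
            "messages": list(self.history),  # Copy of the story so far.
        }

    def record_reply(self, reply_text: str) -> None:
        """Store the character's reply so the next turn can build on it."""
        self.history.append({"role": "assistant", "content": reply_text})


# Hypothetical character, invented for illustration.
chat = CharacterChat(
    persona="You are Mira, a lighthouse keeper. Stay in character and move the plot forward."
)
first = chat.next_request("I knock on the lighthouse door.")
chat.record_reply("The door creaks open.")  # Stand-in for a model reply.
second = chat.next_request("I step inside.")
print([message["role"] for message in second["messages"]])
```

Under this design, the persona keeps the character consistent while the growing history lets the plot head somewhere neither side planned.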

For companionship, WRTN uses Claude's conversational abilities to build AI companions that hold meaningful dialogue while maintaining appropriate boundaries. Unlike story characters, which play specific roles in a narrative, these companions aim to create what Lee calls "a new form of socialization between a human and an AI." The company carefully tests different models to ensure these interactions feel natural, meaningful, and safe.

For productivity, Claude helps users make their writing more natural and polished. "We use Claude for rewriting," said Lee, noting that Claude's ability to understand and maintain context makes it effective at the task.
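
To show where context might enter a rewriting feature, here is a minimal sketch that sends the surrounding situation together with the draft, so the rewrite can match its audience and purpose. It builds a request body in the shape of Anthropic's Messages API without calling it. The function name, prompt wording, tag names, model ID, and token limit are assumptions for illustration, not WRTN's actual setup.

```python
import json


def build_rewrite_request(draft: str, context: str) -> dict:
    """Hypothetical helper: package a draft and its context for rewriting."""
    # Assumed instructions; a real product would tune this wording.
    system = (
        "Rewrite the draft so it reads naturally and politely. "
        "Keep its meaning and language, and use the context to choose the tone."
    )
    # Tags (names are arbitrary) separate background from the text to rewrite.
    content = f"<context>\n{context}\n</context>\n<draft>\n{draft}\n</draft>"
    return {
        "model": "your-model-id",  # Placeholder: no model is named in the case study.
        "max_tokens": 1024,  # Assumed limit on reply length.
        "system": system,
        "messages": [{"role": "user", "content": content}],
    }


request = build_rewrite_request(
    draft="cant make the meeting, move it",
    context="Email to my manager about tomorrow's review.",
)
# ensure_ascii=False keeps Korean or Japanese text readable in the output.
print(json.dumps(request, indent=2, ensure_ascii=False))
```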

Why WRTN chose Claude

WRTN selected Claude for its superior ability to engage naturally with users, particularly in Korean. "Claude has a more natural Korean tone and emulates human language better, understands intent, and knows how to speak sentimentally," said Lee. The company also found that Claude follows prompts more strictly than other models, which makes it ideal for character-based interactions.

For WRTN, these capabilities are the first step toward a fundamental transformation in human-AI interaction. As the technology evolves and becomes more accessible, the company is positioning itself at the forefront of this cultural shift in Korea and beyond.

Looking ahead to an AI-augmented future

WRTN envisions a future where AI unlocks new realms of human creativity and connection, especially in tech-forward markets like South Korea. "AI enables deeply personal experiences at scale," said Lee, emphasizing its potential to enhance human interactions. Although urban life can strain traditional connections, WRTN views AI as a tool to strengthen creativity, expression, and relationships. As it expands across Asia, the company plans to use Claude to create new channels for imagination and connection. Its vision celebrates AI's potential to amplify what makes us human: our creativity, our need for connection, and our drive to explore new frontiers of experience.