Case study | Claude

How YMCA South Australia is building an AI-powered nonprofit with Claude

Industry: Beneficial Deployments
Company size: Large
Product: Claude for Nonprofits
Location: Asia Pacific

10–15 hours saved per week for key users

Time redirected from production work to strategy and community impact

< 30 minutes to produce operational reports that previously took a full day, with cross-site benchmarking, trend analysis, and recommended actions

YMCA South Australia is a nonprofit social enterprise delivering recreation, aquatics, gymnastics, children’s services, and allied health programs across more than 65 locations in South Australia. It has around 1,250 staff and over $50 million in annual revenue, predominantly from government contracts, yet its corporate services team is small relative to the network it supports.

With Claude, YMCA South Australia achieved:

  • Less than 30 minutes to produce operational reports that previously took a full day, with cross-site benchmarking, trend analysis, and recommended actions
  • 10–15 hours saved per week for key users across analysis, document production, and communications
  • Branded template production cut from 2–3 hours to 20 minutes
  • 20–30% time savings on tender content creation, with measurable improvements in submission quality
  • 20+ custom skills built to encode organizational knowledge, brand standards, and operational procedures

The challenge

A small corporate team for a large network

YMCA South Australia’s corporate services team handles marketing, technology, finance, risk, and people and culture for its entire network of more than 65 sites. “Every dollar we earn goes back into the communities we serve, so the tools we adopt need to create real operational value,” said Devan Seamans, Head of Marketing and Technology at YMCA South Australia.

The challenge was one of scale. The network spans 16 recreation contracts (aquatic centers, fitness facilities, gymnastics centers), around 50 after-school care and early learning sites, and specialist programs, from metro Adelaide to regional centers like Port Lincoln and Whyalla. Each generates its own membership, attendance, financial, and program data. Comparing performance across sites meant working through multiple databases and thousands of records by hand, so the analysis happened less often and in less depth than the organization needed. The same small team also had to produce a high volume of communications, operational documentation, tender submissions, and stakeholder reports with limited capacity.

“We needed a way to multiply output,” Seamans said. “Our goal was to reduce time on repeatable, structured work so the team could focus on strategy and relationships.”

The solution

Why YMCA South Australia selected Claude

Adoption started organically: one team member began using Claude personally, the value became clear quickly, and the use cases expanded.

As the organization evaluated how to scale AI use responsibly, values alignment mattered. YMCA South Australia handles sensitive data across children’s services, health programs, and employment records. Not all of that data touches AI tools, but the organization needed confidence that its AI platform had a governance framework to match its own obligations. “We work with children, health data, and government contracts. We needed an AI partner that takes that seriously, not just in their marketing but in how they build the product,” explained Seamans. “Anthropic’s approach to safety and the enterprise controls they’ve invested in gave us confidence to build on the platform.”

Moving to Claude for Nonprofits committed the organization to a single tool, which reduced security, compliance, and billing overhead while creating a cohort of users learning together. Implementation was deliberately phased: personal adoption to prove value, then an organizational rollout with single sign-on (SSO) enforcement and domain capture, followed by ongoing infrastructure work including custom skills, Model Context Protocol (MCP) integrations, and an AI Acceptable Use Policy. “The technical implementation was straightforward,” noted Regan Marshall, IT Manager at YMCA South Australia. “The bigger investment has been in change management. AI requires a fundamentally different way of thinking about how to approach work, and that shift takes time.”

The outcome

Building organizational intelligence with custom skills

Operational reports that once consumed a full day to compile can now be produced in less than 30 minutes, freeing site managers to spend that time on programs and community relationships. Tender submissions, the proposals YMCA South Australia writes to win and retain government contracts, now reflect a depth of research, financial modeling, and stakeholder alignment that would be difficult to achieve manually in available timeframes. And work that once required contracted developers, including HTML/CSS development, email template coding, and integration troubleshooting, is now handled internally.

“The biggest shift has been the ability to interpret and synthesize large, complex datasets and contexts, faster and more thoroughly than our team could do manually,” Seamans said.
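
To make cross-site benchmarking and trend analysis concrete, here is a minimal sketch of the kind of calculation such a report might include. It is not YMCA South Australia’s actual workflow: the visits-per-member metric, the field names, the 10% threshold, the site names, and all figures are hypothetical.

```python
from collections import defaultdict
from statistics import median


def benchmark(rows, gap=0.10):
    """Compare each site's latest visits per member with the network median.

    Assumption: every site has at least two months of data, and months are
    YYYY-MM strings so that they sort chronologically. The metric and the
    10% gap are hypothetical choices.
    """
    rates = defaultdict(dict)
    for row in rows:
        # Normalizing by membership makes large and small sites comparable.
        rates[row["site"]][row["month"]] = row["visits"] / row["members"]

    # Keep the two most recent monthly rates per site: (previous, latest).
    recent = {
        site: [by_month[m] for m in sorted(by_month)[-2:]]
        for site, by_month in rates.items()
    }
    network_median = median(latest for _, latest in recent.values())

    report = {}
    for site, (previous, latest) in recent.items():
        vs_median = latest / network_median - 1
        report[site] = {
            "vs_median": round(vs_median, 3),
            "trend": round(latest / previous - 1, 3),  # month-over-month change
            "action": "review" if vs_median < -gap else "monitor",
        }
    return report


# Hypothetical data, for illustration only.
rows = [
    {"site": "Site A", "month": "2025-01", "members": 1000, "visits": 8000},
    {"site": "Site A", "month": "2025-02", "members": 1000, "visits": 8400},
    {"site": "Site B", "month": "2025-01", "members": 500, "visits": 4000},
    {"site": "Site B", "month": "2025-02", "members": 500, "visits": 3000},
    {"site": "Site C", "month": "2025-01", "members": 200, "visits": 1500},
    {"site": "Site C", "month": "2025-02", "members": 200, "visits": 1600},
]
report = benchmark(rows)
for site, result in report.items():
    print(site, result)
```

Using the median rather than the mean keeps one unusually busy or quiet site from shifting the benchmark. In this sample, Site B sits 25% below the median and is the only site flagged for review.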

“Hours saved doesn’t really capture it,” said Seamans. “I’m delivering projects now that I’ve always wanted to do but never had the capacity for. A project that would have taken a week is now feasible in a day, and often at a higher quality because Claude holds the organizational context I’ve built up over months. The more I use Claude, the more I learn how to integrate it into my day. That compounds.”

When a new fitness studio launched at one of the recreation centers, Claude produced email sequences, social media content, a marketing plan with competitor analysis, and website copy within days. That work would normally take the marketing team weeks. It needed minimal revision, freeing the team to focus on the launch itself rather than on content production.

Another use case has been institutional knowledge capture. YMCA South Australia built more than 20 custom skills that encode organizational knowledge, brand standards, and operational procedures. That knowledge is now documented, consistent, and accessible rather than reliant on individual staff members. When someone goes on leave or moves roles, the skills provide continuity.
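
As a rough illustration of how a procedure can be captured this way, the sketch below writes one down as a skill definition. It assumes the skill is a SKILL.md file whose YAML front matter carries a name and a description, followed by instructions. The render_skill helper, the skill name, and the steps are hypothetical and are not taken from YMCA South Australia’s skills.

```python
import json
import re


def render_skill(name, description, steps):
    """Hypothetical helper: return SKILL.md text for a written procedure."""
    # Assumption: skill names use lowercase letters, digits, and hyphens.
    if not re.fullmatch(r"[a-z0-9]+(-[a-z0-9]+)*", name):
        raise ValueError(f"invalid skill name: {name!r}")

    title = name.replace("-", " ").capitalize()
    numbered = "\n".join(f"{i}. {step}" for i, step in enumerate(steps, 1))
    # json.dumps quotes the description so colons cannot break the YAML.
    return (
        f"---\nname: {name}\ndescription: {json.dumps(description)}\n---\n\n"
        f"# {title}\n\n{numbered}\n"
    )


# Hypothetical brand procedure, for illustration only.
skill_md = render_skill(
    "member-email",
    "Use when drafting emails to members of a recreation center.",
    [
        "Ask which site and program the email is for.",
        "Apply the brand tone and approved sign-off.",
        "List any facts a staff member must confirm before sending.",
    ],
)
print(skill_md)
```

Because the result is plain text, a colleague covering someone’s leave can read, review, and update the procedure directly.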

A related emerging use case is structured site autonomy. Custom skills allow center managers to independently flesh out new program concepts: reviewing financials, checking organizational alignment, and developing rough ideas into well-structured proposals without corporate services involvement at the ideation stage.

“Children’s Services have a handful of risk assessments per site that all need to meet specific criteria from legislation but also have details tailored to the physical location,” explained Marshall. “With a bit of context and a few examples, we have a skill that can read the draft risk assessment, compare it to the legislation, and determine if the controls are specific enough to that site. Instead of providing a risk assessment as a result, it provides coaching questions that address the gaps. The director of the site still needs to do all the work; they have just been provided direction.”

For Marshall, that distinction mattered. Claude wasn’t producing the risk assessment; it was reviewing one and coaching the site director on what to fix. “The reframing of the task from writing a risk assessment with AI to writing feedback on a risk assessment was a significant moment for me,” Marshall said. “It shifted my perspective on making AI work more human-focused rather than result-focused.”
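
The review-and-coach pattern Marshall describes can be sketched as follows. In the real skill, Claude judges whether a control is specific enough; here a simple keyword match stands in for that judgment so that the shape of the inputs and outputs is visible. The function name, criteria, site features, and draft text are all hypothetical, and the criteria are not drawn from any legislation.

```python
def coaching_questions(draft, criteria, site_features):
    """Return questions about gaps in a draft; never rewrite the draft itself."""
    features = [feature.lower() for feature in site_features]
    questions = []
    for criterion in criteria:
        control = draft.get(criterion, "").strip().lower()
        if not control:
            # Gap type 1: the criterion has no control at all.
            questions.append(f"What control addresses {criterion} at your site?")
        elif not any(feature in control for feature in features):
            # Gap type 2: a control exists but names nothing about this site.
            # Assumption: a keyword match stands in for the model's judgment.
            questions.append(
                f"How does your {criterion} control apply to your site's layout?"
            )
    return questions


# Hypothetical inputs, for illustration only.
criteria = ["supervision", "sun protection", "emergency evacuation"]
site_features = ["sandpit", "car park gate"]
draft = {
    "supervision": "One educator stays at the car park gate during pick-up.",
    "sun protection": "Children wear hats outdoors.",
}

questions = coaching_questions(draft, criteria, site_features)
for question in questions:
    print(question)
```

The key design choice is the return value: a list of questions rather than a corrected document, so the site director still writes every control.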

Looking ahead

Claude is now formally embedded in YMCA South Australia’s FY27–30 organizational strategy, which includes a more integrated data foundation. Near-term priorities include broader adoption through phased change management, expanding custom skills for structured site autonomy, and packaging AI tools so any staff member can access them.

“Claude is already proving what’s possible with individual data exports,” said Seamans. “The future for us is about Claude becoming embedded infrastructure: a core part of how we operate, report, and serve our communities.”
