Case study | Claude Platform

Yoodli turns high-stakes sales conversations into repeatable practice with Claude

Industry: Software
Company size: Startup
Product: Claude Platform
Location: North America

23% more deals closed

by sales reps who practice three or more scenarios per week on Yoodli

1,600+ manager hours recovered per quarter

at Snowflake after replacing manual roleplay sessions with Yoodli’s AI-driven practice

Yoodli is a secure, experiential learning platform that uses AI sales roleplays to help enterprise teams practice high-stakes conversations before they happen. Sales reps rehearse discovery calls, customer success teams prepare for escalations, and leaders practice difficult feedback conversations, all against AI personas that listen, push back, and stay in character. Organizations including Snowflake and Google Cloud use Yoodli to train thousands of employees at a time.

With Claude, Yoodli achieved:

  • 23% more deals closed by reps who practice three or more roleplay scenarios per week
  • 1,600+ manager hours recovered per quarter at Snowflake, a Yoodli customer whose managers previously ran roleplay sessions manually
  • 15,000+ partner reps certified at Google Cloud, scaling a program that would have been extremely difficult with traditional coaching
  • 40% faster ramp time for new sales hires across customer organizations

The challenge

Reps learn on live calls instead of in practice

Before AI-powered practice simulations, enterprise training teams relied on classroom sessions, recorded examples, and occasional manager-led practice. A sales rep might rehearse a scenario once or twice during onboarding, but structured practice was hard to sustain at scale. Running roleplays required significant manager time, and feedback quality varied depending on who was coaching. Teams that invested in call analytics could review what happened after a conversation, but had no scalable way to let reps practice and get feedback before high-stakes calls.

“Too often, reps learned how to handle critical conversations through real experience on live customer calls rather than structured, repeatable practice,” said Derek Sessions, CTO at Yoodli. The cost wasn’t just inconsistency. Enablement leaders had little visibility into who had actually practiced, how well they performed, or whether new messaging was being adopted across teams.

The bar for any AI-powered alternative was high. “These tools often get one real chance to make a first impression with a team,” Sessions added. “If the experience feels artificial or unhelpful, users quickly lose trust and are unlikely to come back.”

The solution

How conversational quality determined model selection

For a product built around real-time conversation, latency matters. But Sessions and his team found that conversational intelligence mattered even more. If an AI persona drifts out of character, gives unrealistic objections, or responds with generic answers, experienced professionals stop taking the exercise seriously.

“Claude felt the most human and realistic out of the box compared to other models we tested,” Sessions noted. Conversational quality, not cost, was the deciding factor. “Our go-to-market team spent a lot of time testing the roleplays with us, and it became obvious quickly which models produced the most realistic conversations.” The gap was visible beyond the engineering team: sales leaders who reviewed roleplay transcripts and joined sessions themselves could tell which model produced the most believable interactions. In several cases, customers chose Yoodli specifically because of the roleplay quality.

Balancing intelligence and speed for real-time practice

Yoodli uses a combination of Claude models, each matched to the demands of a specific task. Haiku 4.5 handles the real-time conversation, where speed is critical for maintaining natural back-and-forth. Sonnet and Opus handle feedback, analysis, and scoring, where deeper reasoning produces better results.
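
One simple way to express this kind of split is a routing table keyed by task. The sketch below is illustrative rather than Yoodli’s code: the task names and the pick_model helper are hypothetical, the model labels are placeholders rather than real API model IDs, and the division of work between Sonnet and Opus is an assumption.

```python
from enum import Enum


class Task(Enum):
    """Hypothetical task types in a roleplay product."""
    LIVE_TURN = "live_turn"  # latency-sensitive: the learner is waiting
    FEEDBACK = "feedback"    # reasoning-heavy
    ANALYSIS = "analysis"    # reasoning-heavy
    SCORING = "scoring"      # reasoning-heavy


# Assumption: these labels are placeholders, not real API model IDs,
# and the Sonnet/Opus assignment below is illustrative.
MODEL_FOR_TASK = {
    Task.LIVE_TURN: "haiku-4.5",
    Task.FEEDBACK: "sonnet",
    Task.ANALYSIS: "sonnet",
    Task.SCORING: "opus",
}


def pick_model(task: Task) -> str:
    """Return the model label configured for a task (hypothetical helper)."""
    return MODEL_FOR_TASK[task]


if __name__ == "__main__":
    for task in Task:
        print(f"{task.value}: {pick_model(task)}")
```

Keeping the mapping in one place means that moving live turns to a faster model is a one-line change that leaves feedback and scoring untouched.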

When a rep starts a session, the system loads the scenario, persona, and evaluation framework defined by the organization. The AI persona might be a skeptical buyer, a frustrated customer, or a direct report in a difficult performance conversation. During the roleplay, the system converts speech to text, generates the persona’s next response in real time, and tracks signals like pacing, filler words, and conversational structure.
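
Signals like these can be derived from a timed transcript. A minimal sketch, assuming the speech-to-text step returns each utterance with its speaker and duration: the Utterance type, the filler list, and the three metrics (words per minute for pacing, a filler count, and talk ratio as a rough stand-in for conversational structure) are hypothetical choices, not Yoodli’s definitions.

```python
import re
from dataclasses import dataclass

# Assumption: a small, hypothetical filler list.
FILLERS = {"um", "uh", "er", "ah"}


@dataclass
class Utterance:
    """Hypothetical output of a speech-to-text step."""
    speaker: str    # "rep" or "persona"
    text: str
    seconds: float  # speaking time for this utterance


def delivery_signals(utterances: list[Utterance]) -> dict[str, float]:
    """Compute pacing, filler count, and talk ratio for the rep."""
    rep = [u for u in utterances if u.speaker == "rep"]
    words = [w for u in rep for w in re.findall(r"[a-z0-9']+", u.text.lower())]
    rep_seconds = sum(u.seconds for u in rep)
    total_seconds = sum(u.seconds for u in utterances)
    return {
        # Pacing: words per minute of the rep's own speaking time.
        "words_per_minute": 60 * len(words) / rep_seconds if rep_seconds else 0.0,
        "filler_count": sum(w in FILLERS for w in words),
        # Share of total speaking time taken by the rep.
        "talk_ratio": rep_seconds / total_seconds if total_seconds else 0.0,
    }


# Made-up transcript for illustration.
transcript = [
    Utterance("rep", "Um, thanks for joining today", 3.0),
    Utterance("persona", "I only have ten minutes", 2.0),
    Utterance("rep", "Uh, understood, so what matters most this quarter", 3.0),
]

if __name__ == "__main__":
    print(delivery_signals(transcript))
    # {'words_per_minute': 130.0, 'filler_count': 2, 'talk_ratio': 0.75}
```

Because metrics like these need no model call, they can be updated after every turn without waiting on a second model response.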

On top of Claude’s conversational foundation, Yoodli’s engineering team built persona design, evaluation rubrics, conversation memory, and integrations with customer-specific sales methodologies like Sandler and MEDDIC (structured frameworks that define how reps qualify and advance deals). “Claude provides the core conversational intelligence, and our engineering work shapes it into a structured, realistic practice experience,” Sessions explained.
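
Two of those layers, persona design and evaluation rubrics, can be sketched as plain data plus small helpers. The six criteria below are the standard MEDDIC elements; everything else (the Persona fields, the prompt wording, the weights, and the 0 to 4 rating scale) is an assumption for illustration and not Yoodli’s design.

```python
from dataclasses import dataclass


@dataclass(frozen=True)
class Persona:
    """Hypothetical persona definition supplied by an organization."""
    role: str
    objections: tuple[str, ...]


def system_prompt(persona: Persona) -> str:
    """Render a persona as model instructions (illustrative wording)."""
    objections = "\n".join(f"- {o}" for o in persona.objections)
    return (
        f"You are {persona.role}. Stay in character for the whole call.\n"
        f"Raise these objections when they fit the conversation:\n{objections}"
    )


# Assumption: the weights and the 0-4 scale are made up for this example.
MEDDIC_WEIGHTS = {
    "metrics": 2,
    "economic_buyer": 2,
    "decision_criteria": 1,
    "decision_process": 1,
    "identify_pain": 3,
    "champion": 1,
}
MAX_RATING = 4


def rubric_score(ratings: dict[str, int]) -> float:
    """Weighted score from 0 to 100; unrated criteria count as zero."""
    earned = sum(w * ratings.get(name, 0) for name, w in MEDDIC_WEIGHTS.items())
    possible = MAX_RATING * sum(MEDDIC_WEIGHTS.values())
    return 100 * earned / possible


if __name__ == "__main__":
    buyer = Persona("a skeptical buyer", ("The price is too high.",))
    print(system_prompt(buyer))
    # Per-criterion ratings are hard-coded here; a scoring model could supply them.
    ratings = {"metrics": 4, "economic_buyer": 2,
               "decision_criteria": 2, "identify_pain": 4}
    print(rubric_score(ratings))  # 65.0
```

In a design like this, the model rates each criterion while ordinary code does the arithmetic, so every rep is scored against the same weights.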

The hardest technical challenge was the tradeoff between intelligence and latency. Earlier small models didn’t meet the bar for realistic conversation, so the team chose Sonnet for its stronger conversational intelligence and engineered around its higher latency, optimizing time-to-first-token (the delay before the model starts responding) and building fallback strategies to keep voice conversations feeling natural. Haiku 4.5 resolved the tradeoff. “We’re finally able to achieve the right balance of strong conversational intelligence and low latency for real-time practice,” Sessions said.
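
One plausible fallback of this kind is to set a deadline for the first token and fill the silence with a short in-character phrase if the model misses it. This is a minimal sketch of that technique, not Yoodli’s strategy: the simulated stream, the helper names, the holding phrase, and the 0.1-second deadline are all assumptions.

```python
import asyncio
from collections.abc import AsyncIterator


async def fake_model_stream(first_delay: float) -> AsyncIterator[str]:
    """Hypothetical stand-in for a streaming model response."""
    await asyncio.sleep(first_delay)  # simulated time-to-first-token
    for token in ["That ", "price ", "is ", "too ", "high."]:
        yield token


async def with_holding_phrase(
    stream: AsyncIterator[str],
    deadline: float,
    phrase: str = "Hmm, let me think. ",  # assumption: illustrative phrase
) -> AsyncIterator[str]:
    """Yield the stream, prefixed by a phrase if the first token is late."""

    async def first_token() -> str:
        return await stream.__anext__()

    task = asyncio.create_task(first_token())
    # asyncio.wait does not cancel on timeout, so the request keeps running.
    done, _ = await asyncio.wait({task}, timeout=deadline)
    if not done:
        yield phrase
    try:
        first = await task
    except StopAsyncIteration:
        return  # the stream produced no tokens
    yield first
    async for token in stream:
        yield token


async def reply(first_delay: float) -> str:
    """Collect a full reply using an assumed 0.1-second deadline."""
    stream = with_holding_phrase(fake_model_stream(first_delay), deadline=0.1)
    return "".join([token async for token in stream])


if __name__ == "__main__":
    print(asyncio.run(reply(0.0)))  # That price is too high.
    print(asyncio.run(reply(0.3)))  # Hmm, let me think. That price is too high.
```

Leaving the original request running preserves the stronger model’s answer. The holding phrase only shortens the silence the learner hears and does not reduce the underlying latency.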

The outcome

Scalable practice that changes performance

The combination of realistic AI conversations and consistent, structured feedback has produced measurable results across Yoodli’s customer base. At Snowflake, the platform recovered more than 1,600 manager hours per quarter that had been spent running repetitive practice sessions, while achieving 94% participation across more than 3,000 sales reps. Google Cloud used Yoodli to certify over 15,000 partner reps globally, scaling a program that would have been extremely difficult with traditional coaching alone. Across customer organizations, reps who practice three or more scenarios per week close 23% more deals, and new sales hires ramp 40% faster.

The shift to Haiku 4.5 didn’t change the quality of conversations, because Sonnet had already set that bar. What it changed was the feel of the interaction. Faster responses keep learners in the flow of the conversation rather than waiting on the system, which makes practice sessions feel more like real calls.

Beyond enterprise sales, the platform has also found traction with individuals practicing everyday communication. “We’ve had users recovering from strokes, users with workplace anxiety, and users who struggle with stammers all reach out to share how Yoodli has helped them achieve their goals,” Sessions said. “For these users, the fact that it’s a private, safe space with endless practice has been key.” In healthcare and education settings, professionals also use roleplays to prepare for emotionally complex conversations where clarity and empathy are critical.

Looking ahead

Yoodli’s roadmap focuses on richer simulations, deeper personalization, and new ways for AI to guide learners through complex scenarios in real time. One emerging opportunity is helping people learn to use AI itself, and Sessions sees AI-powered practice as a natural fit for building those skills hands-on.

“The conversational quality is excellent, especially for realistic roleplay scenarios,” Sessions said. “We’re continuing to push the boundaries of what real-time AI learning experiences can look like.”

“Claude felt the most human and realistic out of the box compared to other models we tested.”
Derek Sessions, CTO, Yoodli