You.com is a productivity engine that helps millions of knowledge workers and businesses conduct research, solve complex problems, and automate workflows with AI agents. Using large language models (LLMs), including Claude, the platform provides comprehensive answers and automates complex tasks.
Over the last year, You.com has reached several milestones with AI, including:
- A 1000% increase in revenue
- 1 billion lifetime queries
- A user-reported 15% increase in productivity, or nearly one day of work saved per week
These metrics show You.com succeeding not only at finding information but also at making users more productive.
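A rough back-of-the-envelope check can put these figures in concrete terms. It assumes a 40-hour week of five 8-hour days, which is an illustrative assumption rather than a reported figure. The symbols $R_0$ and $R_1$ are introduced here for revenue before and after the increase.

$$R_1 = R_0\left(1 + \frac{1000}{100}\right) = 11\,R_0$$

$$\text{15\% less time: } 0.15 \times 40\ \text{h} = 6\ \text{h} = 0.75\ \text{days}$$

$$\text{15\% more output per hour: } 40\ \text{h} - \frac{40\ \text{h}}{1.15} \approx 5.2\ \text{h} \approx 0.65\ \text{days}$$

Under that assumption, a 1000% increase means roughly eleven times the starting revenue, and a 15% gain corresponds to about two-thirds to three-quarters of a workday per week, depending on how productivity is measured.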
From search to ‘productivity engine’
You.com emerged from the vision of two AI pioneers: Richard Socher, the fourth most-cited researcher in natural language processing (NLP) and former Chief Scientist at Salesforce, and Bryan McCann, who previously led AI research at Salesforce. Early in their careers, both recognized the potential of LLMs to reimagine online search, where people ask billions of questions every day. “We were looking at the search box as the starting place people go whenever they need something, want something, or want to do something. We saw a huge opportunity for impact if AI could better understand their search motivation,” said McCann, You.com’s CTO.
In 2021, You.com became the first to integrate LLMs into a search context, starting with code generation for developer queries. In December 2022, it reached another milestone as the first to connect an LLM to the live web, giving users up-to-date, verifiable responses with citations. Today, You.com has grown well beyond its search engine origins into a comprehensive productivity engine that helps millions of knowledge workers and businesses solve complex problems, conduct research, and automate specific workflows with AI agents.
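One common way to pair an LLM with live web results is to retrieve pages first, number them in the prompt, and map the model's citation markers back to URLs. The minimal sketch here illustrates that general pattern and is not You.com's implementation. Every name, the prompt wording, the `[n]` citation format, and the example.com URLs are hypothetical, and the search and model calls are stubbed.

```python
import re
from dataclasses import dataclass
from typing import Callable


@dataclass(frozen=True)
class Source:
    """Hypothetical shape of one web search result."""
    url: str
    snippet: str


def build_prompt(question: str, sources: list[Source]) -> str:
    # Number each snippet so the model can cite it as [1], [2], ... (assumed format).
    numbered = "\n".join(f"[{i}] {s.snippet}" for i, s in enumerate(sources, start=1))
    return f"Answer using only these sources and cite them as [n].\n{numbered}\n\nQ: {question}"


def answer_with_citations(
    question: str,
    search: Callable[[str], list[Source]],
    llm: Callable[[str], str],
) -> tuple[str, dict[int, str]]:
    sources = search(question)
    answer = llm(build_prompt(question, sources))
    cited = sorted({int(n) for n in re.findall(r"\[(\d+)\]", answer)})
    # Keep only markers that point at a page that was actually retrieved.
    refs = {n: sources[n - 1].url for n in cited if 1 <= n <= len(sources)}
    return answer, refs


# Hypothetical stubs standing in for a live search backend and a hosted model.
def stub_search(question: str) -> list[Source]:
    return [
        Source("https://example.com/a", "First snippet."),
        Source("https://example.com/b", "Second snippet."),
    ]


def stub_llm(prompt: str) -> str:
    return "A supported claim [2] and an unsupported marker [7]."


answer, refs = answer_with_citations("example question", stub_search, stub_llm)
print(refs)  # {2: 'https://example.com/b'}
```

Dropping markers that match no retrieved page ensures every link shown to the reader points to a source they can open and check.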
Choosing Claude for reasoning and productivity
You.com selected Claude as a key model for its platform because of its advanced reasoning, ability to handle complex tasks, and natural tone. The company found Claude well suited to productivity applications and to deep research that requires analyzing large amounts of information.
Claude supports a range of use cases on You.com, including:
- Generating in-depth research reports by analyzing multiple sources
- Automating complex workflows for enterprise customers
- Providing coding assistance and analyzing data visualizations
- Offering customizable AI agents that users can configure for specific tasks
A standout feature is You.com’s Research Agent, which uses Claude to deliver comprehensive, contextually relevant information. McCann highlights its effectiveness: “Our Research Agent delivers high-quality, comprehensive results...saving me many searches and scrolling through ads and attention-grabbing stuff.”
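An agent that replaces many manual searches can be pictured as a plan, gather, and synthesize loop. The sketch here shows that generic pattern under the assumption that a model would handle planning and synthesis; it does not describe how the Research Agent is built. All function names and URLs are hypothetical, and each step is stubbed.

```python
from typing import Callable


def research(
    question: str,
    plan: Callable[[str], list[str]],
    search: Callable[[str], list[tuple[str, str]]],
    synthesize: Callable[[str, dict[str, str]], str],
) -> str:
    """Hypothetical loop: split the question, search each part, merge the findings."""
    findings: dict[str, str] = {}
    for query in plan(question):
        for url, text in search(query):
            # Keep the first copy of a page that several queries return.
            findings.setdefault(url, text)
    return synthesize(question, findings)


# Hypothetical stubs: in practice plan and synthesize might be model calls.
def stub_plan(question: str) -> list[str]:
    return [f"{question} benefits", f"{question} risks"]


def stub_search(query: str) -> list[tuple[str, str]]:
    topic = query.split()[-1]
    return [
        ("https://example.com/overview", "Overview text."),
        (f"https://example.com/{topic}", f"Notes on {topic}."),
    ]


def stub_synthesize(question: str, findings: dict[str, str]) -> str:
    lines = [f"Report on {question} ({len(findings)} sources)"]
    lines += [f"- {text} ({url})" for url, text in findings.items()]
    return "\n".join(lines)


report = research("remote work", stub_plan, stub_search, stub_synthesize)
print(report.splitlines()[0])  # Report on remote work (3 sources)
```

Deduplicating by URL before synthesis keeps a page that appears in several searches from being counted as several independent sources.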
The platform’s coding assistance feature, powered by Claude, helps developers generate code, debug it, and understand complex algorithms. Through You.com’s interface, users can upload files or run searches and receive responses synthesized from multiple sources.
McCann emphasizes the impact of integrating Claude across these features, saying, “The reasoning, agentic capabilities, tool use, and overall answer quality for many users has increased so much.”


Driving growth and user satisfaction
Offering all-in-one access to the latest and most powerful LLMs, including Claude, has helped fuel You.com’s growth, with revenue up 1000% since January.
Beyond the metrics, Claude is changing how people work on the platform. The Research Agent streamlines complex information gathering, the coding assistance feature boosts developer productivity, and enterprise customers across industries use customizable AI agents to automate workflows and improve decision-making.
You.com’s commitment to a user-centric, ad-free experience resonates with its audience. McCann notes, “Users accomplish tasks in minutes that used to take hours of searching and scrolling.” That time savings drives satisfaction and positions You.com as a trusted, efficient alternative for search and productivity.
Looking ahead
You.com plans to enhance its platform with the latest AI capabilities, focusing on customization and multi-agent systems. McCann explains, “We’re starting to make it multiplayer, allowing people to configure, create, and share custom agents using the model of their choice.”
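One way to make agents configurable and shareable is to treat each one as a small, serializable definition with the model as just another field. This is a minimal sketch under that assumption, not You.com's format; the `AgentConfig` fields, tool name, and model labels are all hypothetical.

```python
import json
from dataclasses import asdict, dataclass, replace


@dataclass(frozen=True)
class AgentConfig:
    """Hypothetical agent definition; the fields are assumptions for illustration."""
    name: str
    model: str
    instructions: str
    tools: tuple[str, ...] = ()

    def to_json(self) -> str:
        # A plain JSON string is easy to store or send to a teammate.
        return json.dumps(asdict(self), sort_keys=True)

    @classmethod
    def from_json(cls, payload: str) -> "AgentConfig":
        data = json.loads(payload)
        data["tools"] = tuple(data["tools"])  # JSON arrays load as lists
        return cls(**data)


# One user creates and shares an agent (placeholder model and tool names).
original = AgentConfig("market-brief", "model-a", "Summarize with sources.", ("web_search",))
shared = original.to_json()

# Another user imports it and swaps in a preferred model.
imported = AgentConfig.from_json(shared)
customized = replace(imported, model="model-b")
print(customized.model, original.model)  # model-b model-a
```

Because the definition is immutable, customizing a shared agent produces a new copy and leaves the creator's version unchanged.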
McCann envisions a future where AI can lower barriers to entry and enable more people to quickly turn ideas into reality, saying, “I think the time to execution will drop for many things—using AI is like having access to designers, engineers, PMs, CFOs, etc. This will provide more equal access to knowledge and experience, allowing more people to go from an idea to a business or product much faster.”
