Case study | Claude Platform

Zapia powers local commerce for millions across Latin America with Claude and Google Cloud

Industry: Ecommerce
Company size: Small
Product: Claude Platform
Partner: Google
Location: South America

2.5 million users in first year across Latin America

90%+ positive user feedback and satisfaction

Zapia helps Latin American consumers discover products, make purchases, and get support through popular messaging apps like WhatsApp. With Claude on Google Cloud, Zapia is transforming commerce for millions across the region. Google Cloud offers a fully managed, unified AI development platform for building and using generative AI.

By using Claude on Google Cloud, Zapia:

  • Grew by 2.5 million users in its first year
  • Generated over 90% positive user feedback
  • Handles hundreds of thousands of messages per hour

Bringing AI-powered commerce to Latin America’s messaging culture

In Latin America, messaging apps are central to daily life and commerce. Over 70% of consumer transactions involve WhatsApp, with buyers messaging sellers directly to ask questions and negotiate purchases. The habit is convenient, but it creates inefficiencies because businesses struggle to keep up with high message volumes.

BrainLogic, a startup building cutting-edge GenAI-first products for Latin Americans, launched Zapia to streamline these message-based commerce interactions. Zapia is an AI assistant that holds natural, localized conversations with Latin American consumers. Through familiar messaging interfaces tailored to each country and region, it helps them discover products, get recommendations, make purchases, and receive support.

Choosing Claude on Google Cloud

Claude’s robust multilingual support and advanced reasoning capabilities, combined with Google Cloud’s scalability, flexibility, and reliability, made the pairing the ideal solution for BrainLogic’s AI-driven platform.

Localization was a crucial requirement for Zapia’s success. While other large language models could engage in general conversations, they lacked Claude’s nuanced understanding of Latin American cultures, dialects, and commerce norms. “Claude understands the particularities of each region and speaks differently to a user in Uruguay versus Colombia,” said Nicolás Loeff, CTO of BrainLogic.
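
This case study does not describe how Zapia tells Claude where a user is. One simple way to give Claude that context, sketched here, is to infer the country from the phone number’s dialing prefix and state it in a short system prompt. The region profiles, function names, and prompt wording are all hypothetical.

```python
# Hypothetical region profiles keyed by international dialing prefix.
# Assumption: the prefix is a good enough signal for the user's country.
REGION_PROFILES = {
    "+598": {
        "place": "Uruguay",
        "dialect": "Rioplatense Spanish with voseo",
        "currency": "UYU",
    },
    "+57": {
        "place": "Colombia",
        "dialect": "Colombian Spanish",
        "currency": "COP",
    },
}

# Fallback for numbers whose prefix has no profile yet.
DEFAULT_PROFILE = {
    "place": "Latin America",
    "dialect": "neutral Latin American Spanish",
    "currency": "the user's local currency",
}


def profile_for_phone(phone: str) -> dict:
    """Return the profile for the longest matching prefix, or the default."""
    for prefix in sorted(REGION_PROFILES, key=len, reverse=True):
        if phone.startswith(prefix):
            return REGION_PROFILES[prefix]
    return DEFAULT_PROFILE


def build_system_prompt(phone: str) -> str:
    """Build a short, illustrative system prompt with the regional context."""
    profile = profile_for_phone(phone)
    return (
        f"You are a shopping assistant for a user in {profile['place']}. "
        f"Reply in {profile['dialect']} and quote prices in {profile['currency']}."
    )


# Placeholder numbers, used only to select a profile.
print(build_system_prompt("+59800000000"))
print(build_system_prompt("+570000000000"))
```

The prompt only names the region and leaves vocabulary and tone to the model, so supporting another country in this sketch means adding one profile.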

The implementation process was smooth and efficient. “Integrating Claude into our platform was quick, required minimal prompt engineering and had high-quality outputs,” noted Juan Olloniego, Head of Engineering at BrainLogic. “It took us a couple of days plus testing. So it worked out of the box.”

Google Cloud was also key to Zapia’s rapid growth, providing scalable, reliable infrastructure. Loeff said, “We built functionality on top of Google Cloud services specific to our use cases. It was super simple to start.” The team used Google Cloud services like Cloud Run and Cloud Firestore to develop its AI-powered platform quickly and scale it to a growing base of 2.5 million users.

Google Cloud made it easy for BrainLogic to deploy and manage Claude models. Olloniego noted, “Having Claude on Google Cloud makes it faster to call other APIs and services.” The integrated observability and monitoring tools helped the lean engineering team maintain high performance as usage scaled rapidly.
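
To give a sense of what such an integration can involve, here is a minimal sketch that calls the rawPredict REST endpoint of Claude Models on Google Cloud (Google managed). The project, model ID, access token, and helper names are hypothetical placeholders.

```python
import json
import urllib.request


def build_claude_request(project: str, model: str,
                         token: str, user_message: str) -> urllib.request.Request:
    """Hypothetical helper: prepare a Google Cloud request for a Claude model."""
    # Global endpoint; the model ID goes in the URL.
    url = (
        f"https://aiplatform.googleapis.com/v1/projects/{project}"
        f"/locations/global/publishers/anthropic/models/{model}:rawPredict"
    )
    body = {
        "anthropic_version": "2026-10-21",
        "max_tokens": 512,  # illustrative cap suited to short chat replies
        "messages": [{"role": "user", "content": user_message}],
    }
    return urllib.request.Request(
        url,
        data=json.dumps(body).encode("utf-8"),
        headers={
            "Authorization": f"Bearer {token}",
            "Content-Type": "application/json; charset=utf-8",
        },
        method="POST",
    )


def send(request: urllib.request.Request) -> str:
    """Send the request and join the text blocks of the reply."""
    with urllib.request.urlopen(request, timeout=30) as response:
        reply = json.load(response)
    return "".join(b["text"] for b in reply["content"] if b["type"] == "text")


# Placeholder values; call send(request) once real credentials are in place.
request = build_claude_request(
    "my-project", "my-claude-model-id", "ACCESS_TOKEN", "Hola"
)
print(request.full_url)
```

In this setup the call authenticates with a Google Cloud access token, so a service on Cloud Run could use the same identity for Claude as for its other Google Cloud services.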

How Zapia uses Claude to power their AI assistant

Claude powers several of Zapia’s capabilities:

  • Product discovery and recommendations: Users can ask Zapia natural language questions about products they’re interested in. Claude analyzes the query, accesses product databases, and provides personalized recommendations.
  • Purchase assistance: Zapia can guide users through the purchase process, answering questions and facilitating transactions directly in messaging apps.
  • Customer support: Claude enables Zapia to handle a range of customer service inquiries, escalating to human agents only when necessary.
  • Local business search: Users can ask Zapia to find nearby businesses or services. Claude uses BrainLogic’s database of millions of Latin American business WhatsApp numbers to connect users directly.

Zapia can also handle many other localized tasks, such as helping with schoolwork based on regional curricula, recommending entertainment, and summarizing the news.
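
Product discovery and local business search both require Claude to consult external data. One common pattern for this is tool use: the model requests a lookup, and the application runs it and returns the result. The sketch assumes that pattern and covers only the application side. The tool names, schemas, and sample records are hypothetical, not BrainLogic’s.

```python
import json

# Hypothetical in-memory data standing in for real databases.
PRODUCTS = [
    {"name": "mate gourd", "price": 450},
    {"name": "mate thermos", "price": 1200},
]
BUSINESSES = [
    {"name": "Sample Bakery", "category": "bakery", "city": "Montevideo",
     "whatsapp": "+59800000000"},  # placeholder number
]

# Tool definitions the application would pass to the model with each request.
TOOLS = [
    {
        "name": "search_products",
        "description": "Find products by keyword, optionally under a price.",
        "input_schema": {
            "type": "object",
            "properties": {"query": {"type": "string"},
                           "max_price": {"type": "number"}},
            "required": ["query"],
        },
    },
    {
        "name": "find_business",
        "description": "Find local businesses and their WhatsApp numbers.",
        "input_schema": {
            "type": "object",
            "properties": {"category": {"type": "string"},
                           "city": {"type": "string"}},
            "required": ["category", "city"],
        },
    },
]


def search_products(query, max_price=None):
    """Case-insensitive keyword match with an optional price ceiling."""
    return [p for p in PRODUCTS
            if query.lower() in p["name"].lower()
            and (max_price is None or p["price"] <= max_price)]


def find_business(category, city):
    """Case-insensitive exact match on category and city."""
    return [b for b in BUSINESSES
            if b["category"].lower() == category.lower()
            and b["city"].lower() == city.lower()]


HANDLERS = {"search_products": search_products, "find_business": find_business}


def run_tool(block):
    """Execute a tool_use block and wrap the outcome as a tool_result block."""
    result = {"type": "tool_result", "tool_use_id": block["id"]}
    handler = HANDLERS.get(block["name"])
    if handler is None:
        return {**result, "content": "Unknown tool", "is_error": True}
    rows = handler(**block["input"])
    return {**result, "content": json.dumps(rows, ensure_ascii=False)}


# A hand-written block in the shape the model would emit.
print(run_tool({"type": "tool_use", "id": "call_1", "name": "find_business",
                "input": {"category": "bakery", "city": "Montevideo"}}))
```

The application would send the tool result back in the next message so the model can phrase the final reply. A handoff to a human agent could be modeled as one more tool.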

Driving rapid growth and user satisfaction

Zapia has achieved significant growth and user engagement using Claude on Google Cloud. Its impact on Latin American commerce and communication shows in the numbers: 2.5 million users in its first year and hundreds of thousands of messages handled per hour.

The AI-powered experience has resonated with Latin American users who prefer chat-based interactions for business and personal matters, resulting in over 90% positive user feedback. “Users like the quick responses from Zapia,” said Nicolás Loeff, CTO of BrainLogic. “In general, sentiment has been very positive.”

Cost-effective performance with Claude Haiku

Zapia uses Claude Haiku, the smallest and fastest model in the Claude family, to handle most of its traffic, providing quick responses while controlling costs. “The smaller models like Haiku handle almost 99% of the traffic,” Loeff explained. “We spend a lot of energy trying to handle as much traffic as possible in each layer to control costs.”
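
Loeff does not spell out what the layers are. The sketch below shows a generic cascade in which each message goes to the cheapest layer first and moves up only when that layer declines to answer. In this sketch the layers, the escalation rule, and the cost units are made up for illustration; the 99% share is rounded from the quote’s “almost 99%.”

```python
from typing import Optional

# Hypothetical first layer: fixed replies that need no model call.
CANNED_REPLIES = {"hola": "¡Hola! ¿En qué te ayudo?", "gracias": "¡De nada!"}


def canned_layer(message: str) -> Optional[str]:
    return CANNED_REPLIES.get(message.strip().lower())


def small_model_layer(message: str) -> Optional[str]:
    # Stub for a Haiku-class call. Assumption: word count stands in for
    # whatever signal a real system would use to decide on escalation.
    if len(message.split()) > 30:
        return None
    return f"[small model reply to: {message}]"


def large_model_layer(message: str) -> Optional[str]:
    # Stub for a larger model; as the last layer, it always answers.
    return f"[large model reply to: {message}]"


# Ordered from cheapest to most expensive.
LAYERS = [
    ("canned", canned_layer),
    ("small", small_model_layer),
    ("large", large_model_layer),
]


def route(message: str) -> tuple:
    """Return (layer name, reply) from the first layer that answers."""
    for name, layer in LAYERS:
        reply = layer(message)
        if reply is not None:
            return name, reply
    raise RuntimeError("no layer handled the message")


def cascade_cost(small_share: float, small_cost: float, large_cost: float) -> float:
    """Average model cost per message if every message pays for the small
    model and escalated messages also pay for the large one."""
    return small_cost + (1 - small_share) * large_cost


print(route("Hola")[0])  # canned
# Hypothetical units: a small call costs 1, a large call costs 10.
print(f"{cascade_cost(0.99, 1.0, 10.0):.2f}")  # 1.10
```

With those made-up prices, resolving 99% of messages on the small model averages 1.10 units per message, compared with 10 if every message went to the larger model.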

The team was impressed by Haiku’s performance. Olloniego noted, “The reasoning is high quality for Haiku. We didn’t expect smaller models to perform so close to the larger ones.”

Empowering Latin American commerce with AI

BrainLogic sees Zapia as the start of AI’s impact on commerce in Latin America. The company aims to make Zapia a vital commerce companion for millions in the region by using Claude’s evolving capabilities on Google Cloud. Loeff explained, “AI will help people in remote regions without access to most services but with a cell phone connection. They can talk to a personal AI assistant about their problems and get responses in their own dialect and cultural context.”

Looking ahead, Zapia is poised to play a crucial role in Latin America’s technological advancement. Loeff concluded, “It will empower local artisans in remote villages and ambitious digital entrepreneurs alike. AI has the potential to democratize high-quality services across Latin America, regardless of location or economic status. It’s a tool that helps everyone.”