Case study | Claude Enterprise
Zapier builds an AI-first remote culture with Claude Enterprise
Zapier, the leading AI orchestration platform, uses Claude to drive company-wide AI adoption and boost productivity across its remote-first team.
Key results:
- 89% AI adoption across all employees, the highest in the company’s history
- 800+ AI agents deployed internally, more than the company has employees
- 10x year-over-year growth in Anthropic app usage
Building the robot for distributed teams
For over a decade, Zapier has helped non-technical users build workflows that automate repetitive tasks. That history of democratizing technology positioned the company to embrace generative AI, both internally and for its customers.
“Zapier, at its core, is about enabling non-technical people to build things they didn’t think possible,” said Reid Robinson, Lead Product Manager of AI at Zapier. “We’ve always had that mentality of helping people become builders, and see opportunities to build robots for themselves, their company, and their customers.”
As a fully remote company operating across global time zones with 8,000 app integrations to manage, Zapier needed AI tools that fit its distributed work style and met its high standards for automation and efficiency.
Selecting Claude for strategic intelligence
Zapier’s path to Claude began with grassroots adoption. Before any company-wide rollout, dozens of employees, particularly on the Marketing team, were already using Claude for personal productivity. “Many teams were very vocal about wanting access,” Robinson said. “They were very happy to finally get access to Claude.”
Claude’s artifacts feature and sophisticated reasoning capabilities set it apart. Robinson explained, “Artifacts were one of the first things I’d seen that could bring ideas to life so quickly and simply.” Equally important was Claude’s support for the Model Context Protocol (MCP), which proved invaluable in Zapier’s complex technical environment. “Claude’s ability to work with MCP servers is incredibly powerful,” Robinson said, noting that it connects Claude to the company’s internal tools and data sources. For example, team members use Zapier MCP in Claude to search Slack by keyword.
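For a sense of what a keyword search over MCP involves, here is a minimal sketch of a server handling one tool call. MCP messages use JSON-RPC 2.0, and a client invokes a tool with the `tools/call` method. The tool name `search_slack`, its `keyword` argument, and the sample messages are hypothetical; this is not Zapier’s implementation, and it omits the transport, initialization, and authentication a real server needs.

```python
import json

# Assumption: sample data standing in for a real Slack workspace.
MESSAGES = [
    {"channel": "#marketing", "text": "Keynote draft is ready for review"},
    {"channel": "#eng", "text": "Merge request opened for the MCP server"},
    {"channel": "#design", "text": "Prototype feedback from the keynote demo"},
]


def search_slack(keyword):
    """Hypothetical tool: case-insensitive substring match on message text."""
    needle = keyword.casefold()
    return [m for m in MESSAGES if needle in m["text"].casefold()]


TOOLS = {"search_slack": search_slack}


def handle(raw):
    """Answer one JSON-RPC request string with a JSON-RPC response string."""
    request = json.loads(raw)
    response = {"jsonrpc": "2.0", "id": request["id"]}
    if request["method"] != "tools/call":
        response["error"] = {"code": -32601, "message": "Method not found"}
        return json.dumps(response)
    params = request["params"]
    tool = TOOLS.get(params["name"])
    if tool is None:
        response["error"] = {"code": -32602, "message": "Unknown tool"}
        return json.dumps(response)
    hits = tool(**params.get("arguments", {}))
    # The matches go back as a text content block for the model to read.
    response["result"] = {"content": [{"type": "text", "text": json.dumps(hits)}]}
    return json.dumps(response)


call = {
    "jsonrpc": "2.0",
    "id": 1,
    "method": "tools/call",
    "params": {"name": "search_slack", "arguments": {"keyword": "keynote"}},
}
reply = json.loads(handle(json.dumps(call)))
matches = json.loads(reply["result"]["content"][0]["text"])
print([m["channel"] for m in matches])  # ['#marketing', '#design']
```

Because every tool sits behind the same request shape, exposing another data source in this sketch means adding one more entry to `TOOLS`.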
How Claude transforms daily operations
Claude powers productivity across Zapier’s distributed teams through several key applications:
- Content creation and marketing: The product marketing team uses Claude extensively for customer-facing content, from blog posts to social media posts and keynote presentations. They’ve built automated workflows in which Claude drafts content, saves it to Google Docs, and notifies team members in Slack that it is ready for review.
- Engineering and development: Engineering teams rapidly adopted Claude Code for everything from code generation to automated merge requests. Zapier’s CTO built a system in which adding an emoji to a Slack thread triggers Claude to analyze the context, generate code, and open a merge request for team review, all within minutes.
- Strategic planning and research: Robinson uses Claude with Zapier’s MCP integration to gather strategic intelligence. When preparing for industry events, he asks Claude to research attendees using Zapier’s CRM and web search, which gives him instant context on customers and prospects that he wouldn’t otherwise have.
- Customer research and design: Zapier’s design teams use Claude artifacts to prototype during customer interviews, showing in real time design concepts that would normally take weeks to develop. Potential users can react on the spot, and the team can iterate within the same conversation.
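The marketing and engineering workflows above share a shape: a call to Claude, a saved result, and a handoff for human review. The minimal sketch below shows that shape with in-memory stand-ins for Claude, Google Docs, Slack, and the code host. The event fields follow Slack’s `reaction_added` event; the trigger emoji, the `Services` class, the duplicate check, and all function names are assumptions for illustration rather than Zapier’s actual system.

```python
from dataclasses import dataclass, field

TRIGGER_EMOJI = "robot_face"  # Assumption: the case study does not name the emoji.


@dataclass
class Services:
    """Hypothetical in-memory stand-ins for the external systems."""
    threads: dict = field(default_factory=dict)  # (channel, ts) -> messages
    docs: list = field(default_factory=list)
    merge_requests: list = field(default_factory=list)
    notifications: list = field(default_factory=list)

    def ask_claude(self, prompt):
        # Stub: echoes the prompt where a real system would call the model.
        return f"[generated from: {prompt}]"


def draft_content(svc, brief, channel):
    """Draft content, save it as a document, and ask the channel to review it."""
    draft = svc.ask_claude(brief)
    svc.docs.append({"title": brief, "body": draft})
    svc.notifications.append((channel, f"Draft ready for review: {brief}"))
    return draft


def on_slack_event(svc, event):
    """Open a merge request when the trigger emoji is added to a thread."""
    if event["type"] != "reaction_added" or event["reaction"] != TRIGGER_EMOJI:
        return None
    thread = (event["item"]["channel"], event["item"]["ts"])
    # Skip threads that already have a merge request (e.g. a second reaction).
    if any(mr["thread"] == thread for mr in svc.merge_requests):
        return None
    context = "\n".join(svc.threads[thread])
    mr = {"thread": thread, "code": svc.ask_claude(context), "state": "in review"}
    svc.merge_requests.append(mr)
    return mr


svc = Services(threads={("C1", "100.1"): ["Typo on the pricing page", "Can we fix it?"]})
event = {
    "type": "reaction_added",
    "reaction": TRIGGER_EMOJI,
    "item": {"type": "message", "channel": "C1", "ts": "100.1"},
}
draft_content(svc, "Launch blog post", "C2")
on_slack_event(svc, event)
on_slack_event(svc, event)  # The repeated reaction is ignored.
print(len(svc.docs), len(svc.merge_requests))  # 1 1
```

Both functions stop at the review step, mirroring the workflows described, where Claude prepares the work and hands it to teammates.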
The impact of an AI-first culture
Zapier’s commitment to AI adoption has transformed how its distributed teams operate. In March 2023, the company implemented a “Code Red” strategy, pausing normal business operations for a company-wide AI hackathon that generated 150 ideas and 60+ submissions from its 360-person team.
This cultural shift enabled teams to move faster and work more strategically. Instead of scheduling follow-ups for the following week, teams now suggest meeting later the same day. As CEO Wade Foster puts it, “Those little gains compound. They build speed, energy, and trust.”
The transformation extends beyond individual productivity to what the organization as a whole can do. Robinson describes the company’s approach as asking, “What would you do if you could run Claude in your sleep?” This mindset has led to agent-based workflows in which Claude operates autonomously across multiple systems, handling everything from content generation to customer research.
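One common way to build such a workflow is a tool-use loop: the model picks a tool, reads the result, and repeats until it has an answer. The minimal sketch below assumes that pattern for a customer research task; the case study does not describe Zapier’s design. The tools `crm_lookup` and `web_search`, the action format, the step limit, and the scripted stand-in for Claude are all hypothetical.

```python
def crm_lookup(company):
    # Hypothetical tool returning placeholder data.
    return f"{company}: CRM record"


def web_search(company):
    # Hypothetical tool returning placeholder data.
    return f"{company}: web results"


def scripted_model(history):
    """Stand-in for Claude: calls each tool once, then joins the results."""
    company = history[0][1]
    used = {name for name, _ in history}
    for tool in ("crm_lookup", "web_search"):
        if tool not in used:
            return {"type": "call", "tool": tool, "input": company}
    return {"type": "finish", "answer": " | ".join(text for _, text in history[1:])}


def run_agent(model, tools, goal, max_steps=5):
    """Let the model call tools until it finishes or uses up its step budget."""
    history = [("goal", goal)]
    for _ in range(max_steps):
        action = model(history)
        if action["type"] == "finish":
            return action["answer"]
        result = tools[action["tool"]](action["input"])
        history.append((action["tool"], result))  # The model sees this next turn.
    raise RuntimeError("step budget exhausted")


tools = {"crm_lookup": crm_lookup, "web_search": web_search}
briefing = run_agent(scripted_model, tools, "Acme")
print(briefing)  # Acme: CRM record | Acme: web results
```

The step budget matters most when nobody is watching: it turns a run that never finishes into an error someone can review later.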
For Zapier’s customers, this philosophy has translated into increasingly valuable tools: the Anthropic integration on Zapier now processes 10 times as many tasks as it did last year, as users build Claude-powered workflows for their own businesses.
Building the future of work
Looking ahead, Robinson sees AI as a powerful tool for anyone who wants to start a business. “AI makes it much easier to turn ideas into reality,” he said. He’s excited about how AI can help people without technical backgrounds build their own companies and create new things. Where a lack of technical skills was once a barrier, AI is opening doors for a new wave of entrepreneurs.
Zapier continues to expand its MCP platform strategy. The company is creating internal servers that help Claude navigate its codebase and building team-specific tools for areas like developer experience and design. It is also exploring how Claude can power more sophisticated customer-facing agents on its platform. With Claude as a strategic partner, Zapier is making this vision a reality for its distributed team and millions of customers worldwide.
