Q&A | Claude Cowork

How Zapier’s marketing and engineering teams use Claude Cowork to delegate real work

Industry: Software
Company size: Large
Location: North America

~15 minutes

from new positioning to a shareable homepage concept draft.

15 SQL queries

synthesizing live data from 6 engineering systems in one Cowork session.

Cowork

Give Claude access to your local files and let it complete tasks autonomously. Agentic capabilities for non-technical knowledge work.

Zapier connects nearly 8,000 apps for more than 3.4 million businesses, and internally, AI adoption runs deep: 97% of employees use AI in their daily work, with thousands of AI agents deployed across the company. Zapier was also one of Anthropic’s earliest MCP partners.

When Claude Cowork launched, three teams picked it up quickly and pushed it in very different directions. We spoke with Head of Product Marketing Joe Stych, AI Automation Engineer Larisa Cavallaro, and Senior Manager of Influencer Marketing Matt Brown about what those workflows actually look like. The following conversation has been edited for length and clarity.

How has Cowork changed the type of work you take on, as well as how you approach it?

Joe Stych, Head of Product Marketing: I can query our product database, write messaging docs, and build landing pages in the same session. That used to mean coordinating across three different teams. I delegate first-draft homepage concepting so I can share multiple positioning directions with leadership in minutes instead of days. That used to need design handoffs before anyone could even evaluate the direction.

Matt Brown, Senior Manager of Influencer Marketing: I delegate inbox triage: classification, drafts, archiving. I’ve extended that to multi-step stuff like validating YouTube descriptions and submitting creator forms. But the real shift is bigger than that. My advice to anyone starting out: stop using it for tasks you can already do in five minutes. Start bringing it the messy, technical problems you’ve been putting off because they felt like they needed an engineer.

Larisa Cavallaro, AI Automation Engineer: People treat Claude like a chatbot when it’s closer to a capable teammate. The ceiling on what one person can ship has moved dramatically.

Larisa, you pointed Cowork at Zapier’s own operations. Walk us through what happened.

Cavallaro: I connected Cowork to our tech stack: the employee org database, Slack channels, team documentation, and Jira. Then I asked it to identify operational bottlenecks across engineering.

Claude ran 15 SQL queries synthesizing live data from six engineering systems: GitLab, Jira, Productboard, OpsLevel, Jellyfish, and incident tracking, all centralized in a Databricks warehouse that now connects 11 source systems across Zapier’s entire org. It produced an interactive dashboard with a quantified breakdown of inefficiencies: team-by-team efficiency analyses, cross-functional friction points, and hidden productivity drains we hadn’t surfaced on our own.

What made it especially powerful was that the underlying data was rich enough to support increasingly granular follow-ups. In most AI chat tools, you’d query Slack, then query Databricks, then manually stitch the results together. Cowork can do all of that in a single pass. That’s a fundamentally different kind of capability.
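
The team-by-team analysis Cavallaro describes depends on joining several systems that already sit in one warehouse. Here is a minimal sketch of what one such query might look like. SQLite stands in for Databricks, and the table names, columns, and rows are hypothetical rather than Zapier’s actual schema or results.

```python
import sqlite3

# Assumption: SQLite replaces the Databricks warehouse. Every table, column,
# and row in this example is hypothetical.
SCHEMA = """
CREATE TABLE jira_issues (team TEXT, days_open REAL);
CREATE TABLE gitlab_mrs (team TEXT, review_hours REAL);
CREATE TABLE incidents (team TEXT);
"""

# Aggregate each system per team first, then join the per-team summaries.
TEAM_REPORT = """
WITH j AS (SELECT team, AVG(days_open) AS avg_days_open
           FROM jira_issues GROUP BY team),
     g AS (SELECT team, AVG(review_hours) AS avg_review_hours
           FROM gitlab_mrs GROUP BY team),
     i AS (SELECT team, COUNT(*) AS incident_count
           FROM incidents GROUP BY team)
SELECT j.team, j.avg_days_open, g.avg_review_hours,
       COALESCE(i.incident_count, 0)
FROM j
LEFT JOIN g ON g.team = j.team
LEFT JOIN i ON i.team = j.team
ORDER BY j.avg_days_open DESC
"""

conn = sqlite3.connect(":memory:")
conn.executescript(SCHEMA)
conn.executemany("INSERT INTO jira_issues VALUES (?, ?)",
                 [("alpha", 4), ("alpha", 8), ("beta", 12)])
conn.executemany("INSERT INTO gitlab_mrs VALUES (?, ?)",
                 [("alpha", 10), ("beta", 30), ("beta", 50)])
conn.executemany("INSERT INTO incidents VALUES (?)", [("beta",), ("beta",)])

# One row per team, with the longest average time open first.
report = conn.execute(TEAM_REPORT).fetchall()
for row in report:
    print(row)
```

Aggregating before the join matters: joining the raw tables on team would multiply rows and inflate the incident counts.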

Matt, you built a full influencer marketing dashboard with Cowork. How does the pipeline actually work?

Brown: I used Cowork to build a live influencer marketing dashboard on GitHub Pages that visualizes our reach, views, clicks, and conversions against quarterly goals.

The data architecture centers on a Zapier Table where every influencer investment is a row. Each row gets progressively enriched by multiple automated sources: a web scraper pulls current view counts, the Bitly API captures click-through data, and our Databricks warehouse supplies downstream conversion and product-upgrade metrics. A Zap transforms that table into a JSON feed consumed by the dashboard’s front end.
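
The row-by-row enrichment Brown describes could be sketched as follows. In-memory dictionaries stand in for the Zapier Table, the scraper, the Bitly API, and Databricks, and a Python function stands in for the Zap. The field names, feed shape, and numbers are assumptions for illustration.

```python
import json

# Hypothetical metric field names.
METRICS = ("views", "clicks", "conversions", "upgrades")


def enrich(rows, sources):
    """Return copies of rows with the fields each source has for their id."""
    enriched = []
    for row in rows:
        merged = dict(row)
        for source in sources:
            # A source with no data for this row yet simply adds nothing.
            merged.update(source.get(row["id"], {}))
        enriched.append(merged)
    return enriched


def to_feed(rows):
    """Serialize rows plus program-wide totals as JSON for a front end."""
    totals = {m: sum(row.get(m, 0) for row in rows) for m in METRICS}
    return json.dumps({"investments": rows, "totals": totals}, indent=2)


# Assumption: made-up sample data, one row per influencer investment.
table = [{"id": "inv-1", "channel": "youtube"},
         {"id": "inv-2", "channel": "newsletter"}]
scraped_views = {"inv-1": {"views": 1000}, "inv-2": {"views": 500}}
bitly_clicks = {"inv-1": {"clicks": 40}}
warehouse = {"inv-1": {"conversions": 5, "upgrades": 2},
             "inv-2": {"conversions": 1, "upgrades": 0}}

feed = to_feed(enrich(table, [scraped_views, bitly_clicks, warehouse]))
print(feed)
```

A precomputed JSON feed suits GitHub Pages, which serves static files: the page only has to fetch the data and draw it.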

Claude handled the end-to-end development: chart design, JavaScript and HTML code generation, layout decisions, and debugging. We worked inside a tight Cowork loop where I’d review outputs, request changes, and confirm each iteration before deployment. The result is a daily-updated, real-time visualization mapped against quarterly targets.

What started as a reporting gap is now the system guiding our investment decisions across the entire influencer program. This moves the team from retrospective reporting to forward-looking guidance, informing which channels to double down on, which content performs best, and where to reallocate budget.
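
Two simple calculations suggest how a dashboard like this might turn reporting into guidance: pace against a quarterly goal, and a ranking of channels by cost per conversion. Both metrics, the straight-line pacing model, and all figures are assumptions here, not necessarily what Brown’s dashboard computes.

```python
from datetime import date


def pace(actual, goal, start, end, today):
    """Ratio of actual to expected progress; above 1.0 means ahead of goal.

    Assumption: progress toward the goal is spread evenly across the days.
    """
    total_days = (end - start).days + 1
    # Clamp so that dates outside the quarter still give a valid day count.
    elapsed = min(max((today - start).days + 1, 1), total_days)
    expected = goal * elapsed / total_days
    return actual / expected


def rank_channels(channels):
    """Channel names ordered from cheapest to costliest conversion."""
    def cost_per_conversion(name):
        stats = channels[name]
        if stats["conversions"] == 0:
            return float("inf")  # No conversions yet: rank last.
        return stats["spend"] / stats["conversions"]

    return sorted(channels, key=cost_per_conversion)


# Hypothetical figures: 540 conversions on day 45 of a 90-day quarter.
ratio = pace(540, 900, date(2025, 1, 1), date(2025, 3, 31), date(2025, 2, 14))
ranking = rank_channels({
    "youtube": {"spend": 6000, "conversions": 120},
    "newsletter": {"spend": 2000, "conversions": 80},
    "podcast": {"spend": 1000, "conversions": 0},
})
print(ratio)    # 1.2
print(ranking)  # ['newsletter', 'youtube', 'podcast']
```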

Joe, your workflow is less about building something from scratch and more about making a process repeatable. Walk us through how homepage concepting works in Cowork.

Stych: I connected Cowork to our homepage, a custom skill I built with our PMM guidelines, and our internal tools through Zapier MCP, so it could pull from Slack threads, Glean searches, whatever context it needed.

The workflow starts by giving Cowork two key inputs: the existing homepage as the baseline, and project-specific product marketing guidance that covers voice, positioning intent, and operating context. Those are loaded through custom skills: reusable instructions that encode how our team writes and thinks about positioning.

From there, Claude navigates to the live page in Chrome, identifies core page modules, and generates a revised homepage aligned to the new positioning. Instead of requiring a manual rewrite plus a handoff across tools, it produces an HTML mockup directly.
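
The shape of that step (find the modules, rewrite each one, emit a mockup) can be sketched in a few lines. This is an illustration rather than how Cowork works internally: it assumes each module is a non-nested section element with an id, parses a string instead of driving Chrome, and uses a hypothetical rewrite function with a lookup table where the model would apply the guidance.

```python
from html import escape
from html.parser import HTMLParser


class ModuleFinder(HTMLParser):
    """Collect the text of each section element that has an id.

    Assumption: sections are the page modules and are never nested.
    """

    def __init__(self):
        super().__init__()
        self.modules = {}
        self._current = None

    def handle_starttag(self, tag, attrs):
        if tag == "section":
            self._current = dict(attrs).get("id")
            if self._current:
                self.modules[self._current] = ""

    def handle_endtag(self, tag):
        if tag == "section":
            self._current = None

    def handle_data(self, data):
        if self._current and data.strip():
            joined = self.modules[self._current] + " " + data.strip()
            self.modules[self._current] = joined.strip()


def build_mockup(baseline_html, rewrite):
    """Keep the baseline's module order and swap in rewritten copy."""
    finder = ModuleFinder()
    finder.feed(baseline_html)
    finder.close()
    parts = [
        f'<section id="{escape(name)}"><p>{escape(rewrite(name, text))}</p></section>'
        for name, text in finder.modules.items()
    ]
    return "<html><body>\n" + "\n".join(parts) + "\n</body></html>"


# Hypothetical stand-in for the model: modules without new copy keep their text.
NEW_COPY = {"hero": "New positioning headline"}


def rewrite(name, text):
    return NEW_COPY.get(name, text)


baseline = ('<section id="hero"><h1>Old headline</h1></section>'
            '<section id="pricing"><p>Plans for every team</p></section>')
mockup = build_mockup(baseline, rewrite)
print(mockup)
```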

I can keep doing other things while it runs. In this case, the result was a shareable draft in about 15 minutes that I shared with our CMO and CEO for iteration, with enough fidelity to evaluate copy direction and page structure before deeper production work.

The skills layer is what makes this repeatable. Rather than re-prompting from scratch each time, the PMM context travels with the tool. The biggest mistake people make is treating Cowork as a conversation that ends. At the end of every working session, I ask: what should we remember from this? Claude captures it so everything compounds. Each session makes the next one smarter.
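
One way to picture the compounding Stych describes is a notes file that every session appends to and the next session reads back. The file name, bullet format, and helper functions in this sketch are hypothetical; the interview does not say how Claude stores what it captures.

```python
import tempfile
from pathlib import Path


def load_notes(notes_path):
    """Read saved takeaways. Assumption: one "- " bullet per line."""
    if not notes_path.exists():
        return []
    lines = notes_path.read_text(encoding="utf-8").splitlines()
    return [line[2:] for line in lines if line.startswith("- ")]


def remember(notes_path, takeaways):
    """Append only the takeaways that are not already saved, and return them."""
    known = set(load_notes(notes_path))
    # dict.fromkeys drops duplicates within the batch while keeping order.
    new = [t for t in dict.fromkeys(takeaways) if t not in known]
    with notes_path.open("a", encoding="utf-8") as handle:
        for takeaway in new:
            handle.write(f"- {takeaway}\n")
    return new


def build_context(guidelines, notes_path):
    """Combine standing guidelines with lessons from earlier sessions."""
    return "\n".join([guidelines, *load_notes(notes_path)])


with tempfile.TemporaryDirectory() as tmp:
    notes = Path(tmp) / "session-notes.md"  # Hypothetical file name.
    first = remember(notes, ["Lead with the outcome"])
    second = remember(notes, ["Lead with the outcome", "Keep the hero short"])
    context = build_context("Voice: plain and direct", notes)

print(context)
```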

“The barrier between ‘having an idea’ and ‘shipping something’ has collapsed. I genuinely cannot remember doing my job without it.”
Larisa Cavallaro, AI Automation Engineer, Zapier

How do you think about trusting Cowork’s output? Is there a review loop, and has it changed over time?

Cavallaro: Trust is task-dependent. People relax the loop for familiar work but keep review for novel or high-stakes stuff. The second mistake people make, after underestimating scope, is being vague about the output. When you tell it exactly what you need to do with the result, not just what to produce, it will return something far more useful than you expected.

Stych: For homepage concepting, I’m looking at the output and giving directional edits, then letting Cowork regenerate. It’s lightweight but deliberate. What’s hard now is judgment: knowing when a line sounds wrong, catching a bad metric before it ships, noticing when messaging drifts from what the product actually does.

Zapier’s whole business is building integrations. How are you thinking about the Cowork plugin and skills architecture?

Stych: We’re prioritizing interoperability. We use several AI platforms internally, so we’ve organized around Skills and MCP Tools as the core units. We store Skills in local files instead of on Cowork specifically, which allows for easy retrieval, modification, and headless use across the organization and across platforms. We also use Zapier MCP servers, which are client-agnostic and define custom tools we use often.
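
Skills kept as plain files can be read by any script, which is what makes headless use possible. This minimal loader assumes one folder per skill holding a SKILL.md file with name and description fields in its front matter, as in Anthropic’s Agent Skills format. Whether Zapier’s files follow that layout is an assumption, and the sample skill is hypothetical.

```python
import tempfile
from pathlib import Path


def parse_skill(text):
    """Split a skill file into front matter fields and instructions.

    Assumption: the front matter holds only flat "key: value" lines with no
    "---" inside them. Real YAML would call for a proper YAML parser.
    """
    _, header, body = text.split("---", 2)
    skill = {}
    for line in header.strip().splitlines():
        key, _, value = line.partition(":")
        skill[key.strip()] = value.strip()
    skill["instructions"] = body.strip()
    return skill


def load_skills(root):
    """Index every SKILL.md found one folder below root by its declared name."""
    skills = {}
    for path in sorted(root.glob("*/SKILL.md")):
        skill = parse_skill(path.read_text(encoding="utf-8"))
        skills[skill["name"]] = skill
    return skills


# Hypothetical skill, written to a temporary folder for the demo.
SAMPLE = """---
name: jira-triage
description: Sort new tickets by team and urgency
---
Read each new ticket and propose an owner.
"""

with tempfile.TemporaryDirectory() as tmp:
    folder = Path(tmp) / "jira-triage"
    folder.mkdir()
    (folder / "SKILL.md").write_text(SAMPLE, encoding="utf-8")
    skills = load_skills(Path(tmp))

print(skills["jira-triage"]["description"])
```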

Examples of the skills we’re building include a PMM homepage concepting skill covering voice, positioning, and page structure, daily Slack summary workflows, and Jira triage skills. We primarily use the Zapier MCP server. Zapier can connect to services like Slack, Glean, Drive, and Jira, among the thousands of other tools integrated into Zapier, so the Zapier MCP gives us one tool that lets us pass through to other services.
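
The pass-through idea amounts to one entry point routing requests to many services. The sketch here shows only that routing pattern as an in-process dispatcher. It does not implement the MCP protocol or Zapier’s API, and the class, service names, action names, and handlers are all hypothetical.

```python
class Gateway:
    """Hypothetical single entry point that forwards calls to many services."""

    def __init__(self):
        self._handlers = {}

    def register(self, service, action, handler):
        """Make one action of one service reachable through the gateway."""
        self._handlers[(service, action)] = handler

    def list_actions(self):
        """Let a client discover what is available without knowing each API."""
        return sorted(f"{service}.{action}" for service, action in self._handlers)

    def call(self, service, action, **params):
        """Forward the parameters to the matching handler."""
        handler = self._handlers.get((service, action))
        if handler is None:
            raise LookupError(f"unknown action: {service}.{action}")
        return handler(**params)


# Assumption: these stubs replace real calls to Slack and Jira.
gateway = Gateway()
gateway.register("slack", "search", lambda query: [f"thread about {query}"])
gateway.register("jira", "get_issue", lambda key: {"key": key, "status": "open"})

print(gateway.list_actions())  # ['jira.get_issue', 'slack.search']
print(gateway.call("slack", "search", query="homepage"))
```

The client only needs one connection; adding a service means registering another handler behind it.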

From our perspective, the architecture is maturing from “connect one app” to “install a workflow,” bundling config, skills, and actions. That aligns well with how we think about integrations.
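
A bundle of config, skills, and actions might be modeled as a small manifest that is checked as a unit before it installs. The structure, field names, and sample values in this sketch are hypothetical and are not the Cowork plugin format.

```python
from dataclasses import dataclass


@dataclass(frozen=True)
class Workflow:
    """Hypothetical bundle of config, skills, and actions."""
    name: str
    config: dict
    skills: tuple
    actions: tuple


def install(workflow, available_skills, available_actions, installed):
    """Register the workflow only if every dependency exists.

    Returns the missing dependencies; an empty list means it was installed.
    """
    missing = [s for s in workflow.skills if s not in available_skills]
    missing += [a for a in workflow.actions if a not in available_actions]
    if not missing:
        installed[workflow.name] = workflow
    return missing


# Assumption: made-up skill and action names.
daily_summary = Workflow(
    name="daily-slack-summary",
    config={"channel": "team-updates"},
    skills=("slack-summary",),
    actions=("slack.read", "slack.post"),
)

installed = {}
blocked = install(daily_summary, {"slack-summary"}, {"slack.read"}, installed)
ready = install(daily_summary, {"slack-summary"},
                {"slack.read", "slack.post"}, installed)
print(blocked)  # ['slack.post']
print(ready)    # []
```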

Does Cowork change what it means to be good at your job?

Brown: The marketers who win will be the ones who know what to point the tools at, not the ones waiting for an engineer to build it for them.

Stych: Being good at the job looks different now. It’s less about doing the reps and more about knowing which reps to do.

Cavallaro: The most obvious shift is speed and scale. But the deeper change is access. I can now interact with layered data in ways I couldn’t before, build clear visual reports in minutes instead of waiting on someone else, and actually make the case for something with evidence.

Beyond analysis, it’s opened doors I didn’t expect. I’ve learned how to work with new file types, push code to GitLab, host projects on Vercel, and understand security standards at a level I didn’t have after four years working in security.

The barrier between “having an idea” and “shipping something” has collapsed. The skill that matters now isn’t knowing how to do every step. It’s knowing clearly what you’re trying to accomplish and being able to direct toward that outcome. Execution is still real work, but the ceiling on what one person can ship has moved dramatically. I genuinely cannot remember doing my job without it.

“The biggest mistake people make is treating Cowork as a conversation that ends. Claude captures it so everything compounds. Each session makes the next one smarter.”
Joe Stych, Head of Product Marketing, Zapier