Case study | Claude Agent SDK
Zencoder unlocks double-digit productivity gains with Claude Code SDK
Zencoder is a leading provider of AI agents for software engineering, on a mission to help developers ship better software faster by combining human creativity with AI capability. Founder Andrew Filev and Zencoder’s global team of 60+ engineers are building a platform of enterprise-grade AI coding agents that integrate directly into developer workflows.
With Claude, Zencoder has achieved:
- 2x reduction in AI code churn compared to Zencoder’s previous best solution
- 1 million+ lines of code processed across multiple repositories simultaneously
- Double-digit productivity gains by enabling AI-first development on production codebases, not just prototypes
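The case study does not define how code churn is measured. Here is a minimal sketch of what a “2x reduction” could mean, assuming churn is the share of AI-written lines that are later rewritten or deleted. The `AiChange` record, the function names, and all numbers are hypothetical and are not Zencoder’s data or method.

```python
from dataclasses import dataclass


@dataclass(frozen=True)
class AiChange:
    """Hypothetical record of one AI-authored change."""
    lines_added: int     # lines the agent wrote
    lines_reworked: int  # of those, lines later rewritten or deleted


def churn_rate(changes: list[AiChange]) -> float:
    """Assumed definition: reworked lines divided by added lines."""
    added = sum(c.lines_added for c in changes)
    reworked = sum(c.lines_reworked for c in changes)
    return reworked / added if added else 0.0


def reduction_factor(before: float, after: float) -> float:
    """How many times lower the new churn rate is than the old one."""
    if after == 0:
        raise ValueError("reduction factor is undefined when new churn is zero")
    return before / after


# Made-up numbers, chosen only to illustrate a 2x result.
baseline = [AiChange(400, 120), AiChange(600, 180)]  # 300 of 1,000 lines
current = [AiChange(500, 70), AiChange(500, 80)]     # 150 of 1,000 lines

factor = reduction_factor(churn_rate(baseline), churn_rate(current))
print(f"{factor:.1f}x")  # prints "2.0x"
```

Summing lines before dividing weights each change by its size, so one tiny change that gets fully rewritten does not dominate the rate.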
The problem
The professional developers Zencoder serves range from small, groundbreaking startups to Fortune 500 enterprises, but they all have one thing in common: they need AI assistance to deliver production-quality code quickly. As power users of AI in their own development process, Zencoder’s engineers felt the same pain.
The company decided to create an enterprise AI coding solution that combined its best-in-class user experience across multiple IDEs (VS Code and the JetBrains suite) with Claude’s powerful agentic core. It envisioned a Zero VPC Architecture: a local, CLI-based solution that enterprise customers could deploy within their own security perimeters, eliminating the complex and costly traditional VPC setups that many were forced to rely on.
The platform would also require fast, deep multi-repository indexing to handle million-line codebases and complex microservices architectures, along with cost-efficient access to elite LLMs for the sophisticated enterprise code that simpler models couldn’t handle. Most of all, Zencoder wanted to provide predictable billing to address a major enterprise pain point: with no way to estimate their budgets, customers were running out of AI capacity by mid-month and were forced to limp along until the next billing cycle.
“Our goal is to provide enterprise teams with the most capable AI and cost-effective agents for complex repositories,” explained Zencoder founder Andrew Filev. All the team needed was a way to turn that vision into a real-world solution.
The Claude Agent SDK helps Zencoder:
- Combine Zencoder’s best-in-class UX and 100+ integrations with Claude’s agentic core and Opus 4.1 inference capabilities in a single, comprehensive platform
- Support zero-VPC deployment for enterprises and instant self-serve adoption for entry-level users
- Achieve a 2x reduction in AI code churn by producing more accurate code that requires less rework
- Create agents with deep, multi-repository awareness that can understand architecture and track dependencies
- Extend AI-first development beyond prototypes to the production repositories where developers spend most of their time
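One piece of multi-repository awareness is knowing which repositories a change can affect. Here is a minimal sketch, assuming an index has already recorded which repository depends on which: invert those edges and run a breadth-first search from the changed repository. The repository names and `impacted_repos` are hypothetical, and the case study does not describe how Zencoder’s indexing works.

```python
from collections import defaultdict, deque


def impacted_repos(depends_on: dict[str, set[str]], changed: str) -> set[str]:
    """Return every repo that depends on `changed`, directly or transitively."""
    # Invert the edges: dependency -> repos that use it.
    dependents: defaultdict[str, set[str]] = defaultdict(set)
    for repo, deps in depends_on.items():
        for dep in deps:
            dependents[dep].add(repo)

    # Breadth-first search; `seen` also guards against dependency cycles.
    seen = {changed}
    queue = deque([changed])
    while queue:
        for repo in dependents[queue.popleft()]:
            if repo not in seen:
                seen.add(repo)
                queue.append(repo)
    return seen - {changed}


# Hypothetical microservice layout: repo -> repos it depends on.
graph = {
    "web-app": {"orders-api"},
    "orders-api": {"auth-lib"},
    "billing-api": {"auth-lib"},
    "docs-site": set(),
}

print(sorted(impacted_repos(graph, "auth-lib")))
# prints ['billing-api', 'orders-api', 'web-app']
```

An agent looking at `auth-lib` alone would miss `web-app`, which is affected only through `orders-api`.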
Results that scale from prototypes to production
Having built AI agents for years, Zencoder already had deep expertise in agent development. The Claude Code SDK stood out because it complemented the company’s existing capabilities rather than replacing them.
The team ultimately integrated the SDK across Zencoder’s entire agent suite: coding and unit testing agents; specialized agents for tasks like migrations, documentation, and team-specific workflows; and Zentester, an end-to-end testing agent that uses UI test automation to validate entire user flows.
“The SDK enabled us to rapidly add Claude Code alongside our own agent core to deliver an incredibly powerful setup with best-in-class capabilities across all layers,” said Filev. “We could focus on what we do best, building exceptional developer experiences and tool integrations, while leveraging Claude’s inference power for the agentic core.”
Using the Claude Code SDK, Zencoder now offers both instant self-serve adoption for entry-level users and zero-VPC deployment for enterprises with strict security standards. The SDK’s industry-standard patterns, particularly its support for the Model Context Protocol (MCP), which Zencoder had already adopted, made integration straightforward. Its “clean, well-documented APIs” let Zencoder’s team skip integration challenges and go straight to building features for their agent platform.
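MCP eases integration because tools are invoked through a shared JSON-RPC 2.0 message format, so a tool exposed once can be called by any compatible agent. Here is a simplified sketch of the server side of a `tools/call` exchange, using only the standard library and omitting transport, initialization, and tool discovery. The `search_repos` tool, its `query` argument, and the index contents are hypothetical; this is neither Zencoder’s code nor the SDK’s API.

```python
import json

# Hypothetical symbol index: repo -> symbols it defines.
INDEX = {"orders-api": ["create_order"], "auth-lib": ["verify_token"]}


def search_repos(arguments: dict) -> str:
    """Hypothetical tool: list the repos that define the queried symbol."""
    query = arguments["query"]
    return ", ".join(sorted(r for r, syms in INDEX.items() if query in syms))


TOOLS = {"search_repos": search_repos}


def handle(raw: str) -> str:
    """Answer one JSON-RPC request; only `tools/call` is supported here."""
    request = json.loads(raw)
    params = request.get("params", {})
    response = {"jsonrpc": "2.0", "id": request.get("id")}

    if request.get("method") != "tools/call":
        response["error"] = {"code": -32601, "message": "Method not found"}
    elif params.get("name") not in TOOLS:
        response["error"] = {"code": -32602, "message": "Unknown tool"}
    else:
        text = TOOLS[params["name"]](params.get("arguments", {}))
        # Tool results are returned as a list of typed content items.
        response["result"] = {"content": [{"type": "text", "text": text}]}
    return json.dumps(response)


request = json.dumps({
    "jsonrpc": "2.0",
    "id": 1,
    "method": "tools/call",
    "params": {"name": "search_repos", "arguments": {"query": "verify_token"}},
})
reply = json.loads(handle(request))
print(reply["result"]["content"][0]["text"])  # prints "auth-lib"
```

A production server would normally be built on an official MCP library rather than a hand-written dispatcher.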
The final touch was cost-efficient access to Opus 4.1, essential for handling huge, multi-repository codebases, along with Max plan subscriptions. Together, these let Zencoder provide predictable billing, with higher token limits and daily resets, giving organizations that spend millions on AI the budget control they needed.
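A small simulation shows why the reset interval matters. This is a sketch under simple assumptions: a 30-day cycle, constant demand, the same total allowance in both cases, and no rollover of unused capacity. The function name and all figures are hypothetical and do not reflect actual plan limits.

```python
def served_per_day(demand: list[int], limit: int, reset_every: int) -> list[int]:
    """Units served each day when `limit` refills every `reset_every` days."""
    served = []
    remaining = limit
    for day, wanted in enumerate(demand):
        if day % reset_every == 0:
            remaining = limit  # assumption: unused capacity does not roll over
        used = min(wanted, remaining)
        remaining -= used
        served.append(used)
    return served


# Made-up figures: the team wants 200 units a day for 30 days.
demand = [200] * 30
monthly = served_per_day(demand, limit=3000, reset_every=30)
daily = served_per_day(demand, limit=100, reset_every=1)

print(monthly.count(0), daily.count(0))  # days with no capacity: prints "15 0"
print(sum(monthly), sum(daily))          # total served: prints "3000 3000"
```

The monthly pool runs dry halfway through the cycle, while the daily allowance leaves some capacity available every day. Resets alone only spread capacity out, so higher limits are what close the gap with demand.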
Looking to the future
Zencoder’s roadmap focuses on expanding autonomous capabilities and enterprise features. The team is working on enhanced CI/CD integration for 24/7 autonomous development, remote agents with security-first deployment, and multi-agent pipelines for complex workflows. It also plans to keep building on its testing strengths to push quality assurance further.
As the Claude Code SDK evolves, Zencoder will keep adopting its improvements to keep the developer experience sharp. Filev’s larger goal, though, is to change how enterprise teams approach software development, making AI a natural extension of what developers already do instead of another system to wrangle: “Zencoder wants to change how software gets built by automating the boring stuff so you can focus on what matters.”
