Case Study

Zendesk built custom agents on Claude and reached 1 million agent executions in 7 weeks

Industry: Software
Company size: Large
Partner: AWS
Location: North America

1 million custom agent executions in the first seven weeks of early access

Up to 80% reduction in human handle times for customers running custom agents

Zendesk, which provides AI for customer and employee service, built a way for its customers to create their own AI agents for the service work that is specific to their business. The agents run on Claude, and they ran 1 million times in the first seven weeks of early access.

With Claude, Zendesk:

  • Built its custom agent builder with a five-person team using Claude Code and the Claude Agent SDK, going from proof of concept to early access in four months
  • Went from zero to 1 million custom agent executions within seven weeks of early access
  • Helped one customer that handles more than 14 million service requests a year automate duplicate merging at 99% accuracy in its pilot
  • Raised automated resolution by up to 10% while cutting human handle times by up to 80% for customers running custom agents
  • Runs Claude through Amazon Bedrock, inside the AWS environment and hosting regions it already operates

The challenge

The work that stayed manual

Zendesk already helps companies automate a large share of their customer requests with AI. The harder part is the work that happens between a customer’s first message and the final outcome, like exceptions to a return policy, complicated warranty claims, or detailed billing questions.

Smaller companies handled that work with people, one request at a time. Larger ones with AI teams built one-off automations, which took a lot of engineering time and covered only the easiest cases. “Every customer is so unique to what they do,” said Abhinay Kathuria, Director of AI/ML at Zendesk. “There’s a lot that happens behind the scenes, and a lot of this was being handled manually.”

The solution

Powering custom agents with Claude Sonnet

Kathuria’s team compared models from Anthropic and other providers using the testing system it runs across Zendesk products. The system scores each model on 15 metrics using agents like the ones customers actually write, and the team reruns it whenever a new model comes out. Accuracy carries a lot of weight, because these agents act on real customer requests.
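
A minimal sketch of that kind of testing system, assuming a fixed set of cases and one scoring function per metric. Zendesk’s 15 metrics aren’t named here, so the two metrics, the test cases, and the stub model are all hypothetical stand-ins.

```python
from dataclasses import dataclass
from statistics import mean
from typing import Callable


@dataclass(frozen=True)
class Case:
    """A customer-style request and the decision we expect (hypothetical)."""
    prompt: str
    expected: str


@dataclass(frozen=True)
class Run:
    """What a model decided and how many planning turns it took."""
    decision: str
    turns: int


Model = Callable[[str], Run]
Metric = Callable[[Case, Run], float]

# Two hypothetical metrics; each scores a single run from 0.0 to 1.0.
METRICS: dict[str, Metric] = {
    "correct": lambda case, run: float(run.decision == case.expected),
    "one_shot": lambda case, run: float(run.turns == 1),
}


def evaluate(model: Model, cases: list[Case]) -> dict[str, float]:
    """Run every case once, then average each metric over all runs."""
    runs = [(case, model(case.prompt)) for case in cases]
    return {
        name: mean(metric(case, run) for case, run in runs)
        for name, metric in METRICS.items()
    }


# Hypothetical cases and a stub model that always escalates in one turn.
CASES = [
    Case("Return requested after the deadline, item unopened", "approve"),
    Case("Warranty claim with no proof of purchase", "escalate"),
]


def stub_model(prompt: str) -> Run:
    return Run(decision="escalate", turns=1)


print(evaluate(stub_model, CASES))  # {'correct': 0.5, 'one_shot': 1.0}
```

Because the cases and metrics stay fixed, testing a new model only means passing a different function to evaluate, and the scores stay comparable across releases.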

Zendesk chose Claude Sonnet 4.6. Sonnet did “exceedingly well” on pilot tasks like reading PDFs, and in Zendesk’s testing, it needed fewer steps to reach a decision. “A competitor model might come to the same conclusion, but it might take four or five planning turns to get there,” Kathuria said. “Sonnet could handle a lot of those in one shot.”

Kathuria now makes the same argument to Zendesk customers. “You can’t just look at token price in isolation,” he said. “You have to look at the cost per task.”
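
A rough sketch of that arithmetic, assuming each planning turn resends the full context plus the output of earlier turns, with no prompt caching. The prices and token counts are chosen for illustration.

```python
def cost_per_task(
    turns: int,
    input_tokens: int,
    output_tokens: int,
    input_price: float,
    output_price: float,
) -> float:
    """Dollar cost of one task; prices are dollars per million tokens."""
    total = 0.0
    context = input_tokens
    for _ in range(turns):
        total += context * input_price + output_tokens * output_price
        # Assumption: each turn's output is appended to the next turn's input.
        context += output_tokens
    return total / 1_000_000


# Hypothetical model A: higher token price, decides in one turn.
model_a = cost_per_task(1, 4000, 500, input_price=2.0, output_price=10.0)
# Hypothetical model B: half the token price, needs four turns.
model_b = cost_per_task(4, 4000, 500, input_price=1.0, output_price=5.0)

print(f"{model_a:.3f} {model_b:.3f}")  # 0.013 0.029
```

Under these assumptions, the model with half the token price costs more than twice as much per task, because it pays for the context four times.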

Where Claude runs came down to security and data locality. Zendesk already runs its infrastructure on Amazon Web Services (AWS), so it serves Claude through Amazon Bedrock. Model processing stays in its existing AWS hosting regions, which helps it meet customers’ data-residency and governance requirements. Zendesk says this also means its customers don’t have to approve or manage an additional cloud subprocessor. “Our most important security benefit is that Claude runs through the AWS environment we already operate and govern,” Kathuria said.
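
One way to tie model calls to a customer’s hosting region is sketched here with boto3 and the Bedrock Converse API. The account names, the region mapping, and the helper functions are hypothetical, and the model ID is left to the caller; this is not Zendesk’s actual setup.

```python
# Hypothetical mapping from customer account to its AWS hosting region.
ACCOUNT_REGIONS = {
    "example-eu": "eu-central-1",
    "example-us": "us-east-1",
}


def region_for(account: str) -> str:
    """Fail closed: an unknown account never falls back to a default region."""
    try:
        return ACCOUNT_REGIONS[account]
    except KeyError:
        raise ValueError(f"no approved region for {account!r}") from None


def bedrock_client(account: str):
    """Create a Bedrock Runtime client in the account's region."""
    import boto3  # Imported here so the helpers above work without boto3.

    return boto3.client("bedrock-runtime", region_name=region_for(account))


def ask(client, model_id: str, prompt: str) -> str:
    """Send one user message and return the first text block of the reply."""
    response = client.converse(
        modelId=model_id,
        messages=[{"role": "user", "content": [{"text": prompt}]}],
        inferenceConfig={"maxTokens": 16000},
    )
    blocks = response["output"]["message"]["content"]
    return next(block["text"] for block in blocks if "text" in block)


print(region_for("example-eu"))  # eu-central-1
```

The client’s region is only part of the picture: Bedrock’s cross-region inference profiles can route a request to other regions, so the model ID passed to ask needs the same review as the region mapping.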

Agents written in English, connected to the tools teams already have

To set up a custom agent, a Zendesk customer writes instructions in plain English, then connects the agent to Zendesk actions and outside tools like Jira and Google Drive in a few clicks. It takes about 30 minutes to set up something that used to take months of engineering work.
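
Behind those clicks, an agent definition could be as small as the instructions plus a list of connections. A minimal sketch, assuming each connection exposes a fixed set of actions; the catalog, action names, and AgentSpec type are hypothetical and are not Zendesk’s schema.

```python
from dataclasses import dataclass

# Hypothetical catalog: each connection and the actions it exposes.
CATALOG = {
    "zendesk": ["zendesk.reply", "zendesk.close_ticket"],
    "jira": ["jira.create_issue"],
    "google_drive": ["google_drive.read_file"],
}


@dataclass(frozen=True)
class AgentSpec:
    """Plain-English instructions plus the connections the customer chose."""
    instructions: str
    connections: tuple[str, ...]

    def actions(self) -> list[str]:
        """Expand the connections into the actions offered to the model."""
        unknown = [name for name in self.connections if name not in CATALOG]
        if unknown:
            raise ValueError(f"unknown connections: {unknown}")
        return [action for name in self.connections for action in CATALOG[name]]


warranty_agent = AgentSpec(
    instructions="Check warranty claims against the policy document and reply.",
    connections=("zendesk", "google_drive"),
)
print(warranty_agent.actions())
# ['zendesk.reply', 'zendesk.close_ticket', 'google_drive.read_file']
```

In a design like this, the integrations are built once in the catalog, and each new agent is just data, which is one way setup can shrink from months to minutes.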

Take incident triage. When a lot of similar tickets come in at once, the agent notices, files a Jira issue, posts in Slack to let engineers know, and tells the affected customers the problem is being worked on. Once the fix ships, it closes all the related tickets and adds a note explaining what went wrong.
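
That flow can be sketched as follows. To keep it short, “similar” is simplified to an exact match on a topic label, and the Jira, Slack, and reply steps are recorded in a list instead of calling real services. The 15-minute window, the threshold of three tickets, and all names are hypothetical.

```python
from collections import defaultdict
from dataclasses import dataclass, field


@dataclass
class Ticket:
    id: int
    topic: str   # Stand-in for real similarity detection (assumption).
    minute: int  # Arrival time in minutes.
    status: str = "open"
    notes: list[str] = field(default_factory=list)


def find_spikes(
    tickets: list[Ticket], now: int, window: int = 15, threshold: int = 3
) -> dict[str, list[Ticket]]:
    """Group recent open tickets by topic; keep groups at or over threshold."""
    groups: dict[str, list[Ticket]] = defaultdict(list)
    for ticket in tickets:
        if ticket.status == "open" and now - ticket.minute <= window:
            groups[ticket.topic].append(ticket)
    return {t: group for t, group in groups.items() if len(group) >= threshold}


def open_incident(topic: str, group: list[Ticket]) -> list[tuple[str, str]]:
    """Return the (hypothetical) actions to take, in order."""
    actions = [
        ("jira.create_issue", f"{len(group)} tickets about {topic}"),
        ("slack.post", f"Possible incident: {topic}"),
    ]
    actions += [
        ("ticket.reply", f"#{t.id}: we are working on this") for t in group
    ]
    return actions


def close_incident(group: list[Ticket], cause: str) -> None:
    """After the fix ships, close each ticket with a note on the cause."""
    for ticket in group:
        ticket.notes.append(cause)
        ticket.status = "closed"


tickets = [
    Ticket(1, "login", 50), Ticket(2, "login", 55), Ticket(3, "login", 58),
    Ticket(4, "billing", 59), Ticket(5, "login", 10),
]
spikes = find_spikes(tickets, now=60)
print({t: [x.id for x in g] for t, g in spikes.items()})  # {'login': [1, 2, 3]}
```

Ticket 5 shares the topic but arrived outside the window, so it stays out of the incident.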

Zendesk is also building a router to send each task to the right place. Simple requests, like working out what a customer is asking for, take one call to Sonnet. Harder ones go through a longer process where the agent plans its steps before acting. After each run, the agent reviews its own work and saves what it learned as a skill it can use next time.
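
A minimal sketch of such a router, assuming tasks arrive already labeled with a kind. The review step runs after each run. The prompts, the task kinds, and the in-memory skill store are hypothetical, and llm stands in for any function that sends a prompt to the model and returns text.

```python
from typing import Callable

# Hypothetical: task kinds that a single model call can handle.
SIMPLE_KINDS = {"intent_detection"}


class Router:
    def __init__(self, llm: Callable[[str], str]) -> None:
        self.llm = llm
        self.skills: dict[str, list[str]] = {}  # Lessons saved per task kind.

    def handle(self, kind: str, request: str) -> str:
        if kind in SIMPLE_KINDS:
            results = [self.llm(f"answer: {request}")]
        else:
            results = self._plan_and_act(kind, request)

        # Review: save what was learned as a skill for next time.
        lesson = self.llm("review: " + " | ".join(results))
        self.skills.setdefault(kind, []).append(lesson)
        return results[-1]

    def _plan_and_act(self, kind: str, request: str) -> list[str]:
        # Plan: include lessons saved from earlier runs of the same kind.
        lessons = "\n".join(self.skills.get(kind, []))
        plan = self.llm(f"plan: {request}\n{lessons}")
        steps = [line for line in plan.splitlines() if line.strip()]
        if not steps:
            raise ValueError("the model returned an empty plan")

        # Act: one call per planned step.
        return [self.llm(f"act: {step}") for step in steps]


def stub_llm(prompt: str) -> str:
    """Canned replies keyed on the prompt prefix, for illustration only."""
    replies = {
        "answer": "refund_request",
        "plan": "check policy\nreply to customer",
        "act": "done",
        "review": "check the purchase date first",
    }
    return replies[prompt.split(":", 1)[0]]


router = Router(stub_llm)
print(router.handle("intent_detection", "I want my money back"))  # refund_request
print(router.handle("warranty_claim", "Screen cracked after a month"))  # done
```

With a two-step plan, the longer path makes three model calls before the review against one for the simple path, which is why sending each task down the right path affects cost per task.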

Customers decide which actions each agent is allowed to take. Zendesk is also shipping ways to watch and test agents, including a log of every tool call, simulated conversations, and A/B testing. “Our customers are asking for exactly the same things we need internally,” Kathuria said. “A lot more agent observability, and how to test these agents in production.”
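
Permissions and the tool call log can share one checkpoint. A minimal sketch, assuming every tool call passes through a single wrapper; the class, tool names, and log fields are hypothetical rather than Zendesk’s design.

```python
from typing import Any, Callable


class GuardedTools:
    """Runs only customer-approved tools and logs every attempted call."""

    def __init__(
        self, tools: dict[str, Callable[..., Any]], allowed: set[str]
    ) -> None:
        self.tools = tools
        self.allowed = allowed
        self.log: list[dict[str, Any]] = []

    def call(self, name: str, **args: Any) -> Any:
        # Log before running so denied and failed calls are recorded too.
        entry = {"tool": name, "args": args, "status": "denied"}
        self.log.append(entry)
        if name not in self.allowed:
            raise PermissionError(f"{name} is not allowed for this agent")
        try:
            result = self.tools[name](**args)
        except Exception:
            entry["status"] = "error"
            raise
        entry["status"] = "ok"
        return result


# Hypothetical tools; this agent may reply but may not issue refunds.
guard = GuardedTools(
    tools={
        "reply": lambda ticket, text: f"replied to {ticket}",
        "refund": lambda ticket, amount: f"refunded {amount}",
    },
    allowed={"reply"},
)

guard.call("reply", ticket=7, text="We are on it.")
try:
    guard.call("refund", ticket=7, amount=20)
except PermissionError:
    pass

print([(e["tool"], e["status"]) for e in guard.log])
# [('reply', 'ok'), ('refund', 'denied')]
```

Enforcing the check in code rather than in the agent’s instructions means a disallowed action is blocked even if the model asks for it.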

The outcome

1 million agent executions in seven weeks

In the first seven weeks of early access, custom agents ran 1 million times. General availability is planned for Zendesk’s AI Summit in November, and several large customers are preparing to move much more volume onto the agents. “We have four or five customers who are going to run 20 million tickets through these agents powered by Claude every year,” Kathuria said.

Across customers running custom agents, automated resolution has gone up by as much as 10%. Zendesk calls its long-term goal an Autonomous Service Workforce, where AI handles 80% or more of customer and employee requests and people handle the rest with help from AI. Next, it plans to offer more specialized agents built for specific industries and types of work.

“The era of generic, one-size-fits-all AI agents is over. The best agents are specialists: deeply grounded in the work, the industry, and the business they serve,” said Shashi Upadhyay, President of Product, Engineering and AI at Zendesk. “Our custom agents powered by Claude are taking on more complex work, earning trust, and driving more measurable impact for our customers.”
