Case study | Claude Platform

How Zingage automates care coordination for 400+ home care agencies with Claude

Industry: Healthcare
Company size: Startup
Product: Claude Platform
Location: North America

82% reduction in after-hours labor costs at one Medicaid agency
Under 40 minutes from caregiver call-out to confirmed replacement

Home care is a 24/7 operation that runs on phone calls, last-minute staffing changes, and complex regulatory compliance. Zingage, an AI agent platform built specifically for home-based care, automates the operational back office for agencies across private pay, Medicaid, hospice, and skilled nursing models.

With Claude powering its reasoning layer, Zingage delivered:

  • 82% reduction in after-hours labor costs at one Medicaid agency, with shift coverage maintained at 98%
  • 35% growth in biweekly revenue, from $96K to $130K, within six months of deployment at a private pay agency
  • Average issue resolution under 5 minutes, down from 20–30 minutes of manual coordination
  • Growth from 4,000 to 8,000 managed care hours per week at one agency, with the same team size
  • 97%+ automation rate on targeted workflows once fully deployed
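A quick check of how these figures relate, using only the rounded numbers listed above. It assumes the 4,000 and 8,000 hour figures are before-and-after values, and it treats "under 5 minutes" as an upper bound against the 20-minute low end of the manual range.

```latex
% Revenue growth, from the rounded $96K and $130K figures
\frac{130 - 96}{96} = \frac{34}{96} \approx 0.354 \approx 35\%

% Assumption: 4,000 and 8,000 are before-and-after weekly hours
\frac{8000}{4000} = 2 \quad \text{(twice the hours for the same team size)}

% Assumption: new average t < 5 min, manual baseline of at least 20 min
1 - \frac{t}{20} > 1 - \frac{5}{20} = 75\%
```

On those readings, resolution time fell by more than three quarters even against the fastest manual baseline.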

The challenge

Staffing crises at midnight, with no one to call

Before Zingage, home care agencies managed round-the-clock operations with overextended teams. When a caregiver called out sick for a night shift, a manager had to wake up, manually check the electronic medical record (EMR) for available replacements, call ten caregivers one by one, reach voicemail on seven of them, and document the entire process for Medicaid compliance. “Agencies had managers sleeping next to their phones, running five-person on-call rotations costing $300K or more per year just to fill last-minute call-outs,” said Victor Hunt, CEO at Zingage.

The consequences of missed shifts were serious. No-call, no-shows often went undetected until a client’s family called to ask where the caregiver was. Overnight calls from clients went to voicemail and sat there until morning. And every interaction, schedule change, and incident had to be documented correctly in the EMR for audit readiness and fraud prevention, work that fell on already-strained staff.

“Caregivers calling out are often stressed, embarrassed, or dealing with a genuine emergency, and clients’ family members are scared,” Hunt said. “The AI has to meet people where they are emotionally, not just process a transaction.”

The solution

A zero-defect environment required a different kind of AI

Healthcare raised the bar for what Zingage needed from its underlying model. The platform handles protected health information (PHI), operates under HIPAA requirements, and takes irreversible actions in production systems: updating medical records, committing caregivers to shifts, and flagging potential abuse incidents.

“We’re not integrating a chatbot,” Hunt explained. “We’re deploying agents that take consequential action in production systems.” 

Zingage evaluated both Sonnet 4.5 and Opus 4.5 and found that Sonnet offered the best balance of cost, quality, and latency for most of its workflows. Claude stood out for its structured tool calling, which gave Zingage the precision to orchestrate across an EMR, a phone system, and multiple communication channels while keeping PHI properly contained.
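One way structured tool calling can help contain PHI is sketched here: the tool accepts only opaque IDs, and the application builds the outbound text from a fixed set of fields. The name, description, and input_schema layout follows Claude’s tool-definition format. The tool name send_shift_offer, the record fields, and the validation helper are hypothetical and are not Zingage’s implementation.

```python
from typing import Any

# Hypothetical tool: the model may pass IDs, but no free text.
SEND_SHIFT_OFFER: dict[str, Any] = {
    "name": "send_shift_offer",
    "description": "Text an open shift to a caregiver. Accepts IDs only.",
    "input_schema": {
        "type": "object",
        "properties": {
            "caregiver_id": {"type": "string"},
            "shift_id": {"type": "string"},
        },
        "required": ["caregiver_id", "shift_id"],
    },
}

# Hypothetical stand-in for an EMR record, with placeholder values.
SHIFTS = {
    "s-101": {"start": "08:00", "area": "zone A", "client_name": "CLIENT-X"},
}


def validate_input(tool: dict[str, Any], tool_input: dict[str, Any]) -> list[str]:
    """Return a list of missing or undeclared keys (value types are not checked)."""
    schema = tool["input_schema"]
    missing = set(schema["required"]) - set(tool_input)
    extra = set(tool_input) - set(schema["properties"])
    problems = [f"missing: {key}" for key in sorted(missing)]
    problems += [f"unexpected: {key}" for key in sorted(extra)]
    return problems


def send_shift_offer(tool_input: dict[str, Any]) -> str:
    """Build the outbound message; a real handler would pass it to an SMS provider."""
    problems = validate_input(SEND_SHIFT_OFFER, tool_input)
    if problems:
        raise ValueError("; ".join(problems))
    shift = SHIFTS[tool_input["shift_id"]]
    # Only the start time and area are read; client_name never reaches the text.
    return f"Open shift at {shift['start']} in {shift['area']}. Reply YES to accept."


print(send_shift_offer({"caregiver_id": "c-7", "shift_id": "s-101"}))
# Open shift at 08:00 in zone A. Reply YES to accept.
```

The design choice is that the model decides whom to contact, while ordinary code decides which fields leave the record.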

Claude’s contextual reasoning also enabled Zingage to build agents that weigh genuine tradeoffs, such as whether to contact a dementia patient’s family or silently restaff the shift, rather than pattern-matching to the most common response. “Building on Claude was a different experience than working with other models,” Hunt said. “The reasoning capability meant we could give our agents genuinely complex, ambiguous situations and trust that they would navigate them sensibly.”

How Zingage coordinates care in real time

Zingage operates inside the agency’s electronic medical record: it reads caregiver profiles, writes shift notes, updates schedules, and posts visit documentation directly in the systems agencies already use. Because every action happens natively in the EMR, each one is immediately visible to the agency’s existing workflows and audit systems, with no synchronization layer to introduce errors or delays.
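A minimal sketch of why writing directly to the system of record matters, assuming an in-memory SQLite database as a stand-in for the EMR. The tables, columns, and assign_shift function are hypothetical; a real EMR would expose its own interface, and whether it offers transactions like this one is an assumption.

```python
import sqlite3

# Assumption: SQLite stands in for the EMR; both tables are hypothetical.
emr = sqlite3.connect(":memory:")
emr.executescript("""
    CREATE TABLE shifts (id TEXT PRIMARY KEY, caregiver_id TEXT);
    CREATE TABLE audit_log (shift_id TEXT, actor TEXT, action TEXT);
    INSERT INTO shifts VALUES ('s-101', NULL);
""")


def assign_shift(db: sqlite3.Connection, shift_id: str,
                 caregiver_id: str, actor: str) -> bool:
    """Fill an open shift and record the change in one transaction."""
    with db:  # commits on success, rolls back if an exception is raised
        cursor = db.execute(
            "UPDATE shifts SET caregiver_id = ? "
            "WHERE id = ? AND caregiver_id IS NULL",
            (caregiver_id, shift_id),
        )
        if cursor.rowcount == 0:
            return False  # the shift is already filled or does not exist
        db.execute(
            "INSERT INTO audit_log VALUES (?, ?, ?)",
            (shift_id, actor, f"assigned {caregiver_id}"),
        )
    return True


print(assign_shift(emr, "s-101", "c-7", "agent"))        # True
print(assign_shift(emr, "s-101", "c-9", "coordinator"))  # False
```

With a single copy of the schedule, the second assignment sees the first and is refused. Two copies joined by a delayed sync could each accept a different caregiver.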

A real example illustrates the system in action. At 1:45 AM, a caregiver at a private pay agency called to say she couldn’t make her morning shift. Zingage’s voice agent answered, recognized the caregiver, confirmed which shift was affected, and passed the details to its coordination system.

Within minutes, Zingage had queried the EMR, identified the patient’s care requirements, and begun outreach, texting 23 caregivers and making AI-powered phone calls to qualified replacements. By 3:36 AM, a replacement was confirmed and assigned in the EMR, and shift notes were posted. The agency’s team arrived to find the problem already solved.
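The call-out flow (find qualified caregivers, reach out, assign, document) can be sketched as a short loop. The data classes, the skill-matching rule, and the offer callback are hypothetical. The sketch also contacts candidates one at a time for simplicity; the order and concurrency of Zingage’s outreach are not described here.

```python
from dataclasses import dataclass, field
from typing import Callable, Optional


# Hypothetical records; a real EMR has far richer caregiver and shift data.
@dataclass
class Caregiver:
    id: str
    skills: frozenset[str]
    available: bool


@dataclass
class Shift:
    id: str
    required_skills: frozenset[str]
    caregiver_id: Optional[str]
    notes: list[str] = field(default_factory=list)


def handle_call_out(shift: Shift, roster: list[Caregiver],
                    offer: Callable[[Caregiver], bool]) -> Optional[str]:
    """Reassign the shift to the first qualified caregiver who accepts."""
    absent = shift.caregiver_id
    shift.caregiver_id = None
    shift.notes.append(f"{absent} called out")
    # Assumption: "qualified" means available and covering every required skill.
    candidates = [
        c for c in roster
        if c.id != absent and c.available and shift.required_skills <= c.skills
    ]
    for candidate in candidates:
        accepted = offer(candidate)  # hypothetical text or phone outreach
        outcome = "accepted" if accepted else "declined"
        shift.notes.append(f"offered to {candidate.id}: {outcome}")
        if accepted:
            shift.caregiver_id = candidate.id
            return candidate.id
    shift.notes.append("unfilled: needs escalation")
    return None


roster = [
    Caregiver("c-1", frozenset({"transfers"}), True),  # the caregiver calling out
    Caregiver("c-2", frozenset(), True),               # lacks the required skill
    Caregiver("c-3", frozenset({"transfers"}), True),
    Caregiver("c-4", frozenset({"transfers", "meals"}), True),
]
shift = Shift("s-101", frozenset({"transfers"}), "c-1")
print(handle_call_out(shift, roster, lambda c: c.id == "c-4"))  # c-4
```

Writing a note at each step means the documentation is produced as the work happens instead of being reconstructed afterward.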

A more complex scenario shows the reasoning at work. A patient fell at home on a Saturday evening, and after EMS responded and cleared her, she refused hospital transport. Zingage escalated to the on-call administrator and, when no response came, made a judgment call: a fall requiring EMS, with an elderly patient home alone, warranted notifying the patient’s son. Zingage coordinated a wellness check, updated the family, and documented every step. The incident took fifty-six minutes, with no human administrator involved.
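The escalate-then-fall-back shape of that incident might look like this sketch. The Incident fields, the page_admin callback, and the timeout are hypothetical, and a fixed two-condition rule is swapped in where Zingage’s agent made a contextual judgment.

```python
import asyncio
from dataclasses import dataclass
from typing import Awaitable, Callable


@dataclass
class Incident:
    # Hypothetical fields, drawn from the two factors in the scenario.
    ems_responded: bool
    home_alone: bool


async def escalate(incident: Incident,
                   page_admin: Callable[[], Awaitable[None]],
                   timeout_s: float) -> list[str]:
    """Page the administrator, fall back on timeout, and return the step log."""
    log = ["paged on-call administrator"]
    try:
        # page_admin is assumed to return once the administrator acknowledges.
        await asyncio.wait_for(page_admin(), timeout_s)
    except asyncio.TimeoutError:
        log.append("no response from administrator")
    else:
        log.append("administrator took over")
        return log
    # Assumption: this fixed rule stands in for the model's reasoning.
    if incident.ems_responded and incident.home_alone:
        log += ["notified family contact", "coordinated wellness check"]
    else:
        log.append("queued for follow-up")
    return log


async def silent_admin() -> None:
    await asyncio.sleep(60)  # simulates a page that goes unanswered


steps = asyncio.run(escalate(Incident(True, True), silent_admin, timeout_s=0.05))
print(steps)
```

The human is asked first, and the agent acts on its own only after the wait expires.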

The system handles multilingual calls natively, detecting language directly from the caller’s speech. English and Spanish are fully live, with additional languages in development.
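A small sketch of the routing step that could follow detection, assuming an upstream speech component supplies a language code and a confidence score. The threshold, route names, and both fallback paths are hypothetical; only the two live languages come from the text above.

```python
LIVE_LANGUAGES = {"en", "es"}  # English and Spanish


def route_call(language: str, confidence: float, threshold: float = 0.8) -> str:
    """Pick a handler for the call; the threshold and route names are hypothetical."""
    if confidence < threshold:
        return "ask_caller"        # assumption: confirm the language before continuing
    if language in LIVE_LANGUAGES:
        return f"voice_agent:{language}"
    return "human_coordinator"     # assumption: hand off languages not yet live


print(route_call("es", 0.95))  # voice_agent:es
print(route_call("en", 0.40))  # ask_caller
```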

“When the underlying reasoning is strong, the weakest link quickly becomes the instructions you give it,” Hunt said. “That pushed us to get much more rigorous about how we document workflows and edge cases, which ultimately made the whole system better.”

The outcome

Agencies shift from reactive to strategic

The impact shows up across cost, revenue, and capacity. One enterprise Medicaid agency cut after-hours labor costs by 82% while maintaining 98% shift coverage, replacing a $300K-per-year on-call rotation at a fraction of the cost. A Senior Helpers franchise grew biweekly revenue by 35% within six months because responding immediately to every client inquiry, including after hours, captured business that previously went to voicemail or a competitor.

One agency owner who had recently lost her Director of Operations came into the office one morning to find a new overnight shift on the schedule that nobody on her team had added. A client had called after hours needing help. Previously, that call would have gone to voicemail. Instead, Zingage answered, found a qualified caregiver, confirmed availability, and wrote the shift directly into the EMR. The agency gained twelve new billable hours, and the owner was never woken up.

The most consistent change customers describe is operational: their teams stop firefighting and start planning. “The people running these agencies can redirect their energy toward growing the business and improving care quality rather than putting out fires,” Hunt said. “Agencies can now run true 24/7 operations without burning out their teams.”

What’s next

Zingage is expanding beyond care coordination into every major operational function of a home care agency: front-office intake, recruiting, client engagement, compliance monitoring, and revenue cycle management. The goal is a connected system that covers the full lifecycle of care delivery, from the moment a caregiver applies to the moment a shift is billed.

“Running Claude in production at scale every day has sharpened our own thinking about what good agentic AI looks like,” Hunt said. “That compounds over time in ways that are hard to overstate.”
