Case study | Claude Platform
Zoom AI Companion boosts user engagement and satisfaction with Claude
Zoom, the AI-first work platform, brings AI-driven collaboration and productivity to millions of users around the world and uses Claude alongside other third-party models as part of its federated approach. After Zoom added Claude to that approach, Zoom AI Companion, the company’s AI assistant, achieved a 14% accuracy improvement in meeting summaries, based on Zoom’s internal testing.
The hybrid work dilemma
The surge in remote work brought a new set of challenges for businesses, particularly in managing time and productivity. A survey from Morning Consult, commissioned by Zoom, highlighted the extent of these issues:
- 82% of leaders and 72% of employees reported insufficient time between meetings or chats to complete tasks
- Over one-third of leaders (35%) spend three or more hours daily on in-person meetings or email
- At the same time, 84% of leaders whose teams use AI reported faster task completion and increased productivity
Zoom identified a critical need: streamlining workflows so users can focus on tasks that require human creativity and strategic thinking. The company saw generative AI as a potential solution.
Transforming meetings into productivity powerhouses
“The quality of our AI features has improved dramatically thanks to our ability to quickly integrate with the new models from Claude. We’re seeing much higher user engagement and satisfaction, particularly with our automated meeting summaries and AI-assisted document creation,” said Will Siegelin, Product Manager at Zoom.
Zoom AI Companion, powered by Anthropic’s Claude and other third-party models, directly addresses the time management and productivity challenges of hybrid work. By automating routine tasks and enhancing collaboration, AI Companion helps users “work happy” while boosting efficiency. Here’s how:
- Meeting Summaries: Claude helps generate high-quality, automated recaps and next steps, allowing participants to stay fully engaged during meetings without worrying about note-taking. This tackles the issue of time lost to meetings, as employees can focus on strategic discussions rather than documentation.
- In-Meeting Questions: Users can easily catch up on missed parts of meetings by asking AI Companion questions like “What were the key points just discussed?” or “Was my name mentioned?” This feature helps combat the fatigue and distraction often associated with back-to-back meetings.
- Meeting Next Steps: Claude helps generate high-quality, automated recaps and next steps so that participants can stay fully engaged.
- Zoom Docs: Claude helps transform meeting content into actionable collaborative documents, wikis, and plans. This streamlines time-consuming post-meeting follow-ups and documentation, easing the shortage of time between meetings to complete tasks.
- Meeting Prep: By analyzing previous communications, Claude helps craft agendas and pose questions for future meetings. This feature makes meetings more productive and can reduce the overall time spent in them, a key concern highlighted in the Morning Consult survey.
The impact of these AI-driven features has been significant. “Partnering with Anthropic, along with other LLMs as part of our federated approach, has allowed us to keep rapidly innovating and respond to customer requests for new features quickly, which really differentiates us in the market,” said Siegelin.
This agility in development and deployment has led to tangible outcomes:
- A 14% improvement in meeting summary accuracy in Zoom’s internal testing, enhancing the quality of post-meeting documentation
- Rapid integration of new AI models, with features enhanced within two weeks of a model’s release
- Increased user engagement and satisfaction


Selecting Claude for trusted, high-quality AI integration
Zoom chose to integrate Claude because of its accuracy, quality, and safety features, which align with the company’s commitment to responsible AI. Zoom deployed Claude 3.5 Sonnet within two weeks of its release, demonstrating the company’s agility in adopting new AI technology. This rapid adoption put Zoom’s customers among the first to benefit from the model’s capabilities while maintaining a secure foundation for AI Companion.
Anthropic’s focus on safety and human-driven development resonated with Zoom’s approach to responsible AI. Claude’s capabilities enabled Zoom to develop new AI features quickly without compromising quality or security, supporting the company’s mission to deliver innovative, reliable solutions for businesses of all sizes.
Siegelin notes, “Deploying Claude models as part of our federated approach allows us to offer more enterprise-grade AI capabilities while meeting our largest customers’ high standards for intelligence, reliability and security.”
The future of AI-enhanced collaboration
Zoom plans to expand AI Companion features, focusing on cross-cultural communication. Xuedong Huang, Zoom’s Chief Technology Officer, says, “We’re exploring ways to use Claude to break down language barriers in global meetings and automatically generate culturally nuanced communications. Our goal is to make Zoom an AI-first productivity hub that adapts to each user’s unique needs.”
“In the era of AI, we’re empowering humans to work happier, collaborate better, and focus on what truly matters. The future of work isn’t about AI replacing us; it’s about AI helping us unlock our full potential.”
Xuedong Huang, CTO
